---
title: Apps
url: https://platform.claude.com/docs/en/api/compliance/apps
---

# Apps

## Apps › Chats

### List chats

**GET** `/v1/compliance/apps/chats`

Lists chat metadata, with filters for targeted compliance review.
Results are sorted chronologically (time ascending) by the `order_by`
key, with ties broken by `id`.

Incremental polling with `order_by=updated_at` returns a chat again
after it receives a new message, is moved into or out of a project, or
is deleted in claude.ai. A chat is not guaranteed to be returned again
after other edits, such as a rename.

**Deprecation notice:** Combining `user_ids[]` with any `updated_at.*`
filter is deprecated and will be rejected with HTTP 400 after
2026-09-22. For incremental polling by update time, omit `user_ids[]`
and set `order_by=updated_at` with `after_id` cursor pagination. This
returns the same chats across the whole organization in a single
request stream. For per-user listing, use `created_at.*` filters (or
no time filter) with the default `order_by`. `user_ids[]` with
`order_by=updated_at` is already rejected.
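
A minimal sketch of one such polling request, assuming `curl` is available and the key is in `ANTHROPIC_COMPLIANCE_API_KEY`. The helper name `fetch_updated_chats` and the page size of 1000 are illustrative choices, not part of the API.

```bash
# Hypothetical helper: fetch one org-wide page of chats ordered by update time.
# Usage: fetch_updated_chats [CURSOR]
fetch_updated_chats() {
  local cursor="${1:-}"
  # user_ids[] is omitted on purpose: order_by=updated_at is org-wide only.
  set -- --data-urlencode 'order_by=updated_at' --data-urlencode 'limit=1000'
  # Resume after a saved last_id, passed through unchanged because it is opaque.
  if [ -n "$cursor" ]; then
    set -- "$@" --data-urlencode "after_id=$cursor"
  fi
  curl -sS --fail -G https://api.anthropic.com/v1/compliance/apps/chats \
      -H 'anthropic-version: 2026-10-21' \
      -H "Authorization: Bearer $ANTHROPIC_COMPLIANCE_API_KEY" \
      "$@"
}
```

A poller would typically save the most recent non-null `last_id` and pass it as `CURSOR` on the next run. Because the same chat can be returned again after an update, storing results keyed by `id` avoids duplicates.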

#### Query parameters

- `after_id: optional string`

  Pagination cursor for retrieving the next page of results. To paginate, pass the `last_id` value from the most recent response. Clients should treat this value as an opaque string and not attempt to parse or interpret its contents, as the format may change without notice.

- `before_id: optional string`

  Pagination cursor for retrieving the previous page of results. To paginate, pass the `first_id` value from the most recent response. Only supported for per-user queries (`user_ids[]` set); org-wide queries do not accept `before_id`. Clients should treat this value as an opaque string and not attempt to parse or interpret its contents, as the format may change without notice.

- `created_at: optional object`

  - `gt: optional string`

    Filter chats created after this time (RFC 3339 format)

    format: date-time

  - `gte: optional string`

    Filter chats created at or after this time (RFC 3339 format)

    format: date-time

  - `lt: optional string`

    Filter chats created before this time (RFC 3339 format)

    format: date-time

  - `lte: optional string`

    Filter chats created at or before this time (RFC 3339 format)

    format: date-time

- `limit: optional number`

  Maximum number of results per page (default: 100, max: 1000)

  default: 100, minimum: 1, maximum: 1000

- `order_by: optional "created_at" or "updated_at"`

  Sort key for results. `created_at` (default) sorts by chat creation time. `updated_at` sorts by last update time and is only supported for org-wide queries (omit `user_ids[]`). For org-wide queries, any time filter must match the sort key: `created_at.*` filters require `order_by=created_at`, and `updated_at.*` filters require `order_by=updated_at`.

  default: created_at

  - `"created_at"`

  - `"updated_at"`

- `"organization_ids[]": optional array of string`

  Filter by organization IDs (accepts `org_...` or organization UUID). Enumerate IDs via `GET /v1/compliance/organizations`.

- `"project_ids[]": optional array of string`

  Filter by project IDs. Enumerate IDs via `GET /v1/compliance/apps/projects`. A project whose `is_coordinated` is true holds no chats, so including its ID adds no results. Requires `user_ids[]`; not supported for org-wide queries.

- `updated_at: optional object`

  - `gt: optional string`

    Filter chats updated after this time (RFC 3339 format). Combining `updated_at` filters with `user_ids[]` is deprecated and will be rejected after 2026-09-22; for `updated_at`-windowed polling, omit `user_ids[]` and use `order_by=updated_at` with `after_id` pagination.

    format: date-time

  - `gte: optional string`

    Filter chats updated at or after this time (RFC 3339 format). Combining `updated_at` filters with `user_ids[]` is deprecated and will be rejected after 2026-09-22; for `updated_at`-windowed polling, omit `user_ids[]` and use `order_by=updated_at` with `after_id` pagination.

    format: date-time

  - `lt: optional string`

    Filter chats updated before this time (RFC 3339 format). Combining `updated_at` filters with `user_ids[]` is deprecated and will be rejected after 2026-09-22; for `updated_at`-windowed polling, omit `user_ids[]` and use `order_by=updated_at` with `after_id` pagination.

    format: date-time

  - `lte: optional string`

    Filter chats updated at or before this time (RFC 3339 format). Combining `updated_at` filters with `user_ids[]` is deprecated and will be rejected after 2026-09-22; for `updated_at`-windowed polling, omit `user_ids[]` and use `order_by=updated_at` with `after_id` pagination.

    format: date-time

- `"user_ids[]": optional array of string`

  Filter to chats created by specific users (max 10 per request). Omit for an org-wide query. Enumerate IDs via `GET /v1/compliance/organizations/{org_uuid}/users`. Passing `user_ids[]` together with any `updated_at.*` filter is deprecated and will be rejected after 2026-09-22. For `updated_at`-windowed polling, omit `user_ids[]` and use `order_by=updated_at` with `after_id` pagination.

  maxItems: 10
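
The parameters above can be combined for a per-user query over a creation-time window, roughly as sketched here. The helper name `list_user_chats` is hypothetical, and the dotted query keys (`created_at.gte`, `created_at.lt`) are an assumption based on the `created_at.*` notation used in this section.

```bash
# Hypothetical helper: list chats created in [START, END) by up to 10 users.
# Usage: list_user_chats START END USER_ID...
list_user_chats() {
  local start="$1" end="$2" count id
  shift 2
  # user_ids[] accepts at most 10 entries per request.
  if [ "$#" -lt 1 ] || [ "$#" -gt 10 ]; then
    echo "pass between 1 and 10 user IDs" >&2
    return 2
  fi
  # Append one user_ids[] argument per ID, then drop the bare IDs.
  count="$#"
  for id in "$@"; do
    set -- "$@" --data-urlencode "user_ids[]=$id"
  done
  shift "$count"
  # Assumption: nested filters are sent as dotted keys such as created_at.gte.
  curl -sS --fail -G https://api.anthropic.com/v1/compliance/apps/chats \
      -H 'anthropic-version: 2026-10-21' \
      -H "Authorization: Bearer $ANTHROPIC_COMPLIANCE_API_KEY" \
      --data-urlencode "created_at.gte=$start" \
      --data-urlencode "created_at.lt=$end" \
      "$@"
}
```

For example: `list_user_chats 2025-06-01T00:00:00Z 2025-07-01T00:00:00Z user_xyz456`. The request keeps the default `order_by` and uses no `updated_at.*` filter, so it avoids the deprecated combination.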

#### Headers

- `"anthropic-version": string`

  The version of the Claude API to use. Send an available version on every request. A request that sends any other value, including an empty one, returns a 400 error. This endpoint treats a request that omits this header as version `2023-06-01`; some other Compliance API endpoints return a 400 error instead.

  See [API versions](https://platform.claude.com/docs/en/api/versioning?sdk=http) for the available versions.

- `"x-api-key": optional string`

#### Returns

- `data: array of object`

  List of chat metadata sorted chronologically by the request's `order_by` key (default `created_at`), with ties broken by `id`. A page can hold fewer than `limit` chats, even none, while `has_more` is true.

  - `id: string`

    Chat ID

  - `created_at: string`

    Creation timestamp

    format: date-time

  - `deleted_at: string or null`

    Deletion timestamp, if the chat was deleted

    format: date-time

  - `href: string`

    URL to view this chat in claude.ai

  - `model: string or null`

    Model selected for this chat (e.g. 'claude-opus-5'). May be null for legacy chats that never had a model recorded.

  - `name: string`

    Chat name. Empty when `deleted_at` is set.

  - `organization_uuid: string`

    UUID of the organization this chat belongs to

  - `project_id: string or null`

    ID of the project this chat belongs to, if any

  - `tags: map[string]`

    The tags set on the chat itself, as a map from each tag key's text to its value's text. A project's tags aren't included. Empty when the chat has no tags, when `deleted_at` is set, while the chat is in a project, or when its tags aren't served, so an empty map doesn't always mean that the chat has no tags.

  - `updated_at: string`

    Last update timestamp. Updated when the chat receives a new message, is moved into or out of a project, or is deleted in claude.ai. Other edits, such as renaming the chat, are not guaranteed to change it.

    format: date-time

  - `user: object or null`

    The user who created the chat. Null when the API key is restricted to one organization and the creator is no longer a member of it.

    - `id: string`

      User identifier

    - `email_address: string`

      User's email address

  - `organization_id: string`

    **Deprecated**

    ID of the organization this chat belongs to

- `first_id: string or null`

  Opaque pagination cursor for the start of the current result set. Pass as `before_id` on the next request to page backwards. Backward pagination is only supported for per-user queries (`user_ids[]` set); org-wide queries do not accept `before_id`. Clients should treat this value as an opaque string and not attempt to parse or interpret its contents, as the format may change without notice. Set whenever `has_more` is true, even on an empty page.

- `has_more: boolean`

  Whether more records may exist beyond the current result set

- `last_id: string or null`

  Opaque pagination cursor for the end of the current result set. Pass as `after_id` on the next request to page forwards. Clients should treat this value as an opaque string and not attempt to parse or interpret its contents, as the format may change without notice. Set whenever `has_more` is true, even on an empty page.
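
Because a page can be short or empty while `has_more` is true, a pagination loop should stop on `has_more` rather than on the size of `data`. A minimal sketch, assuming `curl` and `jq` are installed; the helper name `list_all_chats` is hypothetical.

```bash
# Hypothetical helper: print every chat as one JSON object per line.
list_all_chats() {
  local cursor="" page
  while :; do
    set -- --data-urlencode 'limit=1000'
    # The first request has no cursor; later ones pass last_id as after_id.
    if [ -n "$cursor" ]; then
      set -- "$@" --data-urlencode "after_id=$cursor"
    fi
    page=$(curl -sS --fail -G https://api.anthropic.com/v1/compliance/apps/chats \
        -H 'anthropic-version: 2026-10-21' \
        -H "Authorization: Bearer $ANTHROPIC_COMPLIANCE_API_KEY" \
        "$@") || return 1
    printf '%s' "$page" | jq -c '.data[]'
    # Stop only when has_more is false; an empty page is not the end.
    [ "$(printf '%s' "$page" | jq -r '.has_more')" = "true" ] || break
    # last_id is set whenever has_more is true, even on an empty page.
    cursor=$(printf '%s' "$page" | jq -r '.last_id')
  done
}
```

For example, `list_all_chats > chats.jsonl` writes one chat per line.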

#### Example

```bash
curl https://api.anthropic.com/v1/compliance/apps/chats \
    -H 'anthropic-version: 2026-10-21' \
    -H "Authorization: Bearer $ANTHROPIC_COMPLIANCE_API_KEY"
```

##### Response (200)

```json
{
  "data": [
    {
      "id": "claude_chat_abc123",
      "name": "Product Requirements Discussion",
      "created_at": "2025-06-07T08:09:10Z",
      "updated_at": "2025-06-07T09:10:11Z",
      "organization_id": "org_abc123",
      "organization_uuid": "abcdef01-2345-6789-abcd-ef0123456789",
      "project_id": "claude_proj_xyz789",
      "model": "claude-opus-5",
      "user": {
        "id": "user_xyz456",
        "email_address": "user@example.com"
      },
      "tags": {},
      "href": "https://claude.ai/chat/abcdef01-2345-6789-abcd-ef0123456789"
    }
  ],
  "has_more": false,
  "first_id": "eyJrIjogImNyZWF0ZWRfYXQiLCAidCI6ICIyMDI1LTA2LTA3VDA4OjA5OjEwKzAwOjAwIiwgImlkIjogImFiY2RlZjAxLTIzNDUtNjc4OS1hYmNkLWVmMDEyMzQ1Njc4OSJ9",
  "last_id": "eyJrIjogImNyZWF0ZWRfYXQiLCAidCI6ICIyMDI1LTA2LTA3VDA4OjA5OjEwKzAwOjAwIiwgImlkIjogImFiY2RlZjAxLTIzNDUtNjc4OS1hYmNkLWVmMDEyMzQ1Njc4OSJ9"
}
```

### Delete chat

**DELETE** `/v1/compliance/apps/chats/{claude_chat_id}`

Permanently deletes a chat and all associated messages and
files. This is a destructive operation that cannot be undone.

A chat's remote sessions are deleted first. If that deletion cannot be
confirmed, the request returns a 503 with error code
`chat_delete_remote_sessions_unconfirmed` and leaves the chat unchanged.
You can retry the request.
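
One way to retry only that case is sketched here. The helper name `delete_chat`, the limit of five attempts, and the backoff delays are illustrative.

```bash
# Hypothetical helper: delete a chat, retrying the unconfirmed-deletion 503.
# Prints the final response and succeeds only on HTTP 200.
delete_chat() {
  local chat_id="$1" attempt=1 response http_code
  while :; do
    # -i includes the response headers; -w appends the HTTP status code as the last line of output.
    response=$(curl -sS -i -w '\n%{http_code}' -X DELETE \
        "https://api.anthropic.com/v1/compliance/apps/chats/$chat_id" \
        -H 'anthropic-version: 2026-10-21' \
        -H "Authorization: Bearer $ANTHROPIC_COMPLIANCE_API_KEY") || return 1
    http_code=$(printf '%s\n' "$response" | tail -n 1)
    # Look for the error code anywhere in the response.
    if [ "$http_code" = 503 ] && [ "$attempt" -lt 5 ] &&
        printf '%s\n' "$response" | grep -q 'chat_delete_remote_sessions_unconfirmed'; then
      sleep $((attempt * 2))  # Illustrative linear backoff.
      attempt=$((attempt + 1))
    else
      break
    fi
  done
  # Drop the appended status code and print the response.
  printf '%s\n' "$response" | sed '$d'
  [ "$http_code" = 200 ]
}
```

Retrying is safe for this error because the chat is left unchanged. Any other failure is returned to the caller without a retry.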

#### Path parameters

- `claude_chat_id: string`

  The chat ID (tagged ID, e.g., claude_chat_abc123)

#### Headers

- `"anthropic-version": string`

  The version of the Claude API to use. Send an available version on every request. A request that sends any other value, including an empty one, returns a 400 error. This endpoint treats a request that omits this header as version `2023-06-01`; some other Compliance API endpoints return a 400 error instead.

  See [API versions](https://platform.claude.com/docs/en/api/versioning?sdk=http) for the available versions.

- `"x-api-key": optional string`

#### Returns

- `type: optional "claude_chat_deleted"`

  Constant string confirming deletion

  default: claude_chat_deleted

- `claude_chat_id: string`

  The ID of the Claude chat that was deleted

- `id: string`

  **Deprecated**: Use `claude_chat_id` instead; `id` always has the same value.

#### Example

```bash
curl "https://api.anthropic.com/v1/compliance/apps/chats/$CLAUDE_CHAT_ID" \
    -X DELETE \
    -H 'anthropic-version: 2026-10-21' \
    -H "Authorization: Bearer $ANTHROPIC_COMPLIANCE_API_KEY"
```

##### Response (200)

```json
{
  "claude_chat_id": "claude_chat_abc123",
  "id": "claude_chat_abc123",
  "type": "claude_chat_deleted"
}
```

## Apps › Chats › Messages

### Get chat messages

**GET** `/v1/compliance/apps/chats/{claude_chat_id}/messages`

Retrieves message history and file metadata for a specific chat.

#### Path parameters

- `claude_chat_id: string`

  The chat ID (tagged ID, e.g., claude_chat_abc123)

#### Query parameters

- `after_id: optional string`

  Pagination cursor for retrieving the next page of results. To paginate, pass the `last_id` value from the most recent response. Clients should treat this value as an opaque string and not attempt to parse or interpret its contents, as the format may change without notice.

- `before_id: optional string`

  Pagination cursor for retrieving the previous page of results. To paginate, pass the `first_id` value from the most recent response. Clients should treat this value as an opaque string and not attempt to parse or interpret its contents, as the format may change without notice.

- `created_at: optional object`

  - `gt: optional string`

    Filter messages created after this time (RFC 3339 format)

    format: date-time

  - `gte: optional string`

    Filter messages created at or after this time (RFC 3339 format)

    format: date-time

  - `lt: optional string`

    Filter messages created before this time (RFC 3339 format)

    format: date-time

  - `lte: optional string`

    Filter messages created at or before this time (RFC 3339 format)

    format: date-time

- `limit: optional number`

  Maximum number of messages to return (max: 1000). When omitted, the full result set is returned in one response.

  minimum: 1, maximum: 1000

- `order: optional "asc" or "desc"`

  Sort direction for messages within the response. `asc` (the default) returns oldest-first; `desc` returns newest-first.

  default: asc

  - `"asc"`

  - `"desc"`

- `tool_result_max_chars: optional number`

  Maximum characters returned per tool-result text item. Items longer than this are shortened and the block's `truncated` field is set. Pass -1 to disable the limit.

  default: 10000, minimum: -1

- `tool_use_input_max_chars: optional number`

  Maximum characters of JSON-encoded tool input returned per tool_use block. Inputs longer than this are shortened and the block's `truncated` field is set. Pass -1 to disable the limit.

  default: 10000, minimum: -1

- `updated_at: optional object`

  - `gt: optional string`

    Filter messages updated after this time (RFC 3339 format)

    format: date-time

  - `gte: optional string`

    Filter messages updated at or after this time (RFC 3339 format)

    format: date-time

  - `lt: optional string`

    Filter messages updated before this time (RFC 3339 format)

    format: date-time

  - `lte: optional string`

    Filter messages updated at or before this time (RFC 3339 format)

    format: date-time
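
As a sketch of how these parameters work together, the request below asks for a whole chat with both per-request truncation limits disabled. The helper name `get_full_messages` is hypothetical, and a server-side maximum may still shorten very large values.

```bash
# Hypothetical helper: fetch all messages of a chat, oldest first.
# Usage: get_full_messages CHAT_ID
get_full_messages() {
  local chat_id="$1"
  # limit is omitted, so the full result set comes back in one response.
  # -1 disables the default 10000-character limits on tool input and results.
  curl -sS --fail -G \
      "https://api.anthropic.com/v1/compliance/apps/chats/$chat_id/messages" \
      -H 'anthropic-version: 2026-10-21' \
      -H "Authorization: Bearer $ANTHROPIC_COMPLIANCE_API_KEY" \
      --data-urlencode 'order=asc' \
      --data-urlencode 'tool_result_max_chars=-1' \
      --data-urlencode 'tool_use_input_max_chars=-1'
}
```

Checking each block's `truncated` field afterwards confirms whether the content is complete.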

#### Headers

- `"anthropic-version": string`

  The version of the Claude API to use. Send an available version on every request. A request that sends any other value, including an empty one, returns a 400 error. This endpoint treats a request that omits this header as version `2023-06-01`; some other Compliance API endpoints return a 400 error instead.

  See [API versions](https://platform.claude.com/docs/en/api/versioning?sdk=http) for the available versions.

- `"x-api-key": optional string`

#### Returns

- `id: string`

  Chat ID

- `chat_messages: array of object`

  Array of chat messages, sorted by `created_at` in the direction set by `order`

  - `id: string`

    Unique identifier for the message, e.g. 'claude_chat_msg_abcd1234'

  - `artifacts: array of object or null`

    Versioned documents generated or updated by the assistant in this message. Download via `GET /v1/compliance/apps/artifacts/{artifact_version_id}/content`.

    - `id: string`

      Artifact ID, e.g. 'claude_artifact_abc123'

    - `artifact_type: string or null`

      MIME-like artifact type, e.g. 'application/vnd.ant.code'

    - `title: string or null`

      Artifact title

    - `version_id: string`

      Artifact version ID, e.g. 'claude_artifact_version_abc123'

  - `content: array of Text or ToolUse or ToolResult`

    Content blocks within the message

    - `Text object`

      Text content block.

      - `type: "text"`

        default: text

      - `added_as_context: boolean`

        True when this text block was added to a human message as context for the assistant, rather than typed by the user in the message box. The wording of the app's own notes for the assistant is not exported, so such a block has an empty `text`. Other added text is exported and can include content that the user or their app chose. False does not mean that the user typed the text. Always false on the last text block of a message, on assistant messages, and on messages sent before 2026-10-09, whose notes are exported in full.

        default: false

      - `text: string`

        Text content from the human or the assistant

      - `thinking_redacted: boolean`

        True when content enclosed in the assistant's internal-reasoning tags (or the tag markup itself) was removed from `text` during export. Removal never occurs with this field false. Always false on human messages.

        default: false

      - `truncated: boolean`

        True when `text` was shortened by the server's fixed per-string bound (1 MiB). Always false on chat text blocks.

        default: false

    - `ToolUse object`

      Tool invocation requested by the assistant.

      - `type: "tool_use"`

        default: tool_use

      - `id: string or null`

        Tool-use ID, e.g. 'toolu_01AbC...'

      - `input: string`

        Arguments passed to the tool, as a JSON-encoded string. May be shortened; see the `truncated` field.

      - `integration_name: string or null`

        Name of the integration that provides this tool, when applicable

      - `mcp_server_url: string or null`

        Base URL (scheme, host, and path only) of the MCP server that provides this tool, when applicable

      - `name: string`

        Name of the tool invoked

      - `truncated: boolean`

        True when `input` was shortened. Pass `tool_use_input_max_chars=-1` to request full content, subject to any server-side maximum the endpoint enforces.

        default: false

    - `ToolResult object`

      Result returned by a tool invocation.

      - `type: "tool_result"`

        default: tool_result

      - `content: array of object`

        Text content returned by the tool. Generated files are surfaced via the message's `generated_files` list; other non-text item types (including images and links) are omitted.

        - `type: "text"`

          default: text

        - `text: string`

          Text returned by the tool

      - `integration_name: string or null`

        Name of the integration that provides this tool, when applicable

      - `is_error: boolean`

        True when the tool reported an error

      - `mcp_server_url: string or null`

        Base URL (scheme, host, and path only) of the MCP server that provides this tool, when applicable

      - `name: string`

        Name of the tool that produced this result

      - `tool_use_id: string or null`

        ID of the tool_use block this result responds to

      - `truncated: boolean`

        True when one or more text items in `content` were shortened. Pass `tool_result_max_chars=-1` to request full content, subject to any server-side maximum the endpoint enforces.

        default: false

  - `created_at: string`

    Message creation timestamp. For a human message, this is when the user sent it; for an assistant message, it is when the assistant completed the last content block.

    format: date-time

  - `files: array of object or null`

    Binary file attachments uploaded by the user. Download via `GET /v1/compliance/apps/chats/files/{claude_file_id}/content`.

    - `id: string`

      File ID

    - `created_at: string`

      File creation timestamp

      format: date-time

    - `filename: string`

      Display name of the file

    - `md5: string or null`

      Lowercase hex MD5 of the file's preferred downloadable variant, as recorded at upload time. Null when no stored hash is available.

    - `mime_type: string or null`

      MIME type of the file's preferred downloadable variant (e.g. 'application/pdf')

    - `purview_sensitivity_labels: Found or NotApplicable or Unreadable or NotChecked or null`

      The Microsoft Purview sensitivity labels that the file had when it was uploaded. Null when no answer is available, for example because Anthropic had not enabled this field for the organization when the file was uploaded. Always null for a project file. Only `found` with an empty `labels` means that the file had no label. `found` alone does not mean that the file had one, so a rule that looks for labeled files must test the entries of `labels` and not only `type`. Treat an unrecognized `type` as an unknown result. The values come from unsigned text inside the file, so they are a signal to alert on and not proof of how the file is classified.

      - `Found object`

        The file's labels were read. If `labels` is empty, every place where a file of this type can store a label was read, and the file has no label other than ones marked disabled or removed.

        - `type: optional "found"`

          default: found

        - `labels: optional array of object`

          The labels that the file applies, in no particular order: at most 16, and no two with the same `label_id` and `entra_tenant_id`. When at least one label is returned, others may be missing because part of the file could not be read, the file names more than 16 labels, or an ID in it is not a GUID.

          - `label_id: string`

            ID of the label in Microsoft Purview, a lowercase GUID.

          - `entra_tenant_id: optional string or null`

            Directory (tenant) ID of the Microsoft Entra tenant that the label belongs to, a lowercase GUID. Null or absent when the file does not name exactly one tenant for the label, or names something that is not a GUID.

          - `has_protection: optional boolean or null`

            Whether the file says that the label encrypts it. Null or absent when the file does not say.

          - `label_name: optional string or null`

            The name that the file gives the label, at most 256 characters. Returned only in file metadata and on the files of chat messages, not in the Activity Feed. It can differ from the label's display name in Microsoft Purview, so use `label_id` to look that up. Null or absent when no name was recorded, for example because the file stores no usable name or was uploaded before Anthropic began recording names.

          - `set_at: optional string or null`

            When the file says the label was applied, in UTC and whole seconds. Null or absent when it gives no time that can be read.

            format: date-time

      - `NotApplicable object`

        Labels are not read from files of this type, whether or not such a file could hold one.

        - `type: optional "not_applicable"`

          default: not_applicable

      - `Unreadable object`

        No label could be read because of the file itself, for example because it is damaged or in an older Office format such as .doc.

        - `type: optional "unreadable"`

          default: unreadable

      - `NotChecked object`

        The labels were not read, or the read did not complete, for a reason unrelated to the file's content, such as a timeout.

        - `type: optional "not_checked"`

          default: not_checked

    - `size_bytes: number or null`

      Size in bytes of the file's preferred downloadable variant, if known. Null for older files uploaded before size was recorded.

  - `generated_files: array of object or null`

    Downloadable files the assistant created via tool use (e.g. PDF, spreadsheet, slide deck). Distinct from `files`, which are uploads attached to the message. Download via `GET /v1/compliance/apps/chats/generated-files/{claude_gen_file_id}/content`.

    - `id: string`

      Generated-file ID, e.g. 'claude_gen_file_abc123'. Treat the whole ID as an opaque string; the encoding may change without notice.

    - `filename: string`

      Display name of the generated file

    - `md5: string or null`

      Lowercase hex MD5 of the generated file, when available. Null when no stored hash is available.

    - `mime_type: string or null`

      MIME type of the file, when known

    - `size_bytes: number or null`

      Size in bytes of the generated file, when available. Null when the file has expired or size is not recorded.

  - `role: "assistant" or "user"`

    Message sender (user or assistant)

    - `"assistant"`

    - `"user"`

- `created_at: string`

  Creation timestamp

  format: date-time

- `deleted_at: string or null`

  Deletion timestamp, if the chat was deleted

  format: date-time

- `first_id: string or null`

  Opaque pagination cursor for the first message in the current result set. Pass as `before_id` on the next request to page backwards. Clients should treat this value as an opaque string and not attempt to parse or interpret its contents, as the format may change without notice.

- `has_more: boolean`

  Whether more chat messages exist beyond the current result set. Use `last_id` as `after_id` in a follow-up request to page forward.

  default: false

- `href: string`

  URL to view this chat in claude.ai

- `last_id: string or null`

  Opaque pagination cursor for the last message in the current result set. Pass as `after_id` on the next request to page forwards. Clients should treat this value as an opaque string and not attempt to parse or interpret its contents, as the format may change without notice.

- `model: string or null`

  Model selected for this chat (e.g. 'claude-opus-5'). May be null for legacy chats that never had a model recorded.

- `name: string`

  Chat name. Empty when `deleted_at` is set.

- `organization_uuid: string`

  UUID of the organization this chat belongs to

- `project_id: string or null`

  ID of the project this chat belongs to, if any

- `tags: map[string]`

  The tags set on the chat itself, as a map from each tag key's text to its value's text. A project's tags aren't included. Empty when the chat has no tags, when `deleted_at` is set, while the chat is in a project, or when its tags aren't served, so an empty map doesn't always mean that the chat has no tags.

- `updated_at: string`

  Last update timestamp. Updated when the chat receives a new message, is moved into or out of a project, or is deleted in claude.ai. Other edits, such as renaming the chat, are not guaranteed to change it.

  format: date-time

- `user: object or null`

  The user who created the chat. Null when the API key is restricted to one organization and the creator is no longer a member of it.

  - `id: string`

    User identifier

  - `email_address: string`

    User's email address

- `organization_id: string`

  **Deprecated**

  ID of the organization this chat belongs to
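
The rules for `purview_sensitivity_labels` can be sketched as a three-way check over the uploaded files in a response, assuming `jq` is installed. The helper name `purview_status` and the output words `labeled`, `unlabeled`, and `unknown` are illustrative, and treating an absent `labels` field as unknown is a conservative assumption.

```bash
# Hypothetical helper: read a messages response on stdin and print
# one "file ID<TAB>status" line per uploaded file.
purview_status() {
  jq -r '
    .chat_messages[]
    | (.files // [])[]                      # files can be null
    | .purview_sensitivity_labels as $p
    # Null, any type other than found, or absent labels (assumption): unknown.
    | (if $p.type != "found" or $p.labels == null then "unknown"
       elif ($p.labels | length) > 0 then "labeled"
       else "unlabeled" end) as $status
    | "\(.id)\t\($status)"
  '
}
```

Defaulting to `unknown` also covers `type` values that a client does not recognize, so only `found` with an empty `labels` is reported as `unlabeled`.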

#### Example

```bash
curl "https://api.anthropic.com/v1/compliance/apps/chats/$CLAUDE_CHAT_ID/messages" \
    -H 'anthropic-version: 2026-10-21' \
    -H "Authorization: Bearer $ANTHROPIC_COMPLIANCE_API_KEY"
```

##### Response (200)

```json
{
  "id": "claude_chat_abc123",
  "name": "Product Requirements Discussion",
  "created_at": "2025-06-07T08:09:10Z",
  "updated_at": "2025-06-07T08:10:05Z",
  "organization_id": "org_abc123",
  "organization_uuid": "abcdef01-2345-6789-abcd-ef0123456789",
  "project_id": "claude_proj_xyz789",
  "model": "claude-opus-5",
  "user": {
    "id": "user_xyz456",
    "email_address": "user@example.com"
  },
  "tags": {},
  "href": "https://claude.ai/chat/abcdef01-2345-6789-abcd-ef0123456789",
  "chat_messages": [
    {
      "id": "claude_chat_msg_abc123",
      "role": "user",
      "created_at": "2025-06-07T08:09:10Z",
      "content": [
        {
          "type": "text",
          "text": "Can you help me draft requirements for our new dashboard feature?",
          "truncated": false,
          "thinking_redacted": false,
          "added_as_context": false
        }
      ],
      "files": [
        {
          "id": "claude_file_xyz789",
          "filename": "dashboard_mockup_v1.pdf",
          "mime_type": "application/pdf",
          "size_bytes": 12345,
          "md5": "5d41402abc4b2a76b9719d911017c592",
          "created_at": "2025-06-07T08:09:10Z"
        }
      ]
    },
    {
      "id": "claude_chat_msg_def456",
      "role": "assistant",
      "created_at": "2025-06-07T08:09:11Z",
      "content": [
        {
          "type": "text",
          "text": "I'd be happy to help you draft requirements for your dashboard feature...",
          "truncated": false,
          "thinking_redacted": false,
          "added_as_context": false
        }
      ],
      "artifacts": [
        {
          "id": "claude_artifact_abc123",
          "version_id": "claude_artifact_version_xyz789",
          "title": "Dashboard Requirements Draft",
          "artifact_type": "text/markdown"
        }
      ]
    },
    {
      "id": "claude_chat_msg_ghi789",
      "role": "user",
      "created_at": "2025-06-07T08:10:00Z",
      "content": [
        {
          "type": "text",
          "text": "Are there any open support tickets about the dashboard?",
          "truncated": false,
          "thinking_redacted": false,
          "added_as_context": false
        }
      ]
    },
    {
      "id": "claude_chat_msg_jkl012",
      "role": "assistant",
      "created_at": "2025-06-07T08:10:05Z",
      "content": [
        {
          "type": "tool_use",
          "id": "toolu_01Abc",
          "name": "search_tickets",
          "input": "{\"query\":\"dashboard\",\"status\":\"open\"}",
          "truncated": false,
          "integration_name": "Example Integration",
          "mcp_server_url": "https://mcp.example.com"
        },
        {
          "type": "tool_result",
          "tool_use_id": "toolu_01Abc",
          "name": "search_tickets",
          "is_error": false,
          "integration_name": "Example Integration",
          "mcp_server_url": "https://mcp.example.com",
          "content": [
            {
              "type": "text",
              "text": "2 open tickets: #1042 Dashboard loads slowly; #1057 Export button missing"
            }
          ],
          "truncated": false
        },
        {
          "type": "text",
          "text": "There are two open tickets: one about slow loading and one about a missing export button.",
          "truncated": false,
          "thinking_redacted": false,
          "added_as_context": false
        }
      ]
    }
  ],
  "has_more": false,
  "first_id": "eyJtc2dfdXVpZCI6ICIwZjcwYjA2Ni0uLi4ifQ==",
  "last_id": "eyJtc2dfdXVpZCI6ICI3YzFlOWQ0Yi0uLi4ifQ=="
}
```
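
A response like this one mixes three content block types, so a consumer has to branch on `type`. The sketch below flattens them into a plain transcript, assuming `jq` is installed; the helper name `render_transcript` and the line format are illustrative.

```bash
# Hypothetical helper: read a messages response on stdin and print
# one transcript entry per content block.
render_transcript() {
  jq -r '
    .chat_messages[]
    | .role as $role
    | .content[]
    | (if .type == "text" and .added_as_context then "\($role) (added as context): \(.text)"
       elif .type == "text" then "\($role): \(.text)"
       # input is printed as-is, since a shortened value may not be valid JSON.
       elif .type == "tool_use" then "\($role) called \(.name): \(.input)"
       elif .type == "tool_result" then "\(.name) returned: \([.content[].text] | join(" "))"
       else "\($role): [unrecognized block]" end)
      # Flag shortened blocks so a reviewer knows to request full content.
      + (if .truncated then " [truncated]" else "" end)
  '
}
```

For example, `render_transcript < messages.json` works on a saved response.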

## Apps › Chats › Files

### Get file metadata

**GET** `/v1/compliance/apps/chats/files/{claude_file_id}`

Retrieves metadata for a file referenced in chat messages, without
downloading the file content. Use the sibling `/content` endpoint to
download the bytes.
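
When downloading from `/content`, the `Content-MD5` header described under `md5` in Returns can be used to check the served bytes. A minimal sketch, assuming `curl` and GNU coreutils (`base64`, `od`, `md5sum`) and a direct response with no redirect; the helper name `download_file` is hypothetical.

```bash
# Hypothetical helper: download a file and compare it with Content-MD5.
# Usage: download_file FILE_ID OUTPUT_PATH
download_file() {
  local file_id="$1" out="$2" headers header_md5 expected actual
  # -D - writes the headers to stdout; -o writes the body to the output path.
  headers=$(curl -sS --fail -D - -o "$out" \
      "https://api.anthropic.com/v1/compliance/apps/chats/files/$file_id/content" \
      -H 'anthropic-version: 2026-10-21' \
      -H "Authorization: Bearer $ANTHROPIC_COMPLIANCE_API_KEY") || return 1
  # Match both Content-MD5 and the lowercase form used over HTTP/2.
  header_md5=$(printf '%s\n' "$headers" | tr -d '\r' |
      sed -n 's/^[Cc]ontent-[Mm][Dd]5: *//p')
  if [ -z "$header_md5" ]; then
    echo "no Content-MD5 header" >&2
    return 1
  fi
  # The header is base64; convert it to hex to compare with md5sum.
  expected=$(printf '%s' "$header_md5" | base64 -d | od -An -v -tx1 | tr -d ' \n')
  actual=$(md5sum "$out" | cut -d ' ' -f 1)
  if [ "$expected" != "$actual" ]; then
    echo "MD5 mismatch for $file_id" >&2
    return 1
  fi
}
```

The check uses the header rather than the stored `md5` value because the header is authoritative when the two disagree.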

#### Path parameters

- `claude_file_id: string`

  The file ID (tagged ID, e.g., claude_file_abc123). This endpoint also accepts the ID of any `project_file` that a project's attachments endpoint returns.

#### Headers

- `"anthropic-version": string`

  The version of the Claude API to use. Send an available version on every request. A request that sends any other value, including an empty one, returns a 400 error. This endpoint treats a request that omits this header as version `2023-06-01`; some other Compliance API endpoints return a 400 error instead.

  See [API versions](https://platform.claude.com/docs/en/api/versioning?sdk=http) for the available versions.

- `"x-api-key": optional string`

#### Returns

- `id: string`

  File ID

- `claude_chat_ids: array of string`

  Chats this file is attached to. A file can be referenced by messages across multiple chats.

- `created_at: string`

  File creation timestamp

  format: date-time

- `filename: string or null`

  Display name of the file, if set

- `md5: string or null`

  Lowercase hex MD5 of the file's preferred downloadable variant, as recorded at upload time. Null when no stored hash is available. The sibling `/content` endpoint also sets a `Content-MD5` header (base64 per RFC 1864) computed over the exact served bytes; when the two disagree, the header is authoritative.

- `message_ids: array of string`

  Chat message IDs this file is attached to. A file can be referenced by multiple messages.

- `mime_type: string or null`

  MIME type of the file's preferred downloadable variant (e.g. 'application/pdf'). May be null for files with no downloadable content (e.g. code-interpreter outputs).

- `purview_sensitivity_labels: Found or NotApplicable or Unreadable or NotChecked or null`

  The Microsoft Purview sensitivity labels that the file had when it was uploaded. Null when no answer is available (for example, because Anthropic had not enabled this field for the organization when the file was uploaded), and always null for a project file.

  Only `found` with an empty `labels` means that the file had no label. `found` alone does not mean that the file had one, so a rule that looks for labeled files must test the entries of `labels`, not only `type`. Treat a `type` that you do not recognize as an unknown result. The values come from unsigned text inside the file, so they are a signal to alert on, not proof of how the file is classified.

  - `Found object`

    The file's labels were read. If `labels` is empty, every place where a file of this type can store a label was read, and the file has no label other than ones marked disabled or removed.

    - `type: optional "found"`

      default: found

    - `labels: optional array of object`

      The labels that the file applies, in no particular order: at most 16, and no two with the same `label_id` and `entra_tenant_id`. A non-empty list may be incomplete, because part of the file could not be read, the file names more than 16 labels, or an ID in it is not a GUID.

      - `label_id: string`

        ID of the label in Microsoft Purview, a lowercase GUID.

      - `entra_tenant_id: optional string or null`

        Directory (tenant) ID of the Microsoft Entra tenant that the label belongs to, a lowercase GUID. Null or absent when the file does not name exactly one tenant for the label, or names something that is not a GUID.

      - `has_protection: optional boolean or null`

        Whether the file says that the label encrypts it. Null or absent when the file does not say.

      - `label_name: optional string or null`

        The name that the file gives the label, at most 256 characters. Returned only in file metadata and on the files of chat messages, not in the Activity Feed. It can differ from the label's display name in Microsoft Purview, so use `label_id` to look that up. Null or absent when no name was recorded, for example because the file stores no usable name or was uploaded before Anthropic began recording names.

      - `set_at: optional string or null`

        When the file says the label was applied, in UTC and whole seconds. Null or absent when it gives no time that can be read.

        format: date-time

  - `NotApplicable object`

    Labels are not read from files of this type, whether or not such a file could hold one.

    - `type: optional "not_applicable"`

      default: not_applicable

  - `Unreadable object`

    No label could be read because of the file itself, for example because it is damaged or in an older Office format such as .doc.

    - `type: optional "unreadable"`

      default: unreadable

  - `NotChecked object`

    The read was not made or not completed for a reason that has nothing to do with the file's content, such as a timeout.

    - `type: optional "not_checked"`

      default: not_checked

- `size_bytes: number or null`

  Size in bytes of the file's preferred downloadable variant, if known
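
The `purview_sensitivity_labels` rules above can be sketched as a three-way check. This is one possible reading, not an official client: `label_status` and its return values are hypothetical, and treating a `found` result with no `labels` key as unknown is an assumption.

```python
from typing import Optional


def label_status(purview: Optional[dict]) -> str:
    """Hypothetical helper: return "labeled", "unlabeled", or "unknown"."""
    if purview is None or purview.get("type") != "found":
        # Covers null, not_applicable, unreadable, not_checked, and unrecognized types.
        return "unknown"
    labels = purview.get("labels")
    if labels is None:
        # Assumption: an absent list is not evidence that the file has no label.
        return "unknown"
    # Only an empty list means that the file had no label.
    return "labeled" if labels else "unlabeled"


print(label_status({"type": "found", "labels": []}))  # unlabeled
print(label_status({"type": "unreadable"}))  # unknown
```

Keeping "unknown" separate from "unlabeled" prevents a damaged or unchecked file from being reported as having no label.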

#### Example

```bash
curl https://api.anthropic.com/v1/compliance/apps/chats/files/$CLAUDE_FILE_ID \
    -H 'anthropic-version: 2026-10-21' \
    -H "Authorization: Bearer $ANTHROPIC_COMPLIANCE_API_KEY"
```

##### Response (200)

```json
{
  "id": "claude_file_xyz789",
  "filename": "quarterly_report.pdf",
  "mime_type": "application/pdf",
  "size_bytes": 1048576,
  "md5": "5d41402abc4b2a76b9719d911017c592",
  "created_at": "2024-01-15T10:30:00Z",
  "message_ids": [
    "claude_chat_msg_abc123"
  ],
  "claude_chat_ids": [
    "claude_chat_def456"
  ]
}
```

### Delete file

**DELETE** `/v1/compliance/apps/chats/files/{claude_file_id}`

Permanently deletes a specific file. This is a destructive
operation that cannot be undone.

#### Path parameters

- `claude_file_id: string`

  The file ID (tagged ID, e.g., claude_file_abc123)

#### Headers

- `"anthropic-version": string`

  The version of the Claude API to use. Send an available version on every request. A request that sends any other value, including an empty one, returns a 400 error. This endpoint treats a request that omits this header as version `2023-06-01`; some other Compliance API endpoints return a 400 error instead.

  See [API versions](https://platform.claude.com/docs/en/api/versioning?sdk=http) for the available versions.

- `"x-api-key": optional string`

#### Returns

- `type: optional "claude_file_deleted"`

  Constant string confirming deletion

  default: claude_file_deleted

- `claude_file_id: string`

  The ID of the file that was deleted

- `id: string`

  **Deprecated**: Use `claude_file_id` instead; `id` always has the same value.

#### Example

```bash
curl https://api.anthropic.com/v1/compliance/apps/chats/files/$CLAUDE_FILE_ID \
    -X DELETE \
    -H 'anthropic-version: 2026-10-21' \
    -H "Authorization: Bearer $ANTHROPIC_COMPLIANCE_API_KEY"
```

##### Response (200)

```json
{
  "claude_file_id": "claude_file_xyz789",
  "id": "claude_file_xyz789",
  "type": "claude_file_deleted"
}
```

### Download file content

**GET** `/v1/compliance/apps/chats/files/{claude_file_id}/content`

Downloads the binary content of a file referenced in chat messages.

An image file created on or after December 15, 2026 (UTC) downloads as the original
file, in its own format, with any embedded metadata such as location or Content
Credentials. An older image file, or one whose original is unavailable, usually
downloads as a JPEG copy, which may be resized and has no such metadata.
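
A client can use the cutoff to estimate whether an image download is likely to keep its embedded metadata. This sketch assumes that the cutoff applies to the `created_at` value from the file metadata endpoint; `original_expected` is a hypothetical name.

```python
from datetime import datetime, timezone

ORIGINALS_SINCE = datetime(2026, 12, 15, tzinfo=timezone.utc)


def original_expected(created_at: str) -> bool:
    """Hypothetical helper: True if the image was created on or after the cutoff."""
    # Assumption: the cutoff is measured against the metadata field created_at.
    # Replace "Z" because fromisoformat rejects it before Python 3.11.
    created = datetime.fromisoformat(created_at.replace("Z", "+00:00"))
    return created >= ORIGINALS_SINCE


print(original_expected("2024-01-15T10:30:00Z"))  # False
```

A `True` result is not a guarantee, because a newer image whose original is unavailable can still download as a JPEG copy.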

#### Path parameters

- `claude_file_id: string`

  The file ID (tagged ID, e.g., claude_file_abc123). Also use this endpoint for the `id` of any `project_file` that a project's attachments endpoint returns.

#### Headers

- `"anthropic-version": string`

  The version of the Claude API to use. Send an available version on every request. A request that sends any other value, including an empty one, returns a 400 error. This endpoint treats a request that omits this header as version `2023-06-01`; some other Compliance API endpoints return a 400 error instead.

  See [API versions](https://platform.claude.com/docs/en/api/versioning?sdk=http) for the available versions.

- `"x-api-key": optional string`

#### Example

```bash
# Write the binary response to a file instead of the terminal
curl https://api.anthropic.com/v1/compliance/apps/chats/files/$CLAUDE_FILE_ID/content \
    -H 'anthropic-version: 2026-10-21' \
    -H "Authorization: Bearer $ANTHROPIC_COMPLIANCE_API_KEY" \
    -o "$CLAUDE_FILE_ID"
```
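
The `Content-MD5` header is base64, the metadata `md5` field is lowercase hex, and the header is authoritative when they disagree. Below is a minimal sketch of a download that checks the served bytes in that order. The names `md5_matches` and `download_file` are hypothetical, and reading the whole body into memory is a simplification.

```python
import base64
import hashlib
import urllib.parse
import urllib.request
from typing import Optional


def md5_matches(body: bytes, content_md5: Optional[str],
                stored_md5: Optional[str] = None) -> Optional[bool]:
    """Hypothetical helper: return None when there is no hash to compare against."""
    digest = hashlib.md5(body).digest()
    if content_md5 is not None:
        # The header covers the exact served bytes, so it takes precedence.
        return base64.b64decode(content_md5) == digest
    if stored_md5 is not None:
        return digest.hex() == stored_md5
    return None


def download_file(file_id: str, api_key: str, stored_md5: Optional[str] = None) -> bytes:
    """Hypothetical helper: fetch the bytes and raise if the checksum is wrong."""
    url = ("https://api.anthropic.com/v1/compliance/apps/chats/files/"
           f"{urllib.parse.quote(file_id, safe='')}/content")
    request = urllib.request.Request(url, headers={
        "anthropic-version": "2026-10-21",
        "Authorization": f"Bearer {api_key}",
    })
    with urllib.request.urlopen(request) as response:
        body = response.read()  # Simplification: stream large files instead.
        header = response.headers.get("Content-MD5")
    if md5_matches(body, header, stored_md5) is False:
        raise ValueError(f"MD5 mismatch for {file_id}")
    return body
```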

## Apps › Chats › Generated Files

### Get Claude-generated file metadata

**GET** `/v1/compliance/apps/chats/generated-files/{claude_gen_file_id}`

Returns metadata for a file the assistant created via tool use.

Use the sibling `/content` endpoint to download the bytes.

#### Path parameters

- `claude_gen_file_id: string`

  The generated-file ID (e.g., `claude_gen_file_abc123`) as returned in `chat_messages[].generated_files[].id` from `GET /v1/compliance/apps/chats/{claude_chat_id}/messages`. Treat it as an opaque string; every ID listed there is accepted.
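
As a sketch of where these IDs come from, the code below walks a messages response and builds the metadata path for each generated file. It percent-encodes the ID rather than parsing it. `generated_file_paths` is a hypothetical name.

```python
from urllib.parse import quote


def generated_file_paths(messages_response: dict) -> dict:
    """Hypothetical helper: map each generated-file ID to its metadata path."""
    paths = {}
    for message in messages_response.get("chat_messages", []):
        # generated_files can be null, and the example response omits it.
        for generated in message.get("generated_files") or []:
            file_id = generated["id"]
            # The ID is opaque, so escape it as a single path segment.
            paths[file_id] = (
                "/v1/compliance/apps/chats/generated-files/" + quote(file_id, safe="")
            )
    return paths
```

Append `/content` to a path to download the bytes.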

#### Headers

- `"anthropic-version": string`

  The version of the Claude API to use. Send an available version on every request. A request that sends any other value, including an empty one, returns a 400 error. This endpoint treats a request that omits this header as version `2023-06-01`; some other Compliance API endpoints return a 400 error instead.

  See [API versions](https://platform.claude.com/docs/en/api/versioning?sdk=http) for the available versions.

- `"x-api-key": optional string`

#### Returns

- `id: string`

  Opaque generated-file ID, e.g., `claude_gen_file_abc123`.

- `claude_chat_id: string or null`

  The chat this generated file belongs to. When several chats use the file, this is one of them. Null when no chat is recorded for the file.

- `created_at: string or null`

  File creation timestamp, when available

  format: date-time

- `filename: string`

  Display name of the generated file

- `md5: string or null`

  Lowercase hex MD5 of the stored file. Null when no stored hash is available. The sibling `/content` endpoint also sets a `Content-MD5` header (base64 per RFC 1864) computed over the exact served bytes.

- `mime_type: string or null`

  MIME type of the stored file, when available

- `size_bytes: number or null`

  Size in bytes of the stored file, when available

#### Example

```bash
curl https://api.anthropic.com/v1/compliance/apps/chats/generated-files/$CLAUDE_GEN_FILE_ID \
    -H 'anthropic-version: 2026-10-21' \
    -H "Authorization: Bearer $ANTHROPIC_COMPLIANCE_API_KEY"
```

##### Response (200)

```json
{
  "id": "id",
  "claude_chat_id": "claude_chat_id",
  "created_at": "2019-12-27T18:11:19.117Z",
  "filename": "filename",
  "md5": "md5",
  "mime_type": "mime_type",
  "size_bytes": 0
}
```

### Download a Claude-generated file

**GET** `/v1/compliance/apps/chats/generated-files/{claude_gen_file_id}/content`

Downloads the binary content of a file the assistant created via tool use.

#### Path parameters

- `claude_gen_file_id: string`

  The generated-file ID (e.g., `claude_gen_file_abc123`) as returned in `chat_messages[].generated_files[].id` from `GET /v1/compliance/apps/chats/{claude_chat_id}/messages`. Treat it as an opaque string; every ID listed there is accepted.

#### Headers

- `"anthropic-version": string`

  The version of the Claude API to use. Send an available version on every request. A request that sends any other value, including an empty one, returns a 400 error. This endpoint treats a request that omits this header as version `2023-06-01`; some other Compliance API endpoints return a 400 error instead.

  See [API versions](https://platform.claude.com/docs/en/api/versioning?sdk=http) for the available versions.

- `"x-api-key": optional string`

#### Example

```bash
# Write the binary response to a file instead of the terminal
curl https://api.anthropic.com/v1/compliance/apps/chats/generated-files/$CLAUDE_GEN_FILE_ID/content \
    -H 'anthropic-version: 2026-10-21' \
    -H "Authorization: Bearer $ANTHROPIC_COMPLIANCE_API_KEY" \
    -o "$CLAUDE_GEN_FILE_ID"
```

## Apps › Projects

### List projects

**GET** `/v1/compliance/apps/projects`

Lists project metadata with filtering capabilities. Results
are sorted chronologically (time ascending) by `created_at`.

#### Query parameters

- `created_at: optional object`

  - `gt: optional string`

    Filter projects created after this time (RFC 3339 format). See `created_at.gte` for polling advice.

    format: date-time

  - `gte: optional string`

    Filter projects created at or after this time (RFC 3339 format). A newly created project can appear behind projects already returned, so when polling, start each window well before the previous poll began and deduplicate by `id`. A project can also join the list with earlier timestamps; omit the time filters to list those too.

    format: date-time

  - `lt: optional string`

    Filter projects created before this time (RFC 3339 format)

    format: date-time

  - `lte: optional string`

    Filter projects created at or before this time (RFC 3339 format)

    format: date-time

- `limit: optional number`

  Maximum results (default: 20, max: 100)

  default: 20, minimum: 1, maximum: 100

- `"organization_ids[]": optional array of string`

  Filter by organization IDs (accepts `org_...` or organization UUID). Enumerate IDs via `GET /v1/compliance/organizations`.

- `page: optional string`

  Opaque pagination token from a previous response's `next_page` field. Pass this to retrieve the next page of results. Clients should treat this value as an opaque string and not attempt to parse or interpret its contents, as the format may change without notice.

- `updated_at: optional object`

  - `gt: optional string`

    Filter projects updated after this time (RFC 3339 format)

    format: date-time

  - `gte: optional string`

    Filter projects updated at or after this time (RFC 3339 format)

    format: date-time

  - `lt: optional string`

    Filter projects updated before this time (RFC 3339 format)

    format: date-time

  - `lte: optional string`

    Filter projects updated at or before this time (RFC 3339 format)

    format: date-time

- `"user_ids[]": optional array of string`

  Filter by user IDs. Enumerate IDs via `GET /v1/compliance/organizations/{org_uuid}/users`.
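
The polling advice under `created_at.gte` has two parts: overlap the windows, then deduplicate by `id`. A minimal sketch follows. The one-hour overlap is an arbitrary assumption, sending the filter as a dotted `created_at.gte` query key is assumed from how this page names it, and both function names are hypothetical.

```python
from datetime import datetime, timedelta, timezone
from urllib.parse import urlencode

OVERLAP = timedelta(hours=1)  # Assumption: tune this margin to your own data.


def window_query(previous_poll_start: datetime, limit: int = 100) -> str:
    """Hypothetical helper: query string starting before the previous poll began."""
    since = (previous_poll_start - OVERLAP).astimezone(timezone.utc)
    # Assumption: the nested filter is sent as a dotted query key.
    return urlencode({
        "created_at.gte": since.strftime("%Y-%m-%dT%H:%M:%SZ"),
        "limit": limit,
    })


def take_new(projects: list, seen_ids: set) -> list:
    """Hypothetical helper: keep unseen projects and record their IDs in seen_ids."""
    fresh = []
    for project in projects:
        if project["id"] not in seen_ids:
            seen_ids.add(project["id"])
            fresh.append(project)
    return fresh
```

Overlap alone does not catch projects that join the list with earlier timestamps, so an occasional pass without time filters is still needed.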

#### Headers

- `"anthropic-version": string`

  The version of the Claude API to use. Send an available version on every request. A request that sends any other value, including an empty one, returns a 400 error. This endpoint treats a request that omits this header as version `2023-06-01`; some other Compliance API endpoints return a 400 error instead.

  See [API versions](https://platform.claude.com/docs/en/api/versioning?sdk=http) for the available versions.

- `"x-api-key": optional string`

#### Returns

- `data: array of object`

  List of projects sorted by creation date ascending. A page can hold fewer than `limit` projects, even none, while `has_more` is true.

  - `id: string`

    Project identifier. Opaque: more than one prefix is in use (`claude_proj_`, `chan_`), so compare identifiers as whole strings and read a project's kind from `is_coordinated`.

  - `created_at: string`

    Project creation timestamp

    format: date-time

  - `deleted_at: string or null`

    Timestamp when the project was deleted by an end user, or null otherwise. Always null when `is_coordinated` is true.

    format: date-time

  - `href: string or null`

    URL to view this project in claude.ai

  - `is_coordinated: boolean`

    If true, the project's conversations are remote sessions; if false, they are chats

  - `is_private: boolean`

    If false, the project is visible to all organization members; if true, the project is accessible only to the creator and specified collaborators. Always true when `is_coordinated` is true.

  - `name: string`

    Project name

  - `organization_uuid: string`

    Organization UUID this project belongs to

  - `updated_at: string`

    Project last update timestamp. When `is_coordinated` is true, it moves only when the project's own record changes: a message in one of its sessions does not move it.

    format: date-time

  - `user: object or null`

    Project creator information, or null if the creator's account has been deleted or the creator is no longer a member of an organization the key may read

    - `id: string`

      User identifier (tagged ID)

    - `email_address: string`

      User's email address

  - `organization_id: string`

    **Deprecated**

    Organization identifier (tagged ID)

- `has_more: boolean`

  Whether more records exist beyond the current result set

- `next_page: string or null`

  Token to retrieve the next page. Use this as the `page` parameter in your next request.
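
Since a page can be short or empty while `has_more` is true, a pagination loop should stop on `has_more`, not on page size. In this sketch, `iter_all` is a hypothetical name, and `fetch_page` stands in for your own HTTP call, which sends the token as `page` and returns the decoded JSON.

```python
from typing import Callable, Iterator, Optional


def iter_all(fetch_page: Callable[[Optional[str]], dict]) -> Iterator[dict]:
    """Hypothetical helper: yield every item across all pages."""
    token = None  # The first request has no page token.
    while True:
        body = fetch_page(token)
        yield from body["data"]
        token = body["next_page"]
        # An empty data array does not end the loop; has_more does.
        # The token check guards against refetching the first page forever.
        if not body["has_more"] or token is None:
            return


# Made-up responses standing in for the API; the middle page is empty.
pages = {
    None: {"data": [{"id": "a"}], "has_more": True, "next_page": "p2"},
    "p2": {"data": [], "has_more": True, "next_page": "p3"},
    "p3": {"data": [{"id": "b"}], "has_more": False, "next_page": None},
}
print([item["id"] for item in iter_all(pages.__getitem__)])  # ['a', 'b']
```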

#### Example

```bash
curl https://api.anthropic.com/v1/compliance/apps/projects \
    -H 'anthropic-version: 2026-10-21' \
    -H "Authorization: Bearer $ANTHROPIC_COMPLIANCE_API_KEY"
```

##### Response (200)

```json
{
  "data": [
    {
      "id": "claude_proj_abc123",
      "name": "Q4 Product Planning",
      "created_at": "2025-06-01T10:00:00Z",
      "updated_at": "2025-06-15T14:30:00Z",
      "is_private": true,
      "organization_id": "org_abc123",
      "organization_uuid": "abc12345-6789-0abc-def0-123456789abc",
      "user": {
        "id": "user_xyz456",
        "email_address": "user@example.com"
      },
      "href": "https://claude.ai/project/abcdef01-2345-6789-abcd-ef0123456789"
    }
  ],
  "has_more": true,
  "next_page": "page_eyJjcmVhdGVkX2F0IjoiMjAyNS0wNi0wMVQxMDowMDowMFoiLCJ1dWlkIjoiYWJjMTIzIn0="
}
```

### Get project details

**GET** `/v1/compliance/apps/projects/{project_id}`

Retrieves detailed information for a specific project.

#### Path parameters

- `project_id: string`

  The project ID, as the list endpoint returns it (e.g., claude_proj_abc123)

#### Headers

- `"anthropic-version": string`

  The version of the Claude API to use. Send an available version on every request. A request that sends any other value, including an empty one, returns a 400 error. This endpoint treats a request that omits this header as version `2023-06-01`; some other Compliance API endpoints return a 400 error instead.

  See [API versions](https://platform.claude.com/docs/en/api/versioning?sdk=http) for the available versions.

- `"x-api-key": optional string`

#### Returns

- `id: string`

  Project identifier. Opaque: more than one prefix is in use (`claude_proj_`, `chan_`), so compare identifiers as whole strings and read a project's kind from `is_coordinated`.

- `attachments_count: number`

  Number of attachments contained within this project

- `chats_count: number`

  Number of conversations contained within this project: its chats or, when `is_coordinated` is true, its remote sessions, counted up to 5,000

- `created_at: string`

  Project creation timestamp

  format: date-time

- `deleted_at: string or null`

  Timestamp when the project was deleted by an end user, or null otherwise. Always null when `is_coordinated` is true.

  format: date-time

- `description: string`

  Project description

- `href: string or null`

  URL to view this project in claude.ai

- `instructions: string`

  The project's custom instructions (prompt)

- `is_coordinated: boolean`

  If true, the project's conversations are remote sessions; if false, they are chats

- `is_private: boolean`

  If false, the project is visible to all organization members; if true, the project is accessible only to the creator and specified collaborators. Always true when `is_coordinated` is true.

- `name: string`

  Project name

- `organization_uuid: string`

  Organization UUID this project belongs to

- `tags: map[string]`

  The project's tags, as a map from each tag key's text to its value's text. Also empty when tags aren't served for the project, so an empty map doesn't always mean that the project has none.

- `updated_at: string`

  Project last update timestamp. When `is_coordinated` is true, it moves only when the project's own record changes: a message in one of its sessions does not move it.

  format: date-time

- `user: object or null`

  Project creator information, or null if the creator's account has been deleted or the creator is no longer a member of an organization the key may read

  - `id: string`

    User identifier (tagged ID)

  - `email_address: string`

    User's email address

- `organization_id: string`

  **Deprecated**

  Organization identifier (tagged ID)
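
Several of these fields need care when reported: `is_coordinated` decides what `chats_count` counts, the count is capped, and empty `tags` is not proof of no tags. One way to summarize a project is sketched below. `describe_project` is hypothetical.

```python
COUNT_CAP = 5000  # chats_count is counted up to 5,000.


def describe_project(project: dict) -> str:
    """Hypothetical helper: one-line summary that avoids overstating the data."""
    # Read the kind from is_coordinated, never from the ID prefix.
    kind = "remote sessions" if project["is_coordinated"] else "chats"
    count = project["chats_count"]
    # A count at the cap is only a lower bound.
    prefix = "at least " if count >= COUNT_CAP else ""
    tags = ", ".join(f"{key}={value}" for key, value in sorted(project["tags"].items()))
    return f"{project['name']}: {prefix}{count} {kind}; tags: {tags or 'none reported'}"
```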

#### Example

```bash
curl https://api.anthropic.com/v1/compliance/apps/projects/$PROJECT_ID \
    -H 'anthropic-version: 2026-10-21' \
    -H "Authorization: Bearer $ANTHROPIC_COMPLIANCE_API_KEY"
```

##### Response (200)

```json
{
  "id": "claude_proj_01Nm7PqRsTuVwXyZaBcDeFgH",
  "attachments_count": 3,
  "chats_count": 14,
  "created_at": "2025-03-12T18:22:41.123456Z",
  "deleted_at": "2019-12-27T18:11:19.117Z",
  "description": "Planning and research for the Q3 launch",
  "href": "https://claude.ai/project/3c9d2e1f-7a6b-4c58-9d3e-2f1a7b6c5d48",
  "instructions": "Focus on concise, actionable answers.",
  "is_coordinated": true,
  "is_private": true,
  "name": "Q3 Product Launch",
  "organization_id": "org_015eofRkKpogX7uDKUyvBTph",
  "organization_uuid": "a1b2c3d4-e5f6-4789-a012-3456789abcde",
  "tags": {
    "cost_code": "CC-100"
  },
  "updated_at": "2025-03-14T09:05:17.456789Z",
  "user": {
    "id": "user_01WxYzAbCdEfGhJkMnPqRsTu",
    "email_address": "jane.doe@example.com"
  }
}
```

### Delete project

**DELETE** `/v1/compliance/apps/projects/{project_id}`

Deletes a project for compliance purposes.

Hard-deletes the project and all its associated data, including:

- All project documents and files
- All role assignments
- Knowledge base (if RAG is enabled)
- Sync sources

The project must have no attached chats; if it has any, the request returns a 409 error.
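
A caller will usually want to tell the 409 case apart from other failures. This minimal sketch maps it to its own exception and reads the non-deprecated `claude_project_id` field on success. `delete_project`, `ProjectHasChats`, and the `opener` parameter (included so the HTTP call can be swapped out) are hypothetical.

```python
import json
import urllib.error
import urllib.parse
import urllib.request


class ProjectHasChats(Exception):
    """Hypothetical error: the project still has attached chats."""


def delete_project(project_id: str, api_key: str, opener=urllib.request.urlopen) -> str:
    """Hypothetical helper: hard-delete a project and return the deleted ID."""
    url = ("https://api.anthropic.com/v1/compliance/apps/projects/"
           + urllib.parse.quote(project_id, safe=""))
    request = urllib.request.Request(url, method="DELETE", headers={
        "anthropic-version": "2026-10-21",
        "Authorization": f"Bearer {api_key}",
    })
    try:
        with opener(request) as response:
            return json.load(response)["claude_project_id"]
    except urllib.error.HTTPError as error:
        # The endpoint returns 409 if chats exist.
        if error.code == 409:
            raise ProjectHasChats(project_id) from error
        raise
```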

#### Path parameters

- `project_id: string`

  The project ID, as the list endpoint returns it (e.g., claude_proj_abc123)

#### Headers

- `"anthropic-version": string`

  The version of the Claude API to use. Send an available version on every request. A request that sends any other value, including an empty one, returns a 400 error. This endpoint treats a request that omits this header as version `2023-06-01`; some other Compliance API endpoints return a 400 error instead.

  See [API versions](https://platform.claude.com/docs/en/api/versioning?sdk=http) for the available versions.

- `"x-api-key": optional string`

#### Returns

- `type: optional "claude_project_deleted"`

  Constant string confirming deletion.

  default: claude_project_deleted

- `claude_project_id: string`

  The ID of the Claude project that was deleted

- `id: string`

  **Deprecated**: Use `claude_project_id` instead; `id` always has the same value.

#### Example

```bash
curl https://api.anthropic.com/v1/compliance/apps/projects/$PROJECT_ID \
    -X DELETE \
    -H 'anthropic-version: 2026-10-21' \
    -H "Authorization: Bearer $ANTHROPIC_COMPLIANCE_API_KEY"
```

##### Response (200)

```json
{
  "id": "id",
  "claude_project_id": "claude_project_id",
  "type": "claude_project_deleted"
}
```

## Apps › Projects › Attachments

### List project attachments

**GET** `/v1/compliance/apps/projects/{project_id}/attachments`

List files and documents attached to a project.

List files and project documents attached to the project referenced by project_id.
This includes the IDs of attached files, and attached project documents.

The raw binary content of attached files can be downloaded using the
GET /v1/compliance/apps/chats/files/{claude_file_id}/content endpoint.

The text content of attached project documents can be fetched using the
GET /v1/compliance/apps/projects/documents/{claude_proj_doc_id} endpoint.
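
Choosing between the two endpoints comes down to each attachment's `type`. A minimal sketch, where `content_path` is a hypothetical name and raising on an unrecognized `type` is a design assumption:

```python
from urllib.parse import quote


def content_path(attachment: dict) -> str:
    """Hypothetical helper: return the path that serves an attachment's content."""
    attachment_id = quote(attachment["id"], safe="")
    if attachment["type"] == "project_file":
        # Responds with raw bytes.
        return f"/v1/compliance/apps/chats/files/{attachment_id}/content"
    if attachment["type"] == "project_doc":
        # Responds with JSON; the text is in the "content" field.
        return f"/v1/compliance/apps/projects/documents/{attachment_id}"
    # Assumption: failing loudly is safer than silently skipping an attachment.
    raise ValueError(f"unrecognized attachment type: {attachment['type']}")
```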

#### Path parameters

- `project_id: string`

  The project ID, as the list endpoint returns it (e.g., claude_proj_abc123)

#### Query parameters

- `limit: optional number`

  Maximum results (default: 20, max: 100)

  default: 20, minimum: 1, maximum: 100

- `page: optional string`

  Opaque pagination token from a previous response's `next_page` field. Pass this to retrieve the next page of results. Clients should treat this value as an opaque string and not attempt to parse or interpret its contents, as the format may change without notice.

#### Headers

- `"anthropic-version": string`

  The version of the Claude API to use. Send an available version on every request. A request that sends any other value, including an empty one, returns a 400 error. This endpoint treats a request that omits this header as version `2023-06-01`; some other Compliance API endpoints return a 400 error instead.

  See [API versions](https://platform.claude.com/docs/en/api/versioning?sdk=http) for the available versions.

- `"x-api-key": optional string`

#### Returns

- `data: array of ProjectFile or ProjectDoc`

  List of attachments sorted chronologically by `created_at`, with ties broken by `id`

  - `ProjectFile object`

    File attachment reference for compliance responses.

    - `type: "project_file"`

      Discriminator marking this as a binary file

      default: project_file

    - `id: string`

      File identifier (e.g., `claude_file_abcd`). Opaque: in a project whose `is_coordinated` is true, it starts with `claude_proj_file_`, and each save of the file gives it a new `id` and `created_at`, after which the old `id` is not found.

    - `created_at: string`

      Creation timestamp (RFC 3339 format)

      format: date-time

    - `filename: string`

      Display name of the file (e.g., `document.pdf`). In a project whose `is_coordinated` is true, this is the file's path from the project's root.

    - `md5: string or null`

      Lowercase hex MD5 of the file's preferred downloadable variant, when recorded. Null otherwise. Use the per-file `/metadata` endpoint for the authoritative value.

    - `mime_type: string`

      MIME type of the file's preferred downloadable variant when one is recorded, else 'application/octet-stream'. Use the per-file `/metadata` endpoint for the authoritative value.

    - `size_bytes: number or null`

      Size in bytes of the file's preferred downloadable variant, when recorded. Null otherwise. Use the per-file `/metadata` endpoint for the authoritative value.

  - `ProjectDoc object`

    Project document attachment reference for compliance responses.

    - `type: "project_doc"`

      Discriminator marking this as a plain text document

      default: project_doc

    - `id: string`

      Project document identifier (e.g., `claude_proj_doc_abcd`)

    - `created_at: string`

      Creation timestamp (RFC 3339 format)

      format: date-time

    - `filename: string`

      Display name of the document (e.g., `document.txt`)

    - `mime_type: "text/plain"`

      MIME type of the project document, always set to plain text

      default: text/plain

    - `updated_at: string or null`

      Last-modified timestamp of the document. Reserved for future use; currently always null.

      format: date-time

- `has_more: boolean`

  Whether more records exist beyond the current result set

- `next_page: string or null`

  To get the next page, use the 'next_page' from the current response as the 'page' in your next request
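
In a project whose `is_coordinated` is true, a file's `id` changes on every save, so an `id` cannot track the file over time. One option, sketched here, is to compare two listings by `filename`, which is the path from the project's root. `resaved_files` is a hypothetical name.

```python
def resaved_files(before: list, after: list) -> list:
    """Hypothetical helper: files whose path is unchanged but whose ID is new."""
    old_ids = {a["filename"]: a["id"] for a in before if a["type"] == "project_file"}
    return [
        a for a in after
        if a["type"] == "project_file"
        and a["filename"] in old_ids
        and old_ids[a["filename"]] != a["id"]
    ]
```

If a stored `id` is no longer found, list the attachments again and look the file up by path.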

#### Example

```bash
curl https://api.anthropic.com/v1/compliance/apps/projects/$PROJECT_ID/attachments \
    -H 'anthropic-version: 2026-10-21' \
    -H "Authorization: Bearer $ANTHROPIC_COMPLIANCE_API_KEY"
```

##### Response (200)

```json
{
  "data": [
    {
      "id": "id",
      "created_at": "2019-12-27T18:11:19.117Z",
      "filename": "filename",
      "md5": "md5",
      "mime_type": "mime_type",
      "size_bytes": 0,
      "type": "project_file"
    }
  ],
  "has_more": true,
  "next_page": "next_page"
}
```

## Apps › Projects › Collaborators

### List project collaborators

**GET** `/v1/compliance/apps/projects/{project_id}/collaborators`

Lists the users, groups, and organization-wide grants on a project.

Each entry represents one active role assignment on the project. Principals
are returned as a discriminated union on `type`: an individual user, an
RBAC group, the whole organization, or all holders of an organization-level
role.

#### Path parameters

- `project_id: string`

  The project ID, as the list endpoint returns it (e.g., claude_proj_abc123)

#### Query parameters

- `limit: optional number`

  Maximum results (default: 20, max: 100)

  default: 20, minimum: 1, maximum: 100

- `page: optional string`

  Opaque pagination token from a previous response's `next_page` field. Pass this to retrieve the next page of results. Clients should treat this value as an opaque string and not attempt to parse or interpret its contents, as the format may change without notice.

#### Headers

- `"anthropic-version": string`

  The version of the Claude API to use. Send an available version on every request. A request that sends any other value, including an empty one, returns a 400 error. This endpoint treats a request that omits this header as version `2023-06-01`; some other Compliance API endpoints return a 400 error instead.

  See [API versions](https://platform.claude.com/docs/en/api/versioning?sdk=http) for the available versions.

- `"x-api-key": optional string`

#### Returns

- `data: array of User or Group or Organization or OrganizationRole`

  List of collaborators sorted chronologically by `granted_at`, with ties broken by the underlying role-assignment UUID

  - `User object`

    An individual user granted a role on a project.

    - `type: "user"`

      Discriminator marking this as an individual user collaborator

      default: user

    - `granted_at: string`

      When this collaborator was granted access (RFC 3339 format)

      format: date-time

    - `role: "admin" or "editor" or "owner" or "viewer"`

      Role granted on the project

      - `"admin"`

      - `"editor"`

      - `"owner"`

      - `"viewer"`

    - `user_id: string or null`

      Identifier of the user granted access (tagged ID), or null if their account has since been deleted

  - `Group object`

    An RBAC group granted a role on a project.

    - `type: "group"`

      Discriminator marking this as a group collaborator

      default: group

    - `granted_at: string`

      When this collaborator was granted access (RFC 3339 format)

      format: date-time

    - `group_id: string`

      Identifier of the group granted access (tagged ID)

    - `role: "admin" or "editor" or "owner" or "viewer"`

      Role granted on the project

      - `"admin"`

      - `"editor"`

      - `"owner"`

      - `"viewer"`

  - `Organization object`

    An entire organization granted a role on a project.

    - `type: "organization"`

      Discriminator marking this as an organization-wide grant

      default: organization

    - `granted_at: string`

      When this collaborator was granted access (RFC 3339 format)

      format: date-time

    - `organization_uuid: string`

      UUID of the organization granted access

    - `role: "admin" or "editor" or "owner" or "viewer"`

      Role granted on the project

      - `"admin"`

      - `"editor"`

      - `"owner"`

      - `"viewer"`

  - `OrganizationRole object`

    All holders of an organization-level role granted a role on a project.

    - `type: "organization_role"`

      Discriminator marking this as a grant to all organization members holding a specific org-level role

      default: organization_role

    - `granted_at: string`

      When this collaborator was granted access (RFC 3339 format)

      format: date-time

    - `organization_role: string`

      The organization-level role whose holders are granted access

    - `role: "admin" or "editor" or "owner" or "viewer"`

      Role granted on the project

      - `"admin"`

      - `"editor"`

      - `"owner"`

      - `"viewer"`

- `has_more: boolean`

  Whether more records exist beyond the current result set

- `next_page: string or null`

  To get the next page, use the 'next_page' from the current response as the 'page' in your next request
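
Each variant stores its principal in a different field. The sketch below flattens the union into uniform `(type, principal, role)` rows, for example for an access report. `PRINCIPAL_FIELD` and `to_row` are hypothetical names, and raising on an unrecognized `type` is a design assumption.

```python
# Field that identifies the principal for each value of "type".
PRINCIPAL_FIELD = {
    "user": "user_id",
    "group": "group_id",
    "organization": "organization_uuid",
    "organization_role": "organization_role",
}


def to_row(collaborator: dict) -> tuple:
    """Hypothetical helper: return (type, principal, role) for one entry."""
    kind = collaborator["type"]
    if kind not in PRINCIPAL_FIELD:
        # Assumption: an access report should not drop grants it cannot read.
        raise ValueError(f"unrecognized collaborator type: {kind}")
    # The principal is None for a user whose account has been deleted.
    return kind, collaborator[PRINCIPAL_FIELD[kind]], collaborator["role"]
```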

#### Example

```bash
curl https://api.anthropic.com/v1/compliance/apps/projects/$PROJECT_ID/collaborators \
    -H 'anthropic-version: 2026-10-21' \
    -H "Authorization: Bearer $ANTHROPIC_COMPLIANCE_API_KEY"
```

##### Response (200)

```json
{
  "data": [
    {
      "granted_at": "2019-12-27T18:11:19.117Z",
      "role": "admin",
      "type": "user",
      "user_id": "user_id"
    }
  ],
  "has_more": true,
  "next_page": "next_page"
}
```

## Apps › Projects › Documents

### Get project document content

**GET** `/v1/compliance/apps/projects/documents/{document_id}`

Retrieves a specific project document, including its text content.

#### Path parameters

- `document_id: string`

  The document ID (tagged ID, e.g., claude_proj_doc_abc123)

#### Headers

- `"anthropic-version": string`

  The version of the Claude API to use. Send an available version on every request. A request that sends any other value, including an empty one, returns a 400 error. This endpoint treats a request that omits this header as version `2023-06-01`; some other Compliance API endpoints return a 400 error instead.

  See [API versions](https://platform.claude.com/docs/en/api/versioning?sdk=http) for the available versions.

- `"x-api-key": optional string`

#### Returns

- `id: string`

  Project document identifier (tagged ID)

- `content: string`

  Document text content

- `created_at: string`

  Document creation timestamp

  format: date-time

- `filename: string`

  Document filename

- `user: object or null`

  Document creator information, or null if the creator's account has been deleted or the creator is no longer a member of an organization the key may read

  - `id: string`

    User identifier (tagged ID)

  - `email_address: string`

    User's email address

#### Example

```bash
curl https://api.anthropic.com/v1/compliance/apps/projects/documents/$DOCUMENT_ID \
    -H 'anthropic-version: 2026-10-21' \
    -H "Authorization: Bearer $ANTHROPIC_COMPLIANCE_API_KEY"
```

##### Response (200)

```json
{
  "id": "claude_proj_doc_01Qr8StUvWxYzAbCdEfGhJjK",
  "content": "# Design notes\n\n- Item one\n- Item two\n",
  "created_at": "2025-03-12T18:22:41.123456Z",
  "filename": "design-notes.txt",
  "user": {
    "id": "user_01WxYzAbCdEfGhJkMnPqRsTu",
    "email_address": "jane.doe@example.com"
  }
}
```
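
One way to export the document text to disk, sketched under the assumption that `jq` is installed. The helper name `save_document` and the `unknown creator` fallback label are illustrative.

```bash
# Hypothetical helper: write the document text to a file and print the creator's email.
# Assumes jq is installed and ANTHROPIC_COMPLIANCE_API_KEY is set.
save_document() {
  local document_id="$1" out="$2" body
  body=$(curl -sSf "https://api.anthropic.com/v1/compliance/apps/projects/documents/$document_id" \
      -H 'anthropic-version: 2026-10-21' \
      -H "Authorization: Bearer $ANTHROPIC_COMPLIANCE_API_KEY") || return 1
  # -j writes the raw string without appending a newline, so the bytes are unchanged.
  printf '%s\n' "$body" | jq -j '.content' > "$out"
  # user can be null; fall back to an illustrative label.
  printf '%s\n' "$body" | jq -r '.user.email_address // "unknown creator"'
}
```

The caller chooses the output path rather than reusing `filename`, which avoids writing to a path taken from the response.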

### Get project document metadata

**GET** `/v1/compliance/apps/projects/documents/{document_id}/metadata`

Returns metadata for a project document, without the content body.

Use the sibling `GET /v1/compliance/apps/projects/documents/{document_id}`
endpoint to fetch the document text. The `md5` and `size_bytes`
fields here are computed over the UTF-8 encoding of that text, so a DLP
consumer can dedupe or match hashes without downloading every document.
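
A minimal sketch of that hash match, using only metadata requests. It assumes `jq` is installed and that you keep a local file of lowercase MD5 hashes, one per line; the helper name `flag_known_documents` is hypothetical.

```bash
# Hypothetical helper: read document IDs on stdin and print those whose md5
# appears in a local hash list (assumed format: one lowercase hex MD5 per line).
flag_known_documents() {
  local hash_file="$1" id body md5
  while read -r id; do
    body=$(curl -sSf "https://api.anthropic.com/v1/compliance/apps/projects/documents/$id/metadata" \
        -H 'anthropic-version: 2026-10-21' \
        -H "Authorization: Bearer $ANTHROPIC_COMPLIANCE_API_KEY") || return 1
    md5=$(printf '%s\n' "$body" | jq -r '.md5')
    # -x matches the whole line and -F treats the hash as a literal string.
    if grep -qxF -- "$md5" "$hash_file"; then
      printf '%s\n' "$id"
    fi
  done
}
```

For example: `flag_known_documents known-hashes.txt < document-ids.txt`, where both file names are placeholders.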

#### Path parameters

- `document_id: string`

  The document ID (tagged ID, e.g., `claude_proj_doc_abc123`)

#### Headers

- `"anthropic-version": string`

  The version of the Claude API to use. Send an available version on every request. A request that sends any other value, including an empty one, returns a 400 error. This endpoint treats a request that omits this header as version `2023-06-01`; some other Compliance API endpoints return a 400 error instead.

  See [API versions](https://platform.claude.com/docs/en/api/versioning?sdk=http) for the available versions.

- `"x-api-key": optional string`

#### Returns

- `id: string`

  Project document identifier (tagged ID)

- `claude_project_id: string`

  The project this document belongs to

- `created_at: string`

  Document creation timestamp

  format: date-time

- `filename: string`

  Document filename

- `md5: string`

  Lowercase hex MD5 of the document content (UTF-8 encoded), computed over the `content` field returned by the sibling content endpoint.

- `mime_type: "text/plain"`

  MIME type of the document content, always plain text

  default: text/plain

- `size_bytes: number`

  Size in bytes of the document content (UTF-8 encoded)

- `user: object or null`

  Document creator information, or null if the creator's account has been deleted or the creator is no longer a member of an organization the key may read

  - `id: string`

    User identifier (tagged ID)

  - `email_address: string`

    User's email address

#### Example

```bash
curl https://api.anthropic.com/v1/compliance/apps/projects/documents/$DOCUMENT_ID/metadata \
    -H 'anthropic-version: 2026-10-21' \
    -H "Authorization: Bearer $ANTHROPIC_COMPLIANCE_API_KEY"
```

##### Response (200)

```json
{
  "id": "id",
  "claude_project_id": "claude_project_id",
  "created_at": "2019-12-27T18:11:19.117Z",
  "filename": "filename",
  "md5": "md5",
  "mime_type": "text/plain",
  "size_bytes": 0,
  "user": {
    "id": "user_01WxYzAbCdEfGhJkMnPqRsTu",
    "email_address": "jane.doe@example.com"
  }
}
```

### Delete project document

**DELETE** `/v1/compliance/apps/projects/documents/{document_id}`

Delete a project document for compliance purposes.

This is a hard delete: the document is removed permanently.

#### Path parameters

- `document_id: string`

  The document ID (tagged ID, e.g., `claude_proj_doc_abc123`)

#### Headers

- `"anthropic-version": string`

  The version of the Claude API to use. Send an available version on every request. A request that sends any other value, including an empty one, returns a 400 error. This endpoint treats a request that omits this header as version `2023-06-01`; some other Compliance API endpoints return a 400 error instead.

  See [API versions](https://platform.claude.com/docs/en/api/versioning?sdk=http) for the available versions.

- `"x-api-key": optional string`

#### Returns

- `type: "claude_project_document_deleted"`

  Constant string confirming deletion.

  default: claude_project_document_deleted

- `claude_project_document_id: string`

  The ID of the project document that was deleted

- `id: string`

  **Deprecated**: Use `claude_project_document_id` instead; `id` always has the same value.

#### Example

```bash
curl https://api.anthropic.com/v1/compliance/apps/projects/documents/$DOCUMENT_ID \
    -X DELETE \
    -H 'anthropic-version: 2026-10-21' \
    -H "Authorization: Bearer $ANTHROPIC_COMPLIANCE_API_KEY"
```

##### Response (200)

```json
{
  "id": "id",
  "claude_project_document_id": "claude_project_document_id",
  "type": "claude_project_document_deleted"
}
```
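
Because the delete is permanent, a client may want to keep a copy first where its own policy allows that. This sketch assumes `jq` is installed; the helper name `archive_and_delete_document` and the archive step are illustrative, not something the API requires.

```bash
# Hypothetical helper: save the document JSON, then delete the document.
# Assumes jq is installed and ANTHROPIC_COMPLIANCE_API_KEY is set.
archive_and_delete_document() {
  local document_id="$1" archive="$2" body
  local url="https://api.anthropic.com/v1/compliance/apps/projects/documents/$document_id"
  curl -sSf "$url" \
      -H 'anthropic-version: 2026-10-21' \
      -H "Authorization: Bearer $ANTHROPIC_COMPLIANCE_API_KEY" > "$archive" || return 1
  # Do not delete unless a non-empty copy was written.
  [ -s "$archive" ] || return 1
  body=$(curl -sSf -X DELETE "$url" \
      -H 'anthropic-version: 2026-10-21' \
      -H "Authorization: Bearer $ANTHROPIC_COMPLIANCE_API_KEY") || return 1
  # Read the current field rather than the deprecated id field.
  printf '%s\n' "$body" | jq -r '.claude_project_document_id'
}
```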

## Apps › Artifacts

### Get artifact metadata

**GET** `/v1/compliance/apps/artifacts/{artifact_version_id}`

Returns metadata for an artifact version, without the content body.

Use the sibling `/content` endpoint to fetch the artifact text. The
`md5` and `size_bytes` fields here are computed over the UTF-8
encoding of that text, so a DLP consumer can dedupe or match hashes
without downloading every artifact.
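
A minimal sketch of that deduplication, keeping one version ID per distinct `md5` and `size_bytes` pair. It assumes `jq` and `awk` are installed; the helper name `unique_artifact_versions` is hypothetical.

```bash
# Hypothetical helper: read artifact version IDs on stdin and print only the first
# version seen for each (md5, size_bytes) pair. Assumes jq and awk are installed.
unique_artifact_versions() {
  local id body
  while read -r id; do
    if body=$(curl -sSf "https://api.anthropic.com/v1/compliance/apps/artifacts/$id" \
        -H 'anthropic-version: 2026-10-21' \
        -H "Authorization: Bearer $ANTHROPIC_COMPLIANCE_API_KEY"); then
      # Emit "<md5>:<size> <version_id>" so awk can key on the first column.
      printf '%s\n' "$body" | jq -r '"\(.md5):\(.size_bytes) \(.version_id)"'
    else
      echo "skipped $id: metadata request failed" >&2
    fi
  done | awk '!seen[$1]++ { print $2 }'
}
```

Only the printed versions then need a `/content` request.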

#### Path parameters

- `artifact_version_id: string`

  The artifact version ID (tagged ID, e.g., `claude_artifact_version_abc123`)

#### Headers

- `"anthropic-version": string`

  The version of the Claude API to use. Send an available version on every request. A request that sends any other value, including an empty one, returns a 400 error. This endpoint treats a request that omits this header as version `2023-06-01`; some other Compliance API endpoints return a 400 error instead.

  See [API versions](https://platform.claude.com/docs/en/api/versioning?sdk=http) for the available versions.

- `"x-api-key": optional string`

#### Returns

- `id: string`

  Artifact ID, e.g., `claude_artifact_abc123`

- `artifact_type: string or null`

  MIME-like artifact type, e.g., `application/vnd.ant.code`

- `claude_chat_id: string`

  The chat this artifact belongs to

- `created_at: string`

  Artifact version creation timestamp

  format: date-time

- `md5: string`

  Lowercase hex MD5 of the artifact content (UTF-8 encoded), computed over the `content` field returned by the sibling `/content` endpoint.

- `size_bytes: number`

  Size in bytes of the artifact content (UTF-8 encoded)

- `title: string or null`

  Artifact title

- `version_id: string`

  Artifact version ID, e.g., `claude_artifact_version_abc123`

#### Example

```bash
curl https://api.anthropic.com/v1/compliance/apps/artifacts/$ARTIFACT_VERSION_ID \
    -H 'anthropic-version: 2026-10-21' \
    -H "Authorization: Bearer $ANTHROPIC_COMPLIANCE_API_KEY"
```

##### Response (200)

```json
{
  "id": "id",
  "artifact_type": "artifact_type",
  "claude_chat_id": "claude_chat_id",
  "created_at": "2019-12-27T18:11:19.117Z",
  "md5": "md5",
  "size_bytes": 0,
  "title": "title",
  "version_id": "version_id"
}
```

### Download artifact content

**GET** `/v1/compliance/apps/artifacts/{artifact_version_id}/content`

Download the full text content of an artifact version for compliance purposes.

#### Path parameters

- `artifact_version_id: string`

  The artifact version ID (tagged ID, e.g., `claude_artifact_version_abc123`)

#### Headers

- `"anthropic-version": string`

  The version of the Claude API to use. Send an available version on every request. A request that sends any other value, including an empty one, returns a 400 error. This endpoint treats a request that omits this header as version `2023-06-01`; some other Compliance API endpoints return a 400 error instead.

  See [API versions](https://platform.claude.com/docs/en/api/versioning?sdk=http) for the available versions.

- `"x-api-key": optional string`

#### Example

```bash
curl https://api.anthropic.com/v1/compliance/apps/artifacts/$ARTIFACT_VERSION_ID/content \
    -H 'anthropic-version: 2026-10-21' \
    -H "Authorization: Bearer $ANTHROPIC_COMPLIANCE_API_KEY"
```
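
A sketch of checking a download against the `md5` from the metadata endpoint. The `md5` matches the `content` field returned by the `/content` endpoint, so the function extracts it with `jq -j '.content'` before hashing. `jq` and `md5sum` are assumed to be installed, and `download_artifact` is a hypothetical name.

```bash
# Hypothetical helper: download an artifact version and verify its MD5.
# The md5 matches the `content` field returned by the /content endpoint.
download_artifact() {
  local version_id="$1" out="$2" meta body expected actual
  local base="https://api.anthropic.com/v1/compliance/apps/artifacts/$version_id"
  meta=$(curl -sSf "$base" \
      -H 'anthropic-version: 2026-10-21' \
      -H "Authorization: Bearer $ANTHROPIC_COMPLIANCE_API_KEY") || return 1
  body=$(curl -sSf "$base/content" \
      -H 'anthropic-version: 2026-10-21' \
      -H "Authorization: Bearer $ANTHROPIC_COMPLIANCE_API_KEY") || return 1
  printf '%s\n' "$body" | jq -j '.content' > "$out" || return 1
  expected=$(printf '%s\n' "$meta" | jq -r '.md5')
  # md5sum prints "<hash>  -" for stdin; keep only the hash.
  actual=$(md5sum < "$out" | cut -d' ' -f1)
  if [ "$expected" != "$actual" ]; then
    echo "md5 mismatch for $version_id" >&2
    return 1
  fi
}
```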

## Apps › Sessions › Local

### List local sessions

**GET** `/v1/compliance/apps/sessions/local`

List local sessions across the organizations the key may read.

Results are ordered by `created_at` descending. Pagination is
forward-only via `next_page`; there is no reverse cursor.
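
A minimal sketch of walking every page in a creation-time window. It assumes the nested filters are sent in dotted form (`created_at.gte`, `created_at.lt`) and that `jq` is installed; the helper name `list_local_sessions` is hypothetical.

```bash
# Hypothetical helper: print sessions created in [start, end), newest first.
# Assumption: nested filters use dotted names such as created_at.gte.
list_local_sessions() {
  local start="$1" end="$2" page="" body
  while :; do
    # --data-urlencode also escapes the "+" in offsets such as +02:00.
    body=$(curl -sSf -G "https://api.anthropic.com/v1/compliance/apps/sessions/local" \
        -H 'anthropic-version: 2026-10-21' \
        -H "Authorization: Bearer $ANTHROPIC_COMPLIANCE_API_KEY" \
        --data-urlencode "created_at.gte=$start" \
        --data-urlencode "created_at.lt=$end" \
        --data-urlencode 'limit=500' \
        ${page:+--data-urlencode "page=$page"}) || return 1
    printf '%s\n' "$body" | jq -c '.data[]'
    # A null or missing next_page ends the walk.
    page=$(printf '%s\n' "$body" | jq -r '.next_page // empty')
    [ -n "$page" ] || break
  done
}
```

For example: `list_local_sessions 2026-07-01T00:00:00Z 2026-08-01T00:00:00Z`.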

#### Query parameters

- `created_at: optional object`

  - `gt: optional string`

    Only return sessions whose first inference call is strictly after this time (RFC 3339; a UTC offset is required).

    format: date-time

  - `gte: optional string`

    Only return sessions whose first inference call is at or after this time (RFC 3339; a UTC offset is required).

    format: date-time

  - `lt: optional string`

    Only return sessions whose first inference call is strictly before this time (RFC 3339; a UTC offset is required).

    format: date-time

  - `lte: optional string`

    Only return sessions whose first inference call is at or before this time (RFC 3339; a UTC offset is required).

    format: date-time

- `limit: optional number`

  Maximum results (default: 100, max: 500)

  default: 100, minimum: 1, maximum: 500

- `page: optional string`

  Opaque pagination token from a previous response's `next_page` field. Pass this to retrieve the next page of results. Clients should treat this value as an opaque string and not attempt to parse or interpret its contents, as the format may change without notice.

- `updated_at: optional object`

  - `gte: optional string`

    Only return sessions whose last inference call is at or after this time (RFC 3339; a UTC offset is required). Combines with the `created_at` filters and does not change the ordering or pagination. Use it to poll for sessions that have been active since a previous pass: new activity can only add a session to the result, never remove it.

    format: date-time
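
Polling with `updated_at.gte` can be sketched as below. The state file, the helper name `poll_active_sessions`, and using the pass start time as the next watermark are assumptions of this example; `jq` is assumed to be installed.

```bash
# Hypothetical helper: print IDs of sessions active since the previous pass.
# Assumption: a local state file stores the start time of the last successful pass.
poll_active_sessions() {
  local state_file="$1" since="" started page="" body
  if [ -f "$state_file" ]; then since=$(cat "$state_file"); fi
  # Capture the time before reading, so activity during this pass falls in the next window.
  started=$(date -u +%Y-%m-%dT%H:%M:%SZ)
  while :; do
    # With no saved watermark (first pass), the filter is omitted.
    body=$(curl -sSf -G "https://api.anthropic.com/v1/compliance/apps/sessions/local" \
        -H 'anthropic-version: 2026-10-21' \
        -H "Authorization: Bearer $ANTHROPIC_COMPLIANCE_API_KEY" \
        ${since:+--data-urlencode "updated_at.gte=$since"} \
        ${page:+--data-urlencode "page=$page"}) || return 1
    printf '%s\n' "$body" | jq -r '.data[].id'
    page=$(printf '%s\n' "$body" | jq -r '.next_page // empty')
    [ -n "$page" ] || break
  done
  # Advance the watermark only after every page was read.
  printf '%s\n' "$started" > "$state_file"
}
```

A session can appear in consecutive passes, so downstream processing should deduplicate by `id`. Setting the watermark slightly earlier may be prudent if the client clock can drift.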

#### Headers

- `"anthropic-version": string`

  The version of the Claude API to use. Send an available version on every request. A request that sends any other value, including an empty one, returns a 400 error. This endpoint treats a request that omits this header as version `2023-06-01`; some other Compliance API endpoints return a 400 error instead.

  See [API versions](https://platform.claude.com/docs/en/api/versioning?sdk=http) for the available versions.

- `"x-api-key": optional string`

#### Returns

- `data: array of object`

  Page of local sessions, ordered by `created_at` descending; ties are broken by a fixed server-side order. `updated_at` never participates in the ordering; the `updated_at.gte` query parameter filters on it without changing the order or the pagination cursor.

  - `type: "compliance_local_session"`

    default: compliance_local_session

  - `id: string`

    Local session identifier, prefixed `clls_`. Unique within the parent organization. Treat as an opaque string; the format may change without notice.

  - `created_at: string`

    Timestamp of the session's first retained inference call (RFC 3339, UTC). When a session's activity spans the child organization's retention boundary, calls older than the boundary are no longer reflected, so this value is the timestamp of the earliest retained call: always strictly after the boundary, never the boundary itself.

    format: date-time

  - `organization_uuid: string`

    UUID of the child organization the session belongs to

  - `product_surface: string or null`

    The product the session ran in:

    - `cowork`: Cowork in Claude Desktop on the user's machine
    - `claude_code`: Claude Code
    - `claude_science`: Claude Science
    - `claude_in_chrome`: the Claude in Chrome browser extension's built-in chat
    - `office_agents/excel`, `office_agents/powerpoint`, `office_agents/word`, or `office_agents/outlook`: Claude for Microsoft 365, by app
    - `office_agents/google_docs`, `office_agents/google_sheets`, or `office_agents/google_slides`: the Claude add-ins for Google Docs, Google Sheets, and Google Slides, by app
    - `office_agents` alone: Claude for Microsoft 365 or one of the Google add-ins, app not identified

    New values appear as coverage expands; treat unrecognized values as opaque. `null` when the surface was not recorded.

  - `tags: map[string]`

    The tags sent with the session's latest retained inference call, as a map from tag key to tag value. A tag change appears after the session's next call. Empty when that call had no tags (such as a call made in a project) or when the organization's tags aren't served.

  - `truncated: boolean`

    True when the session has more inference calls than the service can return for one session (100,000). The messages endpoint then returns only the session's earliest calls, up to that many, and ends before the session does; `updated_at` is a lower bound on the latest call and can differ between the list and retrieve endpoints. False for every session within that bound.

    default: false

  - `updated_at: string`

    Timestamp of the session's last retained inference call (RFC 3339, UTC). Always at or after `created_at`. When a session's activity spans the child organization's retention boundary, calls older than the boundary are no longer reflected — but because retention removes only the oldest calls, this value (unlike `created_at`) is unaffected until the entire session has aged out. On the list endpoint this value is a lower bound: for a session still active at a page boundary or the upper end of a `created_at` window it can momentarily lag the session's true last activity. Retrieving the session, or its messages, always reflects the exact latest retained call.

    format: date-time

  - `user: object`

    The authenticated user at the time of the session. Always set; `user.id` is always populated. `user.email_address` is null when the user's account has been deleted or the user is no longer a member of an organization the key may read.

    - `id: string`

      User identifier (tagged ID, prefixed `user_`). Always set, so attribution survives after the user's account is deleted or the user leaves the organizations the key may read.

    - `email_address: string or null`

      User's email address. Null when the user's account has been deleted or the user is no longer a member of an organization the key may read. The messages endpoint does not resolve email addresses; this field is always null there.

  - `workspace_id: string or null`

    Workspace identifier (tagged ID, prefixed `wrkspc_`). Null for sessions not attributed to a workspace.

- `next_page: string or null`

  Opaque pagination cursor (prefixed `page_`) for the next page. Null when there is no further page. Treat as an opaque string; the format may change without notice.

#### Example

```bash
curl https://api.anthropic.com/v1/compliance/apps/sessions/local \
    -H 'anthropic-version: 2026-10-21' \
    -H "Authorization: Bearer $ANTHROPIC_COMPLIANCE_API_KEY"
```

##### Response (200)

```json
{
  "data": [
    {
      "type": "compliance_local_session",
      "id": "clls_eyJ2IjoxLCJvIjoiOWEx…",
      "organization_uuid": "9a1e0000-0000-0000-0000-000000000000",
      "workspace_id": "wrkspc_01SvYKoWVRVHoEbwESNvzYdR",
      "user": {
        "id": "user_01GpKpLmNoPqRsTuVwXyZaBc",
        "email_address": "engineer@example.com"
      },
      "product_surface": "cowork",
      "created_at": "2026-07-09T14:02:11Z",
      "updated_at": "2026-07-09T15:47:33Z"
    }
  ]
}
```
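
Since `product_surface` can be null or carry values added later, a client can group on the raw string instead of a fixed list. A minimal sketch, assuming `jq` is installed; the helper name `count_by_surface` and the `unrecorded` label are illustrative.

```bash
# Hypothetical helper: read one or more list responses on stdin and print
# "<product_surface> <count>" lines. Unknown values pass through unchanged.
count_by_surface() {
  # -s gathers all pages into one array; null surfaces get an illustrative label.
  jq -rs '[.[].data[] | .product_surface // "unrecorded"]
          | group_by(.)
          | map("\(.[0]) \(length)")
          | .[]'
}
```

Pipe the output of the request above into `count_by_surface`.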

### Retrieve a local session

**GET** `/v1/compliance/apps/sessions/local/{local_session_id}`

Retrieve one local session.

The response is the same session object the list endpoint returns,
with `user.email_address` resolved the same way. Retention is
enforced when the response is served: a session whose every
inference call has aged out returns 404.
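
A session can therefore age out between a list call and a retrieve call. This sketch treats 404 as a distinct outcome; the helper name `get_local_session` and its return codes are assumptions of the example, and a 404 may have causes other than retention.

```bash
# Hypothetical helper: print the session JSON.
# Illustrative return codes: 0 found, 2 not found (possibly aged out), 1 other failure.
get_local_session() {
  local session_id="$1" response code
  # -w appends the HTTP status code on its own final line.
  response=$(curl -sS -w '\n%{http_code}' \
      "https://api.anthropic.com/v1/compliance/apps/sessions/local/$session_id" \
      -H 'anthropic-version: 2026-10-21' \
      -H "Authorization: Bearer $ANTHROPIC_COMPLIANCE_API_KEY") || return 1
  code=$(printf '%s\n' "$response" | tail -n 1)
  case "$code" in
    200) printf '%s\n' "$response" | sed '$d' ;;  # drop the status line
    404) echo "session $session_id not found (it may have aged out)" >&2; return 2 ;;
    *)   echo "unexpected HTTP status $code" >&2; return 1 ;;
  esac
}
```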

#### Path parameters

- `local_session_id: string`

#### Headers

- `"anthropic-version": string`

  The version of the Claude API to use. Send an available version on every request. A request that sends any other value, including an empty one, returns a 400 error. This endpoint treats a request that omits this header as version `2023-06-01`; some other Compliance API endpoints return a 400 error instead.

  See [API versions](https://platform.claude.com/docs/en/api/versioning?sdk=http) for the available versions.

- `"x-api-key": optional string`

#### Returns

- `type: "compliance_local_session"`

  default: compliance_local_session

- `id: string`

  Local session identifier, prefixed `clls_`. Unique within the parent organization. Treat as an opaque string; the format may change without notice.

- `created_at: string`

  Timestamp of the session's first retained inference call (RFC 3339, UTC). When a session's activity spans the child organization's retention boundary, calls older than the boundary are no longer reflected, so this value is the timestamp of the earliest retained call: always strictly after the boundary, never the boundary itself.

  format: date-time

- `organization_uuid: string`

  UUID of the child organization the session belongs to

- `product_surface: string or null`

  The product the session ran in:

  - `cowork`: Cowork in Claude Desktop on the user's machine
  - `claude_code`: Claude Code
  - `claude_science`: Claude Science
  - `claude_in_chrome`: the Claude in Chrome browser extension's built-in chat
  - `office_agents/excel`, `office_agents/powerpoint`, `office_agents/word`, or `office_agents/outlook`: Claude for Microsoft 365, by app
  - `office_agents/google_docs`, `office_agents/google_sheets`, or `office_agents/google_slides`: the Claude add-ins for Google Docs, Google Sheets, and Google Slides, by app
  - `office_agents` alone: Claude for Microsoft 365 or one of the Google add-ins, app not identified

  New values appear as coverage expands; treat unrecognized values as opaque. `null` when the surface was not recorded.

- `tags: map[string]`

  The tags sent with the session's latest retained inference call, as a map from tag key to tag value. A tag change appears after the session's next call. Empty when that call had no tags (such as a call made in a project) or when the organization's tags aren't served.

- `truncated: boolean`

  True when the session has more inference calls than the service can return for one session (100,000). The messages endpoint then returns only the session's earliest calls, up to that many, and ends before the session does; `updated_at` is a lower bound on the latest call and can differ between the list and retrieve endpoints. False for every session within that bound.

  default: false

- `updated_at: string`

  Timestamp of the session's last retained inference call (RFC 3339, UTC). Always at or after `created_at`. When a session's activity spans the child organization's retention boundary, calls older than the boundary are no longer reflected — but because retention removes only the oldest calls, this value (unlike `created_at`) is unaffected until the entire session has aged out. On the list endpoint this value is a lower bound: for a session still active at a page boundary or the upper end of a `created_at` window it can momentarily lag the session's true last activity. Retrieving the session, or its messages, always reflects the exact latest retained call.

  format: date-time

- `user: object`

  The authenticated user at the time of the session. Always set; `user.id` is always populated. `user.email_address` is null when the user's account has been deleted or the user is no longer a member of an organization the key may read.

  - `id: string`

    User identifier (tagged ID, prefixed `user_`). Always set, so attribution survives after the user's account is deleted or the user leaves the organizations the key may read.

  - `email_address: string or null`

    User's email address. Null when the user's account has been deleted or the user is no longer a member of an organization the key may read. The messages endpoint does not resolve email addresses; this field is always null there.

- `workspace_id: string or null`

  Workspace identifier (tagged ID, prefixed `wrkspc_`). Null for sessions not attributed to a workspace.

#### Example

```bash
curl https://api.anthropic.com/v1/compliance/apps/sessions/local/$LOCAL_SESSION_ID \
    -H 'anthropic-version: 2026-10-21' \
    -H "Authorization: Bearer $ANTHROPIC_COMPLIANCE_API_KEY"
```

##### Response (200)

```json
{
  "type": "compliance_local_session",
  "id": "clls_eyJ2IjoxLCJvIjoiOWEx…",
  "organization_uuid": "9a1e0000-0000-0000-0000-000000000000",
  "workspace_id": "wrkspc_01SvYKoWVRVHoEbwESNvzYdR",
  "user": {
    "id": "user_01GpKpLmNoPqRsTuVwXyZaBc",
    "email_address": "engineer@example.com"
  },
  "product_surface": "cowork",
  "created_at": "2026-07-09T14:02:11Z",
  "updated_at": "2026-07-09T15:47:33Z"
}
```

## Apps › Sessions › Local › Messages

### Retrieve local session messages

**GET** `/v1/compliance/apps/sessions/local/{local_session_id}/messages`

Read one local session's transcript, oldest-first by default.

Retention is enforced at read time: turns at or before the child
organization's retention boundary are never returned. A session
that straddles the boundary carries one leading
`content_unavailable` placeholder (`reason: "retention_elapsed"`)
in place of those turns. The boundary is pinned when the walk's first
page is read and is honored for 24 hours. A cursor older than that is
rejected with a 400; restart the walk to read under the current boundary.
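
To spot the retention placeholder, or any other turn whose content is missing, a client can filter on each message's `provenance`. A minimal sketch, assuming `jq` is installed; the helper name `unavailable_turns` is hypothetical.

```bash
# Hypothetical helper: read a messages response on stdin and print
# "<id> <reason>" for each turn whose content cannot be returned.
unavailable_turns() {
  # provenance is usually null; jq evaluates null.type to null, so those turns are skipped.
  jq -r '.data[]
         | select(.provenance.type == "content_unavailable")
         | "\(.id) \(.provenance.reason)"'
}
```

The `reason` string is printed as-is, so unrecognized values are reported rather than dropped.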

On a very large session, some pages are too large to read and return a
400; retrying does not help. If the request used `order=desc`, read the
session oldest first from its first page instead (omit `order` and
`page`, then follow `next_page`). Rarely, an oldest-first page returns
this 400 too; contact Anthropic support and quote the `request-id`
response header.
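
That recovery path can be sketched as follows: try `order=desc`, and on a 400 discard the partial output and restart oldest first. The helper names, return codes, and output file are assumptions of this example, and `jq` is assumed to be installed.

```bash
# Hypothetical helper: write every message to a file, one JSON object per line.
# Illustrative return codes: 0 done, 2 HTTP 400, 1 other failure.
walk_messages() {
  local session_id="$1" order="$2" out="$3" page="" response code body
  : > "$out"  # start from an empty file on every walk
  while :; do
    # An empty order omits the parameter, which selects the default (oldest first).
    response=$(curl -sS -G -w '\n%{http_code}' \
        "https://api.anthropic.com/v1/compliance/apps/sessions/local/$session_id/messages" \
        -H 'anthropic-version: 2026-10-21' \
        -H "Authorization: Bearer $ANTHROPIC_COMPLIANCE_API_KEY" \
        ${order:+--data-urlencode "order=$order"} \
        ${page:+--data-urlencode "page=$page"}) || return 1
    code=$(printf '%s\n' "$response" | tail -n 1)
    case "$code" in
      200) ;;
      400) return 2 ;;
      *)   return 1 ;;
    esac
    body=$(printf '%s\n' "$response" | sed '$d')  # drop the status line
    printf '%s\n' "$body" | jq -c '.data[]' >> "$out"
    page=$(printf '%s\n' "$body" | jq -r '.next_page // empty')
    [ -n "$page" ] || return 0
  done
}

# Hypothetical helper: prefer newest first, fall back to oldest first after a 400.
read_transcript() {
  local rc=0
  walk_messages "$1" desc "$2" || rc=$?
  if [ "$rc" -eq 2 ]; then
    echo "got 400 with order=desc; restarting oldest first" >&2
    walk_messages "$1" "" "$2"
  else
    return "$rc"
  fi
}
```

After a fallback the file is in oldest-first order, so callers should not assume a direction. The sketch does not retry a 400 from the oldest-first walk.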

#### Path parameters

- `local_session_id: string`

#### Query parameters

- `limit: optional number`

  Maximum results (default: 100, max: 1000)

  default: 100, minimum: 1, maximum: 1000

- `order: optional "asc" or "desc"`

  Sort direction. `asc` (oldest-first, default) or `desc`. On very large sessions some pages are too large to read and return a 400, far more often with `desc`; read those sessions with `asc`, starting again from the first page.

  default: asc

  - `"asc"`

  - `"desc"`

- `page: optional string`

  Opaque pagination token from a previous response's `next_page` field. Pass this to retrieve the next page of results. Clients should treat this value as an opaque string and not attempt to parse or interpret its contents, as the format may change without notice.

- `tool_result_max_bytes: optional number`

  Truncate each text item inside a tool result to at most this many bytes (cut on a code-point boundary). Pass `-1` to request the server maximum (approximately 1 MiB); larger values are clamped to it. `0` is not a valid value.

  default: 10000, minimum: -1, maximum: 2147483647

- `tool_use_input_max_bytes: optional number`

  Truncate each tool-use input to at most this many bytes (cut on a code-point boundary so the result is valid UTF-8). Pass `-1` to request the server maximum (approximately 1 MiB); larger values are clamped to it. `0` is not a valid value.

  default: 10000, minimum: -1, maximum: 2147483647
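
A sketch of requesting the server maximum for tool-use inputs and parsing only the values that were not cut, since a truncated `input` is not valid JSON. It reads the first page only, assumes `jq` is installed, and uses the hypothetical helper name `tool_inputs`.

```bash
# Hypothetical helper: print each tool call on the first page of a transcript.
# Assumes jq is installed and ANTHROPIC_COMPLIANCE_API_KEY is set.
tool_inputs() {
  local session_id="$1" body
  # -1 requests the server maximum (approximately 1 MiB).
  body=$(curl -sSf -G "https://api.anthropic.com/v1/compliance/apps/sessions/local/$session_id/messages" \
      -H 'anthropic-version: 2026-10-21' \
      -H "Authorization: Bearer $ANTHROPIC_COMPLIANCE_API_KEY" \
      --data-urlencode 'tool_use_input_max_bytes=-1') || return 1
  # Decode complete inputs; keep truncated inputs as raw strings.
  printf '%s\n' "$body" | jq -c '.data[].content[]
      | select(.type == "tool_use")
      | {name, truncated, input: (if .truncated then .input else (.input | fromjson) end)}'
}
```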

#### Headers

- `"anthropic-version": string`

  The version of the Claude API to use. Send an available version on every request. A request that sends any other value, including an empty one, returns a 400 error. This endpoint treats a request that omits this header as version `2023-06-01`; some other Compliance API endpoints return a 400 error instead.

  See [API versions](https://platform.claude.com/docs/en/api/versioning?sdk=http) for the available versions.

- `"x-api-key": optional string`

#### Returns

- `data: array of object`

  Transcript turns for this page, in call order: oldest call first by default, newest call first with `order=desc`. The messages of one call carry the call's timestamp and follow each other in transcript order; a page boundary can fall between them.

  - `type: "compliance_local_session_message"`

    default: compliance_local_session_message

  - `id: string`

    Message identifier, prefixed `clsm_`. Stable for as long as the message's turn is retained: identifiers of retained turns do not change as older turns age out of the organization's retention period. The `retention_elapsed` placeholder's identifier is distinct from every retained turn's and changes only when further turns age out.

  - `content: array of Text or ToolUse or ToolResult`

    Content blocks within the message, discriminated on `type` (`text`, `tool_use`, or `tool_result`). These are the same discriminator values as the claude.ai chat-messages endpoint; the tool variants omit `integration_name` and `mcp_server_url`, and `text` carries `truncated`. Empty when `provenance.type` is `content_unavailable`.

    Extended-thinking content is never included. The request's `system` field is never included; a presence-only marker message is emitted when it was set. The request's `tools[]` definitions are never included as transcript messages. Project-level instructions (such as CLAUDE.md files) are included and appear in the message stream as a user-role context block.

    - `Text object`

      Text content block.

      - `type: "text"`

        default: text

      - `text: string`

        Text content from the user or the assistant

      - `truncated: boolean`

        True when any of the following applies:

        - `text` was shortened by the server's fixed per-string bound (approximately 1 MiB).
        - Ancillary content the block carried (such as citations) was omitted.
        - This block stands in for a non-text block whose content is not shown.
        - This block is an explanatory marker the server inserted (its text is enclosed in square brackets, e.g., prefacing client-asserted history).

        No request parameter raises the per-string bound.

        default: false

    - `ToolUse object`

      Tool invocation requested by the assistant.

      - `type: "tool_use"`

        default: tool_use

      - `id: string or null`

        Tool-use ID, e.g., `toolu_01AbC...`

      - `input: string`

        Arguments passed to the tool, as a JSON-encoded string. May be shortened (see the `truncated` field); a truncated value is cut mid-document and is not valid JSON.

      - `name: string`

        Name of the tool invoked

      - `truncated: boolean`

        True when `input` was shortened. Pass `tool_use_input_max_bytes=-1` to request the server maximum.

        default: false

    - `ToolResult object`

      Result returned by a tool invocation.

      - `type: "tool_result"`

        default: tool_result

      - `content: array of object`

        Text content returned by the tool. Non-text item types are omitted and signalled via `truncated` with an in-band item-count marker.

        - `type: "text"`

          default: text

        - `text: string`

          Text returned by the tool

      - `is_error: boolean`

        True when the tool reported an error

      - `name: string`

        Name of the tool that produced this result

      - `tool_use_id: string or null`

        ID of the `tool_use` block this result responds to

      - `truncated: boolean`

        True when one or more text items in `content` were shortened or non-text items were omitted. Pass `tool_result_max_bytes=-1` to request the server maximum.

        default: false

  - `created_at: string`

    When the message was recorded (RFC 3339, UTC)

    format: date-time

  - `model: string or null`

    The model that served this assistant turn, as reported in the `model` field of the underlying Messages API response. Null on user messages and on any assistant message whose `provenance` is set: client-asserted history and synthetic markers were not produced by a model during this session, and for unavailable content the serving model is not known.

  - `provenance: ContentUnavailable or ClientAsserted or SyntheticMarker or null`

    Where this turn's content came from, discriminated on `type`. Null (the common case) means verified content: on an assistant message, content Claude produced during this session; on a user message, content the client sent in a user turn, not necessarily written by a person.

    - `content_unavailable`: the turn's content cannot be returned and `content` is empty; `reason` says why.
    - `client_asserted`: assistant content the client supplied as conversation history; `content` shows what the model received, but its authorship is not verified. Never on user-role messages.
    - `synthetic_marker`: a transcript marker the endpoint generated rather than content either party sent during the session.

    Both `client_asserted` and `synthetic_marker` can result from normal request or client processing, not only client modification. Callers should tolerate unrecognized `type` values.

    - `ContentUnavailable object`

      The turn's content cannot be returned; `content` is empty.

      - `type: "content_unavailable"`

        default: content_unavailable

      - `reason: string`

        Why this turn's content cannot be returned. Values include:

        - `not_captured`: the content was not captured for compliance retrieval.
        - `client_aborted`: the client closed the connection or cancelled the request before the response completed, so the response was not captured for this turn. Any partial output already streamed to the client is not included. Assistant-role turns only.
        - `cmek_key_revoked`: the content is encrypted under the organization's customer-managed key and that key is unavailable.
        - `retention_elapsed`: the content lies past the organization's retention boundary. Set on the placeholder standing in for every pre-boundary turn.
        - `oversize`: the message exceeds the server's per-message size bound even after per-block truncation.
        - `not_yet_available`: the turn was recorded less than about four hours ago and storage did not return its content, for example because it has not arrived yet.

        Callers should tolerate unrecognized values.

        The content of a `not_yet_available` turn is not guaranteed to arrive: a later read may return its content or a different reason, and a turn still missing after about four hours reads `not_captured`. To check again, read the session again from its first page; a page cursor you already hold may not return this turn again. When the content arrives, its messages can have different `id`s from this placeholder.

        `not_captured` is not proof that no record was stored: content that the storage layer's access policies withhold also reads `not_captured`, or `not_yet_available` while the turn is recent.

    - `ClientAsserted object`

      Assistant content that the client supplied as conversation history,
      rather than content Claude produced during this session. `content`
      shows what the model received, but its authorship is not verified.
      This can result from normal request or client processing, not only
      client modification. Never on user-role messages.

      - `type: "client_asserted"`

        default: client_asserted

    - `SyntheticMarker object`

      A transcript marker generated by the endpoint rather than sent by
      either party during the session. A marker indicates that the prompt
      history diverged from what was captured, that the request's `system`
      field was present but is not shown, or that earlier turns a request
      re-sent as history were withheld because they cannot be dated against
      the child organization's data-retention period. The last case applies
      only to organizations with a finite retention period and does not
      affect the request's new user input after its last assistant turn.
      The marker's text names the cause. Markers that report a mismatch with
      captured history can result from normal request or client processing,
      not only client modification.

      - `type: "synthetic_marker"`

        default: synthetic_marker

  - `role: "assistant" or "user"`

    Message role (`user` or `assistant`)

    - `"assistant"`

    - `"user"`

- `next_page: string or null`

  Pagination cursor (prefixed `page_`) for the next page. Null when there is no further page. Treat as an opaque string; the format may change without notice.

- `session: object`

  The local session the messages belong to. `user.email_address` is always null on this endpoint; the messages endpoint does not resolve email addresses.

  - `type: "compliance_local_session"`

    default: compliance_local_session

  - `id: string`

    Local session identifier, prefixed `clls_`. Unique within the parent organization. Treat as an opaque string; the format may change without notice.

  - `created_at: string`

    Timestamp of the session's first retained inference call (RFC 3339, UTC). When a session's activity spans the child organization's retention boundary, calls older than the boundary are no longer reflected, so this value is the timestamp of the earliest retained call: always strictly after the boundary, never the boundary itself.

    format: date-time

  - `organization_uuid: string`

    UUID of the child organization the session belongs to

  - `product_surface: string or null`

    The product the session ran in:

    - `cowork`: Cowork in Claude Desktop on the user's machine.
    - `claude_code`: Claude Code.
    - `claude_science`: Claude Science.
    - `claude_in_chrome`: the Claude in Chrome browser extension's built-in chat.
    - `office_agents/excel`, `office_agents/powerpoint`, `office_agents/word` or `office_agents/outlook`: Claude for Microsoft 365, by app.
    - `office_agents/google_docs`, `office_agents/google_sheets` or `office_agents/google_slides`: the Claude add-ins for Google Docs, Google Sheets, and Google Slides, by app.
    - `office_agents` alone: Claude for Microsoft 365 or one of the Google add-ins, app not identified.

    New values appear as coverage expands; treat unrecognized values as opaque. `null` when the surface was not recorded.

  - `tags: map[string]`

    The tags that the session's latest retained inference call was sent with, as each tag key's text mapped to its value's text. A tag change shows after the session's next call. Empty when that call had no tags, such as one made in a project, or when the organization's tags aren't served.

  - `truncated: boolean`

    True when the session has more inference calls than the service can return for one session (100,000). The messages endpoint then returns only the session's earliest calls, up to that many, and ends before the session does; `updated_at` is a lower bound on the latest call and can differ between the list and retrieve endpoints. False for every session within that bound.

    default: false

  - `updated_at: string`

    Timestamp of the session's last retained inference call (RFC 3339, UTC). Always at or after `created_at`. When a session's activity spans the child organization's retention boundary, calls older than the boundary are no longer reflected — but because retention removes only the oldest calls, this value (unlike `created_at`) is unaffected until the entire session has aged out. On the list endpoint this value is a lower bound: for a session still active at a page boundary or the upper end of a `created_at` window it can momentarily lag the session's true last activity. Retrieving the session, or its messages, always reflects the exact latest retained call.

    format: date-time

  - `user: object`

    The authenticated user at the time of the session. Always set; `user.id` is always populated. `user.email_address` is null when the user's account has been deleted or the user is no longer a member of an organization the key may read.

    - `id: string`

      User identifier (tagged ID, prefixed `user_`). Always set, so attribution survives after the user's account is deleted or the user leaves the organizations the key may read.

    - `email_address: string or null`

      User's email address. Null when the user's account has been deleted or the user is no longer a member of an organization the key may read. The messages endpoint does not resolve email addresses; this field is always null there.

  - `workspace_id: string or null`

    Workspace identifier (tagged ID, prefixed `wrkspc_`). Null for sessions not attributed to a workspace.
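
Because a held cursor may not return a `not_yet_available` turn again, a re-check has to walk the session from its first page. The following is a minimal sketch, assuming `jq` is installed, that the cursor is passed back as a `page` query parameter (as on the remote endpoints), and that the reason field on `provenance` is named `reason`. The function name `pending_turn_ids` is hypothetical.

```bash
# Print the id of every placeholder still marked not_yet_available.
# pending_turn_ids is a hypothetical helper name.
pending_turn_ids() {
  local session_id="$1" page="" body
  while :; do
    # The first request sends no cursor, so each run starts at page one.
    # Assumption: the cursor parameter is named `page`.
    body=$(curl -sS --fail -G \
      "https://api.anthropic.com/v1/compliance/apps/sessions/local/$session_id/messages" \
      ${page:+--data-urlencode "page=$page"} \
      -H 'anthropic-version: 2026-10-21' \
      -H "Authorization: Bearer $ANTHROPIC_COMPLIANCE_API_KEY") || return 1

    # Assumption: the reason field on `provenance` is named `reason`.
    printf '%s\n' "$body" |
      jq -r '.data[] | select(.provenance.reason == "not_yet_available") | .id'

    # A null next_page becomes an empty string and ends the loop.
    page=$(printf '%s\n' "$body" | jq -r '.next_page // empty')
    [ -n "$page" ] || break
  done
}
```

Non-empty output from `pending_turn_ids "$LOCAL_SESSION_ID"` suggests scheduling another full read. The printed `id`s are not a stable join key, since the delivered messages can carry different ones.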

#### Example

```bash
curl "https://api.anthropic.com/v1/compliance/apps/sessions/local/$LOCAL_SESSION_ID/messages" \
    -H 'anthropic-version: 2026-10-21' \
    -H "Authorization: Bearer $ANTHROPIC_COMPLIANCE_API_KEY"
```

##### Response (200)

```json
{
  "data": [
    {
      "id": "clsm_eyJ2IjoxLCJsIjoi…",
      "content": [
        {
          "text": "text",
          "truncated": true,
          "type": "text"
        }
      ],
      "created_at": "2025-03-12T18:22:41.123456Z",
      "model": "claude-opus-5",
      "provenance": null,
      "role": "assistant",
      "type": "compliance_local_session_message"
    }
  ],
  "next_page": "page_eyJ2IjoxLCJmIjoibSIs…",
  "session": {
    "id": "clls_eyJ2IjoxLCJvIjoiOWEx…",
    "created_at": "2025-03-12T18:22:41.123456Z",
    "organization_uuid": "a1b2c3d4-e5f6-4789-a012-3456789abcde",
    "product_surface": "cowork",
    "tags": {
      "foo": "string"
    },
    "truncated": true,
    "type": "compliance_local_session",
    "updated_at": "2025-03-12T18:22:41.123456Z",
    "user": {
      "id": "user_01WxYzAbCdEfGhJkMnPqRsTu",
      "email_address": "jane.doe@example.com"
    },
    "workspace_id": "wrkspc_01SvYKoWVRVHoEbwESNvzYdR"
  }
}
```

## Apps › Sessions › Remote

### List remote sessions

**GET** `/v1/compliance/apps/sessions/remote`

List remote sessions (Cowork sessions that run in Anthropic-managed
cloud environments) across the organizations the key may read.

Each entry carries session metadata only; retrieve a session's
transcript from the messages endpoint. By default the list spans every
such organization; pass up to 500 `organization_ids[]` values to
narrow it. Pass 1 to 10 `user_ids[]` values to scope the
list to specific users: that filter matches the session's owning user,
so agent-owned sessions are excluded whenever it is set. Bound results
in time with the `created_at` range parameters (`created_at.gte`,
`created_at.gt`, `created_at.lt`, `created_at.lte`; RFC 3339). To list
the sessions with transcript activity since a time, use
`order_by=updated_at` with `updated_at.gte` or `updated_at.gt`.
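
As a minimal sketch of combining these filters, the function below requests
the first page of sessions owned by given users and created inside a half-open time
window. It assumes that array filters are sent by repeating the
`user_ids[]` key once per value. The name `list_user_sessions` is
hypothetical.

```bash
# Usage: list_user_sessions FROM TO USER_ID...
# list_user_sessions is a hypothetical helper name.
list_user_sessions() {
  local from="$1" to="$2" user
  shift 2
  # The filter takes 1 to 10 user IDs.
  if [ "$#" -lt 1 ] || [ "$#" -gt 10 ]; then
    echo "expected 1 to 10 user IDs" >&2
    return 2
  fi

  # Replace each positional user ID with a curl option.
  # Assumption: arrays are sent by repeating the key.
  for user in "$@"; do
    set -- "$@" --data-urlencode "user_ids[]=$user"
    shift
  done

  # -G sends the data as a query string; --data-urlencode escapes each
  # value, such as the "+" in an RFC 3339 offset.
  curl -sS --fail -G https://api.anthropic.com/v1/compliance/apps/sessions/remote \
    --data-urlencode "created_at.gte=$from" \
    --data-urlencode "created_at.lt=$to" \
    "$@" \
    -H 'anthropic-version: 2026-10-21' \
    -H "Authorization: Bearer $ANTHROPIC_COMPLIANCE_API_KEY"
}
```

Pairing `gte` with `lt` lets consecutive windows share a boundary without
both matching a session created exactly on it.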

Results are sorted newest first by `created_at`, or least recently
active first with `order_by=updated_at`. Each page holds at most `limit`
sessions (default 100, maximum 500). Pagination is
forward-only: pass the response's `next_page` value back as `page` to
retrieve the next page, and stop when `next_page` is null.
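
One way to write that loop is sketched below, assuming `jq` is installed.
Extra curl options are re-sent with every request, which matters for
`order_by=updated_at` because its time filter is required on every page.
The name `list_remote_sessions` is hypothetical.

```bash
# Print every matching session as one JSON object per line.
# Arguments are extra curl options, repeated on each page.
# list_remote_sessions is a hypothetical helper name.
list_remote_sessions() {
  local page="" body
  while :; do
    body=$(curl -sS --fail -G \
      https://api.anthropic.com/v1/compliance/apps/sessions/remote \
      --data-urlencode 'limit=500' \
      "$@" \
      ${page:+--data-urlencode "page=$page"} \
      -H 'anthropic-version: 2026-10-21' \
      -H "Authorization: Bearer $ANTHROPIC_COMPLIANCE_API_KEY") || return 1

    printf '%s\n' "$body" | jq -c '.data[]'

    # Stop when next_page is null.
    page=$(printf '%s\n' "$body" | jq -r '.next_page // empty')
    [ -n "$page" ] || break
  done
}
```

For example, `list_remote_sessions --data-urlencode 'order_by=updated_at' --data-urlencode "updated_at.gte=$SINCE"`
lists recently active sessions, where `$SINCE` is a placeholder for an
RFC 3339 time within the last 30 days.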

Returns 403 with the `error_code` `organization_compliance_restricted` in
`error.details` when an organization the request covers, or the key's own
organization, has compliance settings that do not allow its remote
sessions to be listed through the Compliance API. No sessions are
returned, and the error does not say which organization it is.
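
Since the error does not name the organization, a client could probe the
organizations one at a time. The sketch below assumes that the error code
appears verbatim in the response body and that the caller already has the
organization identifiers. The name `find_restricted_orgs` is hypothetical.

```bash
# Print each organization ID whose single-organization request is refused.
# find_restricted_orgs is a hypothetical helper name.
find_restricted_orgs() {
  local org response code
  for org in "$@"; do
    # -w appends the HTTP status code on a final line after the body.
    response=$(curl -sS -G \
      https://api.anthropic.com/v1/compliance/apps/sessions/remote \
      --data-urlencode "organization_ids[]=$org" \
      --data-urlencode 'limit=1' \
      -w '\n%{http_code}' \
      -H 'anthropic-version: 2026-10-21' \
      -H "Authorization: Bearer $ANTHROPIC_COMPLIANCE_API_KEY") || return 1

    code=$(printf '%s\n' "$response" | tail -n 1)
    # Assumption: the error code appears verbatim in the body.
    if [ "$code" = 403 ] &&
      printf '%s\n' "$response" | grep -q organization_compliance_restricted; then
      printf '%s\n' "$org"
    fi
  done
}
```

If every organization is printed, the restriction may be on the key's own
organization rather than on the ones probed.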

#### Query parameters

- `created_at: optional object`

  - `gt: optional string`

    Filter remote sessions created after this time (RFC 3339 format). See `created_at.gte` for polling advice.

    format: date-time

  - `gte: optional string`

    Filter remote sessions created at or after this time (RFC 3339 format). A session can join the list some time after its `created_at`, behind sessions already returned. When polling, start each window well before the previous poll began and deduplicate by `id`. An overlap does not catch every late-arriving session; omit the time filters to list the rest.

    format: date-time

  - `lt: optional string`

    Filter remote sessions created before this time (RFC 3339 format)

    format: date-time

  - `lte: optional string`

    Filter remote sessions created at or before this time (RFC 3339 format)

    format: date-time

- `limit: optional number`

  Maximum results (default: 100, max: 500)

  default: 100, minimum: 1, maximum: 500

- `order_by: optional "created_at" or "updated_at"`

  Sort key. `created_at` (default) lists the newest sessions first. `updated_at` lists the least recently active first. Sorting by `updated_at` requires `updated_at.gte` or `updated_at.gt` on every page (within the last 30 days on the first page) and allows no other filter except `organization_ids[]`.

  default: created_at

  - `"created_at"`

  - `"updated_at"`

- `"organization_ids[]": optional array of string`

  Filter to specific child organization identifiers. Omit to enumerate every child organization the key may read.

  maxItems: 500

- `page: optional string`

  Opaque pagination token from a previous response's `next_page` field. Pass this to retrieve the next page of results. Clients should treat this value as an opaque string and not attempt to parse or interpret its contents, as the format may change without notice.

- `"project_ids[]": optional array of string`

  Filter to the sessions of up to 10 projects. Accepts only IDs of projects whose `is_coordinated` is true; any other project's ID returns 400. Also returns 400 when the projects hold more than 5,000 sessions between them. Requires exactly one organization; cannot be combined with `user_ids[]`.

  maxItems: 10

- `updated_at: optional object`

  - `gt: optional string`

    Filter to sessions with transcript activity after this time, or shortly before it (RFC 3339 format). Requires `order_by=updated_at`.

    format: date-time

  - `gte: optional string`

    Filter to sessions with transcript activity at or after this time, or shortly before it (RFC 3339 format). Requires `order_by=updated_at`.

    format: date-time

- `"user_ids[]": optional array of string`

  Filter to sessions owned by specific users (max 10 per request). Agent-owned sessions are excluded when this filter is set.

  maxItems: 10
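
The polling advice under `created_at.gte` (overlapping windows, deduplicated by `id`) could look like the sketch below. It assumes `jq` is installed, that session IDs contain no whitespace, and that a plain text file is enough to remember IDs between polls. The name `poll_new_sessions` is hypothetical, and the size of the overlap is left to the caller.

```bash
# Usage: poll_new_sessions WINDOW_START SEEN_FILE
# WINDOW_START should be well before the previous poll began.
# poll_new_sessions is a hypothetical helper name.
poll_new_sessions() {
  local window_start="$1" seen_file="$2" page="" body id
  touch "$seen_file"
  while :; do
    body=$(curl -sS --fail -G \
      https://api.anthropic.com/v1/compliance/apps/sessions/remote \
      --data-urlencode "created_at.gte=$window_start" \
      ${page:+--data-urlencode "page=$page"} \
      -H 'anthropic-version: 2026-10-21' \
      -H "Authorization: Bearer $ANTHROPIC_COMPLIANCE_API_KEY") || return 1

    # Assumption: IDs contain no whitespace, so word splitting is safe.
    for id in $(printf '%s\n' "$body" | jq -r '.data[].id'); do
      if ! grep -qxF "$id" "$seen_file"; then
        # Print the new ID and record it for later polls.
        printf '%s\n' "$id" | tee -a "$seen_file"
      fi
    done

    page=$(printf '%s\n' "$body" | jq -r '.next_page // empty')
    [ -n "$page" ] || break
  done
}
```

An occasional unfiltered listing, checked against the same file, would pick up sessions that arrived too late for the overlap.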

#### Headers

- `"anthropic-version": string`

  The version of the Claude API to use. Send an available version on every request. A request that sends any other value, including an empty one, returns a 400 error. This endpoint treats a request that omits this header as version `2023-06-01`; some other Compliance API endpoints return a 400 error instead.

  See [API versions](https://platform.claude.com/docs/en/api/versioning?sdk=http) for the available versions.

- `"x-api-key": optional string`

#### Returns

- `data: array of object`

  - `id: string`

    Remote session identifier

  - `agent_id: string or null`

    Identifier of the automated agent that owns the session. Null for user-owned sessions. At most one of `user` and `agent_id` is set.

  - `claude_project_id: string or null`

    ID of the project the session is bound to, as the projects endpoints return it. Null when the session has no project binding.

  - `created_at: string`

    When the session was created (RFC 3339, UTC)

    format: date-time

  - `organization_uuid: string`

    UUID of the organization the session belongs to

  - `product_surface: string or null`

    The Claude product the session was created from. Currently `cowork_remote` (Cowork sessions started on claude.ai web or mobile), `claude_tag` (Claude Tag sessions started in Slack), `claude_in_slack_legacy` (sessions of the earlier Claude in Slack app), or `claude_projects` (the sessions of a project whose `is_coordinated` is true). More values will appear as other surfaces launch, so treat any unrecognized value as an unclassified surface rather than an error. Null for sessions created before this field was recorded, for surfaces that do not stamp it, and for unrecognized tag values.

  - `scheduled_task_id: string or null`

    ID of the scheduled task whose run started the session, prefixed `trig_`. The task may no longer exist. Null when no task is recorded, even if a task started or ran in the session.

  - `scheduled_task_trigger: "api" or "github_event" or "on_demand" or "scheduled" or null`

    What started the scheduled task's run that created the session: its schedule (`scheduled`), a GitHub event (`github_event`), a call to the task's endpoint (`api`) or a request to run it now (`on_demand`). More values may be added. Set only on sessions returned as the user's chat. Null when not known, and always null on the list endpoint.

    - `"api"`

    - `"github_event"`

    - `"on_demand"`

    - `"scheduled"`

  - `slack: object or null`

    A Claude Tag session's Slack conversation. This is the thread, channel or direct message that the session serves now, or null while that is a thread with no first message yet. If the session serves none now, it is the most recent thread that the session served, or otherwise the whole channel that it was created for. A whole direct message is not named once its session stops serving it.

    Null for a session whose `product_surface` is not `claude_tag`, for every session while the list is not narrowed to the products that it serves, and where no conversation is recorded, so null does not show that the session served none. The value can change, or become null, while the session exists, and that alone does not move `updated_at`. Always null on the messages endpoint.

    - `channel_id: string`

      Slack's identifier of the channel, e.g. `C0456EFGH`, or of the direct message, e.g. `D0789JKLM`.

    - `thread_id: string or null`

      Slack's identifier of the thread: the `ts` of its first message, e.g. `1700000000.000100`, which Slack and the Activity Feed name `thread_ts`. It is unique only within `channel_id`. Null when the conversation is a whole channel or direct message.

    - `workspace_id: string or null`

      Slack's identifier of the workspace, e.g. `T0123ABCD`, or of the Slack Enterprise Grid, e.g. `E0123ABCD`, where the conversation is recorded under the Grid and not one of its workspaces. Some older workspace identifiers also begin with `E`. Null when neither is recorded.

  - `started_by_user: object or null`

    The user who initiated an agent-owned session (for example, by mentioning Claude in Slack or via a scheduled trigger). Null for user-owned sessions — where the session's `user` started it — and for agent sessions with no human initiator. For initiators no longer a member of an organization the key may read, the object is populated with `email_address` null.

    - `id: string`

      User identifier

    - `email_address: string or null`

      User's email address. Null when the user is no longer a member of an organization the key may read — `id` remains set so attribution is preserved. The messages endpoint does not resolve email addresses; this field is always null there.

  - `status: string`

    Session lifecycle state. One of `active`, `paused`, `archived`, or `failed` — the lifecycle states the owning product surface exposes — plus `pending`, a brief transient state that resolves before any transcript content exists. The list endpoint includes `pending`; the messages endpoint returns 404 for it. Deleted sessions are not returned on either endpoint. Treat unrecognized values as an unknown state rather than an error.

  - `tags: map[string]`

    The tags set on the session itself, as each tag key's text mapped to its value's text. Empty when the session has no tags, while it is in a project, or when its tags aren't served. It can also be empty when the session is stored under a customer-managed key or the organization's data is kept for a limited time, so an empty map doesn't always mean that the session has no tags.

  - `updated_at: string`

    When the session was last modified (RFC 3339, UTC)

    format: date-time

  - `user: object or null`

    The user who owns the session. Null for sessions owned by an automated agent rather than a user. At most one of `user` and `agent_id` is set. For users no longer a member of an organization the key may read, the object is populated with `email_address` null.

    - `id: string`

      User identifier

    - `email_address: string or null`

      User's email address. Null when the user is no longer a member of an organization the key may read — `id` remains set so attribution is preserved. The messages endpoint does not resolve email addresses; this field is always null there.

- `next_page: string or null`

  Opaque page token; pass as `page` to retrieve the next page. Null when no rows exist after this page. Treat this value as opaque; do not parse or store it long-term, as the format may change without notice.
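
At most one of `user` and `agent_id` is set, so an attribution step has to allow for neither. A minimal sketch, assuming `jq` is installed, follows; the name `summarize_owners` and the `user:`, `agent:`, `unknown` and `-` labels are illustrative.

```bash
# Read a list response on stdin and print, tab-separated:
# session ID, status, owner, and initiating user.
# summarize_owners and the output labels are hypothetical.
summarize_owners() {
  jq -r '
    .data[]
    | [ .id,
        .status,
        (if .user then "user:" + .user.id
         elif .agent_id then "agent:" + .agent_id
         else "unknown" end),
        (.started_by_user.id // "-")
      ]
    | @tsv'
}
```

Keying on `id` rather than `email_address` keeps attribution intact for users who have left the organizations the key may read.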

#### Example

```bash
curl https://api.anthropic.com/v1/compliance/apps/sessions/remote \
    -H 'anthropic-version: 2026-10-21' \
    -H "Authorization: Bearer $ANTHROPIC_COMPLIANCE_API_KEY"
```

##### Response (200)

```json
{
  "data": [
    {
      "id": "cse_01A0000000000000000000000",
      "organization_uuid": "00000000-0000-0000-0000-000000000000",
      "user": {
        "id": "user_01A0000000000000000000000",
        "email_address": "user@example.com"
      },
      "status": "active",
      "created_at": "2026-01-02T03:04:05.000000Z",
      "updated_at": "2026-01-02T03:04:05.000000Z",
      "product_surface": "cowork_remote",
      "claude_project_id": "claude_proj_01Nm7PqRsTuVwXyZaBcDeFgH",
      "scheduled_task_id": "trig_01A0000000000000000000000"
    }
  ],
  "next_page": "page_AAE..."
}
```

## Apps › Sessions › Remote › Messages

### Retrieve remote session messages

**GET** `/v1/compliance/apps/sessions/remote/{claude_remote_session_id}/messages`

Retrieve one remote session's transcript: user prompts, assistant
responses, and tool calls and results. Thinking blocks and images are
not included. Claude's apps can add notes for the assistant to a user's
message without showing them to the user. Some of these notes are withheld:
such a `text` block is returned empty with `added_as_context: true`. Other
added text is returned in full.
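
An empty `text` block can therefore mean withheld text rather than an empty
message. The sketch below makes that visible when rendering a page, assuming
`jq` is installed. The name `render_text` and the bracketed labels are
illustrative.

```bash
# Read a messages response on stdin and print its text blocks,
# labeling anything withheld, shortened, or unavailable.
# render_text and the bracketed labels are hypothetical.
render_text() {
  jq -r '
    .data[]
    | .role as $role
    | if .content_unavailable then "\($role): [content unavailable]"
      else .content[]
        | select(.type == "text")
        | if .added_as_context then "\($role): [app note withheld]"
          elif .truncated then "\($role): \(.text) [truncated]"
          else "\($role): \(.text)" end
      end'
}
```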

For some products, a session is instead returned as the messages of the user's
chat. Message text that the product did not show the user is left out; see
`truncated` and `content_unavailable`. An entry can also stand for input
outside the chat, such as a task or a reaction. For a voice call, only what was
saved to the chat is returned. Such a session can gain messages without its
`updated_at` changing, so read it again periodically.

Such a session can also hold the assistant's tool calls, whether or not the
user saw them. A call is an `assistant` entry with `tool_use` blocks that hold
the arguments the assistant asked for, before any change by the user. Its
result is a `user` entry with `tool_result` blocks and `sent_by_user_id` null,
and can include sensitive data and other people's messages. A block whose
arguments or result are withheld has `truncated` true, and an `assistant`
entry with `content_unavailable` true can stand for withheld calls. Entries
whose `role` is `control` hold permission requests and answers. Calls and
approvals can be incomplete, and neither an `allow` nor a result proves that a
call ran.
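
Calls, results and permission answers can be matched through `tool_use_id`.
A minimal sketch follows, assuming `jq` is installed and that every page of
the transcript is passed on stdin so a call and its result can sit on
different pages. The name `pair_tool_calls` and the output labels are
illustrative.

```bash
# Read one or more messages responses on stdin and print, tab-separated:
# tool-use ID, tool name, result state, and recorded permission decisions.
# pair_tool_calls and the output labels are hypothetical.
pair_tool_calls() {
  jq -rs '
    [.[].data[].content[]] as $blocks
    | $blocks[]
    | select(.type == "tool_use" and .id != null)
    | . as $call
    | [ $call.id,
        $call.name,
        ([$blocks[]
          | select(.type == "tool_result" and .tool_use_id == $call.id)]
         | if length == 0 then "no_result"
           elif any(.[]; .is_error) then "error"
           else "result" end),
        ([$blocks[]
          | select(.type == "control"
                   and .subtype == "permission_response"
                   and .tool_use_id == $call.id)
          | .decision // "unknown"]
         | if length == 0 then "-" else join(",") end)
      ]
    | @tsv'
}
```

The output describes what the transcript recorded, not whether a call ran.
Calls with a null `id` are skipped because nothing can be matched to them.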

Messages are returned oldest first by default; pass `order=desc` to
reverse. Pagination uses the same `page`/`next_page` scheme as the
list endpoint, with at most `limit` messages per page (default 100,
maximum 1000); keep paginating until `next_page` is null.
`tool_use_input_max_bytes` and `tool_result_max_bytes` cap how many
bytes of each tool-use input and each tool-result text item are
returned; a block shortened by either cap carries `truncated: true`.
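
A sketch of a full transcript export, assuming `jq` is installed, is shown
below. It passes `-1` for both caps to request the server maximum. The name
`export_transcript` is hypothetical.

```bash
# Print every message of a remote session, oldest first, one JSON object per line.
# export_transcript is a hypothetical helper name.
export_transcript() {
  local session_id="$1" page="" body
  while :; do
    body=$(curl -sS --fail -G \
      "https://api.anthropic.com/v1/compliance/apps/sessions/remote/$session_id/messages" \
      --data-urlencode 'limit=1000' \
      --data-urlencode 'tool_use_input_max_bytes=-1' \
      --data-urlencode 'tool_result_max_bytes=-1' \
      ${page:+--data-urlencode "page=$page"} \
      -H 'anthropic-version: 2026-10-21' \
      -H "Authorization: Bearer $ANTHROPIC_COMPLIANCE_API_KEY") || return 1

    # Keep the order as returned; created_at can tie or invert.
    printf '%s\n' "$body" | jq -c '.data[]'

    page=$(printf '%s\n' "$body" | jq -r '.next_page // empty')
    [ -n "$page" ] || break
  done
}
```

Blocks can still carry `truncated: true` with `-1`, for example when their
content is withheld or exceeds the server-side maximum.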

The response embeds the session's metadata under `session` alongside
the paginated `data` array. On this endpoint `session.user.email_address`
and `session.started_by_user` are always null; read them from the list
endpoint instead.
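
One way to fill those fields in is to join a saved messages response with
saved list responses. This sketch assumes `jq` is installed and that
`session.id` matches the `id` the list endpoint returns. The name
`attach_identities` is hypothetical.

```bash
# Usage: attach_identities MESSAGES_FILE LIST_FILE
# LIST_FILE may hold several list responses, one after another.
# attach_identities is a hypothetical helper name.
# Assumption: session.id matches the list endpoint's id.
attach_identities() {
  jq --slurpfile list "$2" '
    .session.id as $id
    | ([$list[].data[] | select(.id == $id)] | first) as $row
    | if $row then
        .session.user = $row.user
        | .session.started_by_user = $row.started_by_user
      else . end' "$1"
}
```

When the session is not in the list file, the response is printed unchanged.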

Returns 404 while the session is still `pending`, for deleted sessions,
and for sessions outside the organizations the key may read. A
malformed session identifier returns 400.

Returns 403 with the `error_code` `organization_compliance_restricted` in
`error.details` when the session's organization, or the key's own
organization, has compliance settings that do not allow its remote
sessions to be read through the Compliance API. A retry does not help
until those settings change.
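
These status codes call for different handling. The sketch below maps each to
a next step, assuming the status code alone is enough for a first triage; a
client that needs certainty would also read the error body. The name
`check_session_access` and its labels are hypothetical.

```bash
# Print a one-word triage label for a remote session.
# check_session_access and the labels are hypothetical.
check_session_access() {
  local code
  # Discard the body and keep only the HTTP status code.
  code=$(curl -sS -G -o /dev/null -w '%{http_code}' \
    "https://api.anthropic.com/v1/compliance/apps/sessions/remote/$1/messages" \
    --data-urlencode 'limit=1' \
    -H 'anthropic-version: 2026-10-21' \
    -H "Authorization: Bearer $ANTHROPIC_COMPLIANCE_API_KEY") || return 1

  case "$code" in
    200) echo readable ;;
    400) echo fix_request ;;   # for example, a malformed session identifier
    403) echo do_not_retry ;;  # assumption: compliance settings block access
    404) echo check_list ;;    # pending, deleted, or outside the key's reach
    *)   echo "unexpected_$code" ;;
  esac
}
```

On a 404, the list endpoint's `status` shows whether the session is still
`pending` and worth reading again later.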

#### Path parameters

- `claude_remote_session_id: string`

  The remote session identifier (`cse_...`) to retrieve

#### Query parameters

- `limit: optional number`

  Maximum results (default: 100, max: 1000)

  default: 100, minimum: 1, maximum: 1000

- `order: optional "asc" or "desc"`

  Sort direction: `asc` (oldest first) or `desc` (newest first).

  default: asc

  - `"asc"`

  - `"desc"`

- `page: optional string`

  Opaque pagination token from a previous response's `next_page` field. Pass this to retrieve the next page of results. Clients should treat this value as an opaque string and not attempt to parse or interpret its contents, as the format may change without notice.

- `tool_result_max_bytes: optional number`

  Truncate each text item inside a tool result to at most this many bytes (cut on a code-point boundary). Pass `-1` to request the server maximum. `0` is not a valid value.

  default: 10000, minimum: -1, maximum: 2147483647

- `tool_use_input_max_bytes: optional number`

  Truncate each tool-use input to at most this many bytes (cut on a code-point boundary so the result is valid UTF-8). Pass `-1` to request the server maximum. `0` is not a valid value.

  default: 10000, minimum: -1, maximum: 2147483647

#### Headers

- `"anthropic-version": string`

  The version of the Claude API to use. Send an available version on every request. A request that sends any other value, including an empty one, returns a 400 error. This endpoint treats a request that omits this header as version `2023-06-01`; some other Compliance API endpoints return a 400 error instead.

  See [API versions](https://platform.claude.com/docs/en/api/versioning?sdk=http) for the available versions.

- `"x-api-key": optional string`

#### Returns

- `data: array of object`

  Transcript turns for this page, ordered by transcript position. `created_at` is a commit timestamp and may tie or invert under concurrent writes; do not re-sort by it.

  - `id: string`

    Unique identifier for the message, e.g. `csev_abc123`

  - `content: array of Text or ToolUse or ToolResult or Control`

    Content blocks within the message

    - `Text object`

      Text content block.

      - `type: "text"`

        default: text

      - `added_as_context: boolean`

        True when the server recognized this text block, by its exact wording, as a note that a Claude app adds to a user's message for the assistant, and withheld it: `text` is then empty. The match is on the text alone, so it does not prove that an app wrote the block. False does not mean that the user typed the text: other added text, including some of the apps' notes, is exported in full. Always false on assistant messages.

        default: false

      - `text: string`

        Text content from the user or the assistant. Empty when the text is withheld: see `added_as_context`.

      - `truncated: boolean`

        True when `text` exceeded the server-defined maximum (approximately 1 MiB) and was shortened, or is Claude Code's placeholder for content too large to store. On a session that is returned as the messages of the user's chat, also true when part of the message is left out: for example its files, the words before an edit, or wording that an app added for the assistant. In such a `user` message, a paragraph that is exactly `[…]` can stand for words left out. Not every omission has this mark, and a user can type one, so rely on this field rather than the mark. False does not show that the text is all that the assistant received.

        default: false

    - `ToolUse object`

      Tool invocation requested by the assistant.

      - `type: "tool_use"`

        default: tool_use

      - `id: string or null`

        Tool-use ID, e.g. `toolu_01AbC...`

      - `input: string`

        Arguments passed to the tool, as a JSON-encoded string. May be shortened; see the `truncated` field.

      - `name: string`

        Name of the tool invoked

      - `truncated: boolean`

        True when `input` was shortened. Pass `tool_use_input_max_bytes=-1` to request full content, subject to the server-side maximum. Also true when the arguments are withheld, whatever limit the request sets.

        default: false

    - `ToolResult object`

      Result returned by a tool invocation.

      - `type: "tool_result"`

        default: tool_result

      - `content: array of object`

        Text content returned by the tool. Non-text item types are omitted.

        - `type: "text"`

          default: text

        - `text: string`

          Text returned by the tool

      - `is_error: boolean`

        True when the tool reported an error

      - `name: string`

        Name of the tool that produced this result

      - `tool_use_id: string or null`

        ID of the `tool_use` block this result responds to

      - `truncated: boolean`

        True when one or more text items in `content` were shortened, or `content` is Claude Code's placeholder for content too large to store. Pass `tool_result_max_bytes=-1` to request the full content of shortened items, subject to the server-side maximum. Also true when the result is withheld, whatever limit the request sets.

        default: false

    - `Control object`

      A control event in a remote session, such as a permission request for a tool
      call, an answer to one, or a request about a tool call on the user's own computer.
      Carries identifiers and decisions only, not the tool's input or output. More
      values may be added to `subtype`, `decided_by`, `scope`, `reason`,
      `approval_basis`, `caller_permission_mode` and `code`.

      - `type: "control"`

        default: control

      - `approval_basis: string or null`

        For `remote_tool_call`: how the request was allowed.

        - `attested`: the server matched the call to an approval from the user's Claude app.
        - `carried`: it was sent as allowed on another basis, which does not show whether a person approved the call.
        - `ask`: it was not sent as allowed, which includes a request to decline a call or to say what became of it.

        Null when the server sent the request as the session wrote it; `decision` and `caller_permission_mode` are then null too.

      - `caller_permission_mode: string or null`

        For `remote_tool_call`: the permission mode that the server sent with the request, e.g. `default`, `plan` or `acceptEdits`. It can differ from the session's own. A session that bypasses permissions shows `auto` or a stricter mode.

      - `code: string or null`

        For `remote_tool_result`: why the server refused the request.

        - `no_approval`: it found no approval that matches.
        - `policy_refused`: a policy, setting or limit does not allow it.
        - `trusted_device_required`: it did not confirm that the session is on a trusted device.
        - `unbound`: it did not confirm that the session has a linked computer.
        - `tool_host_no_live_grant`, `bind_surface` or `not_served`: it could not send the request by this route, and the session can have another.
        - `serving_disabled`: it was not sending requests at the time, or the request was canceled.
        - `invalid_request` or `unsupported_protocol`: it could not read the request.

      - `decided_by: "none" or "service" or "user" or null`

        For `permission_response`: who answered. `user` (sent from the session owner's signed-in Claude app, which does not show that a person was present), `service` (Anthropic decided) or `none` (nobody answered). Null when not known.

        - `"none"`

        - `"service"`

        - `"user"`

      - `decision: "allow" or "deny" or null`

        For `permission_response`: `allow` or `deny`, or null when the server cannot tell what the answer decided. For `remote_tool_call`: `allow` when the request was sent as allowed, `deny` when the session reported that the call was declined, and otherwise null. Null on other events.

        - `"allow"`

        - `"deny"`

      - `host: string or null`

        For `remote_tool_call` and `remote_tool_result`: the name of the computer that the call was for, as the session reported it, or `unknown` on a `remote_tool_result` whose request named none.

      - `input_sha256: string or null`

        For `remote_tool_call`: a SHA-256 hash of the arguments sent with the request, in hexadecimal. Equal arguments have equal hashes. A request to say what became of a call may not have that call's arguments.

      - `reason: "error" or "expired" or "no_user_present" or 3 more or null`

        For `permission_response`: why the call was denied. `expired` (nobody answered in time), `no_user_present` (nobody was there to ask), `error` (the request could not be shown or answered), `policy` (a rule or setting refused the call), `stopped` (the turn was stopped) or `other`. Null on an allow, and when not known.

        - `"error"`

        - `"expired"`

        - `"no_user_present"`

        - `"other"`

        - `"policy"`

        - `"stopped"`

      - `replay: boolean or null`

        True on a copy of an earlier event. Null otherwise, or when not known.

      - `request_id: string or null`

        Identifier shared by a request and its answers. Null when not known or withheld.

      - `scope: "always" or "once" or "other" or 2 more or null`

        For `permission_response`: how far an allow reaches. `once` (this call), `session` (later calls of the tool in this session), `site` (later calls for one website), `always` (the user's other sessions too) or `other` (more than this call, in another way). Null on a deny, and when not known.

        - `"always"`

        - `"once"`

        - `"other"`

        - `"session"`

        - `"site"`

      - `subtype: string`

        The kind of event: `permission_request` (a request for permission to call a tool), `permission_response` (an answer to one), `remote_tool_call` (the server sent the user's computer a request to make a tool call, to decline it, or to say what became of it) or `remote_tool_result` (the server refused such a request). A call can have several `remote_tool_call` and `remote_tool_result` events, and none of them shows whether the computer ran it. A block with another value can have further fields; keep the block rather than treating it as an error.

      - `tool_name: string or null`

        Name of the tool the event concerns. On a `remote_tool_call`, it is the name on the computer, which can differ from the `tool_use` block's `name`. Null when not known or withheld.

      - `tool_use_id: string or null`

        ID of the `tool_use` block this event concerns, e.g. `toolu_01AbC...`. That block may not be returned. Null when not known or withheld.

      - `truncated: boolean`

        Always false. Every content block has this field.

        default: false

  - `content_unavailable: boolean`

    True when the stored content could not be returned because it could not be decrypted or exceeded the server's per-event size bound. `content` is empty in that case; this field distinguishes 'no content' from 'content withheld'. Also true on an entry that is not a message and stands in for stored records this endpoint does not return. On a session that is returned as the messages of the user's chat, also true on a message whose text is withheld and on an entry that stands for withheld tool calls.

    default: false

  - `created_at: string`

    When the message was recorded (RFC 3339, UTC)

    format: date-time

  - `delivery: PollEvent or SessionNotice or QueuedNotification or Unknown or null`

    Set on a message the session received outside its own turns, except as noted below; null on every other entry. This is the attribution for a delivered message: key on these fields, not on the message's first text line, which is written for people reading the transcript. An entry that holds several events has one text block per event; `delivery` describes the first event that names a sender.

    A delivered message whose content is withheld for size keeps its `delivery`. If its content could not be read, a `poll_event` has `delivery` null; other types carry only `type`, with every other field null, or, if stored before 2026-08-17 UTC, may have `delivery` null.

    Every value was recorded by the server when it delivered the message, never taken from the message text. More types may be added; treat a `type` you do not recognize as `unknown`.

    - `PollEvent object`

      An event delivered to the session, with or without a Poll tool call: another
      person's Slack message, another bot's post, a wake-up, or an event from a
      source the session subscribed to.

      - `type: "poll_event"`

        default: poll_event

      - `authority: "human_other" or "human_principal" or "peer_agent" or "world_event" or null`

        How the session treats the event, as the server classed it. It does not say who sent the event: a Claude session's Slack post is `world_event`. The values are `human_principal` (a person the server trusts to direct the session on its user's behalf), `human_other` (a person not treated as directing the session for this event), `peer_agent` (treated as another agent) and `world_event` (treated as something the session observed rather than was sent). Null when the server recorded no class, or recorded one that this version of the API does not list.

        - `"human_other"`

        - `"human_principal"`

        - `"peer_agent"`

        - `"world_event"`

      - `event_kind: string or null`

        What kind of event was delivered, for example `slack_message`.

      - `sender: SlackUser or SlackBot or SubscribedSource or 2 more or null`

        Who sent the event. Null when the server recorded no single sender: for example a wake-up, reactions from several people, or some bot posts.

        - `SlackUser object`

          A Slack user account: usually a person, though an app's bot user has one too.
          On an edit or deletion, it is the message's author.

          - `type: "slack_user"`

            default: slack_user

          - `user_id: string`

            The account's Slack user ID.

        - `SlackBot object`

          A bot on Slack.

          - `type: "slack_bot"`

            default: slack_bot

          - `bot_id: string`

            The bot's Slack ID.

        - `SubscribedSource object`

          A source the session subscribed to.

          - `type: "subscribed_source"`

            default: subscribed_source

          - `name: string`

            The source's name.

        - `Server object`

          The server itself sent the event.

          - `type: "server"`

            default: server

        - `Unknown object`

          A sender this version of the API does not describe yet.

          - `type: "unknown"`

            default: unknown

      - `sent_at: string or null`

        When the event was sent (RFC 3339, as the server recorded it): when the Slack message was posted, or when an event from a subscribed source was delivered. Null when the server recorded no time.

    - `SessionNotice object`

      A notice from another remote session or from the server.

      - `type: "session_notice"`

        default: session_notice

      - `notice_class: string or null`

        What kind of notice it is, for example `session_message`.

      - `sender_session_id: string or null`

        The sending remote session's identifier, prefixed `cse_`. Null when the server recorded no sender or the recorded sender is not a session identifier.

    - `QueuedNotification object`

      A notification placed in the session's notification queue, such as a
      pull-request comment, whether or not the session has read it.

      - `type: "queued_notification"`

        default: queued_notification

      - `origin: string or null`

        Where the notification came from, for example `github_webhook`.

      - `queued_at: string or null`

        When the notification was queued (RFC 3339, as the server recorded it). Null when the server recorded no time.

    - `Unknown object`

      A message delivered in a way this version of the API does not describe yet.

      - `type: "unknown"`

        default: unknown

  - `role: "assistant" or "control" or "user"`

    Entry role: `user`, `assistant`, or `control` for a control event, such as a permission request, an answer to one, or a request about a tool call on the user's own computer. A `control` entry can hold other blocks too.

    - `"assistant"`

    - `"control"`

    - `"user"`

  - `sent_by_user_id: string or null`

    Identifier of the human account that sent this turn on an agent-owned session. Often null on user-owned sessions, and null there does not mean that the session's `user` sent the turn. Can also be null on an agent-owned session, where several people may take part, when the turn cannot be attributed to one human account (for example, no sender was recorded). On an entry for a permission request or answer, set only where `decided_by` is `user`.

- `next_page: string or null`

  Opaque page token; pass it as `page` to retrieve the next page. Null when no rows exist after this page. Do not parse the token or store it long-term, as the format may change without notice.

- `session: object`

  Session metadata. `started_by_user`, `user.email_address`, `claude_project_id`, and `slack` are always null on this endpoint.

  - `id: string`

    Remote session identifier

  - `agent_id: string or null`

    Identifier of the automated agent that owns the session. Null for user-owned sessions. At most one of `user` and `agent_id` is set.

  - `claude_project_id: string or null`

    ID of the project the session is bound to, as the projects endpoints return it. Null when the session has no project binding.

  - `created_at: string`

    When the session was created (RFC 3339, UTC)

    format: date-time

  - `organization_uuid: string`

    UUID of the organization the session belongs to

  - `product_surface: string or null`

    The Claude product the session was created from. Current values are `cowork_remote` (Cowork sessions started on claude.ai web or mobile), `claude_tag` (Claude Tag sessions started in Slack), `claude_in_slack_legacy` (sessions of the earlier Claude in Slack app) and `claude_projects` (sessions of a project whose `is_coordinated` is true). More values will appear as other surfaces launch, so treat any unrecognized value as an unclassified surface rather than an error. Null for sessions created before this field was recorded, for surfaces that do not stamp it, and for unrecognized tag values.

  - `scheduled_task_id: string or null`

    ID of the scheduled task whose run started the session, prefixed `trig_`. The task may no longer exist. Null when no task is recorded, even if a task started or ran in the session.

  - `scheduled_task_trigger: "api" or "github_event" or "on_demand" or "scheduled" or null`

    What started the scheduled task's run that created the session: its schedule (`scheduled`), a GitHub event (`github_event`), a call to the task's endpoint (`api`) or a request to run it now (`on_demand`). More values may be added. Set only on sessions returned as the user's chat. Null when not known, and always null on the list endpoint.

    - `"api"`

    - `"github_event"`

    - `"on_demand"`

    - `"scheduled"`

  - `slack: object or null`

    A Claude Tag session's Slack conversation. This is the thread, channel or direct message that the session serves now (null while that is a thread with no first message yet); otherwise the most recent thread that it served; otherwise the whole channel that it was created for. A whole direct message is not named once its session stops serving it.

    Null for a session whose `product_surface` is not `claude_tag`, for every session while the list is not narrowed to the products that it serves, and where no conversation is recorded. A null value therefore does not show that the session served no conversation. The value can change, or become null, while the session exists, and that alone does not move `updated_at`. Always null on the messages endpoint.

    - `channel_id: string`

      Slack's identifier of the channel, e.g. `C0456EFGH`, or of the direct message, e.g. `D0789JKLM`.

    - `thread_id: string or null`

      Slack's identifier of the thread: the `ts` of its first message, e.g. `1700000000.000100`, which Slack and the Activity Feed name `thread_ts`. It is unique only within `channel_id`. Null when the conversation is a whole channel or direct message.

    - `workspace_id: string or null`

      Slack's identifier of the workspace, e.g. `T0123ABCD`, or of the Slack Enterprise Grid, e.g. `E0123ABCD`, where the conversation is recorded under the Grid and not one of its workspaces. Some older workspace identifiers also begin with `E`. Null when neither is recorded.

  - `started_by_user: object or null`

    The user who initiated an agent-owned session (for example, by mentioning Claude in Slack or via a scheduled trigger). Null for user-owned sessions, which the session's `user` started, and for agent sessions with no human initiator. If the initiator is no longer a member of an organization the key may read, the object is populated with `email_address` null.

    - `id: string`

      User identifier

    - `email_address: string or null`

      User's email address. Null when the user is no longer a member of an organization the key may read; `id` remains set so attribution is preserved. Always null on the messages endpoint, which does not resolve email addresses.

  - `status: string`

    Session lifecycle state. One of the states the owning product surface exposes (`active`, `paused`, `archived`, or `failed`), or `pending`, a brief transient state that resolves before any transcript content exists. The list endpoint includes `pending` sessions; the messages endpoint returns 404 for them. Deleted sessions are not returned on either endpoint. Treat unrecognized values as an unknown state rather than an error.

  - `tags: map[string]`

    The tags set on the session itself, as each tag key's text mapped to its value's text. Empty when the session has no tags, while it is in a project, or when its tags aren't served. It can also be empty for a session stored under a customer-managed key, or if the organization's data is kept for a limited time, so empty doesn't always mean that the session has no tags.

  - `updated_at: string`

    When the session was last modified (RFC 3339, UTC)

    format: date-time

  - `user: object or null`

    The user who owns the session. Null for sessions owned by an automated agent rather than a user. At most one of `user` and `agent_id` is set. If the user is no longer a member of an organization the key may read, the object is populated with `email_address` null.

    - `id: string`

      User identifier

    - `email_address: string or null`

      User's email address. Null when the user is no longer a member of an organization the key may read; `id` remains set so attribution is preserved. Always null on the messages endpoint, which does not resolve email addresses.
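Because attribution should come from `delivery` rather than from the message text, a client needs to branch on two levels of `type`. A minimal sketch follows, assuming each entry is a parsed JSON object; the function name `describe_delivery` and the label strings it returns are hypothetical.

```python
from typing import Optional


def describe_delivery(entry: dict) -> Optional[str]:
    """Hypothetical helper: label an entry's sender using only `delivery`."""
    delivery = entry.get("delivery")
    if delivery is None:
        # Not a delivered message, or one whose content could not be read.
        return None

    kind = delivery.get("type")
    if kind == "poll_event":
        sender = delivery.get("sender")
        if sender is None:
            # For example a wake-up or reactions from several people.
            return "poll_event:no_single_sender"
        sender_type = sender.get("type")
        if sender_type == "slack_user":
            return f"slack_user:{sender['user_id']}"
        if sender_type == "slack_bot":
            return f"slack_bot:{sender['bot_id']}"
        if sender_type == "subscribed_source":
            return f"subscribed_source:{sender['name']}"
        if sender_type == "server":
            return "server"
        return "poll_event:unknown_sender"
    if kind == "session_notice":
        return f"session_notice:{delivery.get('sender_session_id') or 'unrecorded'}"
    if kind == "queued_notification":
        return f"queued_notification:{delivery.get('origin') or 'unrecorded'}"
    # Treat any unrecognized delivery type as `unknown`.
    return "unknown"
```

The sketch does not read `authority`, since that field describes how the session treats the event, not who sent it.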

#### Example

```bash
curl https://api.anthropic.com/v1/compliance/apps/sessions/remote/$CLAUDE_REMOTE_SESSION_ID/messages \
    -H 'anthropic-version: 2026-10-21' \
    -H "Authorization: Bearer $ANTHROPIC_COMPLIANCE_API_KEY"
```

##### Response (200)

```json
{
  "data": [
    {
      "id": "id",
      "content": [
        {
          "added_as_context": true,
          "text": "text",
          "truncated": true,
          "type": "text"
        }
      ],
      "content_unavailable": true,
      "created_at": "2019-12-27T18:11:19.117Z",
      "delivery": {
        "authority": "human_other",
        "event_kind": "event_kind",
        "sender": {
          "type": "slack_user",
          "user_id": "user_id"
        },
        "sent_at": "sent_at",
        "type": "poll_event"
      },
      "role": "assistant",
      "sent_by_user_id": "sent_by_user_id"
    }
  ],
  "next_page": "next_page",
  "session": {
    "id": "id",
    "agent_id": "agent_id",
    "claude_project_id": "claude_project_id",
    "created_at": "2019-12-27T18:11:19.117Z",
    "organization_uuid": "organization_uuid",
    "product_surface": "product_surface",
    "scheduled_task_id": "scheduled_task_id",
    "scheduled_task_trigger": "api",
    "slack": {
      "channel_id": "channel_id",
      "thread_id": "thread_id",
      "workspace_id": "workspace_id"
    },
    "started_by_user": {
      "id": "id",
      "email_address": "email_address"
    },
    "status": "status",
    "tags": {
      "foo": "string"
    },
    "updated_at": "2019-12-27T18:11:19.117Z",
    "user": {
      "id": "id",
      "email_address": "email_address"
    }
  }
}
```
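One way to read a whole transcript is to follow `next_page` until it is null and record which entries had their content withheld. This sketch reuses the URL and headers from the curl example and assumes `page` is sent as a query parameter; the names `fetch_page` and `read_transcript` are hypothetical.

```python
import json
import os
import urllib.parse
import urllib.request
from typing import Optional

BASE_URL = "https://api.anthropic.com/v1/compliance/apps/sessions/remote"


def fetch_page(session_id: str, page: Optional[str]) -> dict:
    """Hypothetical helper: request one page of messages."""
    url = f"{BASE_URL}/{urllib.parse.quote(session_id, safe='')}/messages"
    if page is not None:
        # Assumption: the token is passed, unparsed, as a query parameter.
        url += "?" + urllib.parse.urlencode({"page": page})
    request = urllib.request.Request(url, headers={
        "anthropic-version": "2026-10-21",
        "Authorization": f"Bearer {os.environ['ANTHROPIC_COMPLIANCE_API_KEY']}",
    })
    with urllib.request.urlopen(request) as response:
        return json.load(response)


def read_transcript(session_id: str, fetch=fetch_page):
    """Hypothetical helper: return all entries and the IDs of withheld ones."""
    entries, withheld_ids = [], []
    page = None
    while True:
        body = fetch(session_id, page)
        for entry in body["data"]:
            entries.append(entry)
            # Separates withheld content from an entry that is simply empty.
            if entry.get("content_unavailable"):
                withheld_ids.append(entry["id"])
        page = body.get("next_page")
        if page is None:
            return entries, withheld_ids
```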

## Apps › Code › Artifacts

### List Code Artifacts

**GET** `/v1/compliance/apps/code/artifacts`

List Artifacts owned by organizations under the parent organization.

Results are sorted by Artifact identifier, not creation time. Pages may
be short or empty while `next_page` is still set, so continue until
`next_page` is no longer set. An Artifact published during an export may
land before the cursor and be omitted; for a point-in-time-complete
export, re-enumerate after publishing quiesces.
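These paging rules can be sketched as follows. `fetch_page` is a hypothetical callable that takes a page token (or `None`) and returns the parsed response. Repeating passes until two in a row match is a heuristic assumed here for detecting that publishing has quiesced.

```python
from typing import Callable, Optional, Set

# Hypothetical type: takes a page token, returns the parsed JSON response.
FetchPage = Callable[[Optional[str]], dict]


def list_artifact_ids(fetch_page: FetchPage) -> Set[str]:
    """Collect Artifact IDs from one full pass over the list."""
    ids: Set[str] = set()
    page = None
    while True:
        body = fetch_page(page)
        ids.update(artifact["id"] for artifact in body["data"])
        # Stop on a missing token only, never on a short or empty page.
        page = body.get("next_page")
        if page is None:
            return ids


def enumerate_until_stable(fetch_page: FetchPage, max_passes: int = 5) -> Set[str]:
    """Assumed heuristic: repeat passes until two in a row return the same IDs."""
    previous = list_artifact_ids(fetch_page)
    for _ in range(max_passes - 1):
        current = list_artifact_ids(fetch_page)
        if current == previous:
            return current
        previous = current
    raise RuntimeError("the Artifact list was still changing after the last pass")
```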

Artifacts that have been permanently deleted or removed by data
retention are not returned, and neither are Artifacts owned by a
since-deleted child organization. Artifacts listed in a chat message's
`artifacts` field are a separate resource and are not returned here;
download those with
`GET /v1/compliance/apps/artifacts/{artifact_version_id}/content`.

#### Query parameters

- `limit: optional number`

  Maximum results (default: 20, max: 100)

  default: 20, minimum: 1, maximum: 100

- `"organization_ids[]": optional array of string`

  Filter by organization IDs (accepts `org_...` or organization UUID, up to 500). Enumerate IDs via `GET /v1/compliance/organizations`.

  maxItems: 500

- `page: optional string`

  Opaque pagination token from a previous response's `next_page` field. Pass this to retrieve the next page of results. Clients should treat this value as an opaque string and not attempt to parse or interpret its contents, as the format may change without notice.

- `updated_at: optional object`

  - `gt: optional string`

    Return only Artifacts updated after this time (RFC 3339 format). See `updated_at.gte` for the completeness caveat.

    format: date-time

  - `gte: optional string`

    Return only Artifacts updated at or after this time (RFC 3339 format). Time filters match against an eventually consistent index, and Artifacts published before this field was recorded never match, so omit the time filter for compliance-complete enumeration. For incremental export, overlap consecutive windows by a generous margin and dedupe by `id`: back-to-back windows silently miss items whose index update lagged their publish. Folder changes, such as sharing or unsharing a folder or moving an Artifact or folder, can change `read_mode` without changing `updated_at`, so time filters do not pick up those changes. To see an Artifact's current `read_mode`, omit the time filter.

    format: date-time

  - `lt: optional string`

    Return only Artifacts updated before this time (RFC 3339 format). Multiple time operators are AND-ed to the tightest bound. See `updated_at.gte` for the completeness caveat.

    format: date-time

  - `lte: optional string`

    Return only Artifacts updated at or before this time (RFC 3339 format). See `updated_at.gte` for the completeness caveat.

    format: date-time

- `"user_ids[]": optional array of string`

  Filter by owner user IDs (up to 200). Enumerate IDs via `GET /v1/compliance/organizations/{org_uuid}/users`.

  maxItems: 200
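The overlap-and-dedupe advice for `updated_at.gte` might look like the sketch below. The six-hour margin is an arbitrary assumption, the dotted parameter keys are assumed to match the query-string encoding, and the function names are hypothetical.

```python
from datetime import datetime, timedelta, timezone
from typing import Dict, Iterable

# Assumption: choose a margin larger than the index lag you expect.
OVERLAP = timedelta(hours=6)


def to_rfc3339(moment: datetime) -> str:
    """Format a timezone-aware datetime as RFC 3339 in UTC."""
    return moment.astimezone(timezone.utc).strftime("%Y-%m-%dT%H:%M:%SZ")


def window_params(previous_end: datetime, now: datetime) -> Dict[str, str]:
    """Start the new window before the previous one ended."""
    # Assumption: dotted keys are how these filters are encoded on the wire.
    return {
        "updated_at.gte": to_rfc3339(previous_end - OVERLAP),
        "updated_at.lt": to_rfc3339(now),
    }


def merge_by_id(store: Dict[str, dict], artifacts: Iterable[dict]) -> Dict[str, dict]:
    """Dedupe by `id`; a later window's copy replaces an earlier one."""
    for artifact in artifacts:
        store[artifact["id"]] = artifact
    return store
```

Overlapping windows reduce misses caused by index lag, but an unfiltered pass is still needed for Artifacts with a null `updated_at` and for `read_mode` changes made through folders.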

#### Headers

- `"anthropic-version": string`

  The version of the Claude API to use. Send an available version on every request. A request that sends any other value, including an empty one, returns a 400 error. This endpoint treats a request that omits this header as version `2023-06-01`; some other Compliance API endpoints return a 400 error instead.

  See [API versions](https://platform.claude.com/docs/en/api/versioning?sdk=http) for the available versions.

- `"x-api-key": optional string`

#### Returns

- `data: array of object`

  Page of Artifacts

  - `id: string`

    Artifact identifier (tagged ID)

  - `artifact_type: "claude_dashboards" or "claude_design" or "claude_design_systems" or 6 more`

    Which kind of Artifact this is. `code` is a page or site that was not made from an Artifact type, whichever Claude product it came from (for example Claude Code, chat or Cowork). Otherwise, the value names the built-in Artifact type it was made from: `claude_docs` (Claude Docs), `claude_slides` (Slides), `claude_design` (Design), `claude_design_systems` (a design system), `claude_motion` (Motion), `claude_dashboards` (Dashboards) or `claude_sheets` (Claude Sheets). `other` is an Artifact made from a built-in type this list does not name yet.

    - `"claude_dashboards"`

    - `"claude_design"`

    - `"claude_design_systems"`

    - `"claude_docs"`

    - `"claude_motion"`

    - `"claude_sheets"`

    - `"claude_slides"`

    - `"code"`

    - `"other"`

  - `name: string or null`

    The Artifact's current title, or null if none is recorded. Unlike `versions[].name`, it never falls back to a version identifier. It holds the title even when `versions` is empty, which is the case for a Claude Doc or a Claude Sheet. If nobody has named the Artifact, it can be a default title. It can differ from the title of the version that `published_version_id` names, and a Doc's title can differ from the first heading in its export.

  - `organization_uuid: string`

    UUID of the organization this Artifact belongs to

  - `owner_user_id: string or null`

    Artifact owner's user identifier (tagged ID), or null for Artifacts published by an agent session rather than a user account. When set, it survives after the owner's account is deleted or the owner leaves every organization under the parent.

  - `published_version_id: string or null`

    Identifier of the version shown to a non-owner viewer when `read_mode` permits them: the version the owner has pinned for non-owner readers if one is pinned, otherwise the owner's latest. When `read_mode` is `owner`, no non-owner sees any version, but the field still reports which version would be served if `read_mode` were widened. Null for a Claude Doc or a Claude Sheet; see `versions`.

  - `read_mode: "org" or "owner" or "public" or "users"`

    Who can view this Artifact: only its owner (`owner`), a named set of users (`users`), every member of its organization (`org`), or anyone on the internet (`public`)

    - `"org"`

    - `"owner"`

    - `"public"`

    - `"users"`

  - `updated_at: string or null`

    Artifact last update timestamp, or null for Artifacts published before this field was recorded

    format: date-time

  - `user: object or null`

    Artifact owner with email, or null if the Artifact was published by an agent session, the owner's account has been deleted, or the owner is no longer a member of an organization the key may read

    - `id: string`

      User identifier (tagged ID)

    - `email_address: string`

      User's email address

  - `versions: array of object`

    Up to roughly 20 of this Artifact's most recently published versions (older versions are not retained). Metadata only; use `GET /v1/compliance/apps/code/artifacts/{artifact_id}/versions/{version_id}` to download a version's content. Empty for a Claude Doc or a Claude Sheet, because their versions hold only the web page that displays them, not the Doc's text or the Sheet's data. Download a Doc's text or a Sheet's data with `GET /v1/compliance/apps/code/artifacts/{artifact_id}/content?multi_file_format=zip`.

    - `id: string`

      Opaque version identifier

    - `created_at: string or null`

      When this version was published

      format: date-time

    - `name: string`

      Artifact title at this version. Falls back to the version identifier when the title for an older version is no longer retained.

- `has_more: boolean`

  Whether `next_page` is set. May be true even when the next page is empty, so continue until `next_page` is no longer set.

- `next_page: string or null`

  Token to retrieve the next page. Pass it as the `page` parameter in your next request.
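Since `versions` is empty for Docs and Sheets, an exporter has to pick the download endpoint from `artifact_type`. A minimal sketch, assuming each Artifact is an item from `data`; `download_paths` is a hypothetical name, and always requesting `multi_file_format=zip` is a choice made here for simplicity.

```python
from typing import List
from urllib.parse import quote

BASE_PATH = "/v1/compliance/apps/code/artifacts"


def download_paths(artifact: dict) -> List[str]:
    """Hypothetical helper: list the request paths needed to export an Artifact."""
    base = f"{BASE_PATH}/{quote(artifact['id'], safe='')}"
    if artifact["artifact_type"] in ("claude_docs", "claude_sheets"):
        # Their text or data is served by the content endpoint.
        return [f"{base}/content?multi_file_format=zip"]
    # Assumption: ask for a ZIP every time; a version can still arrive as one file.
    return [
        f"{base}/versions/{quote(version['id'], safe='')}?multi_file_format=zip"
        for version in artifact["versions"]
    ]
```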

#### Example

```bash
curl https://api.anthropic.com/v1/compliance/apps/code/artifacts \
    -H 'anthropic-version: 2026-10-21' \
    -H "Authorization: Bearer $ANTHROPIC_COMPLIANCE_API_KEY"
```

##### Response (200)

```json
{
  "data": [
    {
      "id": "cart_01Tu9VwXyZaBcDeFgHiJkLmN",
      "artifact_type": "code",
      "name": "Team dashboard",
      "organization_uuid": "a1b2c3d4-e5f6-4789-a012-3456789abcde",
      "owner_user_id": "user_01WxYzAbCdEfGhJkMnPqRsTu",
      "published_version_id": "1741803761-9f3a",
      "read_mode": "org",
      "updated_at": "2025-03-14T09:05:17.456789Z",
      "user": {
        "id": "user_01WxYzAbCdEfGhJkMnPqRsTu",
        "email_address": "jane.doe@example.com"
      },
      "versions": [
        {
          "id": "1741803761-9f3a",
          "created_at": "2025-03-12T18:22:41.123456Z",
          "name": "Team dashboard"
        }
      ]
    }
  ],
  "has_more": true,
  "next_page": "cGFnZV90b2tlbl9leGFtcGxlXzE3MzQ1Njc4OTA="
}
```

### Download Code Artifact Version Content

**GET** `/v1/compliance/apps/code/artifacts/{artifact_id}/versions/{version_id}`

Streams the content of one version of an Artifact as the response body, in chunks with no `Content-Length`. With `multi_file_format=zip`, a version with more than one file comes back as a ZIP archive of its files. The exception is a version of a Claude Doc or a Claude Sheet (an Artifact whose `artifact_type` is `claude_docs` or `claude_sheets`), which never comes back as a ZIP.

Some Artifacts keep content outside their versions' files, such as data saved while people use them and files uploaded separately from a version. A download of a version does not include that content, and a ZIP archive's index, `files.json`, does not list it.

Headers: `Content-Type` (`application/zip` for a ZIP archive, otherwise the stored MIME type), `Content-Disposition: attachment; filename*=utf-8''<name>` (RFC 5987), `Cache-Control: no-store, private` and, when available, `Content-MD5` (base64). `<name>` is `{artifact_id}-{version_id}.zip` for a ZIP archive, otherwise `{artifact_id}-{version_id}.txt`, whatever the content is. `Content-MD5` is sent only for a single file stored uncompressed, so a ZIP archive never has it. Check the body against it when present.
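A sketch of that check, assuming the header holds the base64 encoding of the body's raw MD5 digest, as `Content-MD5` conventionally does. The name `md5_matches` is hypothetical.

```python
import base64
import hashlib
from typing import Iterable, Optional


def md5_matches(chunks: Iterable[bytes], content_md5: Optional[str]) -> Optional[bool]:
    """Hypothetical helper: return None when there is no header to check."""
    if content_md5 is None:
        return None
    digest = hashlib.md5()
    for chunk in chunks:
        # Hash incrementally, since the body arrives in chunks.
        digest.update(chunk)
    # Assumption: the header is base64 of the raw digest bytes, not of the hex string.
    actual = base64.b64encode(digest.digest()).decode("ascii")
    return actual == content_md5.strip()
```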

Errors specific to this download:

- `404`: the Artifact doesn't exist or the API key cannot read it, or the version is no longer kept. Older versions are dropped as new ones are published, so list the Artifact's versions again. You also get this when the organization's customer-managed encryption key can't be used. Retry once the key can be used again.
- `503`: the content can't be served right now, for example because its upload is still in progress or was abandoned. Retry with backoff.
- `422` with `error.details.error_code` `multi_file_unavailable`: the version cannot be returned as a single file, for example because it has more than one file. Add `multi_file_format=zip` when the error's message says to. A Claude Doc's or a Claude Sheet's version with more than one file gets this error with or without `multi_file_format=zip`, because it holds only the web page that displays the Doc or the Sheet. Download the Doc's text or the Sheet's data with `GET /v1/compliance/apps/code/artifacts/{artifact_id}/content?multi_file_format=zip`.
- `422` with `file_set_unavailable`: the request sets `multi_file_format=zip`, the version has more than one file, and one of them has a path the API cannot export. Do not retry.
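These errors can be mapped to next steps roughly as follows. The function and the action strings are hypothetical, and the caller sets `message_asks_for_zip` to true when the error's message says to add `multi_file_format=zip`.

```python
def next_action(status: int, body: dict, artifact_type: str, message_asks_for_zip: bool) -> str:
    """Hypothetical helper: choose a follow-up for a failed version download."""
    details = (body.get("error") or {}).get("details") or {}
    code = details.get("error_code")

    if status == 404:
        # Also covers a missing Artifact, no read access, or an unusable key.
        return "relist_versions"
    if status == 503:
        return "retry_with_backoff"
    if status == 422 and code == "multi_file_unavailable":
        if artifact_type in ("claude_docs", "claude_sheets"):
            return "use_content_endpoint"
        # Add `multi_file_format=zip` when the error's message says to.
        return "retry_with_zip" if message_asks_for_zip else "stop"
    # Covers `file_set_unavailable` and anything not listed above.
    return "stop"
```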

An error after the download has started stops the body early, with the `200` status already sent. For example, this happens when a file stored compressed is too large once decompressed. A download that runs past a time limit stops the same way, so a large ZIP archive can end early, for example on a slow connection. For a single file with no `Content-MD5`, the only sign is a transfer that aborts before its last chunk, so treat a download that aborts this way as failed.
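One way to keep a truncated body from being mistaken for a complete file is to write to a temporary path and rename it only after the transfer ends cleanly. This sketch assumes `response` is an `http.client`-style object, such as the one `urllib.request.urlopen` returns, which raises `IncompleteRead` when a chunked transfer ends early; `save_if_complete` and the `.part` suffix are hypothetical.

```python
import http.client
import os
import shutil


def save_if_complete(response, path: str) -> bool:
    """Hypothetical helper: keep the file only if the whole body arrived."""
    partial = path + ".part"  # hypothetical temporary name
    with open(partial, "wb") as out:
        try:
            shutil.copyfileobj(response, out)
            complete = True
        except (http.client.IncompleteRead, OSError):
            # Truncated chunked body, dropped connection, timeout, or write error.
            complete = False
    if complete:
        os.replace(partial, path)
    else:
        os.remove(partial)
    return complete
```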

A ZIP archive of a version's files holds one top-level folder, named for the Artifact and version. That folder holds an index, `files.json`, and, under `files/`, the version's files that the archive includes. The index is written last, so treat an archive as incomplete if it cannot be opened or has no `files.json` in its top-level folder.

An archive can leave out some of the version's files, even all of them, and the response is still a `200`. Read `files` and `omitted_files` in the index to see which of them the archive holds and which it leaves out. An archive that holds no file has no `files/` folder. An Artifact can also keep content outside the version's files, and neither field shows when that is left out.

`files.json` includes these fields:

- `artifact_id`: the Artifact ID, as in the request.
- `version_id`: the version ID, as in the request.
- `title`: the title of the version in the archive, or that version's ID when no title is kept.
- `created_at`: when the version was published (RFC 3339, UTC), or null when that is not known.
- `files`: one entry for each file under `files/`, with `original_path` (the file's path in the version), `exported_as` (its path in the archive), `sha256` (lowercase hex), `size_bytes` (before compression) and `mime_type`. `exported_as` is the top-level folder, then `files/`, then `original_path`. A name that could not be saved or opened safely on every operating system is changed. Use `exported_as`, not `original_path`, to find a file in the archive.
- `omitted_files`: the version's files left out of the archive, each with `original_path`, `sha256`, `size_bytes` and `mime_type`. Some Artifacts are made from an Artifact type, which is itself an Artifact and holds files shared by everything made from it, such as the app that displays every Slides deck. Those shared files can be left out when an organization other than the Artifact's owns the type, as Anthropic does for its built-in types, or when the type has access rules the API does not recognize. Any other file the version points to in another Artifact can also be left out.

`files` and `omitted_files` together list at most 21,000 files, none over 32 MiB, and the `size_bytes` of the files in `files` add up to at most 1 GiB.
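The index makes it possible to check an archive end to end. A minimal sketch; the name `verify_archive` and its error messages are hypothetical.

```python
import json
import zipfile
from typing import List


def verify_archive(source) -> List[str]:
    """Hypothetical helper: check listed files, return the omitted paths."""
    try:
        archive = zipfile.ZipFile(source)
    except zipfile.BadZipFile as error:
        raise ValueError("incomplete archive: cannot be opened") from error

    with archive:
        # Match only <top-level folder>/files.json, not a nested file of that name.
        indexes = [
            name for name in archive.namelist()
            if name.count("/") == 1 and name.endswith("/files.json")
        ]
        if len(indexes) != 1:
            raise ValueError("incomplete archive: no files.json")
        index = json.loads(archive.read(indexes[0]))

        for entry in index["files"]:
            # Look up by `exported_as`, since unsafe names are changed on export.
            data = archive.read(entry["exported_as"])
            # `size_bytes` is the size before compression.
            if len(data) != entry["size_bytes"]:
                raise ValueError(f"mismatch in {entry['original_path']}")

    return [entry["original_path"] for entry in index["omitted_files"]]
```

A non-empty return value means the response was a `200` but the archive does not hold every file in the version.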

#### Path parameters

- `artifact_id: string`

  The Artifact ID (tagged ID, e.g., `cart_abc123`)

- `version_id: string`

  Opaque version identifier from the Artifact's `versions` list

#### Query parameters

- `multi_file_format: optional string`

  Set to `zip`, its only value, to ask for a ZIP archive with an index, `files.json`, when a version cannot be returned as a single file, such as when it has more than one file. Any other version can still come back as a single file, so check whether the file name in `Content-Disposition` ends in `.zip`. A Claude Doc's or a Claude Sheet's version never comes back as a ZIP.
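That file-name check could be written as below, assuming the header has the `filename*=utf-8''<name>` form this endpoint documents. It is not a general RFC 5987 parser, and both function names are hypothetical.

```python
import re
from urllib.parse import unquote


def attachment_name(content_disposition: str) -> str:
    """Hypothetical helper: extract and percent-decode the file name."""
    # Assumption: UTF-8 charset and an empty language tag.
    match = re.search(r"filename\*=utf-8''([^;]+)", content_disposition, re.IGNORECASE)
    if match is None:
        raise ValueError("no filename* parameter in Content-Disposition")
    return unquote(match.group(1).strip())


def is_zip_archive(content_disposition: str) -> bool:
    """A single file is always named `.txt`, so `.zip` marks an archive."""
    return attachment_name(content_disposition).endswith(".zip")
```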

#### Headers

- `"anthropic-version": string`

  The version of the Claude API to use. Send an available version on every request. A request that sends any other value, including an empty one, returns a 400 error. This endpoint treats a request that omits this header as version `2023-06-01`; some other Compliance API endpoints return a 400 error instead.

  See [API versions](https://platform.claude.com/docs/en/api/versioning?sdk=http) for the available versions.

- `"x-api-key": optional string`

#### Example

```bash
curl https://api.anthropic.com/v1/compliance/apps/code/artifacts/$ARTIFACT_ID/versions/$VERSION_ID \
    -H 'anthropic-version: 2026-10-21' \
    -H "Authorization: Bearer $ANTHROPIC_COMPLIANCE_API_KEY"
```

### Download Code Artifact Content

**GET** `/v1/compliance/apps/code/artifacts/{artifact_id}/content`

Streams an Artifact's current content as the response body, in chunks with no `Content-Length`.

For a Claude Doc (an Artifact whose `artifact_type` is `claude_docs`), the request must set `multi_file_format=zip`, and the content is the Doc's text as a ZIP archive of Word files. That ZIP has no `files.json`. It holds one Word file per text tab, in tab order, named `NN-<tab id>.docx`, where `NN` counts from `01`. A Doc with one text tab gets one file, `01-document.docx`.

For a Claude Sheet (an Artifact whose `artifact_type` is `claude_sheets`), the request must set `multi_file_format=zip` too, and the content is the Sheet's data as a ZIP archive that holds one .xlsx file, named `01-<id>.xlsx`, where `<id>` is an opaque identifier. The file has all of the Sheet's tabs and, when the Sheet has dropdowns, one more hidden tab that lists their options. It leaves out charts, conditional formatting and comments, among other things. A formula that an .xlsx file cannot hold is written as its result. If the Sheet's formulas cannot be calculated in time, every formula comes with `#VALUE!` in place of its result. That ZIP has no `files.json` either.
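With no `files.json` to read, the numeric prefix is what gives the order of the files in a Doc or Sheet export. A small sketch, assuming every `.docx` or `.xlsx` entry follows the `NN-<id>` naming described here; `ordered_export_files` is a hypothetical name.

```python
import posixpath
import zipfile
from typing import List


def ordered_export_files(source) -> List[str]:
    """Hypothetical helper: list a Doc's or Sheet's files in tab order."""
    with zipfile.ZipFile(source) as archive:
        names = [n for n in archive.namelist() if n.endswith((".docx", ".xlsx"))]

    def position(name: str) -> int:
        # Assumption: the base name starts with a number and a hyphen.
        return int(posixpath.basename(name).split("-", 1)[0])

    # Sort numerically rather than relying on the archive's entry order.
    return sorted(names, key=position)
```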

For any other Artifact, the download is of the latest version. With `multi_file_format=zip`, when the latest version has more than one file, it comes back as a ZIP archive of its files. Some Artifacts keep content outside their versions' files, such as data saved while people use them and files uploaded separately from a version. A single file does not include that content. A ZIP archive of a version's files includes it only if its index, `files.json`, lists it.

Headers: `Content-Type` (`application/zip` for a ZIP archive, otherwise the stored MIME type), `Content-Disposition: attachment; filename*=utf-8''<name>` (RFC 5987), `Cache-Control: no-store, private` and, when available, `Content-MD5` (base64). `<name>` is `{artifact_id}.zip` for a ZIP archive, otherwise `{artifact_id}.txt`, whatever the content is. `Content-MD5` is always sent for a Claude Doc's or a Claude Sheet's ZIP, is sent for a single file only when that file is stored uncompressed, and is never sent for a ZIP archive of a version's files. Check the body against it when present.

Errors specific to this download:

- `404`: the Artifact doesn't exist, or the API key cannot read it.
- `400` with `error.details.error_code` `cmek_key_disabled`: the organization's customer-managed encryption key can't be used, for example because it is disabled or revoked. Retry once the key can be used again.
- `503`: the content can't be produced right now. Wait the number of seconds in the `Retry-After` header, or retry with backoff when it is absent.
- `422` with `multi_file_unavailable`: the Artifact is a Claude Doc or a Claude Sheet and the request does not set `multi_file_format=zip`, or the latest version cannot be returned as a single file. Add the parameter when the error's message says to.
- `422` with `file_set_unavailable`: the request sets `multi_file_format=zip`, the Artifact is neither a Claude Doc nor a Claude Sheet, and one of the latest version's files has a path the API cannot export. Do not retry.
- `422` with `document_unavailable`: Claude Docs has no document it can export for the Doc, for example because it has no text tab or is in the trash. For a Claude Sheet, nothing can be returned as an .xlsx file, for example because the Sheet is in the trash. Retrying will not help unless that changes.
- `422` with `document_too_large`: the Doc's or the Sheet's export is over 16 MiB. Do not retry.
- `422` with `cmek_org_unsupported`: the organization uses customer-managed encryption keys and the export can't be served for it right now. Try again later, and contact Anthropic support if this continues.
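Only some of these errors are worth retrying on a timer. The sketch below picks a delay under that reading; the exponential backoff, its base and cap, and the name `retry_delay` are assumptions rather than values the API prescribes.

```python
from typing import Optional

BASE_SECONDS = 2.0   # assumption
MAX_SECONDS = 300.0  # assumption


def retry_delay(status: int, error_code: Optional[str],
                retry_after: Optional[str], attempt: int) -> Optional[float]:
    """Hypothetical helper: seconds to wait, or None for no timed retry."""
    backoff = min(BASE_SECONDS * 2 ** attempt, MAX_SECONDS)
    if status == 503:
        # Prefer the server's Retry-After value when it is a number of seconds.
        if retry_after is not None and retry_after.strip().isdigit():
            return float(retry_after)
        return backoff
    if status == 422 and error_code == "cmek_org_unsupported":
        return backoff
    # Other errors need a changed request or an outside change, or are final.
    return None
```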

An error after the download has started stops the body early, with the `200` status already sent. For example, this happens when a file stored compressed is too large once decompressed. A download that runs past a time limit stops the same way, so a large ZIP archive can end early, for example on a slow connection. For a single file with no `Content-MD5`, the only sign is a transfer that aborts before its last chunk, so treat a download that aborts this way as failed.

A ZIP archive of a version's files holds one top-level folder, named for the Artifact. That folder holds an index, `files.json`, and a `files/` folder with the version's files that the archive includes. The index is written last, so treat an archive as incomplete if it cannot be opened or has no `files.json` in its top-level folder.

An archive can leave out some or even all of the version's files, and the response is still a `200`. Read `files` and `omitted_files` in the index to see which files the archive holds and which it leaves out. An archive that holds no files has no `files/` folder. An Artifact can also keep content outside the version's files, and neither field shows when that content is left out.
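
These checks can be sketched as follows for an archive of a version's files. The names `extract_archive` and `list_omitted` are hypothetical, `unzip` and `jq` are assumed to be installed, and the target directory is assumed to be new or empty.

```bash
# Hypothetical helper. Usage: extract_archive ZIP_FILE TARGET_DIR
# Prints the path of the index, or fails if the archive is incomplete.
# Assumes TARGET_DIR is new or empty.
extract_archive() {
  local index
  unzip -q "$1" -d "$2" >&2 || return 1
  # The glob matches one folder level, so a files.json under files/ is ignored.
  for index in "$2"/*/files.json; do
    if [ -f "$index" ]; then
      printf '%s\n' "$index"
      return 0
    fi
  done
  return 1
}

# Hypothetical helper. Usage: list_omitted INDEX_FILE
# Prints the original path of each file left out of the archive.
list_omitted() {
  jq -r '.omitted_files[].original_path' "$1"
}
```

A typical call is `index=$(extract_archive content.zip out) && list_omitted "$index"`. Empty output means that the index lists no omitted files, not that all of the Artifact's content was exported.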

`files.json` includes these fields:

- `artifact_id`: the Artifact ID, as in the request.
- `version_id`: `null`.
- `title`: the title of the version in the archive, or that version's ID when no title is kept.
- `created_at`: when the version was published (RFC 3339, UTC), or `null` when that is not known.
- `files`: one entry for each file under `files/`, with `original_path` (the file's path in the version), `exported_as` (its path in the archive), `sha256` (lowercase hex), `size_bytes` (before compression) and `mime_type`. `exported_as` is the top-level folder, then `files/`, then `original_path`, except that a name that could not be saved or opened safely on every operating system is changed. For that reason, use `exported_as`, not `original_path`, to find a file in the archive.
- `omitted_files`: the version's files left out of the archive, each with `original_path`, `sha256`, `size_bytes` and `mime_type`. Some Artifacts are made from an Artifact type, which is itself an Artifact and holds files shared by everything made from it, such as the app that displays every Slides deck. Those shared files can be left out when an organization other than the Artifact's owns the type, as Anthropic does for its built-in types, or when the type has access rules the API does not recognize. Any other file the version points to in another Artifact can also be left out.

`files` and `omitted_files` together list at most 21,000 files, none over 32 MiB, and the `size_bytes` of the files in `files` add up to at most 1 GiB.
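
The `sha256` and `exported_as` fields are enough to check an extracted archive against its index. This is a minimal sketch: `verify_files` is a hypothetical name, and it assumes `jq` and GNU `sha256sum` are installed.

```bash
# Hypothetical helper. Usage: verify_files EXTRACT_DIR INDEX_FILE
# EXTRACT_DIR is the directory that contains the archive's top-level folder.
# Assumes jq and GNU sha256sum.
verify_files() {
  local dir="$1" index="$2" sums
  # Build "<hash>  <path>" lines, the format that sha256sum --check reads.
  sums=$(jq -r '.files[] | "\(.sha256)  \(.exported_as)"' "$index") || return 1
  # An archive can hold no files, which leaves nothing to check.
  [ -n "$sums" ] || return 0
  # exported_as starts with the top-level folder, so resolve it from EXTRACT_DIR.
  (cd "$dir" && printf '%s\n' "$sums" | sha256sum --check --quiet -)
}
```

The function fails if a listed file is missing or its hash differs.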

For a Claude Data dashboard (`claude_dashboards`) or a Claude Motion film (`claude_motion`), the ZIP archive also holds the Artifact's content. A dashboard's content is its page, its queries, the rows that editors saved and its saved query results. A film's content is its code, its text, the changes that editors made and a list of its media files. The content is in `files/_data.jsonl`, with one JSON object per line, each with a `type`:

- A `record` line has `collection`, `key` and `data`.
- The `end` line comes last and has `whole`.

The file is cut short at 30 MiB, at about 10,000 records or after a time limit, and the response is still a `200`. A dashboard's saved query results are cut first, then its saved rows. A film's list of media files is cut first, then its code and editors' changes. If records may be missing, the file is named `files/_data.partial.jsonl` and `whole` is `false`. These limits can change.
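
Because a cut-short file still arrives with a `200`, a client can check both the file name and the `end` line. In this sketch, `data_status` and the labels it prints are hypothetical, and `jq` is assumed to be installed.

```bash
# Hypothetical helper. Usage: data_status TOP_LEVEL_FOLDER
# Prints whole, partial or absent (illustrative labels). Assumes jq.
data_status() {
  local files="$1/files"
  if [ -f "$files/_data.partial.jsonl" ]; then
    echo "partial"
  elif [ ! -f "$files/_data.jsonl" ]; then
    echo "absent"
  elif tail -n 1 "$files/_data.jsonl" |
      jq -e '.type == "end" and .whole == true' >/dev/null; then
    # jq -e exits 0 only when the expression is true.
    echo "whole"
  else
    # The last line is not an end line, or whole is not true.
    echo "partial"
  fi
}
```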

The file holds only the current content, which can change without a new version. It omits earlier versions, a dashboard's drafts and a film's other variants, and it can hold material that a film doesn't show.

The file also omits uploaded files, although a record can hold an uploaded file's address or a small image, font or sound. It omits each person's private content, other organizations' saved results and any collection that the app doesn't export. Records can identify people, and saved query results contain rows fetched with one member's access to a data source. The format of `collection`, `key` and `data` is app-specific and can change without notice. Ignore unknown types and fields.
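
A reader that tolerates format changes selects the line types it knows and skips the rest. As a minimal sketch, the hypothetical `count_records` counts `record` lines per `collection`, assuming `jq` is installed.

```bash
# Hypothetical helper. Usage: count_records JSONL_FILE
# Prints "<count> <collection>" lines, sorted by collection. Assumes jq.
count_records() {
  # select() skips the end line and unknown types.
  # tostring avoids assuming that collection is a string.
  jq -n -r '
    [inputs | select(.type == "record") | .collection | tostring]
    | group_by(.)
    | .[]
    | "\(length) \(.[0])"
  ' "$1"
}
```

The function prints counts and collection names but never `key` or `data`, which keeps record contents out of logs.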

#### Path parameters

- `artifact_id: string`

  The Artifact ID (tagged ID, e.g., `cart_abc123`)

#### Query parameters

- `multi_file_format: optional string`

  The only accepted value is `zip`. A Claude Doc or a Claude Sheet downloads only with this parameter: a Doc as a ZIP archive of Word files, one per text tab, and a Sheet as a ZIP archive that holds one .xlsx file. Any other Artifact whose latest version has more than one file comes back as a ZIP archive of its files with an index, `files.json`. Otherwise the latest version can still come back as a single file, so check whether the file name in `Content-Disposition` ends in `.zip`.

#### Headers

- `"anthropic-version": string`

  The version of the Claude API to use. Send an available version on every request. A request that sends any other value, including an empty one, returns a 400 error. This endpoint treats a request that omits this header as version `2023-06-01`; some other Compliance API endpoints return a 400 error instead.

  See [API versions](https://platform.claude.com/docs/en/api/versioning?sdk=http) for the available versions.

- `"x-api-key": optional string`

#### Example

```bash
curl "https://api.anthropic.com/v1/compliance/apps/code/artifacts/$ARTIFACT_ID/content" \
    -H 'anthropic-version: 2026-10-21' \
    -H "Authorization: Bearer $ANTHROPIC_COMPLIANCE_API_KEY"
```
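
A request with `multi_file_format=zip` can still return a single file, so the response headers decide how to handle the body. In this sketch, the function names and local file names are hypothetical, and `Content-Disposition` carries the name in the `filename*` parameter.

```bash
# Hypothetical helper. Usage: is_zip HEADERS_FILE
# The name is in the filename*= parameter.
is_zip() {
  grep -i '^content-disposition:' "$1" | tr -d '\r' |
    grep -Eiq 'filename\*=.*\.zip$'
}

# Hypothetical helper. Usage: fetch_content ARTIFACT_ID
# Writes headers.txt and prints the name of the file that holds the body.
fetch_content() {
  curl --fail --silent --show-error \
      --dump-header headers.txt --output content.bin \
      -H 'anthropic-version: 2026-10-21' \
      -H "Authorization: Bearer $ANTHROPIC_COMPLIANCE_API_KEY" \
      "https://api.anthropic.com/v1/compliance/apps/code/artifacts/$1/content?multi_file_format=zip" ||
    return 1

  if is_zip headers.txt; then
    mv content.bin content.zip && echo "content.zip"
  else
    echo "content.bin"
  fi
}
```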

### Delete Code Artifact

**DELETE** `/v1/compliance/apps/code/artifacts/{artifact_id}`

Permanently deletes a Code Artifact and all its versions. This is a
destructive operation that cannot be undone. A 200 response means the
deletion is initiated and the Artifact is claimed; content removal
completes asynchronously.

Returns 404 for an Artifact that doesn't exist, belongs to another parent
organization, or has already been deleted. Returns 403 with error code
`deletion_not_allowed` in place of the 404 when the server cannot delete
in every organization that the key reaches.
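
A caller can branch on these statuses as in the sketch below. The function
`delete_artifact`, its messages and the `delete-response.json` file are
hypothetical.

```bash
# Hypothetical helper. Usage: delete_artifact ARTIFACT_ID
# Saves the response body to delete-response.json (illustrative name).
delete_artifact() {
  local status
  status=$(curl --silent --show-error -X DELETE \
      --output delete-response.json --write-out '%{http_code}' \
      -H 'anthropic-version: 2026-10-21' \
      -H "Authorization: Bearer $ANTHROPIC_COMPLIANCE_API_KEY" \
      "https://api.anthropic.com/v1/compliance/apps/code/artifacts/$1") || return 1

  case "$status" in
    200)
      # Content removal continues asynchronously after this response.
      echo "deletion initiated"
      ;;
    404)
      # Missing, in another parent organization, or already deleted.
      echo "not found"
      return 1
      ;;
    403)
      # Check the saved body for deletion_not_allowed.
      echo "forbidden"
      return 1
      ;;
    *)
      echo "unexpected status $status"
      return 1
      ;;
  esac
}
```

The sketch reports 404 as a failure because the status alone does not
separate a repeated delete from a wrong ID.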

#### Path parameters

- `artifact_id: string`

  The Artifact ID (tagged ID, e.g., `cart_abc123`)

#### Headers

- `"anthropic-version": string`

  The version of the Claude API to use. Send an available version on every request. A request that sends any other value, including an empty one, returns a 400 error. This endpoint treats a request that omits this header as version `2023-06-01`; some other Compliance API endpoints return a 400 error instead.

  See [API versions](https://platform.claude.com/docs/en/api/versioning?sdk=http) for the available versions.

- `"x-api-key": optional string`

#### Returns

- `type: "code_artifact_deleted"`

  Constant string confirming deletion

  default: code_artifact_deleted

- `code_artifact_id: string`

  The ID of the Artifact that was deleted

- `id: string`

  **Deprecated**: Use `code_artifact_id` instead; `id` always has the same value.

#### Example

```bash
curl "https://api.anthropic.com/v1/compliance/apps/code/artifacts/$ARTIFACT_ID" \
    -X DELETE \
    -H 'anthropic-version: 2026-10-21' \
    -H "Authorization: Bearer $ANTHROPIC_COMPLIANCE_API_KEY"
```

##### Response (200)

```json
{
  "code_artifact_id": "cart_xyz789",
  "id": "cart_xyz789",
  "type": "code_artifact_deleted"
}
```