---
title: Artifacts
url: https://platform.claude.com/docs/en/api/compliance/apps/artifacts
---

# Artifacts

## Get artifact metadata

**GET** `/v1/compliance/apps/artifacts/{artifact_version_id}`

Returns metadata for an artifact version, without the content body.

Use the sibling `/content` endpoint to fetch the artifact text. The
`md5` and `size_bytes` fields in this response are computed over the
UTF-8 encoding of that text, so a data loss prevention (DLP) consumer
can deduplicate artifacts or match hashes without downloading each one.
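
To compare local text against these two fields, compute the same values over the same bytes. The following is a minimal sketch, assuming GNU `md5sum` is available and the file is already UTF-8 encoded; `fingerprint` is a hypothetical helper name.

```bash
# Hypothetical helper: print "<md5> <size_bytes>" for a file.
# Assumes the file is already UTF-8 encoded.
fingerprint() {
  # md5sum prints "<hash>  -" for stdin, so keep only the first field.
  fp_md5=$(md5sum < "$1" | cut -d' ' -f1)
  # wc -c counts bytes, not characters; tr strips any padding.
  fp_size=$(wc -c < "$1" | tr -d ' ')
  printf '%s %s\n' "$fp_md5" "$fp_size"
}

sample=$(mktemp)
printf 'hello' > "$sample"   # no trailing newline
fingerprint "$sample"        # prints: 5d41402abc4b2a76b9719d911017c592 5
rm -f "$sample"
```

Both values depend on the exact bytes: an extra trailing newline changes the hash, and a non-ASCII character such as `é` adds two bytes to the size rather than one.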

### Path parameters

- `artifact_version_id: string`

  The artifact version ID (tagged ID, e.g., `claude_artifact_version_abc123`)

### Headers

- `"anthropic-version": string`

  The version of the Claude API to use. Send an available version on every request. A request that sends any other value, including an empty one, returns a 400 error. This endpoint treats a request that omits this header as version `2023-06-01`; some other Compliance API endpoints return a 400 error instead.

  See [API versions](https://platform.claude.com/docs/en/api/versioning?sdk=http) for the available versions.

- `"x-api-key": optional string`
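
One way to send a version on every request is to route all calls through a small wrapper. The following is a minimal sketch; `compliance_get` and the `ANTHROPIC_VERSION` variable are hypothetical names, and the `Authorization` header follows the curl examples on this page.

```bash
# Hypothetical wrapper: GET a Compliance API path with an explicit version.
# ANTHROPIC_VERSION is a hypothetical variable holding an available version.
compliance_get() {
  if [ -z "${ANTHROPIC_VERSION:-}" ]; then
    echo "ANTHROPIC_VERSION is not set" >&2
    return 1
  fi
  # --fail makes curl exit non-zero on HTTP errors such as 400.
  curl --silent --show-error --fail "https://api.anthropic.com$1" \
    -H "anthropic-version: $ANTHROPIC_VERSION" \
    -H "Authorization: Bearer ${ANTHROPIC_COMPLIANCE_API_KEY:-}"
}
```

Call it as `compliance_get "/v1/compliance/apps/artifacts/$ARTIFACT_VERSION_ID"`. The local check matters because curl does not send a header that has nothing after the colon, so an unset variable would omit the header and this endpoint would fall back to `2023-06-01` without an error.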

### Returns

- `id: string`

  Artifact ID, e.g., `claude_artifact_abc123`

- `artifact_type: string or null`

  MIME-like artifact type, e.g., `application/vnd.ant.code`

- `claude_chat_id: string`

  ID of the chat this artifact belongs to

- `created_at: string`

  Artifact version creation timestamp

  format: date-time

- `md5: string`

  Lowercase hex MD5 of the artifact content (UTF-8 encoded). Matches the MD5 of the `content` field returned by the sibling `/content` endpoint.

- `size_bytes: number`

  Size in bytes of the artifact content (UTF-8 encoded)

- `title: string or null`

  Artifact title

- `version_id: string`

  Artifact version ID, e.g., `claude_artifact_version_abc123`

### Example

```bash
# Set ARTIFACT_VERSION_ID and ANTHROPIC_COMPLIANCE_API_KEY before running.
curl "https://api.anthropic.com/v1/compliance/apps/artifacts/$ARTIFACT_VERSION_ID" \
    -H 'anthropic-version: 2026-10-21' \
    -H "Authorization: Bearer $ANTHROPIC_COMPLIANCE_API_KEY"
```

#### Response (200)

```json
{
  "id": "id",
  "artifact_type": "artifact_type",
  "claude_chat_id": "claude_chat_id",
  "created_at": "2019-12-27T18:11:19.117Z",
  "md5": "md5",
  "size_bytes": 0,
  "title": "title",
  "version_id": "version_id"
}
```
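
This response carries enough information to skip duplicate content before downloading anything. The following is a minimal sketch, assuming `jq` is installed and that you already have a list of version IDs; `content_key` and `unique_versions` are hypothetical helper names.

```bash
# Hypothetical helper: print "<md5>:<size_bytes>" for one version ID.
# Prints nothing if the request fails. Assumes jq is installed.
content_key() {
  curl --silent --show-error --fail \
    "https://api.anthropic.com/v1/compliance/apps/artifacts/$1" \
    -H 'anthropic-version: 2026-10-21' \
    -H "Authorization: Bearer $ANTHROPIC_COMPLIANCE_API_KEY" |
    jq -r '"\(.md5):\(.size_bytes)"'
}

# Hypothetical helper: read version IDs from stdin, one per line, and
# print only the first ID seen for each distinct content key.
unique_versions() {
  while read -r version_id; do
    key=$(content_key "$version_id")
    if [ -z "$key" ]; then
      echo "no metadata for $version_id" >&2
      continue
    fi
    printf '%s %s\n' "$key" "$version_id"
  done | awk '!seen[$1]++ { print $2 }'
}
```

Run it as `unique_versions < version_ids.txt`, where `version_ids.txt` is a hypothetical input file. MD5 is not collision resistant, so treat a matching key as a strong hint of identical content rather than proof.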

## Download artifact content

**GET** `/v1/compliance/apps/artifacts/{artifact_version_id}/content`

Returns the full text content of an artifact version for compliance purposes.

### Path parameters

- `artifact_version_id: string`

  The artifact version ID (tagged ID, e.g., `claude_artifact_version_abc123`)

### Headers

- `"anthropic-version": string`

  The version of the Claude API to use. Send an available version on every request. A request that sends any other value, including an empty one, returns a 400 error. This endpoint treats a request that omits this header as version `2023-06-01`; some other Compliance API endpoints return a 400 error instead.

  See [API versions](https://platform.claude.com/docs/en/api/versioning?sdk=http) for the available versions.

- `"x-api-key": optional string`

### Example

```bash
# Set ARTIFACT_VERSION_ID and ANTHROPIC_COMPLIANCE_API_KEY before running.
curl "https://api.anthropic.com/v1/compliance/apps/artifacts/$ARTIFACT_VERSION_ID/content" \
    -H 'anthropic-version: 2026-10-21' \
    -H "Authorization: Bearer $ANTHROPIC_COMPLIANCE_API_KEY"
```
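
A download can be checked against the `md5` field from the metadata endpoint. The following is a minimal sketch, assuming the response is JSON with the text in a `content` field (as the `md5` description suggests) and that `jq` and GNU `md5sum` are installed; `artifact_get`, `md5_matches`, and `download_artifact` are hypothetical helper names.

```bash
# Hypothetical helper: GET a path under the artifacts endpoint.
artifact_get() {
  curl --silent --show-error --fail \
    "https://api.anthropic.com/v1/compliance/apps/artifacts/$1" \
    -H 'anthropic-version: 2026-10-21' \
    -H "Authorization: Bearer $ANTHROPIC_COMPLIANCE_API_KEY"
}

# Hypothetical helper: succeed if file $1 has the MD5 given in $2.
md5_matches() {
  [ "$(md5sum < "$1" | cut -d' ' -f1)" = "$2" ]
}

# Hypothetical helper: save version $1 to file $2, then verify its hash.
download_artifact() {
  expected=$(artifact_get "$1" | jq -r '.md5')
  # Assumption: the body is JSON with a "content" field.
  # jq -j writes the raw string without adding a trailing newline.
  artifact_get "$1/content" | jq -j '.content' > "$2"
  md5_matches "$2" "$expected"
}
```

Call it as `download_artifact "$ARTIFACT_VERSION_ID" artifact.txt`; a non-zero exit status means the saved file does not match the reported hash. If the endpoint returns the text directly instead of JSON, drop the `jq -j` step and write the response body to the file as-is.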

## Domain types

### Artifact Retrieve Response

- `ArtifactRetrieveResponse object`

  Artifact version metadata for `GET /v1/compliance/apps/artifacts/{artifact_version_id}`.

  Returns metadata only. Use the sibling `/content` endpoint to fetch the
  artifact body.

  - `id: string`

    Artifact ID, e.g., `claude_artifact_abc123`

  - `artifact_type: string or null`

    MIME-like artifact type, e.g., `application/vnd.ant.code`

  - `claude_chat_id: string`

    ID of the chat this artifact belongs to

  - `created_at: string`

    Artifact version creation timestamp

    format: date-time

  - `md5: string`

    Lowercase hex MD5 of the artifact content (UTF-8 encoded). Matches the MD5 of the `content` field returned by the sibling `/content` endpoint.

  - `size_bytes: number`

    Size in bytes of the artifact content (UTF-8 encoded)

  - `title: string or null`

    Artifact title

  - `version_id: string`

    Artifact version ID, e.g., `claude_artifact_version_abc123`
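
`artifact_type` and `title` can be null, so a consumer should handle that case explicitly. The following is a minimal sketch, assuming `jq` is installed; `summarize_artifact` and the fallback labels `unknown` and `untitled` are hypothetical.

```bash
# Hypothetical helper: read an ArtifactRetrieveResponse from stdin and
# print version_id, artifact_type, title, and size_bytes, tab-separated.
summarize_artifact() {
  # The // operator substitutes a hypothetical label when a field is null.
  jq -r '[.version_id,
          (.artifact_type // "unknown"),
          (.title // "untitled"),
          .size_bytes] | @tsv'
}
```

Pipe the metadata response into `summarize_artifact` to get one line per artifact version. The `@tsv` filter escapes tabs and newlines inside a title, so each record stays on a single line.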