---
title: Artifacts
url: https://platform.claude.com/docs/en/api/compliance/apps/code/artifacts
---

# Artifacts

## List Code Artifacts

**GET** `/v1/compliance/apps/code/artifacts`

List Artifacts owned by organizations under the parent organization.

Results are sorted by Artifact identifier, not by creation time. Pages may
be short or empty while `next_page` is still set, so continue until
`next_page` is null or absent. An Artifact published during an export may
sort before the cursor and be omitted. For an export that is complete as
of a point in time, enumerate again after publishing has stopped.
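
A minimal sketch of that pagination loop, assuming `curl` and `jq` are
installed. The function name `list_all_artifacts` is hypothetical.

```bash
#!/usr/bin/env bash
# Assumes curl and jq are available.
API_BASE="https://api.anthropic.com/v1/compliance/apps/code/artifacts"

# Hypothetical helper: prints every Artifact as one JSON object per line.
list_all_artifacts() {
  local page body
  page=""
  while :; do
    # -G sends the --data-urlencode values as query parameters.
    # The page parameter is added only once a token is known.
    body=$(curl -sS --fail -G "$API_BASE" \
      -H 'anthropic-version: 2026-10-21' \
      -H "Authorization: Bearer $ANTHROPIC_COMPLIANCE_API_KEY" \
      --data-urlencode 'limit=100' \
      ${page:+--data-urlencode "page=$page"}) || return 1
    printf '%s\n' "$body" | jq -c '.data[]' || return 1
    # Stop on a null or missing next_page, never on an empty data array.
    page=$(printf '%s\n' "$body" | jq -r '.next_page // empty') || return 1
    [ -n "$page" ] || break
  done
}
```

For example, `list_all_artifacts > artifacts.jsonl` writes one Artifact
per line.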

Artifacts that have been permanently deleted or removed by data
retention are not returned, and neither are Artifacts owned by a
since-deleted child organization. Artifacts listed in a chat message's
`artifacts` field are a separate resource and are not returned here;
download those with
`GET /v1/compliance/apps/artifacts/{artifact_version_id}/content`.

### Query parameters

- `limit: optional number`

  Maximum number of results per page (default: 20, max: 100)

  default: 20, minimum: 1, maximum: 100

- `"organization_ids[]": optional array of string`

  Filter by organization IDs (accepts `org_...` or organization UUID, up to 500). Enumerate IDs via `GET /v1/compliance/organizations`.

  maxItems: 500

- `page: optional string`

  Opaque pagination token from a previous response's `next_page` field. Pass this to retrieve the next page of results. Clients should treat this value as an opaque string and not attempt to parse or interpret its contents, as the format may change without notice.

- `updated_at: optional object`

  - `gt: optional string`

    Return only Artifacts updated after this time (RFC 3339 format). See `updated_at.gte` for the completeness caveat.

    format: date-time

  - `gte: optional string`

    Return only Artifacts updated at or after this time (RFC 3339 format). Time filters match against an eventually consistent index, and Artifacts published before this field was recorded never match, so omit the time filter for compliance-complete enumeration. For incremental export, overlap consecutive time windows by a generous margin and deduplicate by `id`: back-to-back windows silently miss items whose index update lagged behind their publish. Folder changes, such as sharing or unsharing a folder or moving an Artifact or folder, can change `read_mode` without changing `updated_at`, so time filters do not pick up those changes. To see an Artifact's current `read_mode`, omit the time filter.

    format: date-time

  - `lt: optional string`

    Return only Artifacts updated before this time (RFC 3339 format). Multiple time operators are AND-ed to the tightest bound. See `updated_at.gte` for the completeness caveat.

    format: date-time

  - `lte: optional string`

    Return only Artifacts updated at or before this time (RFC 3339 format). See `updated_at.gte` for the completeness caveat.

    format: date-time

- `"user_ids[]": optional array of string`

  Filter by owner user IDs (up to 200). Enumerate IDs via `GET /v1/compliance/organizations/{org_uuid}/users`.

  maxItems: 200
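
One way to build the overlapping windows that `updated_at.gte` calls for, assuming `jq` is installed and each export is stored as one JSON object per line. The names `window_start` and `merge_by_id` are hypothetical, and the one-hour default overlap is an arbitrary choice, not a documented value.

```bash
#!/usr/bin/env bash
# Assumes jq is available.

# Hypothetical helper: RFC 3339 start of the next window.
# $1 = start of the previous run (Unix seconds), $2 = overlap in seconds.
# The 3600-second default is an assumption; choose a margin that suits you.
window_start() {
  jq -rn --argjson t "$1" --argjson s "${2:-3600}" '$t - $s | todate'
}

# Hypothetical helper: merges JSON Lines files and keeps one record per id.
# group_by is stable, so the record from the last file given wins.
merge_by_id() {
  jq -cs 'group_by(.id) | map(last) | .[]' "$@"
}
```

Pass the window start as a query parameter, for example `--data-urlencode "updated_at.gte=$(window_start "$LAST_RUN")"`, then run `merge_by_id previous.jsonl window.jsonl`.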

### Headers

- `"anthropic-version": string`

  The version of the Claude API to use. Send an available version on every request. A request that sends any other value, including an empty one, returns a 400 error. This endpoint treats a request that omits this header as version `2023-06-01`; some other Compliance API endpoints return a 400 error instead.

  See [API versions](https://platform.claude.com/docs/en/api/versioning?sdk=http) for the available versions.

- `"x-api-key": optional string`

### Returns

- `data: array of object`

  Page of Artifacts

  - `id: string`

    Artifact identifier (tagged ID)

  - `artifact_type: "claude_dashboards" or "claude_design" or "claude_design_systems" or 6 more`

    Which kind of Artifact this is. `code` is a page or site that was not made from an Artifact type, whichever Claude product it came from (for example Claude Code, chat or Cowork). Any other value names the built-in Artifact type it was made from: `claude_docs` (Claude Docs), `claude_slides` (Slides), `claude_design` (Design), `claude_design_systems` (a design system), `claude_motion` (Motion), `claude_dashboards` (Dashboards) or `claude_sheets` (Claude Sheets). `other` is an Artifact made from a built-in type this list does not name yet.

    - `"claude_dashboards"`

    - `"claude_design"`

    - `"claude_design_systems"`

    - `"claude_docs"`

    - `"claude_motion"`

    - `"claude_sheets"`

    - `"claude_slides"`

    - `"code"`

    - `"other"`

  - `name: string or null`

    The Artifact's current title, or null if none is recorded. Unlike `versions[].name`, it never falls back to a version identifier. It holds the title even when `versions` is empty, which is the case for a Claude Doc or a Claude Sheet. If nobody has named the Artifact, it can be a default title. It can differ from the title of the version that `published_version_id` names, and a Doc's title can differ from the first heading in its export.

  - `organization_uuid: string`

    UUID of the organization this Artifact belongs to

  - `owner_user_id: string or null`

    Artifact owner's user identifier (tagged ID), or null for Artifacts published by an agent session rather than a user account. When set, it survives after the owner's account is deleted or the owner leaves every organization under the parent.

  - `published_version_id: string or null`

    Identifier of the version a non-owner sees when `read_mode` permits it: the version the owner has pinned for non-owner readers if one is pinned, otherwise the owner's latest. When `read_mode` is `owner`, no non-owner can view any version; the field still reports which version would be served if `read_mode` were widened. Null for a Claude Doc or a Claude Sheet; see `versions`.

  - `read_mode: "org" or "owner" or "public" or "users"`

    Who can view this Artifact: only its owner (`owner`), a named set of users (`users`), every member of its organization (`org`), or anyone on the internet (`public`)

    - `"org"`

    - `"owner"`

    - `"public"`

    - `"users"`

  - `updated_at: string or null`

    Artifact last update timestamp, or null for Artifacts published before this field was recorded

    format: date-time

  - `user: object or null`

    Artifact owner with email, or null if the Artifact was published by an agent session, the owner's account has been deleted, or the owner is no longer a member of an organization the key may read

    - `id: string`

      User identifier (tagged ID)

    - `email_address: string`

      User's email address

  - `versions: array of object`

    Up to roughly 20 of the most recently published versions of this Artifact (older versions are not retained). Metadata only; use `GET /v1/compliance/apps/code/artifacts/{artifact_id}/versions/{version_id}` to download a version's content. Empty for a Claude Doc or a Claude Sheet, because their versions hold only the web page that displays them, not the Doc's text or the Sheet's data. Download a Doc's text or a Sheet's data with `GET /v1/compliance/apps/code/artifacts/{artifact_id}/content?multi_file_format=zip`.

    - `id: string`

      Opaque version identifier

    - `created_at: string or null`

      When this version was published

      format: date-time

    - `name: string`

      Artifact title at this version. Falls back to the version identifier when the title for an older version is no longer retained.

- `has_more: boolean`

  Whether `next_page` is set. May be true even when the next page is empty, so continue until `next_page` is null or absent.

- `next_page: string or null`

  Token to retrieve the next page. Pass it as the `page` parameter in your next request.
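
Because `versions` is empty for a Claude Doc or a Claude Sheet, an export has to pick a download endpoint per Artifact. A minimal sketch, assuming `jq` is installed and the input is one Artifact object per line; `download_urls` is a hypothetical name.

```bash
#!/usr/bin/env bash
# Assumes jq is available.
API_BASE="https://api.anthropic.com/v1/compliance/apps/code/artifacts"

# Hypothetical helper: reads Artifact objects on stdin, prints download URLs.
# Docs and Sheets use the content endpoint; other types get one URL per
# retained version.
download_urls() {
  jq -r --arg base "$API_BASE" '
    if .artifact_type == "claude_docs" or .artifact_type == "claude_sheets" then
      "\($base)/\(.id | @uri)/content?multi_file_format=zip"
    else
      .id as $id
      | .versions[]
      | "\($base)/\($id | @uri)/versions/\(.id | @uri)?multi_file_format=zip"
    end'
}
```

For example, `jq -c '.data[]' page.json | download_urls` lists the URLs for one saved response.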

### Example

```bash
curl https://api.anthropic.com/v1/compliance/apps/code/artifacts \
    -H 'anthropic-version: 2026-10-21' \
    -H "Authorization: Bearer $ANTHROPIC_COMPLIANCE_API_KEY"
```

#### Response (200)

```json
{
  "data": [
    {
      "id": "cart_01Tu9VwXyZaBcDeFgHiJkLmN",
      "artifact_type": "code",
      "name": "Team dashboard",
      "organization_uuid": "a1b2c3d4-e5f6-4789-a012-3456789abcde",
      "owner_user_id": "user_01WxYzAbCdEfGhJkMnPqRsTu",
      "published_version_id": "1741803761-9f3a",
      "read_mode": "org",
      "updated_at": "2025-03-14T09:05:17.456789Z",
      "user": {
        "id": "user_01WxYzAbCdEfGhJkMnPqRsTu",
        "email_address": "jane.doe@example.com"
      },
      "versions": [
        {
          "id": "1741803761-9f3a",
          "created_at": "2025-03-12T18:22:41.123456Z",
          "name": "Team dashboard"
        }
      ]
    }
  ],
  "has_more": true,
  "next_page": "cGFnZV90b2tlbl9leGFtcGxlXzE3MzQ1Njc4OTA="
}
```

## Download Code Artifact Version Content

**GET** `/v1/compliance/apps/code/artifacts/{artifact_id}/versions/{version_id}`

Streams the content of one version of an Artifact as the response body, in chunks with no `Content-Length`. With `multi_file_format=zip`, a version with more than one file comes back as a ZIP archive of its files. The exception is a version of a Claude Doc or a Claude Sheet (an Artifact whose `artifact_type` is `claude_docs` or `claude_sheets`), which never comes back as a ZIP archive.

Some Artifacts keep content outside their versions' files, such as data saved while people use them and files uploaded separately from a version. A download of a version does not include that content, and a ZIP archive's index, `files.json`, does not list it.

Headers: `Content-Type` (`application/zip` for a ZIP archive, otherwise the stored MIME type), `Content-Disposition: attachment; filename*=utf-8''<name>` (RFC 5987), `Cache-Control: no-store, private` and, when available, `Content-MD5` (base64). `<name>` is `{artifact_id}-{version_id}.zip` for a ZIP archive, otherwise `{artifact_id}-{version_id}.txt`, whatever the content is. `Content-MD5` is sent only for a single file stored uncompressed, so it is never sent for a ZIP archive. Check the body against it when present.
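
A sketch of that check, assuming `openssl` is installed and the response was saved with `curl -D headers.txt -o body`. The name `check_content_md5` and its exit codes are hypothetical.

```bash
#!/usr/bin/env bash
# Assumes openssl, awk and base64 are available.

# Hypothetical helper: $1 = saved headers file, $2 = saved body file.
# Returns 0 on a match, 1 on a mismatch, 2 when there is no Content-MD5.
check_content_md5() {
  local expected actual
  # Header names are case-insensitive and header lines end in CRLF.
  expected=$(tr -d '\r' < "$1" |
    awk -F': *' 'tolower($1) == "content-md5" { print $2 }')
  [ -n "$expected" ] || return 2
  # Content-MD5 is the base64 of the raw 16-byte digest, not of its hex form.
  actual=$(openssl dgst -md5 -binary < "$2" | base64)
  [ "$expected" = "$actual" ]
}
```

A separate exit code for a missing header keeps "not verified" distinct from "verified".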

Errors specific to this download:

- `404`: the Artifact doesn't exist or the API key cannot read it, or the version is no longer kept. Older versions are dropped as new ones are published, so list the Artifact's versions again. You also get this when the organization's customer-managed encryption key can't be used. Retry once the key can be used again.
- `503`: the content can't be served right now, for example because its upload is still in progress or was abandoned. Retry with backoff.
- `422` with `error.details.error_code` `multi_file_unavailable`: the version cannot be returned as a single file, for example because it has more than one file. Add `multi_file_format=zip` when the error's message says to. A Claude Doc's or a Claude Sheet's version with more than one file gets this error with or without `multi_file_format=zip`, because it holds only the web page that displays the Doc or the Sheet. Download the Doc's text or the Sheet's data with `GET /v1/compliance/apps/code/artifacts/{artifact_id}/content?multi_file_format=zip`.
- `422` with `file_set_unavailable`: the request sets `multi_file_format=zip`, the version has more than one file, and one of them has a path the API cannot export. Do not retry.
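
These errors can be sketched as a small decision table. The function `version_error_action` and the action labels it prints are hypothetical, not part of the API.

```bash
#!/usr/bin/env bash

# Hypothetical helper: $1 = HTTP status, $2 = error.details.error_code (may be
# empty), $3 = artifact_type. Prints a made-up label for the next step.
version_error_action() {
  case "$1:$2" in
    404:*) echo "relist-versions" ;;    # or wait for the encryption key
    503:*) echo "retry-with-backoff" ;;
    422:multi_file_unavailable)
      case "$3" in
        # Docs and Sheets fail here with or without multi_file_format=zip.
        claude_docs | claude_sheets) echo "use-content-endpoint" ;;
        *) echo "add-zip-if-message-says-so" ;;
      esac
      ;;
    422:file_set_unavailable) echo "do-not-retry" ;;
    *) echo "unexpected" ;;
  esac
}
```

The error code can be read from a saved error body with `jq -r '.error.details.error_code // empty'`.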

An error after the download has started stops the body early, with the `200` status already sent. For example, this happens when a file stored compressed is too large once decompressed. A download that runs past a time limit stops the same way, so a large ZIP archive can end early, for example on a slow connection. For a single file with no `Content-MD5`, the only sign is a transfer that aborts before its last chunk, so treat a download that aborts this way as failed.
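
One way to avoid keeping a truncated body is to rely on the client's exit status rather than the HTTP status. This sketch assumes `curl`, which exits non-zero when a chunked transfer ends before its last chunk; `download_or_fail` and the `.part` suffix are hypothetical.

```bash
#!/usr/bin/env bash
# Assumes curl is available.

# Hypothetical helper: $1 = URL, $2 = destination path.
# Writes to a temporary name and renames only after a complete transfer.
download_or_fail() {
  # --fail covers HTTP errors; an aborted transfer also exits non-zero.
  if curl -sS --fail -o "$2.part" \
    -H 'anthropic-version: 2026-10-21' \
    -H "Authorization: Bearer $ANTHROPIC_COMPLIANCE_API_KEY" \
    "$1"; then
    mv "$2.part" "$2"
  else
    rm -f "$2.part"
    return 1
  fi
}
```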

A ZIP archive of a version's files holds one top-level folder, named for the Artifact and version. That folder holds an index, `files.json`, and, under `files/`, the version's files that the archive includes. The index is written last, so treat an archive as incomplete if it cannot be opened or has no `files.json` in its top-level folder.

An archive can leave out some of the version's files, even all of them, and the response is still a `200`. Read `files` and `omitted_files` in the index to see which of them the archive holds and which it leaves out. An archive that holds no file has no `files/` folder. An Artifact can also keep content outside the version's files, and neither field shows when that is left out.
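
A sketch of both checks, assuming Info-ZIP `unzip` and `jq` are installed. The name `list_omitted_files` is hypothetical.

```bash
#!/usr/bin/env bash
# Assumes Info-ZIP unzip and jq are available.

# Hypothetical helper: $1 = ZIP archive of a version's files.
# Fails if the archive looks incomplete, otherwise prints the omitted paths.
list_omitted_files() {
  local index
  # -tq tests the archive quietly.
  if ! unzip -tq "$1" > /dev/null; then
    echo "archive cannot be opened" >&2
    return 1
  fi
  # -Z1 lists entry names; the index sits directly in the top-level folder.
  if ! index=$(unzip -Z1 "$1" | grep -E '^[^/]+/files\.json$'); then
    echo "archive has no files.json" >&2
    return 1
  fi
  # -p writes one entry to stdout.
  unzip -p "$1" "$index" | jq -r '.omitted_files[].original_path'
}
```

Empty output means only that no version file was left out; it says nothing about content kept outside the version.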

`files.json` includes these fields:

- `artifact_id`: the Artifact ID, as in the request.
- `version_id`: the version ID, as in the request.
- `title`: the title of the version in the archive, or that version's ID when no title is kept.
- `created_at`: when the version was published (RFC 3339, UTC), or null when that is not known.
- `files`: one entry for each file under `files/`, with `original_path` (the file's path in the version), `exported_as` (its path in the archive), `sha256` (lowercase hex), `size_bytes` (before compression) and `mime_type`. `exported_as` is the top-level folder, then `files/`, then `original_path`. A name that could not be saved or opened safely on every operating system is changed. Use `exported_as`, not `original_path`, to find a file in the archive.
- `omitted_files`: the version's files left out of the archive, each with `original_path`, `sha256`, `size_bytes` and `mime_type`. Some Artifacts are made from an Artifact type, which is itself an Artifact and holds files shared by everything made from it, such as the app that displays every Slides deck. Those shared files can be left out when an organization other than the Artifact's owns the type, as Anthropic does for its built-in types, or when the type has access rules the API does not recognize. Any other file the version points to in another Artifact can also be left out.

`files` and `omitted_files` together list at most 21,000 files, none over 32 MiB, and the `size_bytes` of the files in `files` add up to at most 1 GiB.
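
The `sha256` and `exported_as` fields are enough to verify an extracted archive. A minimal sketch, assuming `jq` and `sha256sum` are installed and that exported paths contain no newlines or backslashes; `verify_files` is a hypothetical name.

```bash
#!/usr/bin/env bash
# Assumes jq and sha256sum are available.

# Hypothetical helper: $1 = directory the archive was extracted into,
# $2 = path to its files.json. Returns non-zero if any file fails its hash.
verify_files() {
  local count
  count=$(jq '.files | length' "$2") || return 1
  # An archive can hold no files; sha256sum rejects an empty checklist.
  [ "$count" -gt 0 ] || return 0
  # exported_as starts with the top-level folder, so check from the root.
  # Assumption: exported paths have no newlines or backslashes.
  jq -r '.files[] | "\(.sha256)  \(.exported_as)"' "$2" |
    (cd "$1" && sha256sum -c -)
}
```

For example, after `unzip archive.zip -d out`, run `verify_files out out/*/files.json`.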

### Path parameters

- `artifact_id: string`

  The Artifact ID (tagged ID, e.g., `cart_abc123`)

- `version_id: string`

  Opaque version identifier from the Artifact's `versions` list

### Query parameters

- `multi_file_format: optional string`

  Set to `zip`, its only value, to ask for a ZIP archive with an index, `files.json`, when a version cannot be returned as a single file, such as when it has more than one file. Any other version can still come back as a single file, so check whether the file name in `Content-Disposition` ends in `.zip`. A Claude Doc's or a Claude Sheet's version never comes back as a ZIP.
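
A sketch of that file-name check, assuming the headers were saved with `curl -D` and that `filename*` is the last `Content-Disposition` parameter, as in the format this endpoint documents. The name `is_zip_response` is hypothetical.

```bash
#!/usr/bin/env bash

# Hypothetical helper: $1 = saved headers file.
# Succeeds when the Content-Disposition file name ends in .zip.
# Assumption: filename* is the last parameter on the header line.
is_zip_response() {
  tr -d '\r' < "$1" | grep -iqE '^content-disposition:.*\.zip$'
}
```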

### Headers

- `"anthropic-version": string`

  The version of the Claude API to use. Send an available version on every request. A request that sends any other value, including an empty one, returns a 400 error. This endpoint treats a request that omits this header as version `2023-06-01`; some other Compliance API endpoints return a 400 error instead.

  See [API versions](https://platform.claude.com/docs/en/api/versioning?sdk=http) for the available versions.

- `"x-api-key": optional string`

### Example

```bash
curl "https://api.anthropic.com/v1/compliance/apps/code/artifacts/$ARTIFACT_ID/versions/$VERSION_ID" \
    -H 'anthropic-version: 2026-10-21' \
    -H "Authorization: Bearer $ANTHROPIC_COMPLIANCE_API_KEY"
```

## Download Code Artifact Content

**GET** `/v1/compliance/apps/code/artifacts/{artifact_id}/content`

Streams an Artifact's current content as the response body, in chunks with no `Content-Length`.

For a Claude Doc (an Artifact whose `artifact_type` is `claude_docs`), the request must set `multi_file_format=zip`, and the content is the Doc's text as a ZIP archive of Word files. That ZIP has no `files.json`. It holds one Word file per text tab, in tab order, named `NN-<tab id>.docx`, where `NN` counts from `01`. A Doc with one text tab gets one file, `01-document.docx`.

For a Claude Sheet (an Artifact whose `artifact_type` is `claude_sheets`), the request must set `multi_file_format=zip` too, and the content is the Sheet's data as a ZIP archive that holds one .xlsx file, named `01-<id>.xlsx`, where `<id>` is an opaque identifier. The file has all of the Sheet's tabs and, when the Sheet has dropdowns, one more hidden tab that lists their options. It leaves out charts, conditional formatting and comments, among other things. A formula that an .xlsx file cannot hold is written as its result. If the Sheet's formulas cannot be calculated in time, every formula comes with `#VALUE!` in place of its result. That ZIP has no `files.json` either.

For any other Artifact, the download is of the latest version. With `multi_file_format=zip`, when the latest version has more than one file, it comes back as a ZIP archive of its files. Some Artifacts keep content outside their versions' files, such as data saved while people use them and files uploaded separately from a version. A single file does not include that content. A ZIP archive of a version's files includes it only if its index, `files.json`, lists it.

Headers: `Content-Type` (`application/zip` for a ZIP archive, otherwise the stored MIME type), `Content-Disposition: attachment; filename*=utf-8''<name>` (RFC 5987), `Cache-Control: no-store, private` and, when available, `Content-MD5` (base64). `<name>` is `{artifact_id}.zip` for a ZIP archive, otherwise `{artifact_id}.txt`, whatever the content is. `Content-MD5` is always sent for a Claude Doc's or a Claude Sheet's ZIP, is sent for a single file only when that file is stored uncompressed, and is never sent for a ZIP archive of a version's files. Check the body against it when present.

Errors specific to this download:

- `404`: the Artifact doesn't exist, or the API key cannot read it.
- `400` with `error.details.error_code` `cmek_key_disabled`: the organization's customer-managed encryption key can't be used, for example because it is disabled or revoked. Retry once the key can be used again.
- `503`: the content can't be produced right now. Wait the number of seconds in the `Retry-After` header, or retry with backoff when it is absent.
- `422` with `multi_file_unavailable`: the Artifact is a Claude Doc or a Claude Sheet and the request does not set `multi_file_format=zip`, or the latest version cannot be returned as a single file. Add the parameter when the error's message says to.
- `422` with `file_set_unavailable`: the request sets `multi_file_format=zip`, the Artifact is neither a Claude Doc nor a Claude Sheet, and one of the latest version's files has a path the API cannot export. Do not retry.
- `422` with `document_unavailable`: Claude Docs has no document it can export for the Doc, for example because it has no text tab or is in the trash. For a Claude Sheet, nothing can be returned as an .xlsx file, for example because the Sheet is in the trash. Retrying will not help unless that changes.
- `422` with `document_too_large`: the Doc's or the Sheet's export is over 16 MiB. Do not retry.
- `422` with `cmek_org_unsupported`: the organization uses customer-managed encryption keys and the export can't be served for it right now. Try again later, and contact Anthropic support if this continues.
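
The `503` rule can be sketched as a retry loop that honors `Retry-After` and otherwise backs off exponentially. This assumes `curl`; the names `retry_delay` and `fetch_content`, the doubling delay and the limit of five retries are illustrative choices.

```bash
#!/usr/bin/env bash
# Assumes curl and awk are available.
API_BASE="https://api.anthropic.com/v1/compliance/apps/code/artifacts"

# Hypothetical helper: $1 = headers file, $2 = attempt number (from 0).
# Prints Retry-After when it is a number of seconds, else 2^attempt.
retry_delay() {
  local secs
  secs=$(tr -d '\r' < "$1" |
    awk -F': *' 'tolower($1) == "retry-after" { print $2 }')
  case "$secs" in
    '' | *[!0-9]*) echo $((1 << $2)) ;;
    *) echo "$secs" ;;
  esac
}

# Hypothetical helper: $1 = Artifact ID, $2 = destination path.
# On a non-200 response, $2 holds the error body.
fetch_content() {
  local attempt status
  attempt=0
  while :; do
    # A non-zero curl exit (such as an aborted transfer) is a failure.
    status=$(curl -sS -D "$2.headers" -o "$2" -w '%{http_code}' \
      -H 'anthropic-version: 2026-10-21' \
      -H "Authorization: Bearer $ANTHROPIC_COMPLIANCE_API_KEY" \
      "$API_BASE/$1/content?multi_file_format=zip") || return 1
    # Retry only on 503, at most five times (an assumed limit).
    if [ "$status" != 503 ] || [ "$attempt" -ge 5 ]; then
      break
    fi
    sleep "$(retry_delay "$2.headers" "$attempt")"
    attempt=$((attempt + 1))
  done
  [ "$status" = 200 ]
}
```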

An error after the download has started stops the body early, with the `200` status already sent. For example, this happens when a file stored compressed is too large once decompressed. A download that runs past a time limit stops the same way, so a large ZIP archive can end early, for example on a slow connection. For a single file with no `Content-MD5`, the only sign is a transfer that aborts before its last chunk, so treat a download that aborts this way as failed.

A ZIP archive of a version's files holds one top-level folder, named for the Artifact. That folder holds an index, `files.json`, and, under `files/`, the version's files that the archive includes. The index is written last, so treat an archive as incomplete if it cannot be opened or has no `files.json` in its top-level folder.

An archive can leave out some of the version's files, even all of them, and the response is still a `200`. Read `files` and `omitted_files` in the index to see which of them the archive holds and which it leaves out. An archive that holds no file has no `files/` folder. An Artifact can also keep content outside the version's files, and neither field shows when that is left out.

`files.json` includes these fields:

- `artifact_id`: the Artifact ID, as in the request.
- `version_id`: null.
- `title`: the title of the version in the archive, or that version's ID when no title is kept.
- `created_at`: when the version was published (RFC 3339, UTC), or null when that is not known.
- `files`: one entry for each file under `files/`, with `original_path` (the file's path in the version), `exported_as` (its path in the archive), `sha256` (lowercase hex), `size_bytes` (before compression) and `mime_type`. `exported_as` is the top-level folder, then `files/`, then `original_path`. A name that could not be saved or opened safely on every operating system is changed. Use `exported_as`, not `original_path`, to find a file in the archive.
- `omitted_files`: the version's files left out of the archive, each with `original_path`, `sha256`, `size_bytes` and `mime_type`. Some Artifacts are made from an Artifact type, which is itself an Artifact and holds files shared by everything made from it, such as the app that displays every Slides deck. Those shared files can be left out when an organization other than the Artifact's owns the type, as Anthropic does for its built-in types, or when the type has access rules the API does not recognize. Any other file the version points to in another Artifact can also be left out.

`files` and `omitted_files` together list at most 21,000 files, none over 32 MiB, and the `size_bytes` of the files in `files` add up to at most 1 GiB.

For a Claude Data dashboard (`claude_dashboards`) or a Claude Motion film (`claude_motion`), the ZIP archive also has the Artifact's content. For a dashboard, that is its page, its queries, the rows that editors saved and saved query results. For a film, that is its code, its text, the changes that editors made and a list of its media files. The content is in `files/_data.jsonl`, with one JSON object per line, each with a `type`:

- A `record` line has `collection`, `key` and `data`.
- The `end` line comes last and has `whole`.

The file is cut short at 30 MiB, at about 10,000 records or after a time limit, and the response is still a `200`. A dashboard's saved query results are cut first, then its saved rows. A film's list of media files is cut first, then its code and editors' changes. If records may be missing, the file is named `files/_data.partial.jsonl` and `whole` is `false`. These limits can change.

The file has only the current content, which can change without a new version. It omits earlier versions, a dashboard's drafts and a film's other variants. It can hold material that a film doesn't show.

It also omits uploaded files, although a record can hold an uploaded file's address or a small image, font or sound. It omits each person's private content, other organizations' saved results and any collection that the app doesn't export. Records can identify people. Saved query results contain rows fetched with one member's access to a data source. The format of `collection`, `key` and `data` is app-specific and can change without notice. Ignore unknown types and fields.
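
A sketch of reading that file while skipping unknown line types, assuming `jq` is installed, that the `type` values are spelled `record` and `end`, and that `whole` is a boolean. The name `read_records` and its exit codes are hypothetical.

```bash
#!/usr/bin/env bash
# Assumes jq is available.

# Hypothetical helper: $1 = _data.jsonl or _data.partial.jsonl.
# Prints each record; returns 2 when records may be missing.
read_records() {
  local whole
  # Assumption: type is "record" or "end", and whole is true or false.
  whole=$(jq -r 'select(.type == "end") | .whole' "$1") || return 1
  # Keep only the documented fields; other types and fields are ignored.
  jq -c 'select(.type == "record") | {collection, key, data}' "$1" || return 1
  # A missing end line leaves whole empty, which also counts as partial.
  if [ "$whole" != true ]; then
    echo "records may be missing" >&2
    return 2
  fi
}
```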

### Path parameters

- `artifact_id: string`

  The Artifact ID (tagged ID, e.g., `cart_abc123`)

### Query parameters

- `multi_file_format: optional string`

  Set to `zip`, its only value. A Claude Doc downloads only this way, as a ZIP archive of Word files, one per text tab. So does a Claude Sheet, as a ZIP archive that holds one .xlsx file. For any other Artifact, when the latest version has more than one file, it comes back as a ZIP archive of its files with an index, `files.json`. Otherwise the latest version can still come back as a single file, so check whether the file name in `Content-Disposition` ends in `.zip`.

### Headers

- `"anthropic-version": string`

  The version of the Claude API to use. Send an available version on every request. A request that sends any other value, including an empty one, returns a 400 error. This endpoint treats a request that omits this header as version `2023-06-01`; some other Compliance API endpoints return a 400 error instead.

  See [API versions](https://platform.claude.com/docs/en/api/versioning?sdk=http) for the available versions.

- `"x-api-key": optional string`

### Example

```bash
curl "https://api.anthropic.com/v1/compliance/apps/code/artifacts/$ARTIFACT_ID/content" \
    -H 'anthropic-version: 2026-10-21' \
    -H "Authorization: Bearer $ANTHROPIC_COMPLIANCE_API_KEY"
```

## Delete Code Artifact

**DELETE** `/v1/compliance/apps/code/artifacts/{artifact_id}`

Permanently deletes a Code Artifact and all its versions. This is a
destructive operation that cannot be undone. A 200 response means the
deletion has started and the Artifact is claimed for it; content removal
completes asynchronously.

Returns 404 for an Artifact that doesn't exist, belongs to another parent
organization, or has already been deleted. Returns 403 with error code
`deletion_not_allowed` in place of the 404 when the server cannot delete
in every organization that the key reaches.
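
A minimal sketch of handling those responses, assuming `curl`. The name
`delete_artifact`, its messages and its exit codes are hypothetical.

```bash
#!/usr/bin/env bash
# Assumes curl is available.
API_BASE="https://api.anthropic.com/v1/compliance/apps/code/artifacts"

# Hypothetical helper: $1 = Artifact ID. This cannot be undone.
delete_artifact() {
  local status
  status=$(curl -sS -o /dev/null -w '%{http_code}' -X DELETE \
    -H 'anthropic-version: 2026-10-21' \
    -H "Authorization: Bearer $ANTHROPIC_COMPLIANCE_API_KEY" \
    "$API_BASE/$1") || return 1
  case "$status" in
    200) echo "deletion started" ;;          # removal finishes later
    404) echo "not found"; return 2 ;;       # missing, other parent, or deleted
    403) echo "not allowed"; return 3 ;;     # e.g. deletion_not_allowed
    *) echo "unexpected status $status"; return 1 ;;
  esac
}
```

A 404 gets its own exit code because it does not show whether an earlier
call deleted the Artifact or the ID was never reachable.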

### Path parameters

- `artifact_id: string`

  The Artifact ID (tagged ID, e.g., `cart_abc123`)

### Headers

- `"anthropic-version": string`

  The version of the Claude API to use. Send an available version on every request. A request that sends any other value, including an empty one, returns a 400 error. This endpoint treats a request that omits this header as version `2023-06-01`; some other Compliance API endpoints return a 400 error instead.

  See [API versions](https://platform.claude.com/docs/en/api/versioning?sdk=http) for the available versions.

- `"x-api-key": optional string`

### Returns

- `type: "code_artifact_deleted"`

  Constant string confirming deletion

  default: code_artifact_deleted

- `code_artifact_id: string`

  The ID of the Artifact that was deleted

- `id: string`

  **Deprecated**: Use `code_artifact_id` instead; `id` always has the same value.

### Example

```bash
curl "https://api.anthropic.com/v1/compliance/apps/code/artifacts/$ARTIFACT_ID" \
    -X DELETE \
    -H 'anthropic-version: 2026-10-21' \
    -H "Authorization: Bearer $ANTHROPIC_COMPLIANCE_API_KEY"
```

#### Response (200)

```json
{
  "code_artifact_id": "cart_xyz789",
  "id": "cart_xyz789",
  "type": "code_artifact_deleted"
}
```

## Domain types

### Artifact List Response

- `ArtifactListResponse object`

  An Artifact: a page or site from a Claude product such as Claude Code,
  chat or Cowork, or a document made from one of Anthropic's built-in
  Artifact types (Claude Docs, Slides, Design, …). `artifact_type` says
  which.

  - `id: string`

    Artifact identifier (tagged ID)

  - `artifact_type: "claude_dashboards" or "claude_design" or "claude_design_systems" or 6 more`

    Which kind of Artifact this is. `code` is a page or site that was not made from an Artifact type, whichever Claude product it came from (for example Claude Code, chat or Cowork). Any other value names the built-in Artifact type it was made from: `claude_docs` (Claude Docs), `claude_slides` (Slides), `claude_design` (Design), `claude_design_systems` (a design system), `claude_motion` (Motion), `claude_dashboards` (Dashboards) or `claude_sheets` (Claude Sheets). `other` is an Artifact made from a built-in type this list does not name yet.

    - `"claude_dashboards"`

    - `"claude_design"`

    - `"claude_design_systems"`

    - `"claude_docs"`

    - `"claude_motion"`

    - `"claude_sheets"`

    - `"claude_slides"`

    - `"code"`

    - `"other"`

  - `name: string or null`

    The Artifact's current title, or null if none is recorded. Unlike `versions[].name`, it never falls back to a version identifier. It holds the title even when `versions` is empty, which is the case for a Claude Doc or a Claude Sheet. If nobody has named the Artifact, it can be a default title. It can differ from the title of the version that `published_version_id` names, and a Doc's title can differ from the first heading in its export.

  - `organization_uuid: string`

    UUID of the organization this Artifact belongs to

  - `owner_user_id: string or null`

    Artifact owner's user identifier (tagged ID), or null for Artifacts published by an agent session rather than a user account. When set, it survives after the owner's account is deleted or the owner leaves every organization under the parent.

  - `published_version_id: string or null`

    Identifier of the version a non-owner sees when `read_mode` permits it: the version the owner has pinned for non-owner readers if one is pinned, otherwise the owner's latest. When `read_mode` is `owner`, no non-owner can view any version; the field still reports which version would be served if `read_mode` were widened. Null for a Claude Doc or a Claude Sheet; see `versions`.

  - `read_mode: "org" or "owner" or "public" or "users"`

    Who can view this Artifact: only its owner (`owner`), a named set of users (`users`), every member of its organization (`org`), or anyone on the internet (`public`)

    - `"org"`

    - `"owner"`

    - `"public"`

    - `"users"`

  - `updated_at: string or null`

    Artifact last update timestamp, or null for Artifacts published before this field was recorded

    format: date-time

  - `user: object or null`

    Artifact owner with email, or null if the Artifact was published by an agent session, the owner's account has been deleted, or the owner is no longer a member of an organization the key may read

    - `id: string`

      User identifier (tagged ID)

    - `email_address: string`

      User's email address

  - `versions: array of object`

    Up to roughly 20 of the most recently published versions of this Artifact (older versions are not retained). Metadata only; use `GET /v1/compliance/apps/code/artifacts/{artifact_id}/versions/{version_id}` to download a version's content. Empty for a Claude Doc or a Claude Sheet, because their versions hold only the web page that displays them, not the Doc's text or the Sheet's data. Download a Doc's text or a Sheet's data with `GET /v1/compliance/apps/code/artifacts/{artifact_id}/content?multi_file_format=zip`.

    - `id: string`

      Opaque version identifier

    - `created_at: string or null`

      When this version was published

      format: date-time

    - `name: string`

      Artifact title at this version. Falls back to the version identifier when the title for an older version is no longer retained.

### Artifact Delete Response

- `ArtifactDeleteResponse object`

  Response for deleting a Code Artifact.

  - `type: "code_artifact_deleted"`

    Constant string confirming deletion

    default: code_artifact_deleted

  - `code_artifact_id: string`

    The ID of the Artifact that was deleted

  - `id: string`

    **Deprecated**: Use `code_artifact_id` instead; `id` always has the same value.