---
title: Attachments
url: https://platform.claude.com/docs/en/api/compliance/apps/projects/attachments
---

# Attachments

## List project attachments

**GET** `/v1/compliance/apps/projects/{project_id}/attachments`

List the files and project documents attached to the project identified by `project_id`. The response includes the ID of each attached file and project document.

To download the raw binary content of an attached file, use the
`GET /v1/compliance/apps/chats/files/{claude_file_id}/content` endpoint.

To fetch the text content of an attached project document, use the
`GET /v1/compliance/apps/projects/documents/{claude_proj_doc_id}` endpoint.
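
Because files and project documents are served by different endpoints, a client has to pick the path from each attachment's `type`. The following is a minimal sketch of that routing step. The function name `attachment_content_path` is hypothetical, and the sketch assumes the `id` returned in the list can be used directly as the path parameter.

```bash
# Hypothetical helper: print the content path for one attachment.
# Assumption: the listed id is accepted as-is by the content endpoints.
# Usage: attachment_content_path TYPE ID
attachment_content_path() {
  local type="$1" id="$2"
  case "$type" in
    # Binary files are downloaded from the file content endpoint.
    project_file) printf '/v1/compliance/apps/chats/files/%s/content\n' "$id" ;;
    # Project documents are fetched from the documents endpoint.
    project_doc) printf '/v1/compliance/apps/projects/documents/%s\n' "$id" ;;
    # Fail on any type this sketch does not recognize.
    *) printf 'unknown attachment type: %s\n' "$type" >&2; return 1 ;;
  esac
}

attachment_content_path project_file claude_file_abcd
# /v1/compliance/apps/chats/files/claude_file_abcd/content
```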

### Path parameters

- `project_id: string`

  The project ID, as returned by the list endpoint (e.g., `claude_proj_abc123`)

### Query parameters

- `limit: optional number`

  Maximum results (default: 20, max: 100)

  default: 20, minimum: 1, maximum: 100

- `page: optional string`

  Opaque pagination token from a previous response's `next_page` field. Pass it to retrieve the next page of results. Do not parse or interpret its contents, because the format may change without notice.
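
Since the token format is unspecified, it is safest to URL-encode it rather than paste it into the query string. This sketch requests a single page, checks `limit` against the documented range, and lets curl handle the encoding. The function name `fetch_attachments_page` is hypothetical; the host, version, and authorization header are copied from the curl example on this page.

```bash
# Hypothetical helper: request one page of attachments.
# Usage: fetch_attachments_page PROJECT_ID [LIMIT] [PAGE_TOKEN]
fetch_attachments_page() {
  local project_id="$1" limit="${2:-20}" page="${3:-}"

  # Accept only integers from 1 to 100, the documented range for limit.
  case "$limit" in
    [1-9] | [1-9][0-9] | 100) ;;
    *) echo 'limit must be an integer from 1 to 100' >&2; return 1 ;;
  esac

  # Collect the query parameters; omit page on the first request.
  set -- --data-urlencode "limit=$limit"
  if [ -n "$page" ]; then
    set -- "$@" --data-urlencode "page=$page"
  fi

  # --get moves the encoded parameters into the query string.
  curl --silent --show-error --fail --get "$@" \
      -H 'anthropic-version: 2026-10-21' \
      -H "Authorization: Bearer $ANTHROPIC_COMPLIANCE_API_KEY" \
      "https://api.anthropic.com/v1/compliance/apps/projects/$project_id/attachments"
}
```

For example, `fetch_attachments_page claude_proj_abc123 50` would request the first 50 attachments.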

### Headers

- `"anthropic-version": string`

  The version of the Claude API to use. Send an available version on every request. A request that sends any other value, including an empty one, returns a 400 error. This endpoint treats a request that omits this header as version `2023-06-01`; some other Compliance API endpoints return a 400 error instead.

  See [API versions](https://platform.claude.com/docs/en/api/versioning?sdk=http) for the available versions.

- `"x-api-key": optional string`
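
When the version comes from a variable, an unset value is easy to miss: curl does not send a header that has nothing after the colon, so this endpoint would treat the request as version `2023-06-01`. One way to guard against that is sketched here. The function name `compliance_get` and the variable `ANTHROPIC_VERSION` are hypothetical; the host and authorization header follow the curl example on this page.

```bash
# Hypothetical helper: send a GET request with an explicit API version.
# ANTHROPIC_VERSION is an assumed variable name for this sketch.
# Usage: compliance_get PATH
compliance_get() {
  local path="$1"

  # Stop early so the version header is never dropped by accident.
  if [ -z "${ANTHROPIC_VERSION:-}" ]; then
    echo 'ANTHROPIC_VERSION must be set' >&2
    return 1
  fi

  # --fail makes curl exit with an error on HTTP 400 and above.
  curl --silent --show-error --fail \
      -H "anthropic-version: $ANTHROPIC_VERSION" \
      -H "Authorization: Bearer $ANTHROPIC_COMPLIANCE_API_KEY" \
      "https://api.anthropic.com$path"
}
```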

### Returns

- `data: array of ProjectFile or ProjectDoc`

  List of attachments sorted chronologically by `created_at`, with ties broken by `id`

  - `ProjectFile object`

    File attachment reference for compliance responses.

    - `type: "project_file"`

      Discriminator marking this as a binary file

      default: project_file

    - `id: string`

      File identifier (e.g., `claude_file_abcd`). Treat this value as opaque. In a project whose `is_coordinated` is true, the identifier starts with `claude_proj_file_`, and each save of the file assigns a new `id` and `created_at`; the old `id` is then no longer found.

    - `created_at: string`

      Creation timestamp (RFC 3339 format)

      format: date-time

    - `filename: string`

      Display name of the file (e.g., `document.pdf`). In a project whose `is_coordinated` is true, this is the file's path from the project's root.

    - `md5: string or null`

      Lowercase hex MD5 of the file's preferred downloadable variant, when recorded. Null otherwise. Use the per-file `/metadata` endpoint for the authoritative value.

    - `mime_type: string`

      MIME type of the file's preferred downloadable variant, when recorded. `application/octet-stream` otherwise. Use the per-file `/metadata` endpoint for the authoritative value.

    - `size_bytes: number or null`

      Size in bytes of the file's preferred downloadable variant, when recorded. Null otherwise. Use the per-file `/metadata` endpoint for the authoritative value.

  - `ProjectDoc object`

    Project document attachment reference for compliance responses.

    - `type: "project_doc"`

      Discriminator marking this as a plain text document

      default: project_doc

    - `id: string`

      Project document identifier (e.g., `claude_proj_doc_abcd`)

    - `created_at: string`

      Creation timestamp (RFC 3339 format)

      format: date-time

    - `filename: string`

      Display name of the document (e.g., `document.txt`)

    - `mime_type: "text/plain"`

      MIME type of the project document, always `text/plain`

      default: text/plain

    - `updated_at: string or null`

      Last-modified timestamp of the document. Reserved for future use; currently always null.

      format: date-time

- `has_more: boolean`

  Whether more records exist beyond the current result set

- `next_page: string or null`

  To get the next page, use the 'next_page' from the current response as the 'page' in your next request
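
Together, `has_more` and `next_page` are enough to walk the full list. The loop sketched here prints every attachment as one JSON object per line. It assumes `jq` is installed and that paging should stop when `has_more` is false or `next_page` is null. The function name `list_all_attachments` is hypothetical, and retries and rate limiting are left out.

```bash
# Hypothetical helper: print all attachments, one JSON object per line.
# Assumption: jq is available for parsing the response.
# Usage: list_all_attachments PROJECT_ID
list_all_attachments() {
  local project_id="$1" page="" body

  while :; do
    # Send the page parameter only once a token has been received.
    if [ -n "$page" ]; then
      set -- --data-urlencode "page=$page"
    else
      set --
    fi

    body=$(curl --silent --show-error --fail --get \
        --data-urlencode 'limit=100' "$@" \
        -H 'anthropic-version: 2026-10-21' \
        -H "Authorization: Bearer $ANTHROPIC_COMPLIANCE_API_KEY" \
        "https://api.anthropic.com/v1/compliance/apps/projects/$project_id/attachments") || return 1

    # Emit the attachments on this page.
    printf '%s' "$body" | jq -c '.data[]'

    # Read the next token; an empty result ends the loop.
    page=$(printf '%s' "$body" | jq -r 'if .has_more then (.next_page // "") else "" end')
    [ -n "$page" ] || break
  done
}
```

Requesting the maximum `limit` of 100 keeps the number of round trips low.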

### Example

```bash
curl "https://api.anthropic.com/v1/compliance/apps/projects/$PROJECT_ID/attachments" \
    -H 'anthropic-version: 2026-10-21' \
    -H "Authorization: Bearer $ANTHROPIC_COMPLIANCE_API_KEY"
```

#### Response (200)

```json
{
  "data": [
    {
      "id": "id",
      "created_at": "2019-12-27T18:11:19.117Z",
      "filename": "filename",
      "md5": "md5",
      "mime_type": "mime_type",
      "size_bytes": 0,
      "type": "project_file"
    }
  ],
  "has_more": true,
  "next_page": "next_page"
}
```
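
The `md5` field in a `project_file` entry can serve as a basic integrity check after a download. This sketch assumes the downloaded bytes are the file's preferred downloadable variant and that GNU `md5sum` is available. The function name `verify_download` and its exit codes are hypothetical choices for illustration.

```bash
# Hypothetical helper: compare a downloaded file with the listed md5 value.
# Assumption: the download is the variant the md5 field describes.
# Exit codes: 0 = match, 1 = mismatch, 2 = no checksum recorded.
# Usage: verify_download FILE EXPECTED_MD5
verify_download() {
  local file="$1" expected="${2:-}" actual

  # md5 may be null, in which case there is nothing to compare.
  if [ -z "$expected" ] || [ "$expected" = null ]; then
    return 2
  fi

  # md5sum prints lowercase hex first; keep only that field.
  actual=$(md5sum < "$file" | cut -d ' ' -f 1)
  [ "$actual" = "$expected" ]
}
```

A separate exit code for the null case lets a caller fall back to the per-file `/metadata` endpoint instead of reporting a corrupt download.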

## Domain types

### Attachment List Response

- `AttachmentListResponse = ProjectFile or ProjectDoc`

  - `ProjectFile object`

    File attachment reference for compliance responses.

    - `type: "project_file"`

      Discriminator marking this as a binary file

      default: project_file

    - `id: string`

      File identifier (e.g., `claude_file_abcd`). Treat this value as opaque. In a project whose `is_coordinated` is true, the identifier starts with `claude_proj_file_`, and each save of the file assigns a new `id` and `created_at`; the old `id` is then no longer found.

    - `created_at: string`

      Creation timestamp (RFC 3339 format)

      format: date-time

    - `filename: string`

      Display name of the file (e.g., `document.pdf`). In a project whose `is_coordinated` is true, this is the file's path from the project's root.

    - `md5: string or null`

      Lowercase hex MD5 of the file's preferred downloadable variant, when recorded. Null otherwise. Use the per-file `/metadata` endpoint for the authoritative value.

    - `mime_type: string`

      MIME type of the file's preferred downloadable variant, when recorded. `application/octet-stream` otherwise. Use the per-file `/metadata` endpoint for the authoritative value.

    - `size_bytes: number or null`

      Size in bytes of the file's preferred downloadable variant, when recorded. Null otherwise. Use the per-file `/metadata` endpoint for the authoritative value.

  - `ProjectDoc object`

    Project document attachment reference for compliance responses.

    - `type: "project_doc"`

      Discriminator marking this as a plain text document

      default: project_doc

    - `id: string`

      Project document identifier (e.g., `claude_proj_doc_abcd`)

    - `created_at: string`

      Creation timestamp (RFC 3339 format)

      format: date-time

    - `filename: string`

      Display name of the document (e.g., `document.txt`)

    - `mime_type: "text/plain"`

      MIME type of the project document, always `text/plain`

      default: text/plain

    - `updated_at: string or null`

      Last-modified timestamp of the document. Reserved for future use; currently always null.

      format: date-time
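
The two variants share `id`, `filename`, and `mime_type`, but only `ProjectFile` has `size_bytes`, so code that reads variant-specific fields should branch on `type` first. A small sketch of that pattern follows, assuming `jq` is installed. The function name `summarize_attachments` and the placeholder values `unknown` and `n/a` are hypothetical.

```bash
# Hypothetical helper: read a list response on stdin and print one
# tab-separated row per attachment (type, id, filename, mime_type, size).
# Assumption: jq is available; "unknown" and "n/a" are illustrative labels.
# A null size_bytes prints as "unknown"; documents have no size and print "n/a".
summarize_attachments() {
  jq -r '
    .data[]
    | if .type == "project_file" then
        [.type, .id, .filename, .mime_type, (.size_bytes // "unknown")]
      elif .type == "project_doc" then
        [.type, .id, .filename, .mime_type, "n/a"]
      else
        error("unknown attachment type: \(.type)")
      end
    | @tsv
  '
}
```

Raising an error on an unrecognized `type` keeps an unexpected variant from being dropped silently.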