---
title: Chats
url: https://platform.claude.com/docs/en/api/compliance/apps/chats
---

# Chats

## List chats

**GET** `/v1/compliance/apps/chats`

Lists chat metadata, with filters for targeted compliance review.
Results are sorted in ascending time order by the `order_by` key, with
ties broken by `id`.

Incremental polling with `order_by=updated_at` returns a chat again
after it receives a new message, is moved into or out of a project, or
is deleted in claude.ai. A chat is not guaranteed to be returned again
after other edits, such as a rename.
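
Because the same chat can come back more than once, a polling client typically keeps only the newest record per `id`. The following is a minimal sketch, assuming `jq` is installed, the collected chats are stored as one JSON object per line, and all timestamps use the same UTC format. The function name `latest_chats` is hypothetical.

```bash
# Hypothetical helper: reads one chat object per line on stdin and keeps,
# for each id, the record with the greatest updated_at.
# Assumption: timestamps share one UTC format, so string order is time order.
latest_chats() {
  jq -s -c 'group_by(.id) | map(max_by(.updated_at)) | .[]'
}
```

For example, `latest_chats < chats.ndjson` (a hypothetical file name) prints one line per chat. A rename may not appear in this output, since it is not guaranteed to change `updated_at`.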

**Deprecation notice:** Combining `user_ids[]` with any `updated_at.*`
filter is deprecated and will be rejected with HTTP 400 after
2026-09-22. For incremental polling by update time, omit `user_ids[]`
and set `order_by=updated_at` with `after_id` cursor pagination. This
returns the same chats across the whole organization in a single
request stream. For per-user listing, use `created_at.*` filters (or
no time filter) with the default `order_by`. Combining `user_ids[]`
with `order_by=updated_at` is already rejected.
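
The recommended org-wide polling pattern could look like the sketch below. It assumes `jq` is installed and that a `last_id` saved from one run can be sent as `after_id` on a later run. The function name `poll_updated_chats` and the cursor file are hypothetical.

```bash
# Hypothetical helper: prints each chat as one JSON line and saves the cursor.
# Assumption: a saved last_id stays usable as after_id on a later run.
poll_updated_chats() {
  local cursor_file="$1" cursor page last_id
  cursor=$(cat "$cursor_file" 2>/dev/null || true)
  while :; do
    # No user_ids[]: order_by=updated_at is only supported org-wide.
    # after_id is sent only when a cursor is available.
    page=$(curl -fsS -G https://api.anthropic.com/v1/compliance/apps/chats \
      -H 'anthropic-version: 2026-10-21' \
      -H "Authorization: Bearer $ANTHROPIC_COMPLIANCE_API_KEY" \
      -d order_by=updated_at \
      -d limit=1000 \
      ${cursor:+--data-urlencode "after_id=$cursor"}) || return 1

    printf '%s\n' "$page" | jq -c '.data[]'

    # Keep the previous cursor when last_id is null.
    last_id=$(printf '%s\n' "$page" | jq -r '.last_id // empty')
    if [ -n "$last_id" ]; then
      cursor="$last_id"
      printf '%s\n' "$cursor" > "$cursor_file"
    fi

    # Stop on has_more, not on an empty page.
    [ "$(printf '%s\n' "$page" | jq -r '.has_more')" = true ] || break
  done
}
```

The loop ends only when `has_more` is false, because a page can be empty while more records remain. The cursor is stored and sent back unchanged, never parsed.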

### Query parameters

- `after_id: optional string`

  Pagination cursor for retrieving the next page of results. To paginate, pass the `last_id` value from the most recent response. Clients should treat this value as an opaque string and not attempt to parse or interpret its contents, as the format may change without notice.

- `before_id: optional string`

  Pagination cursor for retrieving the previous page of results. To paginate, pass the `first_id` value from the most recent response. Only supported for per-user queries (`user_ids[]` set); org-wide queries do not accept it. Clients should treat this value as an opaque string and not attempt to parse or interpret its contents, as the format may change without notice.

- `created_at: optional object`

  - `gt: optional string`

    Filter chats created after this time (RFC 3339 format)

    format: date-time

  - `gte: optional string`

    Filter chats created at or after this time (RFC 3339 format)

    format: date-time

  - `lt: optional string`

    Filter chats created before this time (RFC 3339 format)

    format: date-time

  - `lte: optional string`

    Filter chats created at or before this time (RFC 3339 format)

    format: date-time

- `limit: optional number`

  Maximum number of results per page (default: 100, max: 1000)

  default: 100, minimum: 1, maximum: 1000

- `order_by: optional "created_at" or "updated_at"`

  Sort key for results. `created_at` (default) sorts by chat creation time. `updated_at` sorts by last update time and is only supported for org-wide queries (omit `user_ids[]`). For org-wide queries, any time filter must match the sort key: `created_at.*` filters require `order_by=created_at`, and `updated_at.*` filters require `order_by=updated_at`.

  default: created_at

  - `"created_at"`

  - `"updated_at"`

- `"organization_ids[]": optional array of string`

  Filter by organization IDs (accepts `org_...` or organization UUID). Enumerate IDs via `GET /v1/compliance/organizations`.

- `"project_ids[]": optional array of string`

  Filter by project IDs. Enumerate IDs via `GET /v1/compliance/apps/projects`. A project whose `is_coordinated` is true holds no chats, so passing its ID adds no results. Requires `user_ids[]`; not supported for org-wide queries.

- `updated_at: optional object`

  - `gt: optional string`

    Filter chats updated after this time (RFC 3339 format). Combining `updated_at` filters with `user_ids[]` is deprecated and will be rejected after 2026-09-22; for `updated_at`-windowed polling, omit `user_ids[]` and use `order_by=updated_at` with `after_id` pagination.

    format: date-time

  - `gte: optional string`

    Filter chats updated at or after this time (RFC 3339 format). Combining `updated_at` filters with `user_ids[]` is deprecated and will be rejected after 2026-09-22; for `updated_at`-windowed polling, omit `user_ids[]` and use `order_by=updated_at` with `after_id` pagination.

    format: date-time

  - `lt: optional string`

    Filter chats updated before this time (RFC 3339 format). Combining `updated_at` filters with `user_ids[]` is deprecated and will be rejected after 2026-09-22; for `updated_at`-windowed polling, omit `user_ids[]` and use `order_by=updated_at` with `after_id` pagination.

    format: date-time

  - `lte: optional string`

    Filter chats updated at or before this time (RFC 3339 format). Combining `updated_at` filters with `user_ids[]` is deprecated and will be rejected after 2026-09-22; for `updated_at`-windowed polling, omit `user_ids[]` and use `order_by=updated_at` with `after_id` pagination.

    format: date-time

- `"user_ids[]": optional array of string`

  Filter to chats created by specific users (max 10 per request). Omit for an org-wide query. Enumerate IDs via `GET /v1/compliance/organizations/{org_uuid}/users`. Passing `user_ids[]` together with any `updated_at.*` filter is deprecated and will be rejected after 2026-09-22. For `updated_at`-windowed polling, omit `user_ids[]` and use `order_by=updated_at` with `after_id` pagination.

  maxItems: 10
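
A per-user query that avoids the deprecated combination pairs `user_ids[]` with `created_at.*` filters and the default sort. This sketch assumes nested filters are sent in dotted form (`created_at.gte`, `created_at.lt`) and that array parameters are sent by repeating the key. The function name `list_user_chats` is hypothetical, and only the first page is requested.

```bash
# Hypothetical helper: list_user_chats START END USER_ID...
# Assumptions: dotted filter names and one repeated user_ids[] key per user.
list_user_chats() {
  local start="$1" end="$2" count user
  shift 2
  count=$#
  if [ "$count" -lt 1 ] || [ "$count" -gt 10 ]; then
    echo "expected 1 to 10 user IDs" >&2
    return 2
  fi

  # Append one curl option pair per user, then drop the bare user IDs.
  for user in "$@"; do
    set -- "$@" --data-urlencode "user_ids[]=$user"
  done
  shift "$count"

  # Half-open window: created at or after START and before END.
  curl -fsS -G https://api.anthropic.com/v1/compliance/apps/chats \
    -H 'anthropic-version: 2026-10-21' \
    -H "Authorization: Bearer $ANTHROPIC_COMPLIANCE_API_KEY" \
    --data-urlencode "created_at.gte=$start" \
    --data-urlencode "created_at.lt=$end" \
    "$@"
}
```

For example, `list_user_chats 2025-06-01T00:00:00Z 2025-07-01T00:00:00Z user_xyz456` requests one user's chats for June 2025. Using `gte` with `lt` lets adjacent windows meet without overlapping.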

### Headers

- `"anthropic-version": string`

  The version of the Claude API to use. Send an available version on every request. A request that sends any other value, including an empty one, returns a 400 error. This endpoint treats a request that omits this header as version `2023-06-01`; some other Compliance API endpoints return a 400 error instead.

  See [API versions](https://platform.claude.com/docs/en/api/versioning?sdk=http) for the available versions.

- `"x-api-key": optional string`

### Returns

- `data: array of object`

  List of chat metadata sorted chronologically by the request's `order_by` key (default `created_at`), with ties broken by `id`. A page can hold fewer than `limit` chats, even none, while `has_more` is true.

  - `id: string`

    Chat ID

  - `created_at: string`

    Creation timestamp

    format: date-time

  - `deleted_at: string or null`

    Deletion timestamp, or null if the chat has not been deleted

    format: date-time

  - `href: string`

    URL to view this chat in claude.ai

  - `model: string or null`

    Model selected for this chat (e.g., `claude-opus-5`). May be null for legacy chats that never had a model recorded.

  - `name: string`

    Chat name. Empty when `deleted_at` is set.

  - `organization_uuid: string`

    UUID of the organization this chat belongs to

  - `project_id: string or null`

    ID of the project this chat belongs to

  - `tags: map[string]`

    The tags set on the chat itself, as a map from each tag key's text to its value's text. A project's tags aren't included. Empty when the chat has no tags, when `deleted_at` is set, while the chat is in a project, or when its tags aren't served, so an empty map doesn't always mean that the chat has no tags.

  - `updated_at: string`

    Last update timestamp. Updated when the chat receives a new message, is moved into or out of a project, or is deleted in claude.ai. Other edits, such as renaming the chat, are not guaranteed to change it.

    format: date-time

  - `user: object or null`

    The user who created the chat. Null when the API key is restricted to one organization and the creator is no longer a member of it.

    - `id: string`

      User identifier

    - `email_address: string`

      User's email address

  - `organization_id: string`

    **Deprecated**

    ID of the organization this chat belongs to

- `first_id: string or null`

  Opaque pagination cursor for the start of the current result set. Pass as `before_id` on the next request to page backwards. Backward pagination is only supported for per-user queries (`user_ids[]` set); org-wide queries do not accept `before_id`. Clients should treat this value as an opaque string and not attempt to parse or interpret its contents, as the format may change without notice. Set whenever `has_more` is true, even on an empty page.

- `has_more: boolean`

  Whether more records may exist beyond the current result set

- `last_id: string or null`

  Opaque pagination cursor for the end of the current result set. Pass as `after_id` on the next request to page forwards. Clients should treat this value as an opaque string and not attempt to parse or interpret its contents, as the format may change without notice. Set whenever `has_more` is true, even on an empty page.
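
Several of these fields can be null or empty, so a report should not assume they are set. The sketch below assumes `jq` is installed; the function name `summarize_chats`, the column choice, and the `-` placeholder are illustrative assumptions.

```bash
# Hypothetical helper: reads one list response on stdin and prints
# tab-separated id, state, creator email, model, and name.
# Assumption: "-" stands in for a null or empty value.
summarize_chats() {
  jq -r '.data[] | [
    .id,
    (if .deleted_at then "deleted" else "active" end),
    (.user.email_address // "-"),
    (.model // "-"),
    (if .name == "" then "-" else .name end)
  ] | @tsv'
}
```

In `jq`, reading a field of a null value yields null, so a null `user` falls through to the placeholder instead of raising an error.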

### Example

```bash
curl https://api.anthropic.com/v1/compliance/apps/chats \
    -H 'anthropic-version: 2026-10-21' \
    -H "Authorization: Bearer $ANTHROPIC_COMPLIANCE_API_KEY"
```

#### Response (200)

```json
{
  "data": [
    {
      "id": "claude_chat_abc123",
      "name": "Product Requirements Discussion",
      "created_at": "2025-06-07T08:09:10Z",
      "updated_at": "2025-06-07T09:10:11Z",
      "organization_id": "org_abc123",
      "organization_uuid": "abcdef01-2345-6789-abcd-ef0123456789",
      "project_id": "claude_proj_xyz789",
      "model": "claude-opus-5",
      "user": {
        "id": "user_xyz456",
        "email_address": "user@example.com"
      },
      "tags": {},
      "href": "https://claude.ai/chat/abcdef01-2345-6789-abcd-ef0123456789"
    }
  ],
  "has_more": false,
  "first_id": "eyJrIjogImNyZWF0ZWRfYXQiLCAidCI6ICIyMDI1LTA2LTA3VDA4OjA5OjEwKzAwOjAwIiwgImlkIjogImFiY2RlZjAxLTIzNDUtNjc4OS1hYmNkLWVmMDEyMzQ1Njc4OSJ9",
  "last_id": "eyJrIjogImNyZWF0ZWRfYXQiLCAidCI6ICIyMDI1LTA2LTA3VDA4OjA5OjEwKzAwOjAwIiwgImlkIjogImFiY2RlZjAxLTIzNDUtNjc4OS1hYmNkLWVmMDEyMzQ1Njc4OSJ9"
}
```

## Delete chat

**DELETE** `/v1/compliance/apps/chats/{claude_chat_id}`

Permanently deletes a chat and all associated messages and
files. This is a destructive operation that cannot be undone.

A chat's remote sessions are deleted first. If that deletion cannot be
confirmed, the request returns a 503 with error code
`chat_delete_remote_sessions_unconfirmed` and leaves the chat unchanged.
You can retry the request.
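
Since this 503 leaves the chat unchanged, a client can retry it with a delay. The sketch below assumes the error code appears somewhere in the response body (the exact error shape is not shown here, so it matches a substring). The function name `delete_chat`, the attempt limit, and the exponential backoff are illustrative choices, not API requirements.

```bash
# Hypothetical helper: delete_chat CHAT_ID [MAX_ATTEMPTS]
# Assumption: the error code appears as text in the 503 response body.
delete_chat() {
  local chat_id="$1" max_attempts="${2:-5}" attempt=1 delay=1
  local response http_code body
  while :; do
    # -w appends the HTTP status code on its own final line.
    response=$(curl -sS -X DELETE -w '\n%{http_code}' \
      "https://api.anthropic.com/v1/compliance/apps/chats/$chat_id" \
      -H 'anthropic-version: 2026-10-21' \
      -H "Authorization: Bearer $ANTHROPIC_COMPLIANCE_API_KEY") || return 1
    http_code=$(printf '%s\n' "$response" | tail -n 1)
    body=$(printf '%s\n' "$response" | sed '$d')

    if [ "$http_code" = 200 ]; then
      printf '%s\n' "$body"
      return 0
    fi

    # Retry only the documented 503; report every other failure.
    case "$http_code:$body" in
      503:*chat_delete_remote_sessions_unconfirmed*) ;;
      *) printf 'delete failed (%s): %s\n' "$http_code" "$body" >&2; return 1 ;;
    esac

    if [ "$attempt" -ge "$max_attempts" ]; then
      echo "giving up after $attempt attempts" >&2
      return 1
    fi
    sleep "$delay"
    delay=$((delay * 2))
    attempt=$((attempt + 1))
  done
}
```

Limiting retries to this one error keeps an irreversible request from being repeated on failures whose outcome is unknown.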

### Path parameters

- `claude_chat_id: string`

  The chat ID (tagged ID, e.g., `claude_chat_abc123`)

### Headers

- `"anthropic-version": string`

  The version of the Claude API to use. Send an available version on every request. A request that sends any other value, including an empty one, returns a 400 error. This endpoint treats a request that omits this header as version `2023-06-01`; some other Compliance API endpoints return a 400 error instead.

  See [API versions](https://platform.claude.com/docs/en/api/versioning?sdk=http) for the available versions.

- `"x-api-key": optional string`

### Returns

- `type: optional "claude_chat_deleted"`

  Constant string confirming deletion

  default: claude_chat_deleted

- `claude_chat_id: string`

  The ID of the Claude chat that was deleted

- `id: string`

  **Deprecated**: Use `claude_chat_id` instead; `id` always has the same value.

### Example

```bash
curl "https://api.anthropic.com/v1/compliance/apps/chats/$CLAUDE_CHAT_ID" \
    -X DELETE \
    -H 'anthropic-version: 2026-10-21' \
    -H "Authorization: Bearer $ANTHROPIC_COMPLIANCE_API_KEY"
```

#### Response (200)

```json
{
  "claude_chat_id": "claude_chat_abc123",
  "id": "claude_chat_abc123",
  "type": "claude_chat_deleted"
}
```

## Domain types

### Chat List Response

- `ChatListResponse object`

  Chat metadata for listing chats (without messages).

  - `id: string`

    Chat ID

  - `created_at: string`

    Creation timestamp

    format: date-time

  - `deleted_at: string or null`

    Deletion timestamp, or null if the chat has not been deleted

    format: date-time

  - `href: string`

    URL to view this chat in claude.ai

  - `model: string or null`

    Model selected for this chat (e.g., `claude-opus-5`). May be null for legacy chats that never had a model recorded.

  - `name: string`

    Chat name. Empty when `deleted_at` is set.

  - `organization_uuid: string`

    UUID of the organization this chat belongs to

  - `project_id: string or null`

    ID of the project this chat belongs to

  - `tags: map[string]`

    The tags set on the chat itself, as a map from each tag key's text to its value's text. A project's tags aren't included. Empty when the chat has no tags, when `deleted_at` is set, while the chat is in a project, or when its tags aren't served, so an empty map doesn't always mean that the chat has no tags.

  - `updated_at: string`

    Last update timestamp. Updated when the chat receives a new message, is moved into or out of a project, or is deleted in claude.ai. Other edits, such as renaming the chat, are not guaranteed to change it.

    format: date-time

  - `user: object or null`

    The user who created the chat. Null when the API key is restricted to one organization and the creator is no longer a member of it.

    - `id: string`

      User identifier

    - `email_address: string`

      User's email address

  - `organization_id: string`

    **Deprecated**

    ID of the organization this chat belongs to

### Chat Delete Response

- `ChatDeleteResponse object`

  Response for deleting a Claude chat.

  - `type: optional "claude_chat_deleted"`

    Constant string confirming deletion

    default: claude_chat_deleted

  - `claude_chat_id: string`

    The ID of the Claude chat that was deleted

  - `id: string`

    **Deprecated**: Use `claude_chat_id` instead; `id` always has the same value.

## Chats › Messages

### Get chat messages

**GET** `/v1/compliance/apps/chats/{claude_chat_id}/messages`

Retrieves message history and file metadata for a specific chat.
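
Each message holds a list of typed content blocks (`text`, `tool_use`, `tool_result`), so producing a readable history means branching on `type`. This is a minimal sketch, assuming `jq` is installed; the function name `render_transcript` and the bracketed markers are hypothetical.

```bash
# Hypothetical helper: reads one messages response on stdin and prints
# one entry per content block. The bracketed markers are an assumed format.
render_transcript() {
  jq -r '.chat_messages[] | .role as $role | .content[] |
    (if .type == "text" then "\($role): \(.text)"
     elif .type == "tool_use" then "tool call \(.name): \(.input)"
     elif .type == "tool_result" then
       "tool result \(.name): \([.content[].text] | join(" "))"
     else "\($role): [unrecognized block \(.type)]" end)
    + (if .truncated then " [truncated]" else "" end)
    + (if .thinking_redacted then " [reasoning removed]" else "" end)
    + (if .added_as_context then " [added as context]" else "" end)'
}
```

Printing the flags next to the text lets a reviewer see which entries were shortened, redacted, or added as context.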

#### Path parameters

- `claude_chat_id: string`

  The chat ID (tagged ID, e.g., `claude_chat_abc123`)

#### Query parameters

- `after_id: optional string`

  Pagination cursor for retrieving the next page of results. To paginate, pass the `last_id` value from the most recent response. Clients should treat this value as an opaque string and not attempt to parse or interpret its contents, as the format may change without notice.

- `before_id: optional string`

  Pagination cursor for retrieving the previous page of results. To paginate, pass the `first_id` value from the most recent response. Clients should treat this value as an opaque string and not attempt to parse or interpret its contents, as the format may change without notice.

- `created_at: optional object`

  - `gt: optional string`

    Filter messages created after this time (RFC 3339 format)

    format: date-time

  - `gte: optional string`

    Filter messages created at or after this time (RFC 3339 format)

    format: date-time

  - `lt: optional string`

    Filter messages created before this time (RFC 3339 format)

    format: date-time

  - `lte: optional string`

    Filter messages created at or before this time (RFC 3339 format)

    format: date-time

- `limit: optional number`

  Maximum number of results per page (max: 1000). When omitted, the full result set is returned in one response.

  minimum: 1, maximum: 1000

- `order: optional "asc" or "desc"`

  Sort direction for messages within the response. `asc` (the default) returns oldest-first; `desc` returns newest-first.

  default: asc

  - `"asc"`

  - `"desc"`

- `tool_result_max_chars: optional number`

  Maximum characters returned per tool-result text item. Items longer than this are shortened and the block's `truncated` field is set. Pass -1 to disable the limit.

  default: 10000, minimum: -1

- `tool_use_input_max_chars: optional number`

  Maximum characters of JSON-encoded tool input returned per `tool_use` block. Inputs longer than this are shortened and the block's `truncated` field is set. Pass -1 to disable the limit.

  default: 10000, minimum: -1

- `updated_at: optional object`

  - `gt: optional string`

    Filter messages updated after this time (RFC 3339 format)

    format: date-time

  - `gte: optional string`

    Filter messages updated at or after this time (RFC 3339 format)

    format: date-time

  - `lt: optional string`

    Filter messages updated before this time (RFC 3339 format)

    format: date-time

  - `lte: optional string`

    Filter messages updated at or before this time (RFC 3339 format)

    format: date-time
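
To export a long chat without the default 10000-character limits, a client can disable both limits and page with `after_id`. The sketch below assumes `jq` is installed; the function name `fetch_all_messages` and the page size are illustrative choices.

```bash
# Hypothetical helper: prints every message of a chat as one JSON line.
# Assumption: a page size of 1000 (the documented maximum) suits the client.
fetch_all_messages() {
  local chat_id="$1" cursor="" page
  while :; do
    # -1 disables the tool input and tool result character limits.
    page=$(curl -fsS -G \
      "https://api.anthropic.com/v1/compliance/apps/chats/$chat_id/messages" \
      -H 'anthropic-version: 2026-10-21' \
      -H "Authorization: Bearer $ANTHROPIC_COMPLIANCE_API_KEY" \
      -d limit=1000 \
      -d tool_result_max_chars=-1 \
      -d tool_use_input_max_chars=-1 \
      ${cursor:+--data-urlencode "after_id=$cursor"}) || return 1

    printf '%s\n' "$page" | jq -c '.chat_messages[]'

    # Continue from last_id while more messages remain.
    [ "$(printf '%s\n' "$page" | jq -r '.has_more')" = true ] || break
    cursor=$(printf '%s\n' "$page" | jq -r '.last_id')
  done
}
```

A server-side maximum can still apply, so check each block's `truncated` field even when passing -1.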

#### Headers

- `"anthropic-version": string`

  The version of the Claude API to use. Send an available version on every request. A request that sends any other value, including an empty one, returns a 400 error. This endpoint treats a request that omits this header as version `2023-06-01`; some other Compliance API endpoints return a 400 error instead.

  See [API versions](https://platform.claude.com/docs/en/api/versioning?sdk=http) for the available versions.

- `"x-api-key": optional string`

#### Returns

- `id: string`

  Chat ID

- `chat_messages: array of object`

  Array of chat messages sorted by `created_at`, in the direction set by `order`

  - `id: string`

    Unique identifier for the message, e.g., `claude_chat_msg_abcd1234`

  - `artifacts: array of object or null`

    Versioned documents generated or updated by the assistant in this message. Download via `GET /v1/compliance/apps/artifacts/{artifact_version_id}/content`.

    - `id: string`

      Artifact ID, e.g., `claude_artifact_abc123`

    - `artifact_type: string or null`

      MIME-like artifact type, e.g., `application/vnd.ant.code`

    - `title: string or null`

      Artifact title

    - `version_id: string`

      Artifact version ID, e.g., `claude_artifact_version_abc123`

  - `content: array of Text or ToolUse or ToolResult`

    Content blocks within the message

    - `Text object`

      Text content block.

      - `type: "text"`

        default: text

      - `added_as_context: boolean`

        True when this text block was added to a human message as context for the assistant, meaning the user did not type it in the message box. The app's own notes for the assistant are not exported, so such a block has an empty `text`. Other added text is exported and can include content that the user or their app chose. False does not mean that the user typed the text. Always false on the last text block of a message, on assistant messages, and on messages sent before 2026-10-09, whose notes are exported in full.

        default: false

      - `text: string`

        Text content from the human or the assistant

      - `thinking_redacted: boolean`

        True when content enclosed in the assistant's internal-reasoning tags (or the tag markup itself) was removed from `text` during export. When false, no such content was removed. Always false on human messages.

        default: false

      - `truncated: boolean`

        True when `text` was shortened by the server's fixed per-string bound (1 MiB). Always false on chat text blocks.

        default: false

    - `ToolUse object`

      Tool invocation requested by the assistant.

      - `type: "tool_use"`

        default: tool_use

      - `id: string or null`

        Tool-use ID, e.g., `toolu_01AbC...`

      - `input: string`

        Arguments passed to the tool, as a JSON-encoded string. May be shortened; see the `truncated` field.

      - `integration_name: string or null`

        Name of the integration that provides this tool, when applicable

      - `mcp_server_url: string or null`

        Base URL (scheme, host, and path only) of the MCP server that provides this tool, when applicable

      - `name: string`

        Name of the tool invoked

      - `truncated: boolean`

        True when `input` was shortened. Pass `tool_use_input_max_chars=-1` to request full content, subject to any server-side maximum the endpoint enforces.

        default: false

    - `ToolResult object`

      Result returned by a tool invocation.

      - `type: "tool_result"`

        default: tool_result

      - `content: array of object`

        Text content returned by the tool. Generated files are surfaced via the message's `generated_files` list; other non-text item types (including images and links) are omitted.

        - `type: "text"`

          default: text

        - `text: string`

          Text returned by the tool

      - `integration_name: string or null`

        Name of the integration that provides this tool, when applicable

      - `is_error: boolean`

        True when the tool reported an error

      - `mcp_server_url: string or null`

        Base URL (scheme, host, and path only) of the MCP server that provides this tool, when applicable

      - `name: string`

        Name of the tool that produced this result

      - `tool_use_id: string or null`

        ID of the `tool_use` block this result responds to

      - `truncated: boolean`

        True when one or more text items in `content` were shortened. Pass `tool_result_max_chars=-1` to request full content, subject to any server-side maximum the endpoint enforces.

        default: false

  - `created_at: string`

    Message creation timestamp. For a user message, the time the user sent it; for an assistant message, the time the assistant completed the last content block.

    format: date-time

  - `files: array of object or null`

    Binary file attachments uploaded by the user. Download via `GET /v1/compliance/apps/chats/files/{claude_file_id}/content`.

    - `id: string`

      File ID

    - `created_at: string`

      File creation timestamp

      format: date-time

    - `filename: string`

      Display name of the file

    - `md5: string or null`

      Lowercase hex MD5 of the file's preferred downloadable variant, as recorded at upload time. Null when no stored hash is available.

    - `mime_type: string or null`

      MIME type of the file's preferred downloadable variant (e.g., `application/pdf`)

    - `purview_sensitivity_labels: Found or NotApplicable or Unreadable or NotChecked or null`

      The Microsoft Purview sensitivity labels that the file had when it was uploaded. Null when no answer is available, for example because Anthropic had not enabled this field for the organization when the file was uploaded. Always null for a project file. Only `found` with an empty `labels` means that the file had no label. `found` alone does not mean that the file had one, so a rule that looks for labeled files must test the entries of `labels` and not only `type`. Treat an unrecognized `type` as an unknown result. The values come from unsigned text inside the file, so they are a signal to alert on, not proof of how the file is classified.

      - `Found object`

        The file's labels were read. If `labels` is empty, every place where a file of this type can store a label was read, and the file has no label other than ones marked disabled or removed.

        - `type: optional "found"`

          default: found

        - `labels: optional array of object`

          The labels that the file applies, in no particular order: at most 16, and no two with the same `label_id` and `entra_tenant_id`. If there is at least one, others may exist, because part of the file could not be read, the file names more than 16, or an ID in it is not a GUID.

          - `label_id: string`

            ID of the label in Microsoft Purview, a lowercase GUID.

          - `entra_tenant_id: optional string or null`

            Directory (tenant) ID of the Microsoft Entra tenant that the label belongs to, a lowercase GUID. Null or absent when the file does not name exactly one tenant for the label, or names something that is not a GUID.

          - `has_protection: optional boolean or null`

            Whether the file says that the label encrypts it. Null or absent when the file does not say.

          - `label_name: optional string or null`

            The name that the file gives the label, at most 256 characters. Returned only in file metadata and on the files of chat messages, not in the Activity Feed. It can differ from the label's display name in Microsoft Purview, so use `label_id` to look that up. Null or absent when no name was recorded, for example because the file stores no usable name or was uploaded before Anthropic began recording names.

          - `set_at: optional string or null`

            When the file says the label was applied, in UTC and whole seconds. Null or absent when it gives no time that can be read.

            format: date-time

      - `NotApplicable object`

        Labels are not read from files of this type, whether or not such a file could hold one.

        - `type: optional "not_applicable"`

          default: not_applicable

      - `Unreadable object`

        No label could be read because of the file itself, for example because it is damaged or in an older Office format such as `.doc`.

        - `type: optional "unreadable"`

          default: unreadable

      - `NotChecked object`

        The read was not made or not completed for a reason that has nothing to do with the file's content, such as a timeout.

        - `type: optional "not_checked"`

          default: not_checked

    - `size_bytes: number or null`

      Size in bytes of the file's preferred downloadable variant, if known. Null for older files uploaded before size was recorded.

  - `generated_files: array of object or null`

    Downloadable files the assistant created via tool use (e.g. PDF, spreadsheet, slide deck). Distinct from `files`, which are uploads attached to the message. Download via `GET /v1/compliance/apps/chats/generated-files/{claude_gen_file_id}/content`.

    - `id: string`

      Generated-file ID, e.g., `claude_gen_file_abc123`. Treat the whole ID as an opaque string; the encoding may change without notice.

    - `filename: string`

      Display name of the generated file

    - `md5: string or null`

      Lowercase hex MD5 of the generated file, when available. Null when no stored hash is available.

    - `mime_type: string or null`

      MIME type of the file, when known

    - `size_bytes: number or null`

      Size in bytes of the generated file, when available. Null when the file has expired or size is not recorded.

  - `role: "assistant" or "user"`

    Message sender (user or assistant)

    - `"assistant"`

    - `"user"`

- `created_at: string`

  Creation timestamp

  format: date-time

- `deleted_at: string or null`

  Deletion timestamp, or null if the chat has not been deleted

  format: date-time

- `first_id: string or null`

  Opaque pagination cursor for the first message in the current result set. Pass as `before_id` on the next request to page backwards. Clients should treat this value as an opaque string and not attempt to parse or interpret its contents, as the format may change without notice.

- `has_more: boolean`

  Whether more chat messages exist beyond the current result set. Use `last_id` as `after_id` in a follow-up request to page forward.

  default: false

- `href: string`

  URL to view this chat in claude.ai

- `last_id: string or null`

  Opaque pagination cursor for the last message in the current result set. Pass as `after_id` on the next request to page forwards. Clients should treat this value as an opaque string and not attempt to parse or interpret its contents, as the format may change without notice.

- `model: string or null`

  Model selected for this chat (e.g., `claude-opus-5`). May be null for legacy chats that never had a model recorded.

- `name: string`

  Chat name. Empty when `deleted_at` is set.

- `organization_uuid: string`

  UUID of the organization this chat belongs to

- `project_id: string or null`

  ID of the project this chat belongs to

- `tags: map[string]`

  The tags set on the chat itself, as a map from each tag key's text to its value's text. A project's tags aren't included. Empty when the chat has no tags, when `deleted_at` is set, while the chat is in a project, or when its tags aren't served, so an empty map doesn't always mean that the chat has no tags.

- `updated_at: string`

  Last update timestamp. Updated when the chat receives a new message, is moved into or out of a project, or is deleted in claude.ai. Other edits, such as renaming the chat, are not guaranteed to change it.

  format: date-time

- `user: object or null`

  The user who created the chat. Null when the API key is restricted to one organization and the creator is no longer a member of it.

  - `id: string`

    User identifier

  - `email_address: string`

    User's email address

- `organization_id: string`

  **Deprecated**

  ID of the organization this chat belongs to
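
The rules for `purview_sensitivity_labels` reduce to three outcomes per file. The sketch below assumes `jq` is installed and treats `found` without a `labels` field as unknown, which is a conservative assumption. The function name `classify_file_labels` and the verdict names are hypothetical.

```bash
# Hypothetical helper: reads one messages response on stdin and prints
# tab-separated file id, verdict, and comma-separated label IDs.
# Assumption: "found" with no labels field is reported as unknown.
classify_file_labels() {
  jq -r '.chat_messages[] | (.files // [])[] |
    .purview_sensitivity_labels as $p |
    (if $p.type == "found" and (($p.labels // []) | length) > 0 then "labeled"
     elif $p.type == "found" and $p.labels == [] then "unlabeled"
     else "unknown" end) as $verdict |
    [.id, $verdict, ([($p.labels // [])[] | .label_id] | join(","))] | @tsv'
}
```

Null, `not_applicable`, `unreadable`, `not_checked`, and any unrecognized `type` all fall into `unknown`, so they are never mistaken for an unlabeled file.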

#### Example

```bash
curl "https://api.anthropic.com/v1/compliance/apps/chats/$CLAUDE_CHAT_ID/messages" \
    -H 'anthropic-version: 2026-10-21' \
    -H "Authorization: Bearer $ANTHROPIC_COMPLIANCE_API_KEY"
```

##### Response (200)

```json
{
  "id": "claude_chat_abc123",
  "name": "Product Requirements Discussion",
  "created_at": "2025-06-07T08:09:10Z",
  "updated_at": "2025-06-07T08:10:05Z",
  "organization_id": "org_abc123",
  "organization_uuid": "abcdef01-2345-6789-abcd-ef0123456789",
  "project_id": "claude_proj_xyz789",
  "model": "claude-opus-5",
  "user": {
    "id": "user_xyz456",
    "email_address": "user@example.com"
  },
  "tags": {},
  "href": "https://claude.ai/chat/abcdef01-2345-6789-abcd-ef0123456789",
  "chat_messages": [
    {
      "id": "claude_chat_msg_abc123",
      "role": "user",
      "created_at": "2025-06-07T08:09:10Z",
      "content": [
        {
          "type": "text",
          "text": "Can you help me draft requirements for our new dashboard feature?",
          "truncated": false,
          "thinking_redacted": false,
          "added_as_context": false
        }
      ],
      "files": [
        {
          "id": "claude_file_xyz789",
          "filename": "dashboard_mockup_v1.pdf",
          "mime_type": "application/pdf",
          "size_bytes": 12345,
          "md5": "5d41402abc4b2a76b9719d911017c592",
          "created_at": "2025-06-07T08:09:10Z"
        }
      ]
    },
    {
      "id": "claude_chat_msg_def456",
      "role": "assistant",
      "created_at": "2025-06-07T08:09:11Z",
      "content": [
        {
          "type": "text",
          "text": "I'd be happy to help you draft requirements for your dashboard feature...",
          "truncated": false,
          "thinking_redacted": false,
          "added_as_context": false
        }
      ],
      "artifacts": [
        {
          "id": "claude_artifact_abc123",
          "version_id": "claude_artifact_version_xyz789",
          "title": "Dashboard Requirements Draft",
          "artifact_type": "text/markdown"
        }
      ]
    },
    {
      "id": "claude_chat_msg_ghi789",
      "role": "user",
      "created_at": "2025-06-07T08:10:00Z",
      "content": [
        {
          "type": "text",
          "text": "Are there any open support tickets about the dashboard?",
          "truncated": false,
          "thinking_redacted": false,
          "added_as_context": false
        }
      ]
    },
    {
      "id": "claude_chat_msg_jkl012",
      "role": "assistant",
      "created_at": "2025-06-07T08:10:05Z",
      "content": [
        {
          "type": "tool_use",
          "id": "toolu_01Abc",
          "name": "search_tickets",
          "input": "{\"query\":\"dashboard\",\"status\":\"open\"}",
          "truncated": false,
          "integration_name": "Example Integration",
          "mcp_server_url": "https://mcp.example.com"
        },
        {
          "type": "tool_result",
          "tool_use_id": "toolu_01Abc",
          "name": "search_tickets",
          "is_error": false,
          "integration_name": "Example Integration",
          "mcp_server_url": "https://mcp.example.com",
          "content": [
            {
              "type": "text",
              "text": "2 open tickets: #1042 Dashboard loads slowly; #1057 Export button missing"
            }
          ],
          "truncated": false
        },
        {
          "type": "text",
          "text": "There are two open tickets: one about slow loading and one about a missing export button.",
          "truncated": false,
          "thinking_redacted": false,
          "added_as_context": false
        }
      ]
    }
  ],
  "has_more": false,
  "first_id": "eyJtc2dfdXVpZCI6ICIwZjcwYjA2Ni0uLi4ifQ==",
  "last_id": "eyJtc2dfdXVpZCI6ICI3YzFlOWQ0Yi0uLi4ifQ=="
}
```
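
In this response, the `input` of a `tool_use` block is a JSON-encoded string rather than a nested object, so it needs a second parse. A minimal sketch, assuming `jq` is installed, that messages sit under `chat_messages`, and that a truncated `input` may not be valid JSON. The function name `tool_calls` is hypothetical.

```bash
# Hypothetical helper: reads one messages response on stdin and prints
# one compact JSON object per tool call, with `input` decoded.
# Assumption: truncated inputs may not parse, so they are skipped.
tool_calls() {
  jq -c '.chat_messages[]
         | (.content // [])[]
         | select(.type == "tool_use" and (.truncated | not))
         | {name, input: (.input | fromjson)}'
}

# Usage: tool_calls < messages.json
```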

## Chats › Files

### Get file metadata

**GET** `/v1/compliance/apps/chats/files/{claude_file_id}`

Retrieves metadata for a file referenced in chat messages, without
downloading the file content. Use the sibling `/content` endpoint to
download the bytes.

#### Path parameters

- `claude_file_id: string`

  The file ID (a tagged ID, e.g., `claude_file_abc123`). This endpoint also accepts the ID of any `project_file` returned by a project's attachments endpoint.

#### Headers

- `"anthropic-version": string`

  The version of the Claude API to use. Send an available version on every request. A request that sends any other value, including an empty one, returns a 400 error. This endpoint treats a request that omits this header as version `2023-06-01`; some other Compliance API endpoints return a 400 error instead.

  See [API versions](https://platform.claude.com/docs/en/api/versioning?sdk=http) for the available versions.

- `"x-api-key": optional string`

#### Returns

- `id: string`

  File ID

- `claude_chat_ids: array of string`

  Chats this file is attached to. A file can be referenced by messages across multiple chats.

- `created_at: string`

  File creation timestamp

  format: date-time

- `filename: string or null`

  Display name of the file, if set

- `md5: string or null`

  Lowercase hex MD5 of the file's preferred downloadable variant, as recorded at upload time. Null when no stored hash is available. The sibling `/content` endpoint also sets a `Content-MD5` header (base64 per RFC 1864) computed over the exact served bytes; when the two disagree, the header is authoritative.

- `message_ids: array of string`

  Chat message IDs this file is attached to. A file can be referenced by multiple messages.

- `mime_type: string or null`

  MIME type of the file's preferred downloadable variant (e.g., `application/pdf`). May be null for files with no downloadable content (e.g., code-interpreter outputs).

- `purview_sensitivity_labels: Found or NotApplicable or Unreadable or NotChecked or null`

  The Microsoft Purview sensitivity labels that the file had when it was uploaded. Null when no answer is available, for example because Anthropic had not enabled this field for the organization when the file was uploaded. Always null for a project file.

  Only `found` with an empty `labels` means that the file had no label. `found` alone does not mean that the file had one, so a rule that looks for labeled files must check the entries of `labels`, not only `type`. Treat an unrecognized `type` as unknown. The values come from unsigned text inside the file, so use them as a signal to alert on, not as proof of how the file is classified.

  - `Found object`

    The file's labels were read. If `labels` is empty, every place where a file of this type can store a label was read, and the file has no label other than ones marked disabled or removed.

    - `type: optional "found"`

      default: found

    - `labels: optional array of object`

      The labels that the file applies, in no particular order: at most 16, and no two with the same `label_id` and `entra_tenant_id`. A non-empty list may be incomplete if part of the file could not be read, the file names more than 16 labels, or an ID in the file is not a GUID.

      - `label_id: string`

        ID of the label in Microsoft Purview, a lowercase GUID.

      - `entra_tenant_id: optional string or null`

        Directory (tenant) ID of the Microsoft Entra tenant that the label belongs to, a lowercase GUID. Null or absent when the file does not name exactly one tenant for the label, or names something that is not a GUID.

      - `has_protection: optional boolean or null`

        Whether the file says that the label encrypts it. Null or absent when the file does not say.

      - `label_name: optional string or null`

        The name that the file gives the label, at most 256 characters. Returned only in file metadata and on the files of chat messages, not in the Activity Feed. It can differ from the label's display name in Microsoft Purview, so use `label_id` to look up the display name. Null or absent when no name was recorded, for example because the file stores no usable name or was uploaded before Anthropic began recording names.

      - `set_at: optional string or null`

        The time at which the file says the label was applied, in UTC and whole seconds. Null or absent when the file gives no readable time.

        format: date-time

  - `NotApplicable object`

    Labels are not read from files of this type, whether or not such a file could hold one.

    - `type: optional "not_applicable"`

      default: not_applicable

  - `Unreadable object`

    No label could be read because of the file itself, for example because it is damaged or in an older Office format such as `.doc`.

    - `type: optional "unreadable"`

      default: unreadable

  - `NotChecked object`

    The read was not attempted or did not complete, for a reason unrelated to the file's content, such as a timeout.

    - `type: optional "not_checked"`

      default: not_checked

- `size_bytes: number or null`

  Size in bytes of the file's preferred downloadable variant, if known
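
The rules for `purview_sensitivity_labels` reduce to three outcomes: labeled, unlabeled, and unknown. A minimal sketch, assuming `jq` is installed and that `found` without a `labels` array is safest to treat as unknown. The function names and the three output words are hypothetical.

```bash
# Hypothetical helper: label_status TYPE LABEL_COUNT
label_status() {
  case "$1:$2" in
    found:0)      echo unlabeled ;;  # the only case that means "no label"
    found:absent) echo unknown ;;    # assumption: missing `labels` is inconclusive
    found:*)      echo labeled ;;    # at least one label entry
    *)            echo unknown ;;    # null, other types, unrecognized types
  esac
}

# Hypothetical helper: classifies a saved file-metadata response.
label_status_of() {
  label_status \
      "$(jq -r '.purview_sensitivity_labels.type // "null"' "$1")" \
      "$(jq -r '.purview_sensitivity_labels.labels
                | if . == null then "absent" else length end' "$1")"
}

# Usage: label_status_of metadata.json
```

The catch-all branch keeps a future `type` value from being mistaken for an unlabeled file.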

#### Example

```bash
curl "https://api.anthropic.com/v1/compliance/apps/chats/files/$CLAUDE_FILE_ID" \
    -H 'anthropic-version: 2026-10-21' \
    -H "Authorization: Bearer $ANTHROPIC_COMPLIANCE_API_KEY"
```

##### Response (200)

```json
{
  "id": "claude_file_xyz789",
  "filename": "quarterly_report.pdf",
  "mime_type": "application/pdf",
  "size_bytes": 1048576,
  "md5": "5d41402abc4b2a76b9719d911017c592",
  "created_at": "2024-01-15T10:30:00Z",
  "message_ids": [
    "claude_chat_msg_abc123"
  ],
  "claude_chat_ids": [
    "claude_chat_def456"
  ]
}
```
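
The `md5` field is lowercase hex while the `Content-MD5` header is base64, so one must be converted before the two can be compared. A minimal sketch, assuming GNU coreutils `base64` and `od`. The function name is hypothetical, and the base64 value is simply this response's `md5` re-encoded for illustration.

```bash
# Hypothetical helper: converts a base64 Content-MD5 value to lowercase hex.
# Assumption: `base64 -d` is the decode flag, as in GNU coreutils.
content_md5_to_hex() {
  printf '%s' "$1" | base64 -d | od -An -v -tx1 | tr -d ' \n'
  echo
}

content_md5_to_hex 'XUFAKrxLKna5cZ2REBfFkg=='
# prints 5d41402abc4b2a76b9719d911017c592
```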

### Delete file

**DELETE** `/v1/compliance/apps/chats/files/{claude_file_id}`

Permanently deletes a specific file. This is a destructive
operation that cannot be undone.

#### Path parameters

- `claude_file_id: string`

  The file ID (a tagged ID, e.g., `claude_file_abc123`)

#### Headers

- `"anthropic-version": string`

  The version of the Claude API to use. Send an available version on every request. A request that sends any other value, including an empty one, returns a 400 error. This endpoint treats a request that omits this header as version `2023-06-01`; some other Compliance API endpoints return a 400 error instead.

  See [API versions](https://platform.claude.com/docs/en/api/versioning?sdk=http) for the available versions.

- `"x-api-key": optional string`

#### Returns

- `type: optional "claude_file_deleted"`

  Constant string confirming deletion

  default: claude_file_deleted

- `claude_file_id: string`

  The ID of the file that was deleted

- `id: string`

  **Deprecated**: Use `claude_file_id` instead; `id` always has the same value.

#### Example

```bash
curl "https://api.anthropic.com/v1/compliance/apps/chats/files/$CLAUDE_FILE_ID" \
    -X DELETE \
    -H 'anthropic-version: 2026-10-21' \
    -H "Authorization: Bearer $ANTHROPIC_COMPLIANCE_API_KEY"
```

##### Response (200)

```json
{
  "claude_file_id": "claude_file_xyz789",
  "id": "claude_file_xyz789",
  "type": "claude_file_deleted"
}
```
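
Because deletion cannot be undone, a script may want to show the file's metadata and require confirmation first. A minimal sketch, assuming an operator types the confirmation on stdin. The function name and the prompt are hypothetical.

```bash
# Hypothetical helper: delete_file_confirmed CLAUDE_FILE_ID
delete_file_confirmed() {
  local id="$1" answer
  local url="https://api.anthropic.com/v1/compliance/apps/chats/files/$id"

  # Print the metadata to stderr so the operator can check the target.
  curl --fail --silent --show-error "$url" \
      -H 'anthropic-version: 2026-10-21' \
      -H "Authorization: Bearer $ANTHROPIC_COMPLIANCE_API_KEY" >&2 || return 1

  # Assumption: the operator retypes the file ID on stdin to confirm.
  printf '\nType the file ID to delete it permanently: ' >&2
  read -r answer
  if [ "$answer" != "$id" ]; then
    echo 'Aborted.' >&2
    return 1
  fi

  curl --fail --silent --show-error "$url" \
      -X DELETE \
      -H 'anthropic-version: 2026-10-21' \
      -H "Authorization: Bearer $ANTHROPIC_COMPLIANCE_API_KEY"
}

# Usage: delete_file_confirmed "$CLAUDE_FILE_ID"
```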

### Download file content

**GET** `/v1/compliance/apps/chats/files/{claude_file_id}/content`

Downloads the binary content of a file referenced in chat messages.

An image file created on or after December 15, 2026 (UTC) downloads as the original
file, in its own format, with any embedded metadata such as location or Content
Credentials. An older image file, or one whose original is unavailable, usually
downloads as a JPEG copy, which may be resized and has no such metadata.
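
Since an image may arrive as a JPEG copy, the extension in its display name may not match the downloaded bytes. A minimal sketch that picks an extension from the file's leading signature bytes, assuming JPEG, PNG, GIF, and WebP cover the formats you expect. The function name and the `bin` fallback are hypothetical.

```bash
# Hypothetical helper: prints an extension based on the first 12 bytes.
# Assumption: only these four formats matter; anything else maps to "bin".
image_ext() {
  case "$(od -An -v -N12 -tx1 "$1" | tr -d ' \n')" in
    ffd8ff*)                  echo jpg ;;   # JPEG start-of-image marker
    89504e47*)                echo png ;;   # 0x89 followed by "PNG"
    47494638*)                echo gif ;;   # "GIF8"
    52494646????????57454250) echo webp ;;  # "RIFF", 4-byte size, "WEBP"
    *)                        echo bin ;;
  esac
}

# Usage: mv download "download.$(image_ext download)"
```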

#### Path parameters

- `claude_file_id: string`

  The file ID (a tagged ID, e.g., `claude_file_abc123`). This endpoint also accepts the ID of any `project_file` returned by a project's attachments endpoint.

#### Headers

- `"anthropic-version": string`

  The version of the Claude API to use. Send an available version on every request. A request that sends any other value, including an empty one, returns a 400 error. This endpoint treats a request that omits this header as version `2023-06-01`; some other Compliance API endpoints return a 400 error instead.

  See [API versions](https://platform.claude.com/docs/en/api/versioning?sdk=http) for the available versions.

- `"x-api-key": optional string`

#### Example

```bash
# The response is binary, so write it to a file instead of the terminal.
curl "https://api.anthropic.com/v1/compliance/apps/chats/files/$CLAUDE_FILE_ID/content" \
    -H 'anthropic-version: 2026-10-21' \
    -H "Authorization: Bearer $ANTHROPIC_COMPLIANCE_API_KEY" \
    -o "$CLAUDE_FILE_ID"
```
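
This endpoint sets a `Content-MD5` header computed over the exact served bytes, so a download can be checked against it. A minimal sketch, assuming GNU coreutils (`base64`, `od`, `md5sum`) and treating a missing header as a failure. The function name is hypothetical.

```bash
# Hypothetical helper: download_verified CLAUDE_FILE_ID OUTPUT_PATH
download_verified() {
  local id="$1" out="$2" headers expected actual
  headers="$(mktemp)"

  # -D saves the response headers, -o saves the body.
  curl --fail --silent --show-error \
      "https://api.anthropic.com/v1/compliance/apps/chats/files/$id/content" \
      -H 'anthropic-version: 2026-10-21' \
      -H "Authorization: Bearer $ANTHROPIC_COMPLIANCE_API_KEY" \
      -D "$headers" -o "$out" || { rm -f "$headers"; return 1; }

  # Header names are case-insensitive; decode the base64 value to hex.
  expected="$(grep -i '^content-md5:' "$headers" | cut -d: -f2 | tr -d ' \r' |
              base64 -d | od -An -v -tx1 | tr -d ' \n')"
  rm -f "$headers"
  actual="$(md5sum < "$out" | cut -d' ' -f1)"

  # Assumption: an absent header counts as a failed check.
  [ -n "$expected" ] && [ "$expected" = "$actual" ]
}

# Usage: download_verified "$CLAUDE_FILE_ID" report.bin && echo verified
```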

## Chats › Generated Files

### Get Claude-generated file metadata

**GET** `/v1/compliance/apps/chats/generated-files/{claude_gen_file_id}`

Returns metadata for a file the assistant created via tool use.

Use the sibling `/content` endpoint to download the bytes.

#### Path parameters

- `claude_gen_file_id: string`

  The generated-file ID (e.g., `claude_gen_file_abc123`), as returned in `chat_messages[].generated_files[].id` from `GET /v1/compliance/apps/chats/{claude_chat_id}/messages`. Treat it as an opaque string; every ID listed there is accepted.
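
The IDs can be collected from a messages response and passed on unchanged. A minimal sketch for a single page of messages, assuming `jq` is installed and that `generated_files` may be absent or null on a message. Percent-encoding the opaque ID is a precaution, not a documented requirement. The function name is hypothetical.

```bash
# Hypothetical helper: reads one messages response on stdin and prints
# the metadata URL of each generated file.
# Assumption: messages without generated files omit the key or send null.
generated_file_urls() {
  jq -r '.chat_messages[]
         | (.generated_files // [])[]
         | "https://api.anthropic.com/v1/compliance/apps/chats/generated-files/"
           + (.id | @uri)'
}

# Usage: generated_file_urls < messages.json
```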

#### Headers

- `"anthropic-version": string`

  The version of the Claude API to use. Send an available version on every request. A request that sends any other value, including an empty one, returns a 400 error. This endpoint treats a request that omits this header as version `2023-06-01`; some other Compliance API endpoints return a 400 error instead.

  See [API versions](https://platform.claude.com/docs/en/api/versioning?sdk=http) for the available versions.

- `"x-api-key": optional string`

#### Returns

- `id: string`

  Opaque generated-file ID, e.g., `claude_gen_file_abc123`.

- `claude_chat_id: string or null`

  The chat this generated file belongs to. When several chats use the file, this is the ID of one of them. Null when no chat is recorded for the file.

- `created_at: string or null`

  File creation timestamp, when available

  format: date-time

- `filename: string`

  Display name of the generated file

- `md5: string or null`

  Lowercase hex MD5 of the stored file. Null when no stored hash is available. The sibling `/content` endpoint also sets a `Content-MD5` header (base64 per RFC 1864) computed over the exact served bytes.

- `mime_type: string or null`

  MIME type of the stored file, when available

- `size_bytes: number or null`

  Size in bytes of the stored file, when available

#### Example

```bash
curl "https://api.anthropic.com/v1/compliance/apps/chats/generated-files/$CLAUDE_GEN_FILE_ID" \
    -H 'anthropic-version: 2026-10-21' \
    -H "Authorization: Bearer $ANTHROPIC_COMPLIANCE_API_KEY"
```

##### Response (200)

```json
{
  "id": "id",
  "claude_chat_id": "claude_chat_id",
  "created_at": "2019-12-27T18:11:19.117Z",
  "filename": "filename",
  "md5": "md5",
  "mime_type": "mime_type",
  "size_bytes": 0
}
```
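
Both `md5` and `size_bytes` can be null, so a check of a local copy against this metadata should distinguish "no hash to compare" from "hash matched". A minimal sketch, assuming GNU `md5sum` and that null values are passed as the literal word `null` (as `jq -r` prints them). The function name and output words are hypothetical.

```bash
# Hypothetical helper: check_against_metadata FILE MD5 SIZE_BYTES
# Assumption: a null field is passed as the string "null".
check_against_metadata() {
  local file="$1" md5="$2" size="$3"
  if [ "$size" != null ] && [ "$(wc -c < "$file")" -ne "$size" ]; then
    echo mismatch      # recorded size differs from the local size
  elif [ "$md5" = null ]; then
    echo unverified    # no stored hash to compare against
  elif [ "$(md5sum < "$file" | cut -d' ' -f1)" = "$md5" ]; then
    echo verified
  else
    echo mismatch      # hashes differ
  fi
}

# Usage:
#   check_against_metadata output.bin \
#       "$(jq -r .md5 metadata.json)" "$(jq -r .size_bytes metadata.json)"
```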

### Download a Claude-generated file

**GET** `/v1/compliance/apps/chats/generated-files/{claude_gen_file_id}/content`

Downloads the binary content of a file the assistant created via tool use.

#### Path parameters

- `claude_gen_file_id: string`

  The generated-file ID (e.g., `claude_gen_file_abc123`), as returned in `chat_messages[].generated_files[].id` from `GET /v1/compliance/apps/chats/{claude_chat_id}/messages`. Treat it as an opaque string; every ID listed there is accepted.

#### Headers

- `"anthropic-version": string`

  The version of the Claude API to use. Send an available version on every request. A request that sends any other value, including an empty one, returns a 400 error. This endpoint treats a request that omits this header as version `2023-06-01`; some other Compliance API endpoints return a 400 error instead.

  See [API versions](https://platform.claude.com/docs/en/api/versioning?sdk=http) for the available versions.

- `"x-api-key": optional string`

#### Example

```bash
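# The response is binary, so write it to a file instead of the terminal.
curl "https://api.anthropic.com/v1/compliance/apps/chats/generated-files/$CLAUDE_GEN_FILE_ID/content" \
    -H 'anthropic-version: 2026-10-21' \
    -H "Authorization: Bearer $ANTHROPIC_COMPLIANCE_API_KEY" \
    -o "$CLAUDE_GEN_FILE_ID"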
```
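
To save the download under a readable name, the metadata's `filename` can be combined with the file ID. A minimal sketch, assuming display names may repeat across files or contain characters that are unsafe in a path. The function names and naming scheme are hypothetical.

```bash
# Hypothetical helper: joins ID and display name, then replaces every byte
# other than letters, digits, ".", "_", and "-" with "_".
# Assumption: display names are untrusted and may contain "/".
safe_name() {
  printf '%s_%s' "$1" "$2" | LC_ALL=C tr -c 'A-Za-z0-9._-' '_'
}

# Hypothetical helper: save_generated_file CLAUDE_GEN_FILE_ID FILENAME
save_generated_file() {
  curl --fail --silent --show-error \
      "https://api.anthropic.com/v1/compliance/apps/chats/generated-files/$1/content" \
      -H 'anthropic-version: 2026-10-21' \
      -H "Authorization: Bearer $ANTHROPIC_COMPLIANCE_API_KEY" \
      -o "./$(safe_name "$1" "$2")"
}

# Usage: save_generated_file "$CLAUDE_GEN_FILE_ID" "Q2 summary.xlsx"
```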