---
title: Code
url: https://platform.claude.com/docs/en/api/compliance/apps/code
---

# Code

## Code › Artifacts

### List Code Artifacts

**GET** `/v1/compliance/apps/code/artifacts`

List Artifacts owned by organizations under the parent organization.

Results are sorted by Artifact identifier, not by creation time. A page
can be short or empty while `next_page` is still set, so keep requesting
pages until `next_page` is null or absent. An Artifact published during
an export can land before the cursor and be omitted. For an export that
is complete as of a point in time, enumerate again after publishing has
stopped.

Artifacts that have been permanently deleted or removed by data
retention are not returned, and neither are Artifacts owned by a
since-deleted child organization. Artifacts listed in a chat message's
`artifacts` field are a separate resource and are not returned here;
download those with
`GET /v1/compliance/apps/artifacts/{artifact_version_id}/content`.
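
A minimal sketch of the pagination rule: the loop stops only when `next_page` is missing, never because a page came back empty. The URL and headers mirror the curl examples on this page. The helper names `fetch_page` and `iter_artifacts` are hypothetical, and the sketch leaves out error handling and retries.

```python
import json
import os
import urllib.parse
import urllib.request

LIST_URL = "https://api.anthropic.com/v1/compliance/apps/code/artifacts"


def fetch_page(params):
    """Hypothetical helper: send one list request and decode the JSON body."""
    api_key = os.environ["ANTHROPIC_COMPLIANCE_API_KEY"]
    request = urllib.request.Request(
        f"{LIST_URL}?{urllib.parse.urlencode(params)}",
        headers={
            "anthropic-version": "2026-10-21",
            "Authorization": f"Bearer {api_key}",
        },
    )
    with urllib.request.urlopen(request) as response:
        return json.load(response)


def iter_artifacts(fetch=fetch_page, limit=100):
    """Hypothetical helper: yield every Artifact across all pages."""
    params = {"limit": limit}
    while True:
        body = fetch(params)
        yield from body["data"]  # can be empty while more pages remain
        next_page = body.get("next_page")
        if next_page is None:  # null or absent: this was the last page
            return
        # The token is opaque, so pass it back unchanged.
        params = {"limit": limit, "page": next_page}
```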

#### Query parameters

- `limit: optional number`

  Maximum results (default: 20, max: 100)

  default: 20, minimum: 1, maximum: 100

- `"organization_ids[]": optional array of string`

  Filter by organization IDs (accepts `org_...` or organization UUID, up to 500). Enumerate IDs via `GET /v1/compliance/organizations`.

  maxItems: 500

- `page: optional string`

  Opaque pagination token from a previous response's `next_page` field. Pass this to retrieve the next page of results. Clients should treat this value as an opaque string and not attempt to parse or interpret its contents, as the format may change without notice.

- `updated_at: optional object`

  - `gt: optional string`

    Return only Artifacts updated after this time (RFC 3339 format). See `updated_at.gte` for the completeness caveat.

    format: date-time

  - `gte: optional string`

    Return only Artifacts updated at or after this time (RFC 3339 format). Time filters match an eventually consistent index, and Artifacts published before this field was recorded never match, so omit the time filter for a compliance-complete enumeration.

    For incremental export, overlap consecutive windows by a generous margin and deduplicate by `id`: windows that only touch end to end silently miss items whose index update lagged their publish.

    Folder changes, such as sharing or unsharing a folder or moving an Artifact or folder, can change `read_mode` without changing `updated_at`, so time filters do not pick up those changes. To see an Artifact's current `read_mode`, omit the time filter.

    format: date-time

  - `lt: optional string`

    Return only Artifacts updated before this time (RFC 3339 format). Multiple time operators are AND-ed to the tightest bound. See `updated_at.gte` for the completeness caveat.

    format: date-time

  - `lte: optional string`

    Return only Artifacts updated at or before this time (RFC 3339 format). See `updated_at.gte` for the completeness caveat.

    format: date-time

- `"user_ids[]": optional array of string`

  Filter by owner user IDs (up to 200). Enumerate IDs via `GET /v1/compliance/organizations/{org_uuid}/users`.

  maxItems: 200
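
One way to apply the incremental-export advice for `updated_at.gte` is sketched here: start each window before the previous run, then merge the results by `id`. The 24-hour overlap is an arbitrary assumption, and so is sending the filter as the dotted key `updated_at.gte` and each array value as a repeated key. The helper names are hypothetical.

```python
from datetime import datetime, timedelta, timezone
from urllib.parse import urlencode

# Assumption: 24 hours is a generous enough margin for index lag.
OVERLAP = timedelta(hours=24)


def incremental_query(last_run: datetime, organization_ids=(), overlap=OVERLAP):
    """Hypothetical helper: build the query string for the next window."""
    start = (last_run - overlap).astimezone(timezone.utc)
    # Assumption: the nested filter is sent as a dotted key.
    params = [("updated_at.gte", start.strftime("%Y-%m-%dT%H:%M:%SZ"))]
    # Assumption: array filters repeat the key once per value.
    params += [("organization_ids[]", org) for org in organization_ids]
    return urlencode(params)


def merge_by_id(known, batch):
    """Hypothetical helper: keep the most recently seen copy of each Artifact."""
    for artifact in batch:
        known[artifact["id"]] = artifact
    return known
```

Overlap narrows the gap but does not close it, so a periodic pass with no time filter is still needed for Artifacts that time filters never match.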

#### Headers

- `"anthropic-version": string`

  The version of the Claude API to use. Send an available version on every request. A request that sends any other value, including an empty one, returns a 400 error. This endpoint treats a request that omits this header as version `2023-06-01`; some other Compliance API endpoints return a 400 error instead.

  See [API versions](https://platform.claude.com/docs/en/api/versioning?sdk=http) for the available versions.

- `"x-api-key": optional string`

#### Returns

- `data: array of object`

  Page of Artifacts

  - `id: string`

    Artifact identifier (tagged ID)

  - `artifact_type: "claude_dashboards" or "claude_design" or "claude_design_systems" or 6 more`

    The kind of Artifact. `code` is a page or site that was not made from an Artifact type, whichever Claude product it came from (for example Claude Code, chat or Cowork). The other values name the built-in Artifact type it was made from: `claude_docs` (Claude Docs), `claude_slides` (Slides), `claude_design` (Design), `claude_design_systems` (a design system), `claude_motion` (Motion), `claude_dashboards` (Dashboards) or `claude_sheets` (Claude Sheets). `other` is an Artifact made from a built-in type this list does not name yet.

    - `"claude_dashboards"`

    - `"claude_design"`

    - `"claude_design_systems"`

    - `"claude_docs"`

    - `"claude_motion"`

    - `"claude_sheets"`

    - `"claude_slides"`

    - `"code"`

    - `"other"`

  - `name: string or null`

    The Artifact's current title, or null if none is recorded. Unlike `versions[].name`, it never falls back to a version identifier. It holds the title even when `versions` is empty, which is the case for a Claude Doc or a Claude Sheet. If nobody has named the Artifact, it can be a default title. It can differ from the title of the version that `published_version_id` names, and a Doc's title can differ from the first heading in its export.

  - `organization_uuid: string`

    UUID of the organization this Artifact belongs to

  - `owner_user_id: string or null`

    Artifact owner's user identifier (tagged ID), or null for Artifacts published by an agent session rather than a user account. When set, it survives after the owner's account is deleted or the owner leaves every organization under the parent.

  - `published_version_id: string or null`

    Identifier of the version a non-owner viewer sees when `read_mode` permits them: the version the owner has pinned for non-owner readers if one is pinned, otherwise the owner's latest. When `read_mode` is `owner`, no non-owner sees any version, but the field still reports which version would be served if `read_mode` were widened. Null for a Claude Doc or a Claude Sheet; see `versions`.

  - `read_mode: "org" or "owner" or "public" or "users"`

    Who can view this Artifact: only its owner (`owner`), a named set of users (`users`), every member of its organization (`org`), or anyone on the internet (`public`)

    - `"org"`

    - `"owner"`

    - `"public"`

    - `"users"`

  - `updated_at: string or null`

    Artifact last update timestamp, or null for Artifacts published before this field was recorded

    format: date-time

  - `user: object or null`

    Artifact owner with email, or null if the Artifact was published by an agent session, the owner's account has been deleted, or the owner is no longer a member of an organization the key may read

    - `id: string`

      User identifier (tagged ID)

    - `email_address: string`

      User's email address

  - `versions: array of object`

    Up to roughly 20 of the most recently published versions of this Artifact (older versions are not retained). Each entry holds metadata only; use `GET /v1/compliance/apps/code/artifacts/{artifact_id}/versions/{version_id}` to download a version's content. Empty for a Claude Doc or a Claude Sheet, because their versions hold only the web page that displays them, not the Doc's text or the Sheet's data. Download a Doc's text or a Sheet's data with `GET /v1/compliance/apps/code/artifacts/{artifact_id}/content?multi_file_format=zip`.

    - `id: string`

      Opaque version identifier

    - `created_at: string or null`

      When this version was published

      format: date-time

    - `name: string`

      Artifact title at this version. Falls back to the version identifier when the title for an older version is no longer retained.

- `has_more: boolean`

  Whether `next_page` is set. It can be true even when the next page is empty, so continue until `next_page` is null or absent.

- `next_page: string or null`

  Token to retrieve the next page. Pass it as the `page` parameter in your next request.
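
The `artifact_type` and `versions` fields decide which download requests cover an Artifact. The sketch below shows one possible mapping from a list item to request paths. The helper name `download_paths` is hypothetical, and always asking for `multi_file_format=zip` is a choice made here, not a requirement.

```python
from urllib.parse import quote

BASE = "/v1/compliance/apps/code/artifacts"
ZIP = "?multi_file_format=zip"  # assumption: always ask for a ZIP up front


def download_paths(artifact):
    """Hypothetical helper: list the request paths to export one Artifact."""
    root = f"{BASE}/{artifact['id']}"
    kind = artifact["artifact_type"]
    if kind in ("claude_docs", "claude_sheets"):
        # `versions` is empty; the text or data comes from /content only.
        return [f"{root}/content{ZIP}"]
    paths = []
    for version in artifact["versions"]:
        version_id = quote(version["id"], safe="")  # the ID is opaque
        paths.append(f"{root}/versions/{version_id}{ZIP}")
    if kind in ("claude_dashboards", "claude_motion"):
        # The /content archive also carries the current app data.
        paths.append(f"{root}/content{ZIP}")
    return paths
```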

#### Example

```bash
curl https://api.anthropic.com/v1/compliance/apps/code/artifacts \
    -H 'anthropic-version: 2026-10-21' \
    -H "Authorization: Bearer $ANTHROPIC_COMPLIANCE_API_KEY"
```

##### Response (200)

```json
{
  "data": [
    {
      "id": "cart_01Tu9VwXyZaBcDeFgHiJkLmN",
      "artifact_type": "code",
      "name": "Team dashboard",
      "organization_uuid": "a1b2c3d4-e5f6-4789-a012-3456789abcde",
      "owner_user_id": "user_01WxYzAbCdEfGhJkMnPqRsTu",
      "published_version_id": "1741803761-9f3a",
      "read_mode": "org",
      "updated_at": "2025-03-14T09:05:17.456789Z",
      "user": {
        "id": "user_01WxYzAbCdEfGhJkMnPqRsTu",
        "email_address": "jane.doe@example.com"
      },
      "versions": [
        {
          "id": "1741803761-9f3a",
          "created_at": "2025-03-12T18:22:41.123456Z",
          "name": "Team dashboard"
        }
      ]
    }
  ],
  "has_more": true,
  "next_page": "cGFnZV90b2tlbl9leGFtcGxlXzE3MzQ1Njc4OTA="
}
```

### Download Code Artifact Version Content

**GET** `/v1/compliance/apps/code/artifacts/{artifact_id}/versions/{version_id}`

Streams the content of one version of an Artifact as the response body, in chunks with no `Content-Length`. With `multi_file_format=zip`, a version with more than one file comes back as a ZIP archive of its files. The exception is a version of a Claude Doc or a Claude Sheet (an Artifact whose `artifact_type` is `claude_docs` or `claude_sheets`), which never comes back as a ZIP archive.

Some Artifacts keep content outside their versions' files, such as data saved while people use them and files uploaded separately from a version. A download of a version does not include that content, and a ZIP archive's index, `files.json`, does not list it.

Response headers:

- `Content-Type`: `application/zip` for a ZIP archive, otherwise the stored MIME type.
- `Content-Disposition: attachment; filename*=utf-8''<name>` (RFC 5987): `<name>` is `{artifact_id}-{version_id}.zip` for a ZIP archive, otherwise `{artifact_id}-{version_id}.txt`, whatever the content is.
- `Cache-Control: no-store, private`.
- `Content-MD5` (base64), when available: it is only on a single file stored uncompressed, so it is never on a ZIP archive. Check the body against it when present.
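
A small sketch of reading these headers: it extracts the file name from `Content-Disposition` and checks the body against `Content-MD5`. It assumes the header is the base64 encoding of the raw MD5 digest of the body and handles only the `filename*=utf-8''` form shown above. The helper names are hypothetical.

```python
import base64
import hashlib
import re
from urllib.parse import unquote


def attachment_name(content_disposition):
    """Hypothetical helper: return the percent-decoded `filename*` value."""
    match = re.search(r"filename\*=utf-8''([^;]+)", content_disposition, re.IGNORECASE)
    if match is None:
        raise ValueError("no filename* parameter in Content-Disposition")
    return unquote(match.group(1).strip(), encoding="utf-8")


def md5_matches(body, content_md5):
    """Hypothetical helper: True or False, or None when the header is absent."""
    if content_md5 is None:
        return None
    # Assumption: the header is base64 of the 16-byte MD5 digest of the body.
    digest = base64.b64encode(hashlib.md5(body).digest()).decode("ascii")
    return digest == content_md5.strip()
```

A name that ends in `.zip` marks an archive. A `.txt` name says nothing about the content, so read `Content-Type` for that.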

Errors specific to this download:

- `404`: the Artifact doesn't exist or the API key cannot read it, or the version is no longer kept. Older versions are dropped as new ones are published, so list the Artifact's versions again. You also get this when the organization's customer-managed encryption key can't be used. Retry once the key can be used again.
- `503`: the content can't be served right now, for example because its upload is still in progress or was abandoned. Retry with backoff.
- `422` with `error.details.error_code` `multi_file_unavailable`: the version cannot be returned as a single file, for example because it has more than one file. Add `multi_file_format=zip` when the error's message says to. A Claude Doc's or a Claude Sheet's version with more than one file gets this error with or without `multi_file_format=zip`, because it holds only the web page that displays the Doc or the Sheet. Download the Doc's text or the Sheet's data with `GET /v1/compliance/apps/code/artifacts/{artifact_id}/content?multi_file_format=zip`.
- `422` with `file_set_unavailable`: the request sets `multi_file_format=zip`, the version has more than one file, and one of them has a path the API cannot export. Do not retry.
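
The errors above can be sketched as a decision function. The function name and the action strings are hypothetical. As a simplification, it suggests adding `multi_file_format=zip` whenever the request did not set it, where a real client would follow the error's message.

```python
def next_step(status, body, artifact_type, sent_zip):
    """Hypothetical helper: map a failed version download to an action name."""
    details = (body.get("error") or {}).get("details") or {}
    code = details.get("error_code")
    if status == 404:
        # Missing, unreadable, dropped version, or an unusable encryption key.
        return "list_versions_again"
    if status == 503:
        return "retry_with_backoff"
    if status == 422 and code == "multi_file_unavailable":
        if artifact_type in ("claude_docs", "claude_sheets"):
            return "use_content_endpoint"
        # Simplification: a real client should check the error's message.
        return "give_up" if sent_zip else "retry_with_zip"
    if status == 422 and code == "file_set_unavailable":
        return "give_up"
    return "unexpected"
```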

An error after the download has started stops the body early, with the `200` status already sent. For example, this happens when a file stored compressed is too large once decompressed. A download that runs past a time limit stops the same way, so a large ZIP archive can end early, for example on a slow connection. For a single file with no `Content-MD5`, the only sign is a transfer that aborts before its last chunk, so treat a download that aborts this way as failed.
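
One way to avoid keeping a truncated file is to write to a temporary name and rename it only after the last chunk arrives. This sketch assumes `response` is an `http.client.HTTPResponse`, such as the one `urllib.request.urlopen` returns, which raises `IncompleteRead` when a chunked body ends early. The name `save_stream` and the `.part` suffix are hypothetical.

```python
import http.client
from pathlib import Path


def save_stream(response, path, chunk_size=64 * 1024):
    """Hypothetical helper: keep the file only if the transfer completed."""
    target = Path(path)
    partial = target.with_name(target.name + ".part")  # hypothetical suffix
    try:
        with partial.open("wb") as out:
            while chunk := response.read(chunk_size):
                out.write(chunk)
    except (http.client.HTTPException, OSError):
        # IncompleteRead (an HTTPException) or a dropped connection.
        partial.unlink(missing_ok=True)
        raise
    partial.replace(target)
```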

A ZIP archive of a version's files holds one top-level folder, named for the Artifact and version. That folder holds an index, `files.json`, and, under `files/`, the version's files that the archive includes. The index is written last, so treat an archive as incomplete if it cannot be opened or has no `files.json` in its top-level folder.

An archive can leave out some of the version's files, even all of them, and the response is still a `200`. Read `files` and `omitted_files` in the index to see which of them the archive holds and which it leaves out. An archive that holds no file has no `files/` folder. An Artifact can also keep content outside the version's files, and neither field shows when that is left out.

`files.json` includes these fields:

- `artifact_id`: the Artifact ID, as in the request.
- `version_id`: the version ID, as in the request.
- `title`: the title of the version in the archive, or that version's ID when no title is kept.
- `created_at`: when the version was published (RFC 3339, UTC), or null when that is not known.
- `files`: one entry for each file under `files/`, with `original_path` (the file's path in the version), `exported_as` (its path in the archive), `sha256` (lowercase hex), `size_bytes` (before compression) and `mime_type`. `exported_as` is the top-level folder, then `files/`, then `original_path`. A name that could not be saved or opened safely on every operating system is changed. Use `exported_as`, not `original_path`, to find a file in the archive.
- `omitted_files`: the version's files left out of the archive, each with `original_path`, `sha256`, `size_bytes` and `mime_type`. Some Artifacts are made from an Artifact type, which is itself an Artifact and holds files shared by everything made from it, such as the app that displays every Slides deck. Those shared files can be left out when an organization other than the Artifact's owns the type, as Anthropic does for its built-in types, or when the type has access rules the API does not recognize. Any other file the version points to in another Artifact can also be left out.

`files` and `omitted_files` together list at most 21,000 files, none over 32 MiB, and the `size_bytes` of the files in `files` add up to at most 1 GiB.
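
A minimal sketch of checking an archive against its index: it requires `files.json` in the top-level folder, verifies each entry in `files`, and reports what was left out. It assumes `sha256` is computed over a file's uncompressed bytes. The name `check_archive` is hypothetical.

```python
import hashlib
import json
import zipfile


def check_archive(source):
    """Hypothetical helper: verify an archive and return the omitted paths."""
    # An archive that cannot be opened raises zipfile.BadZipFile here.
    with zipfile.ZipFile(source) as archive:
        indexes = [
            name for name in archive.namelist()
            if name.count("/") == 1 and name.endswith("/files.json")
        ]
        if len(indexes) != 1:
            raise ValueError("incomplete archive: no top-level files.json")
        index = json.loads(archive.read(indexes[0]))
        for entry in index["files"]:
            # Look files up by exported_as; names can differ from original_path.
            data = archive.read(entry["exported_as"])
            # Assumption: sha256 covers the uncompressed bytes.
            if (len(data) != entry["size_bytes"]
                    or hashlib.sha256(data).hexdigest() != entry["sha256"]):
                raise ValueError(f"corrupt file: {entry['exported_as']}")
    return [entry["original_path"] for entry in index["omitted_files"]]
```

Reading each file into memory is reasonable here because no file is over 32 MiB.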

#### Path parameters

- `artifact_id: string`

  The Artifact ID (tagged ID, e.g., cart_abc123)

- `version_id: string`

  Opaque version identifier from the Artifact's `versions` list

#### Query parameters

- `multi_file_format: optional string`

  Set to `zip`, its only value, to get a ZIP archive with an index, `files.json`, when a version cannot be returned as a single file, such as when it has more than one file. A version that can be returned as a single file can still come back that way, so check whether the file name in `Content-Disposition` ends in `.zip`. A Claude Doc's or a Claude Sheet's version never comes back as a ZIP.

#### Headers

- `"anthropic-version": string`

  The version of the Claude API to use. Send an available version on every request. A request that sends any other value, including an empty one, returns a 400 error. This endpoint treats a request that omits this header as version `2023-06-01`; some other Compliance API endpoints return a 400 error instead.

  See [API versions](https://platform.claude.com/docs/en/api/versioning?sdk=http) for the available versions.

- `"x-api-key": optional string`

#### Example

```bash
curl "https://api.anthropic.com/v1/compliance/apps/code/artifacts/$ARTIFACT_ID/versions/$VERSION_ID" \
    -H 'anthropic-version: 2026-10-21' \
    -H "Authorization: Bearer $ANTHROPIC_COMPLIANCE_API_KEY"
```

### Download Code Artifact Content

**GET** `/v1/compliance/apps/code/artifacts/{artifact_id}/content`

Streams an Artifact's current content as the response body, in chunks with no `Content-Length`.

For a Claude Doc (an Artifact whose `artifact_type` is `claude_docs`), the request must set `multi_file_format=zip`, and the content is the Doc's text as a ZIP archive of Word files. That ZIP has no `files.json`. It holds one Word file per text tab, in tab order, named `NN-<tab id>.docx`, where `NN` counts from `01`. A Doc with one text tab gets one file, `01-document.docx`.

For a Claude Sheet (an Artifact whose `artifact_type` is `claude_sheets`), the request must set `multi_file_format=zip` too, and the content is the Sheet's data as a ZIP archive that holds one `.xlsx` file, named `01-<id>.xlsx`, where `<id>` is an opaque identifier. That ZIP has no `files.json` either. The file has all of the Sheet's tabs and, when the Sheet has dropdowns, one more hidden tab that lists their options. It leaves out charts, conditional formatting and comments, among other things. A formula that an `.xlsx` file cannot hold is written as its result. If the Sheet's formulas cannot be calculated in time, every formula comes with `#VALUE!` in place of its result.
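
Because these archives have no index, the file names carry the order and the identifiers. The sketch below parses them. The name `export_entries` is hypothetical.

```python
import re
import zipfile

ENTRY = re.compile(r"(\d+)-(.+)\.(?:docx|xlsx)")


def export_entries(source):
    """Hypothetical helper: return (position, id, name) tuples in tab order."""
    entries = []
    with zipfile.ZipFile(source) as archive:
        for name in archive.namelist():
            match = ENTRY.fullmatch(name.rsplit("/", 1)[-1])
            if match is None:
                raise ValueError(f"unexpected entry: {name}")
            entries.append((int(match.group(1)), match.group(2), name))
    return sorted(entries)  # numeric position first
```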

For any other Artifact, the download is of the latest version. With `multi_file_format=zip`, when the latest version has more than one file, it comes back as a ZIP archive of its files. Some Artifacts keep content outside their versions' files, such as data saved while people use them and files uploaded separately from a version. A single file does not include that content. A ZIP archive of a version's files includes it only if its index, `files.json`, lists it.

Response headers:

- `Content-Type`: `application/zip` for a ZIP archive, otherwise the stored MIME type.
- `Content-Disposition: attachment; filename*=utf-8''<name>` (RFC 5987): `<name>` is `{artifact_id}.zip` for a ZIP archive, otherwise `{artifact_id}.txt`, whatever the content is.
- `Cache-Control: no-store, private`.
- `Content-MD5` (base64), when available: it is always on a Claude Doc's or a Claude Sheet's ZIP, on a single file only when that file is stored uncompressed, and never on a ZIP archive of a version's files. Check the body against it when present.

Errors specific to this download:

- `404`: the Artifact doesn't exist, or the API key cannot read it.
- `400` with `error.details.error_code` `cmek_key_disabled`: the organization's customer-managed encryption key can't be used, for example because it is disabled or revoked. Retry once the key can be used again.
- `503`: the content can't be produced right now. Wait the number of seconds in the `Retry-After` header, or retry with backoff when it is absent.
- `422` with `multi_file_unavailable`: the Artifact is a Claude Doc or a Claude Sheet and the request does not set `multi_file_format=zip`, or the latest version cannot be returned as a single file. Add the parameter when the error's message says to.
- `422` with `file_set_unavailable`: the request sets `multi_file_format=zip`, the Artifact is neither a Claude Doc nor a Claude Sheet, and one of the latest version's files has a path the API cannot export. Do not retry.
- `422` with `document_unavailable`: for a Claude Doc, Claude Docs has no document it can export, for example because the Doc has no text tab or is in the trash. For a Claude Sheet, nothing can be returned as an `.xlsx` file, for example because the Sheet is in the trash. Retrying will not help unless that changes.
- `422` with `document_too_large`: the Doc's or the Sheet's export is over 16 MiB. Do not retry.
- `422` with `cmek_org_unsupported`: the organization uses customer-managed encryption keys and the export can't be served for it right now. Try again later, and contact Anthropic support if this continues.
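
The retry guidance in these errors can be sketched as a function that returns how long to wait, or `None` when repeating the same request is not advised. Exponential backoff with full jitter, the 60-second cap and the one-hour wait for encryption key errors are assumptions chosen for illustration. The name `retry_delay` is hypothetical.

```python
import random

MAX_BACKOFF = 60.0   # assumption: cap for exponential backoff, in seconds
KEY_WAIT = 3600.0    # assumption: how long "later" is for key errors
KEY_ERRORS = {"cmek_key_disabled", "cmek_org_unsupported"}


def retry_delay(status, error_code, retry_after, attempt):
    """Hypothetical helper: seconds to wait, or None to stop retrying."""
    if status == 503:
        if retry_after is not None:
            return float(retry_after)  # the header holds a number of seconds
        # Full jitter: a random wait up to the capped exponential bound.
        return random.uniform(0, min(MAX_BACKOFF, 2.0 ** attempt))
    if error_code in KEY_ERRORS:
        return KEY_WAIT
    return None
```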

An error after the download has started stops the body early, with the `200` status already sent. For example, this happens when a file stored compressed is too large once decompressed. A download that runs past a time limit stops the same way, so a large ZIP archive can end early, for example on a slow connection. For a single file with no `Content-MD5`, the only sign is a transfer that aborts before its last chunk, so treat a download that aborts this way as failed.

A ZIP archive of a version's files holds one top-level folder, named for the Artifact. That folder holds an index, `files.json`, and, under `files/`, the version's files that the archive includes. The index is written last, so treat an archive as incomplete if it cannot be opened or has no `files.json` in its top-level folder.

An archive can leave out some of the version's files, even all of them, and the response is still a `200`. Read `files` and `omitted_files` in the index to see which of them the archive holds and which it leaves out. An archive that holds no file has no `files/` folder. An Artifact can also keep content outside the version's files, and neither field shows when that is left out.

`files.json` includes these fields:

- `artifact_id`: the Artifact ID, as in the request.
- `version_id`: null.
- `title`: the title of the version in the archive, or that version's ID when no title is kept.
- `created_at`: when the version was published (RFC 3339, UTC), or null when that is not known.
- `files`: one entry for each file under `files/`, with `original_path` (the file's path in the version), `exported_as` (its path in the archive), `sha256` (lowercase hex), `size_bytes` (before compression) and `mime_type`. `exported_as` is the top-level folder, then `files/`, then `original_path`. A name that could not be saved or opened safely on every operating system is changed. Use `exported_as`, not `original_path`, to find a file in the archive.
- `omitted_files`: the version's files left out of the archive, each with `original_path`, `sha256`, `size_bytes` and `mime_type`. Some Artifacts are made from an Artifact type, which is itself an Artifact and holds files shared by everything made from it, such as the app that displays every Slides deck. Those shared files can be left out when an organization other than the Artifact's owns the type, as Anthropic does for its built-in types, or when the type has access rules the API does not recognize. Any other file the version points to in another Artifact can also be left out.

`files` and `omitted_files` together list at most 21,000 files, none over 32 MiB, and the `size_bytes` of the files in `files` add up to at most 1 GiB.

For a Claude Data dashboard (`claude_dashboards`) or a Claude Motion film (`claude_motion`), the ZIP archive also has the Artifact's content. For a dashboard, that is its page, its queries, the rows that editors saved and saved query results. For a film, that is its code, its text, the changes that editors made and a list of its media files. The content is in `files/_data.jsonl`, with one JSON object per line, each with a `type`:

- A `record` line has `collection`, `key` and `data`.
- The `end` line comes last and has `whole`.

The file is cut short at 30 MiB, at about 10,000 records or after a time limit, and the response is still a `200`. A dashboard's saved query results are cut first, then its saved rows. A film's list of media files is cut first, then its code and editors' changes. If records may be missing, the file is named `files/_data.partial.jsonl` and `whole` is `false`. These limits can change.

The file has only the current content, which can change without a new version. It omits earlier versions, a dashboard's drafts and a film's other variants. It can hold material that a film doesn't show.

It also omits uploaded files, although a record can hold an uploaded file's address or a small image, font or sound. It omits each person's private content, other organizations' saved results and any collection that the app doesn't export. Records can identify people. Saved query results contain rows fetched with one member's access to a data source. The format of `collection`, `key` and `data` is app-specific and can change without notice. Ignore unknown types and fields.
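
A minimal sketch of reading this file: it accepts either file name, collects `record` lines, skips unknown types, and reports the data as whole only when an `end` line says so. It assumes the file sits under the archive's top-level folder like the other files. The name `read_data_file` is hypothetical.

```python
import json
import zipfile

DATA_PATHS = ("files/_data.jsonl", "files/_data.partial.jsonl")


def read_data_file(source):
    """Hypothetical helper: return (records, whole) from a content archive."""
    records, whole = [], False  # stays False if the end line is missing
    with zipfile.ZipFile(source) as archive:
        # Assumption: the path is <top-level folder>/files/_data*.jsonl.
        names = [n for n in archive.namelist() if n.partition("/")[2] in DATA_PATHS]
        if not names:
            raise ValueError("archive has no data file")
        with archive.open(names[0]) as lines:
            for line in lines:
                if not line.strip():
                    continue
                item = json.loads(line)
                if item.get("type") == "record":
                    records.append((item["collection"], item["key"], item["data"]))
                elif item.get("type") == "end":
                    whole = item["whole"]
                # Any other type is ignored.
    return records, whole
```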

#### Path parameters

- `artifact_id: string`

  The Artifact ID (tagged ID, e.g., cart_abc123)

#### Query parameters

- `multi_file_format: optional string`

  Set to `zip`, its only value. A Claude Doc downloads only this way, as a ZIP archive of Word files, one per text tab. A Claude Sheet also downloads only this way, as a ZIP archive that holds one `.xlsx` file. For any other Artifact, when the latest version has more than one file, it comes back as a ZIP archive of its files with an index, `files.json`. Otherwise the latest version can still come back as a single file, so check whether the file name in `Content-Disposition` ends in `.zip`.

#### Headers

- `"anthropic-version": string`

  The version of the Claude API to use. Send an available version on every request. A request that sends any other value, including an empty one, returns a 400 error. This endpoint treats a request that omits this header as version `2023-06-01`; some other Compliance API endpoints return a 400 error instead.

  See [API versions](https://platform.claude.com/docs/en/api/versioning?sdk=http) for the available versions.

- `"x-api-key": optional string`

#### Example

```bash
curl "https://api.anthropic.com/v1/compliance/apps/code/artifacts/$ARTIFACT_ID/content" \
    -H 'anthropic-version: 2026-10-21' \
    -H "Authorization: Bearer $ANTHROPIC_COMPLIANCE_API_KEY"
```

### Delete Code Artifact

**DELETE** `/v1/compliance/apps/code/artifacts/{artifact_id}`

Permanently deletes a Code Artifact and all its versions. This is a
destructive operation that cannot be undone. A 200 response means the
deletion is initiated and the Artifact is claimed; content removal
completes asynchronously.

Returns 404 for an Artifact that doesn't exist, belongs to another parent
organization, or was already deleted. Returns 403 with error code
`deletion_not_allowed` in place of the 404 when the server cannot delete
in every organization that the key reaches.
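
These responses can be sketched as a small interpreter. It assumes the error code is at `error.details.error_code`, as it is for the download endpoints. The function name and outcome strings are hypothetical.

```python
def delete_outcome(status, body):
    """Hypothetical helper: describe the result of a delete request."""
    if status == 200:
        # Deletion has started; content removal finishes asynchronously.
        return f"initiated:{body['code_artifact_id']}"
    if status == 404:
        # Never existed, another parent organization, or already deleted.
        return "not_found"
    # Assumption: the code is where the download endpoints put it.
    details = (body.get("error") or {}).get("details") or {}
    if status == 403 and details.get("error_code") == "deletion_not_allowed":
        return "not_allowed"
    raise RuntimeError(f"unexpected status {status}")
```

A 404 alone does not prove that this client deleted the Artifact, so it is worth recording each 200 when it arrives.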

#### Path parameters

- `artifact_id: string`

  The Artifact ID (tagged ID, e.g., cart_abc123)

#### Headers

- `"anthropic-version": string`

  The version of the Claude API to use. Send an available version on every request. A request that sends any other value, including an empty one, returns a 400 error. This endpoint treats a request that omits this header as version `2023-06-01`; some other Compliance API endpoints return a 400 error instead.

  See [API versions](https://platform.claude.com/docs/en/api/versioning?sdk=http) for the available versions.

- `"x-api-key": optional string`

#### Returns

- `type: "code_artifact_deleted"`

  Constant string confirming deletion

  default: code_artifact_deleted

- `code_artifact_id: string`

  The ID of the Artifact that was deleted

- `id: string`

  **Deprecated**: Use `code_artifact_id` instead; `id` always has the same value.

#### Example

```bash
curl "https://api.anthropic.com/v1/compliance/apps/code/artifacts/$ARTIFACT_ID" \
    -X DELETE \
    -H 'anthropic-version: 2026-10-21' \
    -H "Authorization: Bearer $ANTHROPIC_COMPLIANCE_API_KEY"
```

##### Response (200)

```json
{
  "code_artifact_id": "cart_xyz789",
  "id": "cart_xyz789",
  "type": "code_artifact_deleted"
}
```