---
title: Collaborators
url: https://platform.claude.com/docs/en/api/compliance/apps/projects/collaborators
---

# Collaborators

## List project collaborators

**GET** `/v1/compliance/apps/projects/{project_id}/collaborators`

List the users, groups, and organization-wide grants on a project.

Each entry represents one active role assignment on the project. Principals
are returned as a union discriminated by `type`: an individual user, an
RBAC group, the whole organization, or all holders of an organization-level
role.
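
Because each variant stores its principal in a different field, a client needs to branch on `type` before reading an identifier. A minimal sketch of that dispatch, assuming `jq` is installed; the function name `describe_collaborators` and the two placeholder labels are hypothetical:

```bash
# Hypothetical helper; assumes jq is installed.
# Reads one response body on stdin and prints one tab-separated line per
# entry: type, principal, role.
describe_collaborators() {
  jq -r '
    .data[]
    # Pick the identifier field that belongs to this variant.
    | (if .type == "user" then (.user_id // "(deleted account)")
       elif .type == "group" then .group_id
       elif .type == "organization" then .organization_uuid
       elif .type == "organization_role" then .organization_role
       else "(unknown type)"
       end) as $principal
    | [.type, $principal, .role]
    | @tsv'
}
```

The `//` fallback covers a null `user_id`, and the final `else` keeps an unrecognized `type` visible in the output instead of dropping the entry.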

### Path parameters

- `project_id: string`

  The project ID, as the list endpoint returns it (e.g., `claude_proj_abc123`)

### Query parameters

- `limit: optional number`

  Maximum number of results per page (default: 20, max: 100)

  default: 20, minimum: 1, maximum: 100

- `page: optional string`

  Opaque pagination token from a previous response's `next_page` field. Pass it to retrieve the next page of results. Clients should not parse or interpret its contents, because the format may change without notice.
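
One way to pass these parameters is sketched here: validate `limit` against the documented range, then let curl encode both values into the query string. The function name `fetch_collaborators_page` is hypothetical, and the version and authorization headers are copied from this page's example request, which assumes `ANTHROPIC_COMPLIANCE_API_KEY` is set.

```bash
# Hypothetical helper: fetch_collaborators_page PROJECT_ID [LIMIT] [PAGE]
# Assumes ANTHROPIC_COMPLIANCE_API_KEY is set in the environment.
fetch_collaborators_page() {
  local project_id="$1"
  local limit="${2:-20}"
  local page="${3:-}"

  # Reject non-numeric values, then values outside the documented 1 to 100 range.
  case "$limit" in
    *[!0-9]*) echo "limit must be a number" >&2; return 2 ;;
  esac
  if [ "$limit" -lt 1 ] || [ "$limit" -gt 100 ]; then
    echo "limit must be between 1 and 100" >&2
    return 2
  fi

  # Collect query arguments; omit page entirely on the first request.
  set -- --data-urlencode "limit=$limit"
  if [ -n "$page" ]; then
    set -- "$@" --data-urlencode "page=$page"
  fi

  # -G sends the encoded data as the query string of a GET request.
  curl -sS --fail -G \
    "https://api.anthropic.com/v1/compliance/apps/projects/$project_id/collaborators" \
    -H 'anthropic-version: 2026-10-21' \
    -H "Authorization: Bearer $ANTHROPIC_COMPLIANCE_API_KEY" \
    "$@"
}
```

Using `--data-urlencode` means the token is forwarded without assuming anything about which characters it contains, for example `fetch_collaborators_page "$PROJECT_ID" 50 "$TOKEN"`.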

### Headers

- `"anthropic-version": string`

  The version of the Claude API to use. Send an available version on every request. A request that sends any other value, including an empty one, returns a 400 error. This endpoint treats a request that omits this header as version `2023-06-01`; some other Compliance API endpoints return a 400 error instead.

  See [API versions](https://platform.claude.com/docs/en/api/versioning?sdk=http) for the available versions.

- `"x-api-key": optional string`
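
To confirm that a version value is accepted before relying on it, a script can send it explicitly and inspect the status code. A rough sketch, where the function name `check_api_version` and its messages are hypothetical, and Bearer authentication with `ANTHROPIC_COMPLIANCE_API_KEY` follows this page's example request:

```bash
# Hypothetical helper: check_api_version PROJECT_ID VERSION
# Assumes ANTHROPIC_COMPLIANCE_API_KEY is set in the environment.
check_api_version() {
  local project_id="$1"
  local version="${2:-}"
  local status

  # Refuse an empty value up front rather than sending the request.
  if [ -z "$version" ]; then
    echo "version must not be empty" >&2
    return 2
  fi

  # Discard the body and capture only the HTTP status code.
  status=$(curl -sS -o /dev/null -w '%{http_code}' \
    "https://api.anthropic.com/v1/compliance/apps/projects/$project_id/collaborators" \
    -H "anthropic-version: $version" \
    -H "Authorization: Bearer $ANTHROPIC_COMPLIANCE_API_KEY") || return 1

  case "$status" in
    200) echo "accepted" ;;
    # A 400 is consistent with an unavailable version but may have other causes.
    400) echo "rejected with 400"; return 1 ;;
    *) echo "unexpected status $status"; return 1 ;;
  esac
}
```

The empty check matters because curl does not send a custom header whose value after the colon is blank, so an unset variable would fall back to `2023-06-01` on this endpoint without any error.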

### Returns

- `data: array of User or Group or Organization or OrganizationRole`

  List of collaborators sorted chronologically by `granted_at`, with ties broken by the underlying role-assignment UUID

  - `User object`

    An individual user granted a role on a project.

    - `type: "user"`

      Discriminator marking this as an individual user collaborator

      default: user

    - `granted_at: string`

      When this collaborator was granted access (RFC 3339 format)

      format: date-time

    - `role: "admin" or "editor" or "owner" or "viewer"`

      Role granted on the project

      - `"admin"`

      - `"editor"`

      - `"owner"`

      - `"viewer"`

    - `user_id: string or null`

      Identifier of the user granted access (tagged ID), or null if their account has since been deleted

  - `Group object`

    An RBAC group granted a role on a project.

    - `type: "group"`

      Discriminator marking this as a group collaborator

      default: group

    - `granted_at: string`

      When this collaborator was granted access (RFC 3339 format)

      format: date-time

    - `group_id: string`

      Identifier of the group granted access (tagged ID)

    - `role: "admin" or "editor" or "owner" or "viewer"`

      Role granted on the project

      - `"admin"`

      - `"editor"`

      - `"owner"`

      - `"viewer"`

  - `Organization object`

    An entire organization granted a role on a project.

    - `type: "organization"`

      Discriminator marking this as an organization-wide grant

      default: organization

    - `granted_at: string`

      When this collaborator was granted access (RFC 3339 format)

      format: date-time

    - `organization_uuid: string`

      UUID of the organization granted access

    - `role: "admin" or "editor" or "owner" or "viewer"`

      Role granted on the project

      - `"admin"`

      - `"editor"`

      - `"owner"`

      - `"viewer"`

  - `OrganizationRole object`

    All holders of an organization-level role, collectively granted a role on a project.

    - `type: "organization_role"`

      Discriminator marking this as a grant to all organization members holding a specific organization-level role

      default: organization_role

    - `granted_at: string`

      When this collaborator was granted access (RFC 3339 format)

      format: date-time

    - `organization_role: string`

      The organization-level role whose holders are granted access

    - `role: "admin" or "editor" or "owner" or "viewer"`

      Role granted on the project

      - `"admin"`

      - `"editor"`

      - `"owner"`

      - `"viewer"`

- `has_more: boolean`

  Whether more records exist beyond the current result set

- `next_page: string or null`

  To get the next page, use the 'next_page' from the current response as the 'page' in your next request
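
The `has_more` and `next_page` fields can drive a loop that walks every page. A minimal sketch, assuming `jq` is installed and `ANTHROPIC_COMPLIANCE_API_KEY` is set; the function name `list_all_collaborators` is hypothetical, and the headers are copied from this page's example request:

```bash
# Hypothetical helper: list_all_collaborators PROJECT_ID
# Assumes jq is installed and ANTHROPIC_COMPLIANCE_API_KEY is set.
# Prints each collaborator as one compact JSON object per line.
list_all_collaborators() {
  local url="https://api.anthropic.com/v1/compliance/apps/projects/$1/collaborators"
  local page=""
  local body

  while :; do
    # Request the maximum page size; add the token after the first request.
    set -- --data-urlencode "limit=100"
    if [ -n "$page" ]; then
      set -- "$@" --data-urlencode "page=$page"
    fi

    # --fail turns HTTP errors into a nonzero exit status, ending the loop.
    body=$(curl -sS --fail -G "$url" \
      -H 'anthropic-version: 2026-10-21' \
      -H "Authorization: Bearer $ANTHROPIC_COMPLIANCE_API_KEY" \
      "$@") || return 1

    printf '%s' "$body" | jq -c '.data[]'

    # Empty when has_more is false or next_page is null.
    page=$(printf '%s' "$body" |
      jq -r 'if .has_more then (.next_page // empty) else empty end')
    [ -n "$page" ] || break
  done
}
```

Stopping on either signal avoids requesting the first page again if `next_page` is null.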

### Example

```bash
# Requires PROJECT_ID and ANTHROPIC_COMPLIANCE_API_KEY to be set in the shell.
curl "https://api.anthropic.com/v1/compliance/apps/projects/$PROJECT_ID/collaborators" \
    -H 'anthropic-version: 2026-10-21' \
    -H "Authorization: Bearer $ANTHROPIC_COMPLIANCE_API_KEY"
```

#### Response (200)

```json
{
  "data": [
    {
      "granted_at": "2019-12-27T18:11:19.117Z",
      "role": "admin",
      "type": "user",
      "user_id": "user_id"
    }
  ],
  "has_more": true,
  "next_page": "next_page"
}
```

## Domain types

### Collaborator List Response

- `CollaboratorListResponse = User or Group or Organization or OrganizationRole`

  - `User object`

    An individual user granted a role on a project.

    - `type: "user"`

      Discriminator marking this as an individual user collaborator

      default: user

    - `granted_at: string`

      When this collaborator was granted access (RFC 3339 format)

      format: date-time

    - `role: "admin" or "editor" or "owner" or "viewer"`

      Role granted on the project

      - `"admin"`

      - `"editor"`

      - `"owner"`

      - `"viewer"`

    - `user_id: string or null`

      Identifier of the user granted access (tagged ID), or null if their account has since been deleted

  - `Group object`

    An RBAC group granted a role on a project.

    - `type: "group"`

      Discriminator marking this as a group collaborator

      default: group

    - `granted_at: string`

      When this collaborator was granted access (RFC 3339 format)

      format: date-time

    - `group_id: string`

      Identifier of the group granted access (tagged ID)

    - `role: "admin" or "editor" or "owner" or "viewer"`

      Role granted on the project

      - `"admin"`

      - `"editor"`

      - `"owner"`

      - `"viewer"`

  - `Organization object`

    An entire organization granted a role on a project.

    - `type: "organization"`

      Discriminator marking this as an organization-wide grant

      default: organization

    - `granted_at: string`

      When this collaborator was granted access (RFC 3339 format)

      format: date-time

    - `organization_uuid: string`

      UUID of the organization granted access

    - `role: "admin" or "editor" or "owner" or "viewer"`

      Role granted on the project

      - `"admin"`

      - `"editor"`

      - `"owner"`

      - `"viewer"`

  - `OrganizationRole object`

    All holders of an organization-level role, collectively granted a role on a project.

    - `type: "organization_role"`

      Discriminator marking this as a grant to all organization members holding a specific organization-level role

      default: organization_role

    - `granted_at: string`

      When this collaborator was granted access (RFC 3339 format)

      format: date-time

    - `organization_role: string`

      The organization-level role whose holders are granted access

    - `role: "admin" or "editor" or "owner" or "viewer"`

      Role granted on the project

      - `"admin"`

      - `"editor"`

      - `"owner"`

      - `"viewer"`
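
The four variants share `type`, `granted_at`, and `role`, and differ only in their identifier field, so a loose shape check fits in one filter. A sketch, assuming `jq` is installed; the function name `invalid_collaborators` is hypothetical, and treating a null identifier as valid only for users is inferred from the field types listed for each variant:

```bash
# Hypothetical helper; assumes jq is installed.
# Reads one response body on stdin and prints every entry that does not
# match one of the four documented variants.
invalid_collaborators() {
  jq -c '
    # Map each discriminator value to its identifier field.
    {user: "user_id",
     group: "group_id",
     organization: "organization_uuid",
     organization_role: "organization_role"} as $id_field
    | ["admin", "editor", "owner", "viewer"] as $roles
    | .data[]
    | select(
        $id_field[.type | tostring] as $f
        # Unknown type, or the identifier field is missing.
        | ($f == null)
          or (has($f) | not)
          # Only user_id is documented as nullable.
          or (.type != "user" and .[$f] == null)
          # The role must be one of the four listed values.
          or ((.role as $r | $roles | any(. == $r)) | not)
          # Checks only that granted_at is a string, not its RFC 3339 syntax.
          or ((.granted_at | type) != "string")
      )'
}
```

Empty output means every entry passed these checks.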