---
title: Delete chat
url: https://platform.claude.com/docs/en/api/compliance/apps/chats/delete
---

# Delete chat

**DELETE** `/v1/compliance/apps/chats/{claude_chat_id}`

Permanently deletes a chat and all of its associated messages and
files. This operation is destructive and cannot be undone.

A chat's remote sessions are deleted first. If that deletion cannot be
confirmed, the request returns a 503 with error code
`chat_delete_remote_sessions_unconfirmed` and leaves the chat unchanged.
You can retry the request.
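
One way to handle this case is to retry only when both the 503 status and that error code are present. The following is a minimal sketch under a few assumptions: the helper name `delete_chat_with_retry`, the attempt limit, and the backoff delays are hypothetical choices, and because the error body's layout is not described on this page, the sketch searches the raw body for the error code string instead of parsing a specific field.

```bash
# Hypothetical helper: delete a chat, retrying only on the documented 503.
# Usage: delete_chat_with_retry CHAT_ID [MAX_ATTEMPTS]
delete_chat_with_retry() {
  local chat_id="$1"
  local max_attempts="${2:-3}"  # assumption: 3 attempts by default
  local delay=2                 # assumption: 2 seconds, doubled after each retry
  local attempt=1 response status body

  while [ "$attempt" -le "$max_attempts" ]; do
    # -w appends the HTTP status code on its own final line.
    response=$(curl -sS -w '\n%{http_code}' \
      "https://api.anthropic.com/v1/compliance/apps/chats/$chat_id" \
      -X DELETE \
      -H 'anthropic-version: 2026-10-21' \
      -H "Authorization: Bearer $ANTHROPIC_COMPLIANCE_API_KEY") || return 1
    status=$(printf '%s\n' "$response" | tail -n 1)
    body=$(printf '%s\n' "$response" | sed '$d')

    case "$status:$body" in
      200:*)
        printf '%s\n' "$body"
        return 0
        ;;
      503:*chat_delete_remote_sessions_unconfirmed*)
        # Assumption: the error code appears verbatim in the response body.
        # The chat is unchanged, so the loop continues and tries again.
        ;;
      *)
        printf 'Delete failed with status %s: %s\n' "$status" "$body" >&2
        return 1
        ;;
    esac

    # Wait before the next attempt, but not after the last one.
    if [ "$attempt" -lt "$max_attempts" ]; then
      sleep "$delay"
      delay=$((delay * 2))
    fi
    attempt=$((attempt + 1))
  done

  echo "Remote session deletion still unconfirmed after $max_attempts attempts" >&2
  return 1
}

# Example call (destructive, so left commented out):
# delete_chat_with_retry "$CLAUDE_CHAT_ID" 5
```

Any other status fails immediately, since this 503 is the only case described here as leaving the chat unchanged and retryable.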

## Path parameters

- `claude_chat_id: string`

  The chat ID (a tagged ID, e.g., `claude_chat_abc123`)

## Headers

- `"anthropic-version": string`

  The version of the Claude API to use. Send an available version on every request. A request that sends any other value, including an empty one, returns a 400 error. This endpoint treats a request that omits this header as version `2023-06-01`; some other Compliance API endpoints return a 400 error instead.

  See [API versions](https://platform.claude.com/docs/en/api/versioning?sdk=http) for the available versions.

- `"x-api-key": optional string`
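
When the version comes from a variable, it can help to check the value before sending the request. curl does not send a custom header that has nothing after the colon, so an empty variable would likely drop `anthropic-version` entirely and this endpoint would fall back to `2023-06-01`. The following minimal sketch guards against that; the variable `ANTHROPIC_VERSION` and the helper `delete_chat` are hypothetical names.

```bash
# Hypothetical helper: refuse to send the request without an explicit version.
# ANTHROPIC_VERSION is an assumed variable name, not one the API defines.
delete_chat() {
  if [ -z "${ANTHROPIC_VERSION:-}" ]; then
    echo "Set ANTHROPIC_VERSION to an available API version" >&2
    return 2
  fi

  # The value is passed through unchecked; an unavailable version returns a 400.
  curl -sS "https://api.anthropic.com/v1/compliance/apps/chats/$1" \
    -X DELETE \
    -H "anthropic-version: $ANTHROPIC_VERSION" \
    -H "Authorization: Bearer $ANTHROPIC_COMPLIANCE_API_KEY"
}

# Example call (destructive, so left commented out):
# ANTHROPIC_VERSION=2026-10-21
# delete_chat "$CLAUDE_CHAT_ID"
```

Always sending the header also keeps the same script pattern usable against the Compliance API endpoints that reject a missing version.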

## Returns

- `type: optional "claude_chat_deleted"`

  Constant string confirming that the chat was deleted

  default: `claude_chat_deleted`

- `claude_chat_id: string`

  The ID of the Claude chat that was deleted

- `id: string`

  **Deprecated**: Use `claude_chat_id` instead; `id` always has the same value.

## Example

```bash
# Requires CLAUDE_CHAT_ID and ANTHROPIC_COMPLIANCE_API_KEY to be set.
curl "https://api.anthropic.com/v1/compliance/apps/chats/$CLAUDE_CHAT_ID" \
    -X DELETE \
    -H 'anthropic-version: 2026-10-21' \
    -H "Authorization: Bearer $ANTHROPIC_COMPLIANCE_API_KEY"
```

### Response (200)

```json
{
  "claude_chat_id": "claude_chat_abc123",
  "id": "claude_chat_abc123",
  "type": "claude_chat_deleted"
}
```
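
A script can confirm which chat was deleted by reading `claude_chat_id` rather than the deprecated `id` field. The following is a minimal sketch that runs against the sample response; the helper name `deleted_chat_id` is hypothetical, and the `sed` pattern assumes the key and its value appear on the same line.

```bash
# Hypothetical helper: print the claude_chat_id value from a response on stdin.
# Assumption: the key and its string value appear on the same line.
deleted_chat_id() {
  sed -n 's/.*"claude_chat_id"[[:space:]]*:[[:space:]]*"\([^"]*\)".*/\1/p'
}

# Sample response body from this page.
response='{
  "claude_chat_id": "claude_chat_abc123",
  "id": "claude_chat_abc123",
  "type": "claude_chat_deleted"
}'

# Compare the returned ID with the ID that was sent in the path.
expected_id="claude_chat_abc123"
if [ "$(printf '%s\n' "$response" | deleted_chat_id)" = "$expected_id" ]; then
  echo "Deleted $expected_id"
fi
```

The check does not depend on `type`, because that field is optional. A JSON parser such as `jq` would be more robust than `sed` where one is available.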