---
title: Delete Code Artifact
url: https://platform.claude.com/docs/en/api/compliance/apps/code/artifacts/delete
---

# Delete Code Artifact

**DELETE** `/v1/compliance/apps/code/artifacts/{artifact_id}`

Permanently deletes a Code Artifact and all its versions. This operation is
destructive and cannot be undone. A 200 response means that deletion has been
initiated and the Artifact has been claimed; content removal completes
asynchronously.

Returns 404 if the Artifact doesn't exist, belongs to another parent
organization, or has already been deleted (a repeated delete). Returns 403
with error code `deletion_not_allowed` instead of the 404 when the server
cannot delete in every organization that the key reaches.
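
A minimal sketch of how a client might tell these outcomes apart. The function name `describe_delete_result` and the labels it prints are hypothetical. The sketch uses `jq` to read the error code from `error.details.error_code` in the error body.

```bash
# Hypothetical helper: map an HTTP status ($1) and response body ($2) to a label.
describe_delete_result() {
  case "$1" in
    200) echo "initiated" ;;  # accepted; content removal finishes asynchronously
    404) echo "not_found" ;;  # missing, other parent organization, or already deleted
    403)
      # The error code is in error.details.error_code when the response carries one.
      case "$(printf '%s' "${2:-}" | jq -r '.error.details.error_code // empty' 2>/dev/null)" in
        deletion_not_allowed) echo "deletion_not_allowed" ;;
        *) echo "forbidden" ;;  # a 403 without that error code
      esac
      ;;
    *) echo "unexpected_status" ;;
  esac
}

describe_delete_result 404 ""  # prints "not_found"
```

The three 404 cases share one status code, so the sketch gives them one label: a 404 on a retry is consistent with an earlier successful delete, but does not prove it.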

## Path parameters

- `artifact_id: string`

  The Artifact ID (tagged ID, e.g., `cart_abc123`)

## Headers

- `"anthropic-version": string`

  The version of the Claude API to use. Send an available version on every request. A request that sends any other value, including an empty one, returns a 400 error. This endpoint treats a request that omits this header as version `2023-06-01`; some other Compliance API endpoints return a 400 error instead.

  See [API versions](https://platform.claude.com/docs/en/api/versioning?sdk=http) for the available versions.

- `"x-api-key": optional string`
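
Because an empty `anthropic-version` value is rejected and an omitted header falls back to `2023-06-01`, a script may want to fail early when its version variable is blank. A minimal sketch, where `version_header` is a hypothetical helper; it checks only that the value is non-empty, not that it is an available version.

```bash
# Hypothetical helper: print the anthropic-version header line for version $1.
# Fails on an empty value; it does not check the list of available versions.
version_header() {
  if [ -z "${1:-}" ]; then
    echo "anthropic-version must not be empty" >&2
    return 1
  fi
  printf 'anthropic-version: %s\n' "$1"
}

version_header 2026-10-21  # prints "anthropic-version: 2026-10-21"
```

The printed line can be passed to `curl` with `-H`.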

## Returns

- `type: "code_artifact_deleted"`

  Constant string confirming deletion

  default: `code_artifact_deleted`

- `code_artifact_id: string`

  The ID of the Artifact that was deleted

- `id: string`

  **Deprecated**: Use `code_artifact_id` instead; `id` always has the same value.

## Example

```bash
# Requires ARTIFACT_ID and ANTHROPIC_COMPLIANCE_API_KEY to be set.
curl "https://api.anthropic.com/v1/compliance/apps/code/artifacts/$ARTIFACT_ID" \
    -X DELETE \
    -H 'anthropic-version: 2026-10-21' \
    -H "Authorization: Bearer $ANTHROPIC_COMPLIANCE_API_KEY"
```

### Response (200)

```json
{
  "code_artifact_id": "cart_xyz789",
  "id": "cart_xyz789",
  "type": "code_artifact_deleted"
}
```
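
A minimal sketch of reading this response: confirm the `type` constant, then take `code_artifact_id` rather than the deprecated `id`. The function name `deleted_artifact_id` is hypothetical, and the pattern matching assumes a flat JSON body like the one above, with each key and its value on the same line.

```bash
# Hypothetical helper: print code_artifact_id from a delete response body ($1).
# Assumption: flat JSON, each key on the same line as its string value.
deleted_artifact_id() {
  # Fail unless the body carries the deletion confirmation constant.
  printf '%s\n' "$1" |
    grep -Eq '"type"[[:space:]]*:[[:space:]]*"code_artifact_deleted"' || return 1
  # Extract the string value of code_artifact_id; the deprecated id is ignored.
  printf '%s\n' "$1" |
    sed -n 's/.*"code_artifact_id"[[:space:]]*:[[:space:]]*"\([^"]*\)".*/\1/p'
}

response='{
  "code_artifact_id": "cart_xyz789",
  "id": "cart_xyz789",
  "type": "code_artifact_deleted"
}'

deleted_artifact_id "$response"  # prints "cart_xyz789"
```

`grep` and `sed` keep the sketch free of extra dependencies; a real JSON parser such as `jq` is more robust for production scripts.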