---
title: Delete file
url: https://platform.claude.com/docs/en/api/compliance/apps/chats/files/delete
---

# Delete file

**DELETE** `/v1/compliance/apps/chats/files/{claude_file_id}`

Permanently deletes a specific file. This is a destructive
operation that cannot be undone.

## Path parameters

- `claude_file_id: string`

  The file ID (tagged ID, e.g., `claude_file_abc123`)
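
Because deletion cannot be undone, a script may want to check the ID and ask for confirmation before it sends the request. The following is a minimal sketch of such a client-side guard. The `confirm_delete` helper is hypothetical, and it lets through IDs that start with `claude_file_` or `claude_proj_file_`, two forms that the file endpoints accept.

```bash
# Hypothetical helper: succeeds only if the ID looks like a tagged file ID
# and the operator retypes it exactly on standard input.
confirm_delete() {
  local file_id="$1"
  local answer=""

  # Allow "claude_file_" or "claude_proj_file_" plus at least one character.
  case "$file_id" in
    claude_file_?*|claude_proj_file_?*) ;;
    *)
      echo "not a tagged file ID: $file_id" >&2
      return 1
      ;;
  esac

  # Prompt on stderr so that stdout stays free for other output.
  printf 'Type %s to confirm permanent deletion: ' "$file_id" >&2
  read -r answer || return 1
  [ "$answer" = "$file_id" ]
}
```

Chaining the guard with `&&`, as in `confirm_delete "$CLAUDE_FILE_ID" && curl ...`, means the request runs only after a successful confirmation.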

## Headers

- `"anthropic-version": string`

  The version of the Claude API to use. Send an available version on every request. A request that sends any other value, including an empty one, returns a 400 error. This endpoint treats a request that omits this header as version `2023-06-01`; some other Compliance API endpoints return a 400 error instead.

  See [API versions](https://platform.claude.com/docs/en/api/versioning?sdk=http) for the available versions.

- `"x-api-key": optional string`
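
One way to follow the versioning rule is to always send a non-empty `anthropic-version` value and branch on the HTTP status. This is a minimal sketch: the `delete_chat_file` helper and the `ANTHROPIC_VERSION` variable are hypothetical, and it assumes that the `2026-10-21` version and bearer-token authentication used in this page's curl example apply to your account.

```bash
# Hypothetical helper: deletes one file and reports the result by HTTP status.
delete_chat_file() {
  local file_id="$1"
  local code=""

  # ANTHROPIC_VERSION is a hypothetical override. The ":-" expansion falls back
  # to an assumed default when the variable is unset or empty.
  local version="${ANTHROPIC_VERSION:-2026-10-21}"

  # Discard the body and capture only the HTTP status code.
  code=$(curl -sS -o /dev/null -w '%{http_code}' -X DELETE \
    "https://api.anthropic.com/v1/compliance/apps/chats/files/$file_id" \
    -H "anthropic-version: $version" \
    -H "Authorization: Bearer $ANTHROPIC_COMPLIANCE_API_KEY") || return 1

  case "$code" in
    200)
      echo "deleted $file_id"
      ;;
    400)
      # An unavailable version is one documented cause of a 400; others may exist.
      echo "400 error: check that version $version is available" >&2
      return 1
      ;;
    *)
      echo "unexpected status $code" >&2
      return 1
      ;;
  esac
}
```

Sending the header explicitly avoids relying on the `2023-06-01` fallback, which some other Compliance API endpoints do not offer.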

## Returns

- `type: optional "claude_file_deleted"`

  Constant string confirming deletion

  default: `claude_file_deleted`

- `claude_file_id: string`

  The ID of the file that was deleted

- `id: string`

  **Deprecated**: Use `claude_file_id` instead; `id` always has the same value.
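
A caller can use these fields to confirm that the intended file was deleted. The sketch below reads `claude_file_id` rather than the deprecated `id`, and treats a missing `type` as its default value. Both helper names are hypothetical. It extracts values with `sed`, which assumes a flat JSON object whose string values contain no escaped quotes; a real JSON parser is the safer choice for anything more complex.

```bash
# Hypothetical helper: prints the string value of key $1 from JSON on stdin.
# Assumption: flat object, no escaped quotes inside values.
json_string() {
  sed -n "s/.*\"$1\"[[:space:]]*:[[:space:]]*\"\([^\"]*\)\".*/\1/p"
}

# Hypothetical helper: succeeds if the response on stdin confirms deletion of ID $1.
verify_deletion() {
  local expected="$1"
  local body="" kind="" deleted_id=""

  body=$(cat)
  kind=$(printf '%s\n' "$body" | json_string type)
  # Read claude_file_id; the id field is deprecated.
  deleted_id=$(printf '%s\n' "$body" | json_string claude_file_id)

  # type is optional, so substitute its default when it is absent.
  [ "${kind:-claude_file_deleted}" = "claude_file_deleted" ] &&
    [ "$deleted_id" = "$expected" ]
}
```

To use it, pipe the response body into the check, as in `curl ... | verify_deletion "$CLAUDE_FILE_ID"`, and inspect the exit status.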

## Example

```bash
# Requires CLAUDE_FILE_ID and ANTHROPIC_COMPLIANCE_API_KEY to be set.
curl "https://api.anthropic.com/v1/compliance/apps/chats/files/$CLAUDE_FILE_ID" \
    -X DELETE \
    -H 'anthropic-version: 2026-10-21' \
    -H "Authorization: Bearer $ANTHROPIC_COMPLIANCE_API_KEY"
```

### Response (200)

```json
{
  "claude_file_id": "claude_file_xyz789",
  "id": "claude_file_xyz789",
  "type": "claude_file_deleted"
}
```