---
title: Delete project
url: https://platform.claude.com/docs/en/api/compliance/apps/projects/delete
---

# Delete project

**DELETE** `/v1/compliance/apps/projects/{project_id}`

Delete a project for compliance purposes.

Hard-deletes the project and all of its associated data, including:

- All project documents and files
- All role assignments
- Knowledge base (if RAG is enabled)
- Sync sources

The project must have no attached chats. If any chats are attached, the request returns a 409 error.
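
Because a 409 means the project still has chats attached, a caller may want to handle it separately from other failures. The following is a minimal sketch that branches on the HTTP status code. The URL, headers, and `ANTHROPIC_COMPLIANCE_API_KEY` variable come from this page; the `delete_project` function name, its messages, and its exit codes are hypothetical.

```bash
# Hypothetical helper: deletes one project and reports the outcome.
# Exit codes (an assumption of this sketch): 0 = deleted,
# 2 = blocked by attached chats, 1 = any other failure.
delete_project() {
  local project_id status
  project_id="$1"

  # Discard the response body and capture only the HTTP status code.
  status=$(curl -s -o /dev/null -w '%{http_code}' \
    "https://api.anthropic.com/v1/compliance/apps/projects/${project_id}" \
    -X DELETE \
    -H 'anthropic-version: 2026-10-21' \
    -H "Authorization: Bearer ${ANTHROPIC_COMPLIANCE_API_KEY}")

  case "$status" in
    200)
      echo "deleted ${project_id}"
      ;;
    409)
      echo "${project_id} still has attached chats" >&2
      return 2
      ;;
    *)
      echo "unexpected status ${status} for ${project_id}" >&2
      return 1
      ;;
  esac
}

# Usage: delete_project claude_proj_abc123
```

A distinct exit code for 409 lets a batch script set those projects aside for follow-up, since the request will keep returning 409 while chats remain attached.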

## Path parameters

- `project_id: string`

  The project ID, as returned by the list endpoint (e.g., `claude_proj_abc123`).

## Headers

- `"anthropic-version": string`

  The version of the Claude API to use. Send an available version on every request. A request that sends any other value, including an empty one, returns a 400 error. This endpoint treats a request that omits this header as version `2023-06-01`; some other Compliance API endpoints return a 400 error instead.

  See [API versions](https://platform.claude.com/docs/en/api/versioning?sdk=http) for the available versions.

- `"x-api-key": optional string`
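
When the `anthropic-version` value comes from a variable, it can help to check it before sending the request. The following minimal sketch refuses to build the header from an empty value. The `version_header` function and the `ANTHROPIC_VERSION` variable are hypothetical names, and the sketch checks only that a value is present, not that it is an available version.

```bash
# Hypothetical helper: prints the anthropic-version header line,
# or fails if no version value was supplied.
version_header() {
  if [ -z "${1:-}" ]; then
    echo "anthropic-version must not be empty" >&2
    return 1
  fi
  printf 'anthropic-version: %s' "$1"
}

# Usage (ANTHROPIC_VERSION is a hypothetical variable name):
#   header=$(version_header "$ANTHROPIC_VERSION") &&
#     curl "https://api.anthropic.com/v1/compliance/apps/projects/$PROJECT_ID" \
#       -X DELETE \
#       -H "$header" \
#       -H "Authorization: Bearer $ANTHROPIC_COMPLIANCE_API_KEY"
```

The check matters with curl in particular: curl does not send a `-H` header that has nothing after the colon, so an unset variable would omit the header and this endpoint would treat the request as version `2023-06-01`.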

## Returns

- `type: optional "claude_project_deleted"`

  Constant string confirming deletion.

  default: `claude_project_deleted`

- `claude_project_id: string`

  The ID of the deleted Claude project.

- `id: string`

  **Deprecated**: Use `claude_project_id` instead; `id` always has the same value.

## Example

```bash
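# PROJECT_ID holds the ID of the project to delete;
# ANTHROPIC_COMPLIANCE_API_KEY holds the key sent as the bearer token.
curl "https://api.anthropic.com/v1/compliance/apps/projects/$PROJECT_ID" \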
    -X DELETE \
    -H 'anthropic-version: 2026-10-21' \
    -H "Authorization: Bearer $ANTHROPIC_COMPLIANCE_API_KEY"
```

### Response (200)

```json
{
  "id": "id",
  "claude_project_id": "claude_project_id",
  "type": "claude_project_deleted"
}
```
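
To confirm that a response refers to the intended project, read `claude_project_id` rather than the deprecated `id` or the optional `type`. The following is a minimal sketch; the `confirm_deleted` function name is hypothetical, and it assumes the key and its value appear on the same line and that the ID contains no escaped quotes.

```bash
# Hypothetical helper: succeeds only if the response body's
# claude_project_id matches the ID that was requested.
confirm_deleted() {
  local expected body actual
  expected="$1"
  body="$2"

  # Extract the string value of claude_project_id.
  # Assumption: key and value share a line and the ID has no escaped quotes.
  actual=$(printf '%s\n' "$body" |
    sed -n 's/.*"claude_project_id"[[:space:]]*:[[:space:]]*"\([^"]*\)".*/\1/p')

  [ -n "$actual" ] && [ "$actual" = "$expected" ]
}

# Usage, with the response body stored in $response:
#   confirm_deleted "$PROJECT_ID" "$response" && echo "confirmed"
```

The `sed` pattern keeps the sketch free of extra dependencies; a JSON parser (for example, `jq -r '.claude_project_id'`) is more robust where one is available.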