---
title: Delete project document
url: https://platform.claude.com/docs/en/api/compliance/apps/projects/documents/delete
---

# Delete project document

**DELETE** `/v1/compliance/apps/projects/documents/{document_id}`

Delete a project document for compliance purposes.

This is a hard delete: the project document is removed permanently.

## Path parameters

- `document_id: string`

  The document ID (a tagged ID, e.g., `claude_proj_doc_abc123`).
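
Because the delete is permanent, it can help to check the ID before placing it in the path. The following is a minimal sketch: `document_delete_url` is a hypothetical helper.

```bash
# Hypothetical helper: print the delete URL for one document ID.
document_delete_url() {
  case "${1:-}" in
    ?*) ;;
    *)
      echo "unexpected document ID: '${1:-}'" >&2
      return 1
      ;;
  esac
  printf 'https://api.anthropic.com/v1/compliance/apps/projects/documents/%s\n' "$1"
}

document_delete_url claude_proj_doc_abc123
```

The check rejects an empty argument, so an unset variable cannot produce a URL with no `{document_id}` segment.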

## Headers

- `"anthropic-version": string`

  The version of the Claude API to use. Send an available version on every request. A request that sends any other value, including an empty one, returns a 400 error. This endpoint treats a request that omits this header as version `2023-06-01`; some other Compliance API endpoints return a 400 error instead.

  See [API versions](https://platform.claude.com/docs/en/api/versioning?sdk=http) for the available versions.

- `"x-api-key": optional string`

## Returns

- `type: "claude_project_document_deleted"`

  Constant string confirming deletion.

  default: `claude_project_document_deleted`

- `claude_project_document_id: string`

  The ID of the deleted project document.

- `id: string`

  **Deprecated**: Use `claude_project_document_id` instead; `id` always has the same value.
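
A client can confirm a deletion from these fields without reading the deprecated `id`. The following is a minimal sketch: `json_string_field` and `confirm_deleted` are hypothetical helpers, the response body is illustrative, and the `sed` extraction assumes a flat JSON object whose string values contain no escaped quotes.

```bash
# Illustrative response body that uses the sample document ID.
response='{
  "id": "claude_proj_doc_abc123",
  "claude_project_document_id": "claude_proj_doc_abc123",
  "type": "claude_project_document_deleted"
}'

# Hypothetical helper: print the string value of key $2 from JSON text $1.
# Assumption: flat object, no escaped quotes inside values.
json_string_field() {
  printf '%s\n' "$1" | sed -n "s/.*\"$2\"[[:space:]]*:[[:space:]]*\"\([^\"]*\)\".*/\1/p"
}

# Hypothetical helper: succeed only if response $1 confirms deletion of document $2.
confirm_deleted() {
  [ "$(json_string_field "$1" type)" = "claude_project_document_deleted" ] &&
    [ "$(json_string_field "$1" claude_project_document_id)" = "$2" ]
}

if confirm_deleted "$response" claude_proj_doc_abc123; then
  echo "deletion confirmed"
fi
```

The `sed` approach avoids extra dependencies; a real JSON parser such as `jq` is the sturdier choice where it is available.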

## Example

```bash
# Permanently delete the document identified by $DOCUMENT_ID.
curl "https://api.anthropic.com/v1/compliance/apps/projects/documents/$DOCUMENT_ID" \
    -X DELETE \
    -H 'anthropic-version: 2026-10-21' \
    -H "Authorization: Bearer $ANTHROPIC_COMPLIANCE_API_KEY"
```

### Response (200)

```json
{
  "id": "id",
  "claude_project_document_id": "claude_project_document_id",
  "type": "claude_project_document_deleted"
}
```
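
By default, curl exits successfully even when the server returns an HTTP error such as a 400, so a script needs to check the status code itself. The following is a minimal sketch that wraps the example request; `delete_project_document` is a hypothetical helper, and treating every status other than 200 as a failure is an assumption.

```bash
# Hypothetical helper: delete document $1 and print the response body on success.
delete_project_document() {
  if [ -z "${1:-}" ] || [ -z "${ANTHROPIC_COMPLIANCE_API_KEY:-}" ]; then
    echo "a document ID and ANTHROPIC_COMPLIANCE_API_KEY are required" >&2
    return 1
  fi

  # -w appends the HTTP status code on its own line after the body.
  out=$(curl -sS -w '\n%{http_code}' \
    "https://api.anthropic.com/v1/compliance/apps/projects/documents/$1" \
    -X DELETE \
    -H 'anthropic-version: 2026-10-21' \
    -H "Authorization: Bearer $ANTHROPIC_COMPLIANCE_API_KEY") || return 1

  # Split the output: the last line is the status, the rest is the body.
  http_code=$(printf '%s\n' "$out" | tail -n 1)
  body=$(printf '%s\n' "$out" | sed '$d')

  # Assumption: any status other than 200 means the delete failed.
  if [ "$http_code" != "200" ]; then
    printf 'delete failed (HTTP %s): %s\n' "$http_code" "$body" >&2
    return 1
  fi
  printf '%s\n' "$body"
}
```

Call it as `delete_project_document "$DOCUMENT_ID"`. Keeping the body on failure preserves the server's error message for logging.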