---
title: Documents
url: https://platform.claude.com/docs/en/api/compliance/apps/projects/documents
---

# Documents

## Get project document content

**GET** `/v1/compliance/apps/projects/documents/{document_id}`

Returns the text content, filename, creation timestamp, and creator of a specific project document.

### Path parameters

- `document_id: string`

  The document ID (tagged ID, e.g., `claude_proj_doc_abc123`)

### Headers

- `"anthropic-version": string`

  The version of the Claude API to use. Send an available version on every request. A request that sends any other value, including an empty one, returns a 400 error. This endpoint treats a request that omits this header as version `2023-06-01`; some other Compliance API endpoints return a 400 error instead.

  See [API versions](https://platform.claude.com/docs/en/api/versioning?sdk=http) for the available versions.

- `"x-api-key": optional string`
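
Because a missing `anthropic-version` header falls back to `2023-06-01` here but fails on some other Compliance API endpoints, a script may want to refuse to run without an explicit version. This is a minimal sketch; the `compliance_get` function and the `API_VERSION` variable are hypothetical names, not part of the API.

```bash
# Hypothetical helper: send a GET request with an explicit API version.
# Assumption: API_VERSION (a hypothetical variable) holds an available version
# and ANTHROPIC_COMPLIANCE_API_KEY is set in the environment.
compliance_get() {
  # Stop early instead of sending a request without a usable version.
  if [ -z "${API_VERSION:-}" ]; then
    echo "API_VERSION is empty or unset" >&2
    return 1
  fi

  # --fail makes curl exit non-zero on HTTP errors such as 400.
  curl --fail --silent --show-error "https://api.anthropic.com$1" \
      -H "anthropic-version: $API_VERSION" \
      -H "Authorization: Bearer $ANTHROPIC_COMPLIANCE_API_KEY"
}

# Usage:
#   API_VERSION=2026-10-21
#   compliance_get "/v1/compliance/apps/projects/documents/$DOCUMENT_ID"
```

The check matters because curl drops a `-H` header that has nothing after the colon, so an empty variable would omit the header rather than trigger the 400 error.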

### Returns

- `id: string`

  Project document identifier (tagged ID)

- `content: string`

  Document text content

- `created_at: string`

  Document creation timestamp

  format: date-time

- `filename: string`

  Document filename

- `user: object or null`

  Document creator information, or `null` if the creator's account has been deleted or the creator is no longer a member of an organization the API key is allowed to read

  - `id: string`

    User identifier (tagged ID)

  - `email_address: string`

    User's email address

### Example

```bash
# Requires DOCUMENT_ID and ANTHROPIC_COMPLIANCE_API_KEY to be set
curl "https://api.anthropic.com/v1/compliance/apps/projects/documents/$DOCUMENT_ID" \
    -H 'anthropic-version: 2026-10-21' \
    -H "Authorization: Bearer $ANTHROPIC_COMPLIANCE_API_KEY"
```

#### Response (200)

```json
{
  "id": "claude_proj_doc_01Qr8StUvWxYzAbCdEfGhJjK",
  "content": "# Design notes\n\n- Item one\n- Item two\n",
  "created_at": "2025-03-12T18:22:41.123456Z",
  "filename": "design-notes.txt",
  "user": {
    "id": "user_01WxYzAbCdEfGhJkMnPqRsTu",
    "email_address": "jane.doe@example.com"
  }
}
```
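
One way to consume this response is to write `content` to disk and report the creator, allowing for `user` being `null`. This is a minimal sketch that assumes `jq` is installed; `save_document`, the `<document_id>.txt` naming scheme, and the `unknown` fallback are hypothetical choices for illustration.

```bash
# Hypothetical helper: save a document's text and print its creator's email.
# Assumptions: jq is installed, the output directory exists, and
# ANTHROPIC_COMPLIANCE_API_KEY is set in the environment.
save_document() {
  local doc_id="$1" out_dir="$2" body

  body=$(curl --fail --silent --show-error \
      "https://api.anthropic.com/v1/compliance/apps/projects/documents/$doc_id" \
      -H 'anthropic-version: 2026-10-21' \
      -H "Authorization: Bearer $ANTHROPIC_COMPLIANCE_API_KEY") || return 1

  # -j writes the decoded string without appending a newline of its own.
  printf '%s' "$body" | jq -j '.content' > "$out_dir/$doc_id.txt"

  # `user` can be null; "unknown" is an illustrative fallback value.
  printf '%s' "$body" | jq -r '.user.email_address // "unknown"'
}

# Usage:
#   save_document "$DOCUMENT_ID" ./export
```

Naming the file after the document ID rather than `filename` avoids collisions if two documents share a filename.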

## Get project document metadata

**GET** `/v1/compliance/apps/projects/documents/{document_id}/metadata`

Returns metadata for a project document, without the content body.

Use the sibling `GET /v1/compliance/apps/projects/documents/{document_id}`
endpoint to fetch the document text. The `md5` and `size_bytes`
fields here are computed over the UTF-8 encoding of that text, so a data
loss prevention (DLP) consumer can deduplicate documents or match hashes
without downloading every document.
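
To match a local file against these fields, compute the same two values over its bytes. This is a minimal sketch that assumes the file is already UTF-8 encoded and that GNU coreutils `md5sum` is available; `fingerprint` is a hypothetical helper name.

```bash
# Hypothetical helper: print "<md5> <size in bytes>" for a local file.
# Assumptions: the file is UTF-8 encoded and GNU md5sum is installed.
fingerprint() {
  local file="$1" hash size
  hash=$(md5sum < "$file" | cut -d' ' -f1)  # lowercase hex digest
  size=$(wc -c < "$file" | tr -d ' ')       # counts bytes, not characters
  printf '%s %s\n' "$hash" "$size"
}

# "café" is 4 characters but 5 bytes in UTF-8 (é is the octal pair 303 251).
tmp=$(mktemp)
printf 'caf\303\251' > "$tmp"
fingerprint "$tmp"
rm -f "$tmp"
```

The comparison is byte for byte, so a different encoding, different line endings, or an extra trailing newline produces a different hash.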

### Path parameters

- `document_id: string`

  The document ID (tagged ID, e.g., `claude_proj_doc_abc123`)

### Headers

- `"anthropic-version": string`

  The version of the Claude API to use. Send an available version on every request. A request that sends any other value, including an empty one, returns a 400 error. This endpoint treats a request that omits this header as version `2023-06-01`; some other Compliance API endpoints return a 400 error instead.

  See [API versions](https://platform.claude.com/docs/en/api/versioning?sdk=http) for the available versions.

- `"x-api-key": optional string`

### Returns

- `id: string`

  Project document identifier (tagged ID)

- `claude_project_id: string`

  The ID of the project this document belongs to

- `created_at: string`

  Document creation timestamp

  format: date-time

- `filename: string`

  Document filename

- `md5: string`

  Lowercase hex MD5 of the document content (UTF-8 encoded). Computed over the `content` field returned by the sibling content endpoint.

- `mime_type: "text/plain"`

  MIME type of the document content, always plain text

  default: text/plain

- `size_bytes: number`

  Size in bytes of the document content (UTF-8 encoded)

- `user: object or null`

  Document creator information, or `null` if the creator's account has been deleted or the creator is no longer a member of an organization the API key is allowed to read

  - `id: string`

    User identifier (tagged ID)

  - `email_address: string`

    User's email address

### Example

```bash
# Requires DOCUMENT_ID and ANTHROPIC_COMPLIANCE_API_KEY to be set
curl "https://api.anthropic.com/v1/compliance/apps/projects/documents/$DOCUMENT_ID/metadata" \
    -H 'anthropic-version: 2026-10-21' \
    -H "Authorization: Bearer $ANTHROPIC_COMPLIANCE_API_KEY"
```

#### Response (200)

```json
{
  "id": "id",
  "claude_project_id": "claude_project_id",
  "created_at": "2019-12-27T18:11:19.117Z",
  "filename": "filename",
  "md5": "md5",
  "mime_type": "text/plain",
  "size_bytes": 0,
  "user": {
    "id": "user_01WxYzAbCdEfGhJkMnPqRsTu",
    "email_address": "jane.doe@example.com"
  }
}
```
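
The metadata response is enough to deduplicate a set of documents before downloading any text. This is a minimal sketch that assumes `jq` is installed and that you already have the document IDs; `unique_documents` is a hypothetical helper, and treating a matching `md5` and `size_bytes` pair as a duplicate is an illustrative choice.

```bash
# Hypothetical helper: print the first document ID seen for each distinct content.
# Assumptions: jq is installed, ANTHROPIC_COMPLIANCE_API_KEY is set, and two
# documents count as duplicates when both md5 and size_bytes match.
unique_documents() {
  local doc_id body

  for doc_id in "$@"; do
    body=$(curl --fail --silent --show-error \
        "https://api.anthropic.com/v1/compliance/apps/projects/documents/$doc_id/metadata" \
        -H 'anthropic-version: 2026-10-21' \
        -H "Authorization: Bearer $ANTHROPIC_COMPLIANCE_API_KEY") || {
      echo "skipping $doc_id: request failed" >&2
      continue
    }

    # Emit "<md5>:<size_bytes> <id>" so the first column is the dedupe key.
    printf '%s' "$body" | jq -r '"\(.md5):\(.size_bytes) \(.id)"'
  done | awk '!seen[$1]++ { print $2 }'  # keep only the first ID per key
}

# Usage:
#   unique_documents "$FIRST_ID" "$SECOND_ID" "$THIRD_ID"
```

MD5 is not collision resistant, so compare the full `content` when a false match would be costly.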

## Delete project document

**DELETE** `/v1/compliance/apps/projects/documents/{document_id}`

Deletes a project document for compliance purposes.

This is a hard delete: the document is removed permanently.

### Path parameters

- `document_id: string`

  The document ID (tagged ID, e.g., `claude_proj_doc_abc123`)

### Headers

- `"anthropic-version": string`

  The version of the Claude API to use. Send an available version on every request. A request that sends any other value, including an empty one, returns a 400 error. This endpoint treats a request that omits this header as version `2023-06-01`; some other Compliance API endpoints return a 400 error instead.

  See [API versions](https://platform.claude.com/docs/en/api/versioning?sdk=http) for the available versions.

- `"x-api-key": optional string`

### Returns

- `type: "claude_project_document_deleted"`

  Constant string confirming deletion.

  default: claude_project_document_deleted

- `claude_project_document_id: string`

  The ID of the project document that was deleted

- `id: string`

  **Deprecated**: Use `claude_project_document_id` instead; `id` always has the same value.

### Example

```bash
# Requires DOCUMENT_ID and ANTHROPIC_COMPLIANCE_API_KEY to be set
curl "https://api.anthropic.com/v1/compliance/apps/projects/documents/$DOCUMENT_ID" \
    -X DELETE \
    -H 'anthropic-version: 2026-10-21' \
    -H "Authorization: Bearer $ANTHROPIC_COMPLIANCE_API_KEY"
```

#### Response (200)

```json
{
  "id": "id",
  "claude_project_document_id": "claude_project_document_id",
  "type": "claude_project_document_deleted"
}
```
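
A script can confirm the deletion by checking `type` and `claude_project_document_id`, rather than the deprecated `id` field. This is a minimal sketch that assumes `jq` is installed; `delete_document` is a hypothetical helper name.

```bash
# Hypothetical helper: delete a document and verify the confirmation body.
# Assumptions: jq is installed and ANTHROPIC_COMPLIANCE_API_KEY is set.
delete_document() {
  local doc_id="$1" body

  body=$(curl --fail --silent --show-error -X DELETE \
      "https://api.anthropic.com/v1/compliance/apps/projects/documents/$doc_id" \
      -H 'anthropic-version: 2026-10-21' \
      -H "Authorization: Bearer $ANTHROPIC_COMPLIANCE_API_KEY") || return 1

  # -e makes jq exit non-zero when the expression evaluates to false.
  printf '%s' "$body" | jq -e --arg id "$doc_id" \
      '.type == "claude_project_document_deleted"
       and .claude_project_document_id == $id' > /dev/null
}

# Usage:
#   delete_document "$DOCUMENT_ID" && echo "deleted $DOCUMENT_ID"
```

Since the deletion is permanent, fetch and store the document content first if you need to retain a copy.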

## Domain types

### Document Retrieve Response

- `DocumentRetrieveResponse object`

  Project document information for compliance responses.

  - `id: string`

    Project document identifier (tagged ID)

  - `content: string`

    Document text content

  - `created_at: string`

    Document creation timestamp

    format: date-time

  - `filename: string`

    Document filename

  - `user: object or null`

    Document creator information, or `null` if the creator's account has been deleted or the creator is no longer a member of an organization the API key is allowed to read

    - `id: string`

      User identifier (tagged ID)

    - `email_address: string`

      User's email address

### Document Delete Response

- `DocumentDeleteResponse object`

  Response for deleting a project document.

  - `type: "claude_project_document_deleted"`

    Constant string confirming deletion.

    default: claude_project_document_deleted

  - `claude_project_document_id: string`

    The ID of the project document that was deleted

  - `id: string`

    **Deprecated**: Use `claude_project_document_id` instead; `id` always has the same value.

### Document Metadata Response

- `DocumentMetadataResponse object`

  Project document metadata for `GET /v1/compliance/apps/projects/documents/{document_id}/metadata`.

  Returns metadata only. Use the sibling endpoint (without `/metadata`)
  to fetch the document text content.

  - `id: string`

    Project document identifier (tagged ID)

  - `claude_project_id: string`

    The ID of the project this document belongs to

  - `created_at: string`

    Document creation timestamp

    format: date-time

  - `filename: string`

    Document filename

  - `md5: string`

    Lowercase hex MD5 of the document content (UTF-8 encoded). Computed over the `content` field returned by the sibling content endpoint.

  - `mime_type: "text/plain"`

    MIME type of the document content, always plain text

    default: text/plain

  - `size_bytes: number`

    Size in bytes of the document content (UTF-8 encoded)

  - `user: object or null`

    Document creator information, or `null` if the creator's account has been deleted or the creator is no longer a member of an organization the API key is allowed to read

    - `id: string`

      User identifier (tagged ID)

    - `email_address: string`

      User's email address