---
title: Download a Claude-generated file
url: https://platform.claude.com/docs/en/api/compliance/apps/chats/generated_files/download
---

# Download a Claude-generated file

**GET** `/v1/compliance/apps/chats/generated-files/{claude_gen_file_id}/content`

Downloads the binary content of a file that the assistant created through tool use.

## Path parameters

- `claude_gen_file_id: string`

  The generated-file ID (e.g., `claude_gen_file_abc123`), as returned in `chat_messages[].generated_files[].id` by `GET /v1/compliance/apps/chats/{claude_chat_id}/messages`. Treat it as an opaque string; this endpoint accepts every ID listed there.
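
The following is a minimal sketch of going from a saved messages response to download URLs. It assumes `jq` is installed, that `chat_messages` is a top-level field of the response, and that some messages may have no `generated_files`. The function names and `messages.json` are hypothetical.

```bash
# Hypothetical helper: read a messages response on stdin, print one ID per line.
# Assumption: chat_messages is top-level. The "?" skips messages whose
# generated_files field is missing or null instead of raising an error.
list_generated_file_ids() {
  jq -r '.chat_messages[].generated_files[]?.id'
}

# Hypothetical helper: place the ID in the path unchanged, without parsing it.
generated_file_url() {
  printf 'https://api.anthropic.com/v1/compliance/apps/chats/generated-files/%s/content\n' "$1"
}

# Usage (messages.json is a hypothetical saved response):
#   list_generated_file_ids < messages.json | while IFS= read -r id; do
#     generated_file_url "$id"
#   done
```

The sketch deliberately does not check for a `claude_gen_file_` prefix, because an opaque ID carries no guarantee about its format.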

## Headers

- `"anthropic-version": string`

  The version of the Claude API to use. Send an available version on every request; any other value, including an empty one, returns a 400 error. If the header is omitted, this endpoint uses version `2023-06-01`, whereas some other Compliance API endpoints return a 400 error.

  See [API versions](https://platform.claude.com/docs/en/api/versioning?sdk=http) for the available versions.

- `"x-api-key": optional string`
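
Because a missing or empty `anthropic-version` behaves differently from a valid one, a script may want to reject a blank value before sending anything. This is a small sketch of such a guard; `version_header` and `API_VERSION` are hypothetical names, and the guard does not check whether the value is an available version.

```bash
# Hypothetical helper: print the header line, or fail if the value is empty.
# It only rejects blank values; the server decides which versions are valid.
version_header() {
  if [ -z "${1:-}" ]; then
    echo "anthropic-version must not be empty" >&2
    return 1
  fi
  printf 'anthropic-version: %s\n' "$1"
}

# Usage (API_VERSION is a hypothetical variable):
#   header="$(version_header "$API_VERSION")" || exit 1
```

The guard is useful with curl in particular: curl does not send a custom header that has nothing after the colon, so a blank variable would drop the header and the request would be treated as version `2023-06-01`.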

## Example

```bash
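# The response is binary, so write it to a file (the output name is arbitrary).
curl "https://api.anthropic.com/v1/compliance/apps/chats/generated-files/$CLAUDE_GEN_FILE_ID/content" \
    -H 'anthropic-version: 2026-10-21' \
    -H "Authorization: Bearer $ANTHROPIC_COMPLIANCE_API_KEY" \
    --output downloaded_file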
```
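
By default, curl saves the response body even when the server returns an error such as a 400. One way to avoid mistaking an error body or a partial transfer for the file is sketched here, using the same URL and headers as the request above. The function name, its arguments, and the temporary-file approach are assumptions for illustration.

```bash
# Hypothetical helper: download_generated_file <claude_gen_file_id> <dest_path>
download_generated_file() {
  local file_id="$1" dest="$2" tmp

  # Create the temporary file next to the destination so mv is a rename.
  tmp="$(mktemp "${dest}.XXXXXX")" || return 1

  # --fail makes curl exit non-zero on HTTP status 400 or above.
  if curl --fail --silent --show-error --output "$tmp" \
      -H 'anthropic-version: 2026-10-21' \
      -H "Authorization: Bearer $ANTHROPIC_COMPLIANCE_API_KEY" \
      "https://api.anthropic.com/v1/compliance/apps/chats/generated-files/$file_id/content"; then
    mv "$tmp" "$dest"
  else
    # Discard the incomplete download and leave any existing dest untouched.
    rm -f "$tmp"
    return 1
  fi
}

# Usage (the destination name is hypothetical):
#   download_generated_file "$CLAUDE_GEN_FILE_ID" ./downloaded_file
```

The destination path appears only after a successful transfer, so later steps in a script can rely on the function's exit status.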