---
title: Download artifact content
url: https://platform.claude.com/docs/en/api/compliance/apps/artifacts/download
---

# Download artifact content

**GET** `/v1/compliance/apps/artifacts/{artifact_version_id}/content`

Download the content of an artifact version for compliance purposes.

Returns the full text content of the artifact version.

## Path parameters

- `artifact_version_id: string`

  The artifact version ID (a tagged ID, e.g., `claude_artifact_version_abc123`).
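
The ID is interpolated directly into the request path, so an empty or malformed value changes which URL is requested. The following is a minimal sketch of a client-side check. The `artifact_content_url` helper is hypothetical.

```bash
# Hypothetical helper: print the content URL for an artifact version ID.
artifact_content_url() {
  local id="${1-}"
  # Reject an empty ID or one containing a slash.
  if [[ -z "$id" || "$id" == */* ]]; then
    echo "invalid artifact version ID: '$id'" >&2
    return 1
  fi
  printf 'https://api.anthropic.com/v1/compliance/apps/artifacts/%s/content\n' "$id"
}
```

For example, `artifact_content_url claude_artifact_version_abc123` prints the full URL, while an empty argument or one containing `/` returns a nonzero status.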

## Headers

- `"anthropic-version": string`

  The version of the Claude API to use. Send an available version on every request. A request that sends any other value, including an empty one, returns a 400 error. This endpoint treats a request that omits this header as version `2023-06-01`; some other Compliance API endpoints return a 400 error instead.

  See [API versions](https://platform.claude.com/docs/en/api/versioning?sdk=http) for the available versions.

- `"x-api-key": optional string`

## Example

```bash
curl "https://api.anthropic.com/v1/compliance/apps/artifacts/$ARTIFACT_VERSION_ID/content" \
    -H 'anthropic-version: 2026-10-21' \
    -H "Authorization: Bearer $ANTHROPIC_COMPLIANCE_API_KEY"
```
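
The request above prints the response body to standard output, even when the server returns an error such as a 400. The following is a minimal sketch that saves the content to a file only when the request succeeds. The `download_artifact` helper and its arguments are hypothetical, and it assumes the response body is the artifact text itself and can be written to disk unchanged.

```bash
# Hypothetical helper: download_artifact <artifact_version_id> <output_file>
download_artifact() {
  local id="$1" out="$2" tmp
  tmp="$(mktemp)" || return 1

  # --fail makes curl exit nonzero on HTTP status 400 or above.
  # Assumption: the response body is the artifact text, saved as-is.
  if curl --fail --silent --show-error \
      "https://api.anthropic.com/v1/compliance/apps/artifacts/${id}/content" \
      -H 'anthropic-version: 2026-10-21' \
      -H "Authorization: Bearer ${ANTHROPIC_COMPLIANCE_API_KEY}" \
      --output "$tmp"; then
    mv "$tmp" "$out"
  else
    local rc=$?
    # Discard any partial download and pass curl's exit status to the caller.
    rm -f "$tmp"
    return "$rc"
  fi
}
```

For example, `download_artifact "$ARTIFACT_VERSION_ID" artifact.txt` writes the content to `artifact.txt` (a hypothetical filename). Downloading to a temporary file first means a failed or interrupted request does not overwrite an earlier copy.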