---
title: Download Code Artifact Content
url: https://platform.claude.com/docs/en/api/compliance/apps/code/artifacts/download
---

# Download Code Artifact Content

**GET** `/v1/compliance/apps/code/artifacts/{artifact_id}/content`

Streams an Artifact's current content as the response body, in chunks with no `Content-Length`.

For a Claude Doc (an Artifact whose `artifact_type` is `claude_docs`), the request must set `multi_file_format=zip`, and the content is the Doc's text as a ZIP archive of Word files. That ZIP has no `files.json`. It holds one Word file per text tab, in tab order, named `NN-<tab id>.docx`, where `NN` counts from `01`. A Doc with one text tab gets one file, `01-document.docx`.

For a Claude Sheet (an Artifact whose `artifact_type` is `claude_sheets`), the request must also set `multi_file_format=zip`, and the content is the Sheet's data as a ZIP archive that holds one .xlsx file, named `01-<id>.xlsx`, where `<id>` is an opaque identifier. That ZIP has no `files.json` either. The .xlsx file has all of the Sheet's tabs and, when the Sheet has dropdowns, one more hidden tab that lists their options. It leaves out charts, conditional formatting and comments, among other things. A formula that an .xlsx file cannot hold is written as its result. If the Sheet's formulas cannot be calculated in time, every formula has `#VALUE!` in place of its result.
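
These two ZIPs have no index, and their file names start with a numeric prefix. A minimal sketch that lists the exported files by their numeric prefix; `list_exports` is a hypothetical helper, not part of the API:

```bash
# Hypothetical helper: reads ZIP entry names on stdin, keeps the NN-prefixed
# .docx and .xlsx files, and sorts them numerically by that prefix.
# Only the file name part of each entry is matched and printed.
list_exports() {
  sed 's|.*/||' | grep -E '^[0-9]+-.+\.(docx|xlsx)$' | sort -t- -k1,1n
}
```

With Info-ZIP `unzip`, `unzip -Z1 doc.zip | list_exports` would print a Doc's Word files in tab order (`doc.zip` is a placeholder name).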

For any other Artifact, the download is the latest version. When the request sets `multi_file_format=zip` and the latest version has more than one file, the response is a ZIP archive of those files. Some Artifacts keep content outside their versions' files, such as data saved while people use them and files uploaded separately from a version. A single-file download does not include that content. A ZIP archive of a version's files includes it only if the archive's index, `files.json`, lists it.
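
These rules decide when the query parameter is needed. A minimal sketch that builds the request URL, assuming the caller already knows the Artifact's `artifact_type`; `content_url` and its third argument are hypothetical:

```bash
# Hypothetical helper. Usage: content_url ARTIFACT_ID ARTIFACT_TYPE [yes|no]
# Assumption: ARTIFACT_TYPE was obtained earlier by the caller.
content_url() {
  base="https://api.anthropic.com/v1/compliance/apps/code/artifacts/$1/content"
  case "$2" in
    claude_docs|claude_sheets) want_zip=yes ;;   # required for these types
    *)                         want_zip="${3:-no}" ;;  # caller's choice
  esac
  if [ "$want_zip" = yes ]; then
    printf '%s?multi_file_format=zip\n' "$base"
  else
    printf '%s\n' "$base"
  fi
}
```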

Response headers:

- `Content-Type`: `application/zip` for a ZIP archive, otherwise the stored MIME type.
- `Content-Disposition: attachment; filename*=utf-8''<name>` (RFC 5987): `<name>` is `{artifact_id}.zip` for a ZIP archive, otherwise `{artifact_id}.txt`, whatever the content is.
- `Cache-Control: no-store, private`.
- `Content-MD5` (base64), when available: it is always present on a Claude Doc's or a Claude Sheet's ZIP, present on a single file only when that file is stored uncompressed, and never present on a ZIP archive of a version's files. Check the body against it when present.
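
A minimal sketch of the `Content-MD5` check, assuming GNU coreutils and response headers saved to a file with curl's `--dump-header`; `check_md5` is a hypothetical helper:

```bash
# Hypothetical helper. Usage: check_md5 HEADERS_FILE BODY_FILE
# Prints "absent", "match" or "mismatch"; returns 1 only on a mismatch.
# Assumption: GNU coreutils (base64 -d, md5sum) are installed.
check_md5() {
  # Header names are case-insensitive, and saved header lines end in CRLF.
  expected=$(grep -i '^content-md5:' "$1" | tail -n 1 | cut -d: -f2 | tr -d ' \r')
  if [ -z "$expected" ]; then
    echo absent
    return 0
  fi
  # Decode the base64 digest to hex so it is comparable with md5sum output.
  want=$(printf '%s' "$expected" | base64 -d | od -An -v -tx1 | tr -d ' \n')
  got=$(md5sum < "$2" | cut -d' ' -f1)
  if [ "$want" = "$got" ]; then
    echo match
  else
    echo mismatch
    return 1
  fi
}
```

An `absent` result says nothing about integrity; it only means this check does not apply to the response.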

Errors specific to this download:

- `404`: the Artifact doesn't exist, or the API key cannot read it.
- `400` with `error.details.error_code` `cmek_key_disabled`: the organization's customer-managed encryption key can't be used, for example because it is disabled or revoked. Retry once the key can be used again.
- `503`: the content can't be produced right now. Wait the number of seconds in the `Retry-After` header, or retry with backoff when it is absent.
- `422` with `multi_file_unavailable`: the Artifact is a Claude Doc or a Claude Sheet and the request does not set `multi_file_format=zip`, or the latest version cannot be returned as a single file. Add the parameter when the error's message says to.
- `422` with `file_set_unavailable`: the request sets `multi_file_format=zip`, the Artifact is neither a Claude Doc nor a Claude Sheet, and one of the latest version's files has a path the API cannot export. Do not retry.
- `422` with `document_unavailable`: for a Claude Doc, Claude Docs has no document it can export, for example because the Doc has no text tab or is in the trash. For a Claude Sheet, nothing can be returned as an .xlsx file, for example because the Sheet is in the trash. Retrying will not help unless that changes.
- `422` with `document_too_large`: the Doc's or the Sheet's export is over 16 MiB. Do not retry.
- `422` with `cmek_org_unsupported`: the organization uses customer-managed encryption keys and the export can't be served for it right now. Try again later, and contact Anthropic support if this continues.
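
The list above can be sketched as a lookup from status and error code to a next step. This assumes the `422` codes arrive in `error.details.error_code`, as the `400` code does. The helper names, the action labels and the backoff schedule (doubling, capped at 60 seconds) are illustrative choices, not API behavior:

```bash
# Hypothetical helper. Usage: next_step HTTP_STATUS [ERROR_CODE]
# Assumption: ERROR_CODE comes from error.details.error_code for 400 and 422.
next_step() {
  case "$1:${2:-}" in
    503:*)                      echo wait-and-retry ;;
    404:*)                      echo check-id-and-access ;;
    400:cmek_key_disabled)      echo retry-when-key-usable ;;
    422:cmek_org_unsupported)   echo retry-later ;;
    422:multi_file_unavailable) echo follow-error-message ;;
    422:document_unavailable)   echo stop-until-artifact-changes ;;
    422:file_set_unavailable|422:document_too_large) echo stop ;;
    *)                          echo unknown ;;
  esac
}

# Hypothetical helper. Usage: retry_delay RETRY_AFTER_VALUE ATTEMPT
# Uses Retry-After when it is a number of seconds; otherwise falls back to
# 2^ATTEMPT seconds, capped at 60 (an illustrative schedule).
retry_delay() {
  case "$1" in
    ''|*[!0-9]*)
      if [ "$2" -ge 6 ]; then echo 60; else echo $((1 << $2)); fi ;;
    *) echo "$1" ;;
  esac
}
```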

An error after the download has started stops the body early, with the `200` status already sent. For example, this happens when a file stored compressed is too large once decompressed. A download that runs past a time limit stops the same way, so a large ZIP archive can end early, for example on a slow connection. For a single file with no `Content-MD5`, the only sign is a transfer that aborts before its last chunk, so treat a download that aborts this way as failed.
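
One way to avoid keeping a truncated body is to write to a temporary name and rename it only when curl exits cleanly. A minimal sketch, using the same headers as this page's example request; `fetch_artifact` and the `.part` and `.headers` suffixes are hypothetical:

```bash
# Hypothetical helper. Usage: fetch_artifact URL OUTPUT_FILE
# Assumption: ANTHROPIC_COMPLIANCE_API_KEY is set in the environment.
fetch_artifact() {
  part="$2.part"
  if curl --fail --silent --show-error \
      -H 'anthropic-version: 2026-10-21' \
      -H "Authorization: Bearer $ANTHROPIC_COMPLIANCE_API_KEY" \
      --dump-header "$2.headers" \
      --output "$part" \
      "$1"; then
    # curl exited 0: no HTTP error and no aborted transfer was reported.
    mv "$part" "$2"
  else
    # HTTP error or aborted transfer: discard whatever was written.
    rm -f "$part"
    return 1
  fi
}
```

The sketch treats any non-zero exit status as a failure rather than matching one code, since curl can report an aborted transfer in more than one way (exit code 18, partial file, is one of them).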

A ZIP archive of a version's files holds one top-level folder, named for the Artifact. That folder holds an index, `files.json`, and, under `files/`, the version's files that the archive includes. The index is written last, so treat an archive as incomplete if it cannot be opened or has no `files.json` in its top-level folder.
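
A minimal sketch of that completeness check, assuming Info-ZIP `unzip`; `archive_complete` is a hypothetical helper. It applies only to an archive of a version's files, since a Doc's or a Sheet's ZIP has no index:

```bash
# Hypothetical helper. Usage: archive_complete ARCHIVE.zip
# Assumption: Info-ZIP unzip (-t tests the archive, -Z1 lists entry names).
archive_complete() {
  # An archive that cannot be opened or tested counts as incomplete.
  unzip -tq "$1" >/dev/null 2>&1 || return 1
  # Match files.json directly inside the top-level folder only, so a file
  # with the same name under files/ does not count as the index.
  unzip -Z1 "$1" | grep -Eq '^[^/]+/files\.json$'
}
```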

An archive can leave out some of the version's files, even all of them, and the response is still a `200`. Read `files` and `omitted_files` in the index to see which of them the archive holds and which it leaves out. An archive that holds no file has no `files/` folder. An Artifact can also keep content outside the version's files, and neither field shows when that is left out.
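
A minimal sketch that summarizes the two fields, assuming `jq` is installed and the index has been extracted; `report_omitted` and its output format are hypothetical:

```bash
# Hypothetical helper. Usage: report_omitted PATH/TO/files.json
# Prints the two counts, then the original_path of each omitted file.
# Assumption: jq is installed.
report_omitted() {
  jq -r '"held: \(.files | length), omitted: \(.omitted_files | length)",
         (.omitted_files[] | .original_path)' "$1"
}
```

An omitted count of zero covers only the version's files, not content kept outside them.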

`files.json` includes these fields:

- `artifact_id`: the Artifact ID, as in the request.
- `version_id`: null.
- `title`: the title of the version in the archive, or that version's ID when no title is kept.
- `created_at`: when the version was published (RFC 3339, UTC), or null when that is not known.
- `files`: one entry for each file under `files/`, with `original_path` (the file's path in the version), `exported_as` (its path in the archive), `sha256` (lowercase hex), `size_bytes` (before compression) and `mime_type`. `exported_as` is the top-level folder, then `files/`, then `original_path`, except that a name that could not be saved or opened safely on every operating system is changed. For that reason, use `exported_as`, not `original_path`, to find a file in the archive.
- `omitted_files`: the version's files left out of the archive, each with `original_path`, `sha256`, `size_bytes` and `mime_type`. Some Artifacts are made from an Artifact type, which is itself an Artifact and holds files shared by everything made from it, such as the app that displays every Slides deck. Those shared files can be left out when an organization other than the Artifact's owns the type, as Anthropic does for its built-in types, or when the type has access rules the API does not recognize. Any other file the version points to in another Artifact can also be left out.
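
A ZIP archive of a version's files has no `Content-MD5`, but the `sha256` values in `files` allow a per-file check. A minimal sketch, assuming `jq`, GNU `sha256sum` and an archive that has already been extracted; `verify_files` is a hypothetical helper:

```bash
# Hypothetical helper. Usage: verify_files EXTRACT_DIR/TOP_FOLDER/files.json
# Assumption: jq and GNU sha256sum are installed.
verify_files() {
  # exported_as starts with the top-level folder, so paths are resolved
  # from the directory that contains that folder.
  root=$(dirname "$(dirname "$1")")
  count=$(jq '.files | length' "$1") || return 1
  # sha256sum -c fails on empty input, and an archive may hold no files.
  if [ "$count" -eq 0 ]; then
    return 0
  fi
  jq -r '.files[] | "\(.sha256)  \(.exported_as)"' "$1" |
    (cd "$root" && sha256sum --check --quiet --strict -)
}
```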

`files` and `omitted_files` together list at most 21,000 files, none over 32 MiB, and the `size_bytes` of the files in `files` add up to at most 1 GiB.
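
In bytes, 32 MiB is 33,554,432 and 1 GiB is 1,073,741,824. A minimal sketch that checks an index against these bounds as a sanity test, assuming `jq`; `within_limits` is a hypothetical helper:

```bash
# Hypothetical helper. Usage: within_limits PATH/TO/files.json
# Returns 0 when the index stays within the stated bounds.
# Assumption: jq 1.5 or later is installed.
within_limits() {
  jq -e '
    (.files + .omitted_files) as $listed
    | ($listed | length) <= 21000
      and all($listed[]; .size_bytes <= 33554432)
      and ([.files[].size_bytes] | add // 0) <= 1073741824
  ' "$1" >/dev/null
}
```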

For a Claude Data dashboard (`claude_dashboards`) or a Claude Motion film (`claude_motion`), the ZIP archive also has the Artifact's content. For a dashboard, that is its page, its queries, the rows that editors saved and saved query results. For a film, that is its code, its text, the changes that editors made and a list of its media files. The content is in `files/_data.jsonl`, with one JSON object per line, each with a `type`:

- A `record` line has `collection`, `key` and `data`.
- The `end` line comes last and has `whole`.

The file is cut short at 30 MiB, at about 10,000 records or after a time limit, and the response is still a `200`. A dashboard's saved query results are cut first, then its saved rows. A film's list of media files is cut first, then its code and editors' changes. If records may be missing, the file is named `files/_data.partial.jsonl` and `whole` is `false`. These limits can change.
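
Since a cut-short file still arrives with a `200`, a client has to look at the file name and the `end` line. A minimal sketch, assuming `jq` and an extracted archive; `data_is_whole` is a hypothetical helper:

```bash
# Hypothetical helper. Usage: data_is_whole EXTRACT_DIR/TOP_FOLDER
# Assumption: jq is installed.
data_is_whole() {
  data="$1/files/_data.jsonl"
  # A partial export is named _data.partial.jsonl, so this path is missing.
  [ -f "$data" ] || return 1
  # The last line must be the end line, and "whole" must not be false.
  tail -n 1 "$data" | jq -e '.type == "end" and .whole != false' >/dev/null
}
```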

The file has only the current content, which can change without a new version. It omits earlier versions, a dashboard's drafts and a film's other variants. It can hold material that a film doesn't show.

The file also omits uploaded files, although a record can hold an uploaded file's address or a small image, font or sound. It omits each person's private content, other organizations' saved results and any collection that the app doesn't export.

Records can identify people, and saved query results contain rows fetched with one member's access to a data source. The format of `collection`, `key` and `data` is app-specific and can change without notice. Ignore unknown types and fields.
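
A reader that selects the line types it knows ignores new ones automatically. A minimal sketch that counts `record` lines per `collection` without looking at `data`, assuming `jq`; `count_records` is a hypothetical helper:

```bash
# Hypothetical helper. Usage: count_records PATH/TO/_data.jsonl
# Prints one JSON object that maps each collection to its record count.
# Assumption: jq 1.5 or later is installed.
count_records() {
  # select() skips the end line and any unknown type. tostring keeps the key
  # valid even if collection is not a string, since its format can change.
  jq -ncS 'reduce (inputs | select(.type == "record")) as $r
             ({}; .[$r.collection | tostring] += 1)' "$1"
}
```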

## Path parameters

- `artifact_id: string`

  The Artifact ID (tagged ID, e.g., `cart_abc123`).

## Query parameters

- `multi_file_format: optional string`

  Set to `zip`, its only value. A Claude Doc downloads only this way, as a ZIP archive of Word files, one per text tab. So does a Claude Sheet, as a ZIP archive that holds one .xlsx file. For any other Artifact, a latest version with more than one file comes back as a ZIP archive of its files with an index, `files.json`. Otherwise the latest version can still come back as a single file, so check whether the file name in `Content-Disposition` ends in `.zip`.
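
A minimal sketch of that file name check, assuming response headers saved with curl's `--dump-header` and the `filename*=utf-8''<name>` form described on this page; `is_zip_download` is a hypothetical helper:

```bash
# Hypothetical helper. Usage: is_zip_download HEADERS_FILE
# Returns 0 when the Content-Disposition file name ends in .zip.
# Assumption: the header uses the filename*=utf-8''<name> form.
is_zip_download() {
  name=$(grep -i '^content-disposition:' "$1" | tail -n 1 | tr -d '\r' |
    sed -e "s/.*filename\*=utf-8''//" -e 's/;.*//')
  case "$name" in
    *.zip) return 0 ;;
    *)     return 1 ;;
  esac
}
```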

## Headers

- `"anthropic-version": string`

  The version of the Claude API to use. Send an available version on every request. A request that sends any other value, including an empty one, returns a 400 error. This endpoint treats a request that omits this header as version `2023-06-01`; some other Compliance API endpoints return a 400 error instead.

  See [API versions](https://platform.claude.com/docs/en/api/versioning?sdk=http) for the available versions.

- `"x-api-key": optional string`

## Example

```bash
curl https://api.anthropic.com/v1/compliance/apps/code/artifacts/$ARTIFACT_ID/content \
    -H 'anthropic-version: 2026-10-21' \
    -H "Authorization: Bearer $ANTHROPIC_COMPLIANCE_API_KEY"
```