---
title: Download Code Artifact Version Content
url: https://platform.claude.com/docs/en/api/compliance/apps/code/artifacts/retrieve_version
---

# Download Code Artifact Version Content

**GET** `/v1/compliance/apps/code/artifacts/{artifact_id}/versions/{version_id}`

Streams the content of one version of an Artifact as the response body, in chunks with no `Content-Length`. With `multi_file_format=zip`, a version with more than one file comes back as a ZIP archive of its files. The exception is a version of a Claude Doc or a Claude Sheet (an Artifact whose `artifact_type` is `claude_docs` or `claude_sheets`), which never comes back as a ZIP archive.

Some Artifacts keep content outside their versions' files, such as data saved while people use them and files uploaded separately from a version. A download of a version does not include that content, and a ZIP archive's index, `files.json`, does not list it.

Response headers:

- `Content-Type`: `application/zip` for a ZIP archive, otherwise the stored MIME type.
- `Content-Disposition`: `attachment; filename*=utf-8''<name>` (RFC 5987). `<name>` is `{artifact_id}-{version_id}.zip` for a ZIP archive, otherwise `{artifact_id}-{version_id}.txt`, whatever the content is.
- `Cache-Control`: `no-store, private`.
- `Content-MD5` (base64), when available: sent only for a single file stored uncompressed, so it is never on a ZIP archive. Check the body against it when present.
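
A minimal sketch of the `Content-MD5` check, assuming the response headers were saved to a file (for example with `curl -D`), the header value is the base64 encoding of the binary MD5 digest, and GNU coreutils is available. `verify_md5` is a hypothetical helper name.

```bash
# Hypothetical helper. Usage: verify_md5 HEADERS_FILE BODY_FILE
# Returns 0 on a match, 1 on a mismatch, 2 when there is no Content-MD5 header.
verify_md5() {
  local expected_b64 expected_hex actual_hex
  # Header names are case-insensitive, and header lines end in CRLF.
  expected_b64=$(tr -d '\r' < "$1" | awk 'tolower($1) == "content-md5:" { print $2 }')
  [ -n "$expected_b64" ] || return 2
  # Assumption: the value is base64 of the 16-byte digest. Convert it to hex.
  expected_hex=$(printf '%s' "$expected_b64" | base64 -d | od -An -v -tx1 | tr -d ' \n')
  actual_hex=$(md5sum < "$2" | cut -d ' ' -f 1)
  [ "$expected_hex" = "$actual_hex" ]
}
```

A missing header gets its own return code because it is expected for ZIP archives and for files stored compressed, and does not mean the body is corrupt.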

Errors specific to this download:

- `404`: the Artifact doesn't exist or the API key cannot read it, or the version is no longer kept. Older versions are dropped as new ones are published, so list the Artifact's versions again. You also get this when the organization's customer-managed encryption key can't be used. Retry once the key can be used again.
- `503`: the content can't be served right now, for example because its upload is still in progress or was abandoned. Retry with backoff.
- `422` with `error.details.error_code` `multi_file_unavailable`: the version cannot be returned as a single file, for example because it has more than one file. Add `multi_file_format=zip` when the error's message says to. A Claude Doc's or a Claude Sheet's version with more than one file gets this error with or without `multi_file_format=zip`, because it holds only the web page that displays the Doc or the Sheet. Download the Doc's text or the Sheet's data with `GET /v1/compliance/apps/code/artifacts/{artifact_id}/content?multi_file_format=zip`.
- `422` with `file_set_unavailable`: the request sets `multi_file_format=zip`, the version has more than one file, and one of them has a path the API cannot export. Do not retry.
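
These errors can be sketched as a small decision table. The helper `next_action` and the action labels it prints are hypothetical, and the sketch assumes the caller has already read the status code, `error.details.error_code` and the Artifact's `artifact_type`.

```bash
# Hypothetical helper. Usage: next_action STATUS [ERROR_CODE] [ARTIFACT_TYPE]
# Prints an illustrative action label. The labels are not part of the API.
next_action() {
  case "$1:${2:-}" in
    404:*)
      # The version may have been dropped, so list the versions again.
      echo "relist-versions" ;;
    503:*)
      echo "retry-with-backoff" ;;
    422:multi_file_unavailable)
      case "${3:-}" in
        # Docs and Sheets get this error with or without multi_file_format=zip.
        claude_docs|claude_sheets) echo "use-content-endpoint" ;;
        *) echo "add-zip-if-message-says-to" ;;
      esac ;;
    422:file_set_unavailable)
      echo "do-not-retry" ;;
    *)
      echo "unhandled" ;;
  esac
}
```

The status code alone does not separate the causes of a `404`, so a client may also want to retry later when the organization uses a customer-managed encryption key.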

An error that occurs after the download has started ends the body early, with the `200` status already sent. This happens, for example, when a file stored compressed is too large once decompressed. A download that runs past a time limit stops the same way, so a large ZIP archive can end early on a slow connection. For a single file with no `Content-MD5`, the only sign is a transfer that aborts before its last chunk, so treat such a download as failed.
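
One way to avoid keeping a truncated body is to write to a temporary file and rename it only when the transfer finishes. This sketch relies on `curl` exiting with a nonzero code when a transfer aborts (for example, 18 for a partial file). The helper `download_or_discard` and the `.part` and `.headers` suffixes are hypothetical, and the request headers are copied from this page's example.

```bash
# Hypothetical helper. Usage: download_or_discard URL OUTPUT_FILE
download_or_discard() {
  local url=$1 out=$2
  # --fail makes HTTP errors (400 and above) exit nonzero. An aborted
  # transfer also exits nonzero, even after a 200 status.
  if curl --fail --silent --show-error \
      -H 'anthropic-version: 2026-10-21' \
      -H "Authorization: Bearer $ANTHROPIC_COMPLIANCE_API_KEY" \
      -D "$out.headers" -o "$out.part" "$url"; then
    mv "$out.part" "$out"
  else
    # Drop the partial body so it is never mistaken for a full download.
    rm -f "$out.part"
    return 1
  fi
}
```

`--fail` also discards the error body, so a client that needs `error.details.error_code` has to read that body another way.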

A ZIP archive of a version's files holds one top-level folder, named for the Artifact and version. That folder holds an index, `files.json`, and, under `files/`, the version's files that the archive includes. The index is written last, so treat an archive as incomplete if it cannot be opened or has no `files.json` in its top-level folder.
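
A minimal sketch of that completeness check, assuming the Info-ZIP `unzip` tool is installed. `archive_is_complete` is a hypothetical helper name.

```bash
# Hypothetical helper. Usage: archive_is_complete ARCHIVE_ZIP
# Returns 0 only if the archive opens and its top-level folder has files.json.
archive_is_complete() {
  # -t tests the archive and fails on a truncated or unreadable one.
  unzip -tq "$1" > /dev/null 2>&1 || return 1
  # -Z1 lists entry names, one per line. The pattern allows exactly one folder.
  unzip -Z1 "$1" | grep -Eq '^[^/]+/files\.json$'
}
```

Matching exactly one folder keeps a version's own file named `files.json`, which sits under `files/`, from being mistaken for the index.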

An archive can leave out some of the version's files, even all of them, and the response is still a `200`. Read `files` and `omitted_files` in the index to see which of them the archive holds and which it leaves out. An archive that holds no file has no `files/` folder. An Artifact can also keep content outside the version's files, and neither field shows when that is left out.
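
Because a `200` does not mean every file was exported, a client can read the index after extracting the archive. This sketch assumes `jq` is installed. `list_omitted` is a hypothetical helper name.

```bash
# Hypothetical helper. Usage: list_omitted PATH_TO_FILES_JSON
# Prints each omitted path. Returns 0 if none were omitted, 1 if some were,
# and 2 if the index cannot be read.
list_omitted() {
  local count
  count=$(jq '.omitted_files | length' "$1") || return 2
  jq -r '.omitted_files[]?.original_path' "$1"
  [ "$count" -eq 0 ]
}
```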

`files.json` includes these fields:

- `artifact_id`: the Artifact ID, as in the request.
- `version_id`: the version ID, as in the request.
- `title`: the title of the version in the archive, or that version's ID when no title is kept.
- `created_at`: when the version was published (RFC 3339, UTC), or null when that is not known.
- `files`: one entry for each file under `files/`, with `original_path` (the file's path in the version), `exported_as` (its path in the archive), `sha256` (lowercase hex), `size_bytes` (before compression) and `mime_type`. `exported_as` is the top-level folder, then `files/`, then `original_path`, except that a name that could not be saved or opened safely on every operating system is changed. Use `exported_as`, not `original_path`, to find a file in the archive.
- `omitted_files`: the version's files left out of the archive, each with `original_path`, `sha256`, `size_bytes` and `mime_type`. Some Artifacts are made from an Artifact type, which is itself an Artifact and holds files shared by everything made from it, such as the app that displays every Slides deck. Those shared files can be left out when an organization other than the Artifact's owns the type, as Anthropic does for its built-in types, or when the type has access rules the API does not recognize. Any other file the version points to in another Artifact can also be left out.
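
The `sha256` and `exported_as` fields are enough to verify an extracted archive. A minimal sketch, assuming `jq` and GNU `sha256sum` are installed and the archive was extracted into a directory without renaming anything. `verify_extracted` is a hypothetical helper name.

```bash
# Hypothetical helper. Usage: verify_extracted EXTRACT_DIR PATH_TO_FILES_JSON
# EXTRACT_DIR is the directory that contains the archive's top-level folder.
verify_extracted() {
  local root=$1 index=$2 count
  count=$(jq '.files | length' "$index") || return 1
  # An archive can hold no files, and sha256sum rejects an empty checklist.
  [ "$count" -gt 0 ] || return 0
  # Build "<hash>  <path>" lines from exported_as, the path in the archive.
  jq -r '.files[] | "\(.sha256)  \(.exported_as)"' "$index" |
    (cd "$root" && sha256sum --check --quiet --strict -)
}
```

The check fails if any listed file is missing or its hash differs. It says nothing about `omitted_files`, which are not in the archive.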

`files` and `omitted_files` together list at most 21,000 files, none over 32 MiB, and the `size_bytes` of the files in `files` add up to at most 1 GiB.
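
As a sanity check on an index, these limits can be written out in bytes (32 MiB is 33,554,432 bytes and 1 GiB is 1,073,741,824 bytes). This sketch assumes `jq` is installed, and `index_within_limits` is a hypothetical helper name.

```bash
# Hypothetical helper. Usage: index_within_limits PATH_TO_FILES_JSON
# jq -e exits 0 when the expression is true and 1 when it is false.
# The count and per-file limits cover both lists. The total covers only files.
index_within_limits() {
  jq -e '(.files + .omitted_files) as $all
    | ($all | length) <= 21000
      and ($all | all(.size_bytes <= 33554432))
      and (([.files[].size_bytes] | add // 0) <= 1073741824)' "$1" > /dev/null
}
```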

## Path parameters

- `artifact_id: string`

  The Artifact ID (a tagged ID, e.g., `cart_abc123`).

- `version_id: string`

  Opaque version identifier from the Artifact's `versions` list.

## Query parameters

- `multi_file_format: optional string`

  Set to `zip`, its only value, to ask for a ZIP archive with an index, `files.json`, when a version cannot be returned as a single file, such as when it has more than one file. Any other version can still come back as a single file, so check whether the file name in `Content-Disposition` ends in `.zip`. A Claude Doc's or a Claude Sheet's version never comes back as a ZIP.
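
A minimal sketch of the file name check, assuming the response headers were saved to a file (for example with `curl -D`) and `Content-Disposition` has the `filename*=utf-8''<name>` form this endpoint documents. `is_zip_response` is a hypothetical helper name.

```bash
# Hypothetical helper. Usage: is_zip_response HEADERS_FILE
# Returns 0 when the file name in Content-Disposition ends in .zip.
is_zip_response() {
  local name
  # Assumption: the header carries filename*=utf-8''<name>.
  name=$(tr -d '\r' < "$1" |
    sed -n "s/^[Cc]ontent-[Dd]isposition:.*filename\*=utf-8''\([^;]*\).*/\1/p")
  case "$name" in
    *.zip) return 0 ;;
    *) return 1 ;;
  esac
}
```

The file name is a safer signal than `Content-Type`, because a single file is sent with its stored MIME type, which could itself be `application/zip`.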

## Headers

- `"anthropic-version": string`

  The version of the Claude API to use. Send an available version on every request. A request that sends any other value, including an empty one, returns a 400 error. This endpoint treats a request that omits this header as version `2023-06-01`; some other Compliance API endpoints return a 400 error instead.

  See [API versions](https://platform.claude.com/docs/en/api/versioning?sdk=http) for the available versions.

- `"x-api-key": optional string`

## Example

```bash
# Streams the version's content to standard output.
curl "https://api.anthropic.com/v1/compliance/apps/code/artifacts/$ARTIFACT_ID/versions/$VERSION_ID" \
    -H 'anthropic-version: 2026-10-21' \
    -H "Authorization: Bearer $ANTHROPIC_COMPLIANCE_API_KEY"
```
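
The same request can ask for a ZIP archive and save the body and headers to files. In this sketch, `download_version_zip` and the output file names are hypothetical, and the IDs are assumed to need no URL encoding.

```bash
# Hypothetical helper. Usage: download_version_zip ARTIFACT_ID VERSION_ID
download_version_zip() {
  local base="https://api.anthropic.com/v1/compliance/apps/code/artifacts"
  # The URL is quoted so the shell does not treat "?" as a glob.
  # The body can still be a single file, so the output name stays neutral.
  curl --fail "$base/$1/versions/$2?multi_file_format=zip" \
      -H 'anthropic-version: 2026-10-21' \
      -H "Authorization: Bearer $ANTHROPIC_COMPLIANCE_API_KEY" \
      -D "$1-$2.headers" \
      -o "$1-$2.download"
}
```

Call it as `download_version_zip "$ARTIFACT_ID" "$VERSION_ID"`, then read `Content-Disposition` in the saved headers to see whether the body is a ZIP archive.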