---
title: Download file content
url: https://platform.claude.com/docs/en/api/compliance/apps/chats/files/download
---

# Download file content

**GET** `/v1/compliance/apps/chats/files/{claude_file_id}/content`

Downloads the binary content of a file referenced in chat messages.

An image file created on or after December 15, 2026 (UTC) downloads as the original
file, in its own format, with any embedded metadata such as location or Content
Credentials. An image file created before that date, or one whose original is
unavailable, usually downloads as a JPEG copy, which may be resized and does not
include this metadata.
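
Because an image can arrive either in its original format or as a JPEG copy, a client may want to choose the file extension from the downloaded bytes rather than from the original file name. The following is a minimal sketch that checks the leading signature bytes. The `image_extension` helper is hypothetical, and the set of formats it recognizes is an assumption, not a list of formats the API supports.

```bash
# Hypothetical helper: print a file extension based on a file's leading bytes.
# Assumption: only JPEG, PNG, GIF, and WebP are of interest; anything else is "bin".
image_extension() {
  local magic
  # Read the first 12 bytes as one continuous lowercase hex string.
  magic=$(head -c 12 "$1" | od -An -v -tx1 | tr -d ' \n')
  case "$magic" in
    ffd8ff*)                  echo jpg ;;   # JPEG start-of-image marker
    89504e470d0a1a0a*)        echo png ;;   # PNG signature
    474946383[79]61*)         echo gif ;;   # "GIF87a" or "GIF89a"
    52494646????????57454250) echo webp ;;  # "RIFF", 4 size bytes, "WEBP"
    *)                        echo bin ;;   # unrecognized format
  esac
}
```

A `jpg` result alone does not show whether the file is an original or a copy, since the original may itself have been a JPEG.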

## Path parameters

- `claude_file_id: string`

  The file ID, a tagged ID such as `claude_file_abc123`. This parameter also accepts the ID of any `project_file` returned by a project's attachments endpoint.
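
Chat file IDs and `project_file` IDs go in the same path segment. As a minimal sketch, the hypothetical `file_content_url` helper builds the request URL for either kind of ID, assuming the ID contains only URL-safe characters and needs no escaping.

```bash
# Hypothetical helper: build the download URL for a chat file or project_file ID.
# Assumption: the ID needs no percent-encoding.
file_content_url() {
  printf 'https://api.anthropic.com/v1/compliance/apps/chats/files/%s/content\n' "$1"
}

file_content_url claude_file_abc123
# prints https://api.anthropic.com/v1/compliance/apps/chats/files/claude_file_abc123/content
```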

## Headers

- `"anthropic-version": string`

  The version of the Claude API to use. Send an available version on every request. A request whose value is not an available version, including an empty value, returns a 400 error. If the header is omitted, this endpoint uses version `2023-06-01`; some other Compliance API endpoints return a 400 error instead.

  See [API versions](https://platform.claude.com/docs/en/api/versioning?sdk=http) for the available versions.

- `"x-api-key": optional string`
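
When the version comes from a shell variable, an empty value is easy to miss: curl does not send a header that has nothing after the colon, so this endpoint would treat the request as version `2023-06-01` rather than reject it. A minimal guard might look like the following; the `version_header` helper is hypothetical, and it checks only that the value is non-empty, not that it is an available version.

```bash
# Hypothetical helper: print the anthropic-version header line,
# or fail if the value is missing or empty.
version_header() {
  if [ -z "${1:-}" ]; then
    echo "anthropic-version must not be empty" >&2
    return 1
  fi
  printf 'anthropic-version: %s\n' "$1"
}

version_header 2026-10-21
# prints anthropic-version: 2026-10-21
```

A script can capture the result with `header=$(version_header "$version") || exit 1` and then pass `-H "$header"` to curl.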

## Example

```bash
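# The response is binary, so write it to a file instead of the terminal.
curl "https://api.anthropic.com/v1/compliance/apps/chats/files/$CLAUDE_FILE_ID/content" \
    -H 'anthropic-version: 2026-10-21' \
    -H "Authorization: Bearer $ANTHROPIC_COMPLIANCE_API_KEY" \
    --output "$CLAUDE_FILE_ID"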
```
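
By default, curl treats an HTTP error such as a 400 as a completed transfer, so an error body could be saved as if it were the file. The sketch below keeps the output only when the request succeeds. The `download_file` helper and the `.part` suffix are hypothetical, and it assumes that a successful download returns status 200.

```bash
# Hypothetical helper: download_file FILE_ID OUTPUT_PATH
download_file() {
  local id="$1" out="$2" code
  # Write the body to a temporary path and capture the HTTP status code.
  code=$(curl -sS -o "$out.part" -w '%{http_code}' \
    "https://api.anthropic.com/v1/compliance/apps/chats/files/$id/content" \
    -H 'anthropic-version: 2026-10-21' \
    -H "Authorization: Bearer $ANTHROPIC_COMPLIANCE_API_KEY") || {
    rm -f "$out.part"  # curl itself failed, e.g. a network error
    return 1
  }
  # Assumption: a successful download returns 200.
  if [ "$code" = "200" ]; then
    mv "$out.part" "$out"
  else
    echo "Download failed with HTTP $code:" >&2
    cat "$out.part" >&2  # show the error body instead of saving it
    rm -f "$out.part"
    return 1
  fi
}
```

For example, `download_file "$CLAUDE_FILE_ID" download.bin` creates `download.bin` on success and returns a non-zero status otherwise.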