---
title: Files
url: https://platform.claude.com/docs/en/api/compliance/apps/chats/files
---

# Files

## Get file metadata

**GET** `/v1/compliance/apps/chats/files/{claude_file_id}`

Retrieves metadata for a file referenced in chat messages, without
downloading the file content. Use the sibling `/content` endpoint to
download the bytes.

### Path parameters

- `claude_file_id: string`

  The file ID (a tagged ID, e.g., `claude_file_abc123`). This parameter also accepts the `id` of any `project_file` that a project's attachments endpoint returns.

### Headers

- `"anthropic-version": string`

  The version of the Claude API to use. Send an available version on every request. A request that sends any other value, including an empty one, returns a 400 error. This endpoint treats a request that omits this header as version `2023-06-01`; some other Compliance API endpoints return a 400 error instead.

  See [API versions](https://platform.claude.com/docs/en/api/versioning?sdk=http) for the available versions.

- `"x-api-key": optional string`
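
Because this endpoint falls back to `2023-06-01` when the version header is missing, it can help to fail early instead of sending an unpinned request. The following is a minimal sketch of such a guard. The `compliance_get` function and the `ANTHROPIC_VERSION` variable are hypothetical names; the base URL and `Authorization` header match the curl examples on this page.

```bash
# Hypothetical helper: GET a Compliance API path with a pinned API version.
# ANTHROPIC_VERSION is an assumed variable name, not one the API defines.
compliance_get() {
  # curl omits a header whose value is empty, so an empty version would
  # silently become a request with no version header. Refuse to send it.
  if [ -z "${ANTHROPIC_VERSION:-}" ]; then
    echo 'ANTHROPIC_VERSION must be set to an available version' >&2
    return 2
  fi

  # --fail makes curl exit non-zero on HTTP 400 and above.
  curl --silent --show-error --fail \
    -H "anthropic-version: $ANTHROPIC_VERSION" \
    -H "Authorization: Bearer $ANTHROPIC_COMPLIANCE_API_KEY" \
    "https://api.anthropic.com$1"
}
```

For example, set `ANTHROPIC_VERSION=2026-10-21` and call `compliance_get "/v1/compliance/apps/chats/files/$CLAUDE_FILE_ID"`.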

### Returns

- `id: string`

  File ID

- `claude_chat_ids: array of string`

  IDs of the chats this file is attached to. A file can be referenced by messages across multiple chats.

- `created_at: string`

  File creation timestamp

  format: date-time

- `filename: string or null`

  Display name of the file, if set

- `md5: string or null`

  Lowercase hex MD5 of the file's preferred downloadable variant, as recorded at upload time. Null when no stored hash is available. The sibling `/content` endpoint also sets a `Content-MD5` header (base64 per RFC 1864) computed over the exact served bytes; when the two disagree, the header is authoritative.

- `message_ids: array of string`

  IDs of the chat messages this file is attached to. A file can be referenced by multiple messages.

- `mime_type: string or null`

  MIME type of the file's preferred downloadable variant (e.g., `application/pdf`). May be null for files with no downloadable content (e.g., code-interpreter outputs).

- `purview_sensitivity_labels: Found or NotApplicable or Unreadable or NotChecked or null`

  The Microsoft Purview sensitivity labels that the file had when it was uploaded. Always null for a project file, and null whenever no answer is available, for example because Anthropic had not enabled this field for the organization when the file was uploaded.

  Only `found` with an empty `labels` array means that the file had no label. `found` alone does not mean that the file had a label, so a rule that looks for labeled files must check the entries of `labels`, not only `type`. Treat a `type` that you do not recognize as an unknown result.

  The values come from unsigned text inside the file, so treat them as a signal to alert on, not as proof of how the file is classified.

  - `Found object`

    The file's labels were read. If `labels` is empty, every place where a file of this type can store a label was read, and the file has no label other than ones marked disabled or removed.

    - `type: optional "found"`

      default: found

    - `labels: optional array of object`

      The labels that the file applies, in no particular order: at most 16, and no two with the same `label_id` and `entra_tenant_id`. A non-empty list may be incomplete, because part of the file could not be read, the file names more than 16 labels, or an ID in the file is not a GUID.

      - `label_id: string`

        ID of the label in Microsoft Purview, a lowercase GUID.

      - `entra_tenant_id: optional string or null`

        Directory (tenant) ID of the Microsoft Entra tenant that the label belongs to, a lowercase GUID. Null or absent when the file does not name exactly one tenant for the label, or names something that is not a GUID.

      - `has_protection: optional boolean or null`

        Whether the file says that the label encrypts it. Null or absent when the file does not say.

      - `label_name: optional string or null`

        The name that the file gives the label, at most 256 characters. Returned only in file metadata and on the files of chat messages, not in the Activity Feed. It can differ from the label's display name in Microsoft Purview, so use `label_id` to look up the display name. Null or absent when no name was recorded, for example because the file stores no usable name or was uploaded before Anthropic began recording names.

      - `set_at: optional string or null`

        When the file says the label was applied, in UTC and whole seconds. Null or absent when it gives no time that can be read.

        format: date-time

  - `NotApplicable object`

    Labels are not read from files of this type, whether or not such a file could hold one.

    - `type: optional "not_applicable"`

      default: not_applicable

  - `Unreadable object`

    No label could be read because of the file itself, for example because it is damaged or in an older Office format such as `.doc`.

    - `type: optional "unreadable"`

      default: unreadable

  - `NotChecked object`

    The labels were not read, or the read did not complete, for a reason unrelated to the file's content, such as a timeout.

    - `type: optional "not_checked"`

      default: not_checked

- `size_bytes: number or null`

  Size in bytes of the file's preferred downloadable variant, if known
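
The rules for `purview_sensitivity_labels` reduce to three outcomes: labeled, unlabeled, or unknown. A minimal sketch of that decision follows, assuming the metadata response is saved to a file and `jq` is installed. The function names are hypothetical, and treating an absent `type` or an absent `labels` array as unknown is a conservative assumption, not documented behavior.

```bash
# Hypothetical helper: map a result type and a label count to an outcome.
label_status() {
  case "$1:$2" in
    found:0)      echo unlabeled ;;  # the only case that means "no label"
    found:[1-9]*) echo labeled ;;    # at least one entry in labels
    # null, not_applicable, unreadable, not_checked, unrecognized types,
    # and (by assumption) found without a labels array
    *)            echo unknown ;;
  esac
}

# Hypothetical helper: read both inputs from a saved metadata response.
label_status_of() {
  label_status \
    "$(jq -r '.purview_sensitivity_labels.type // "null"' "$1")" \
    "$(jq -r '.purview_sensitivity_labels.labels
              | if type == "array" then length else "absent" end' "$1")"
}
```

The catch-all branch means that a `type` you do not recognize is reported as `unknown` rather than mistaken for an unlabeled file.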

### Example

```bash
curl "https://api.anthropic.com/v1/compliance/apps/chats/files/$CLAUDE_FILE_ID" \
    -H 'anthropic-version: 2026-10-21' \
    -H "Authorization: Bearer $ANTHROPIC_COMPLIANCE_API_KEY"
```

#### Response (200)

```json
{
  "id": "claude_file_xyz789",
  "filename": "quarterly_report.pdf",
  "mime_type": "application/pdf",
  "size_bytes": 1048576,
  "md5": "5d41402abc4b2a76b9719d911017c592",
  "created_at": "2024-01-15T10:30:00Z",
  "message_ids": [
    "claude_chat_msg_abc123"
  ],
  "claude_chat_ids": [
    "claude_chat_def456"
  ],
  "purview_sensitivity_labels": null
}
```

## Delete file

**DELETE** `/v1/compliance/apps/chats/files/{claude_file_id}`

Permanently deletes a specific file. This is a destructive
operation that cannot be undone.

### Path parameters

- `claude_file_id: string`

  The file ID (a tagged ID, e.g., `claude_file_abc123`)

### Headers

- `"anthropic-version": string`

  The version of the Claude API to use. Send an available version on every request. A request that sends any other value, including an empty one, returns a 400 error. This endpoint treats a request that omits this header as version `2023-06-01`; some other Compliance API endpoints return a 400 error instead.

  See [API versions](https://platform.claude.com/docs/en/api/versioning?sdk=http) for the available versions.

- `"x-api-key": optional string`

### Returns

- `type: optional "claude_file_deleted"`

  Constant string confirming deletion

  default: claude_file_deleted

- `claude_file_id: string`

  The ID of the file that was deleted

- `id: string`

  **Deprecated**: Use `claude_file_id` instead; `id` always has the same value.

### Example

```bash
curl "https://api.anthropic.com/v1/compliance/apps/chats/files/$CLAUDE_FILE_ID" \
    -X DELETE \
    -H 'anthropic-version: 2026-10-21' \
    -H "Authorization: Bearer $ANTHROPIC_COMPLIANCE_API_KEY"
```

#### Response (200)

```json
{
  "claude_file_id": "claude_file_xyz789",
  "id": "claude_file_xyz789",
  "type": "claude_file_deleted"
}
```
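
Because a deletion cannot be undone, an interactive script might ask for confirmation before sending the request. This is a minimal sketch of one way to do that; the `delete_file` function and the retype-the-ID check are hypothetical client-side additions, not part of the API.

```bash
# Hypothetical helper: delete a file only after its ID is typed back.
delete_file() {
  local file_id answer
  file_id=$1

  # Prompt on stderr so that stdout carries only the API response.
  printf 'Permanently delete %s? Type the file ID to confirm: ' "$file_id" >&2
  read -r answer || answer=

  if [ -z "$file_id" ] || [ "$answer" != "$file_id" ]; then
    echo 'Aborted; no request was sent.' >&2
    return 1
  fi

  # --fail makes curl exit non-zero on HTTP 400 and above.
  curl --silent --show-error --fail -X DELETE \
    -H 'anthropic-version: 2026-10-21' \
    -H "Authorization: Bearer $ANTHROPIC_COMPLIANCE_API_KEY" \
    "https://api.anthropic.com/v1/compliance/apps/chats/files/$file_id"
}
```

To record what was deleted, read `claude_file_id` from the response rather than the deprecated `id`, for example with `delete_file "$CLAUDE_FILE_ID" | jq -r '.claude_file_id'`.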

## Download file content

**GET** `/v1/compliance/apps/chats/files/{claude_file_id}/content`

Downloads the binary content of a file referenced in chat messages.

An image file created on or after December 15, 2026 (UTC) downloads as the original
file, in its own format, with any embedded metadata such as location or Content
Credentials. An older image file, or one whose original is unavailable, usually
downloads as a JPEG copy, which may be resized and has no such metadata.
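
A client can use the `created_at` value from the file metadata to anticipate which variant of an image it is likely to receive. A minimal sketch, assuming `created_at` is a UTC timestamp in the form `2024-01-15T10:30:00Z`; the `expected_image_variant` function and its output strings are hypothetical.

```bash
# Hypothetical helper: predict the variant served for an image file.
# Assumes the timestamp is in UTC and starts with YYYY-MM-DD.
expected_image_variant() {
  local day
  # Turn the date part into a number such as 20240115 for comparison.
  day=$(printf '%s' "$1" | cut -c1-10 | tr -d '-')

  if [ "$day" -ge 20261215 ]; then
    echo original
  else
    echo jpeg-copy
  fi
}
```

The result is only a prediction: a newer image whose original is unavailable usually downloads as a JPEG copy too, so inspect the downloaded file before relying on its embedded metadata.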

### Path parameters

- `claude_file_id: string`

  The file ID (a tagged ID, e.g., `claude_file_abc123`). This parameter also accepts the `id` of any `project_file` that a project's attachments endpoint returns.

### Headers

- `"anthropic-version": string`

  The version of the Claude API to use. Send an available version on every request. A request that sends any other value, including an empty one, returns a 400 error. This endpoint treats a request that omits this header as version `2023-06-01`; some other Compliance API endpoints return a 400 error instead.

  See [API versions](https://platform.claude.com/docs/en/api/versioning?sdk=http) for the available versions.

- `"x-api-key": optional string`

### Example

```bash
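# The response is binary, so write it to a file (named after the file ID here).
curl "https://api.anthropic.com/v1/compliance/apps/chats/files/$CLAUDE_FILE_ID/content" \
    -H 'anthropic-version: 2026-10-21' \
    -H "Authorization: Bearer $ANTHROPIC_COMPLIANCE_API_KEY" \
    --output "$CLAUDE_FILE_ID"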
```
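
This endpoint's `Content-MD5` header is base64, while the metadata `md5` field is lowercase hex, so the header needs decoding before it can be compared with a hex digest. The following is a minimal sketch that checks a download against the header, which is the authoritative value. It assumes GNU coreutils (`base64`, `od`, `md5sum`), and the function names are hypothetical.

```bash
# Hypothetical helper: convert a base64 digest to lowercase hex.
md5_base64_to_hex() {
  printf '%s' "$1" | base64 -d | od -An -v -tx1 | tr -d ' \n'
}

# Hypothetical helper: print the last Content-MD5 value in a header dump.
# Header names are case-insensitive, and lines end in CRLF.
content_md5_header() {
  tr -d '\r' < "$1" |
    awk -F': *' 'tolower($1) == "content-md5" { v = $2 } END { print v }'
}

# Hypothetical helper: succeed only if the header exists and matches the body.
verify_download() {
  local expected actual
  expected=$(md5_base64_to_hex "$(content_md5_header "$1")")
  actual=$(md5sum < "$2" | cut -d' ' -f1)
  [ -n "$expected" ] && [ "$expected" = "$actual" ]
}

# Hypothetical helper: download file ID $1 to path $2, then verify it.
download_file() {
  curl --silent --show-error --fail \
    --dump-header "$2.headers" --output "$2" \
    -H 'anthropic-version: 2026-10-21' \
    -H "Authorization: Bearer $ANTHROPIC_COMPLIANCE_API_KEY" \
    "https://api.anthropic.com/v1/compliance/apps/chats/files/$1/content" &&
    verify_download "$2.headers" "$2"
}
```

Checking against the header rather than the stored `md5` avoids false alarms when the served bytes differ from those hashed at upload time.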

## Domain types

### File Retrieve Response

- `FileRetrieveResponse object`

  File metadata for `GET /v1/compliance/apps/chats/files/{claude_file_id}`.

  Returns metadata only. Use the sibling `/content` endpoint to download
  the file bytes.

  - `id: string`

    File ID

  - `claude_chat_ids: array of string`

    IDs of the chats this file is attached to. A file can be referenced by messages across multiple chats.

  - `created_at: string`

    File creation timestamp

    format: date-time

  - `filename: string or null`

    Display name of the file, if set

  - `md5: string or null`

    Lowercase hex MD5 of the file's preferred downloadable variant, as recorded at upload time. Null when no stored hash is available. The sibling `/content` endpoint also sets a `Content-MD5` header (base64 per RFC 1864) computed over the exact served bytes; when the two disagree, the header is authoritative.

  - `message_ids: array of string`

    IDs of the chat messages this file is attached to. A file can be referenced by multiple messages.

  - `mime_type: string or null`

    MIME type of the file's preferred downloadable variant (e.g., `application/pdf`). May be null for files with no downloadable content (e.g., code-interpreter outputs).

  - `purview_sensitivity_labels: Found or NotApplicable or Unreadable or NotChecked or null`

    The Microsoft Purview sensitivity labels that the file had when it was uploaded. Always null for a project file, and null whenever no answer is available, for example because Anthropic had not enabled this field for the organization when the file was uploaded.

    Only `found` with an empty `labels` array means that the file had no label. `found` alone does not mean that the file had a label, so a rule that looks for labeled files must check the entries of `labels`, not only `type`. Treat a `type` that you do not recognize as an unknown result.

    The values come from unsigned text inside the file, so treat them as a signal to alert on, not as proof of how the file is classified.

    - `Found object`

      The file's labels were read. If `labels` is empty, every place where a file of this type can store a label was read, and the file has no label other than ones marked disabled or removed.

      - `type: optional "found"`

        default: found

      - `labels: optional array of object`

        The labels that the file applies, in no particular order: at most 16, and no two with the same `label_id` and `entra_tenant_id`. A non-empty list may be incomplete, because part of the file could not be read, the file names more than 16 labels, or an ID in the file is not a GUID.

        - `label_id: string`

          ID of the label in Microsoft Purview, a lowercase GUID.

        - `entra_tenant_id: optional string or null`

          Directory (tenant) ID of the Microsoft Entra tenant that the label belongs to, a lowercase GUID. Null or absent when the file does not name exactly one tenant for the label, or names something that is not a GUID.

        - `has_protection: optional boolean or null`

          Whether the file says that the label encrypts it. Null or absent when the file does not say.

        - `label_name: optional string or null`

          The name that the file gives the label, at most 256 characters. Returned only in file metadata and on the files of chat messages, not in the Activity Feed. It can differ from the label's display name in Microsoft Purview, so use `label_id` to look up the display name. Null or absent when no name was recorded, for example because the file stores no usable name or was uploaded before Anthropic began recording names.

        - `set_at: optional string or null`

          When the file says the label was applied, in UTC and whole seconds. Null or absent when it gives no time that can be read.

          format: date-time

    - `NotApplicable object`

      Labels are not read from files of this type, whether or not such a file could hold one.

      - `type: optional "not_applicable"`

        default: not_applicable

    - `Unreadable object`

      No label could be read because of the file itself, for example because it is damaged or in an older Office format such as `.doc`.

      - `type: optional "unreadable"`

        default: unreadable

    - `NotChecked object`

      The labels were not read, or the read did not complete, for a reason unrelated to the file's content, such as a timeout.

      - `type: optional "not_checked"`

        default: not_checked

  - `size_bytes: number or null`

    Size in bytes of the file's preferred downloadable variant, if known
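
Because `label_name` can be absent or differ from the display name in Microsoft Purview, an alerting rule is likely more reliable when it matches on `label_id`. A minimal sketch, assuming `jq` is installed, the response is saved to a file, and a hypothetical watchlist file holds one lowercase GUID per line; the function names are also hypothetical.

```bash
# Hypothetical helper: print each label_id in a saved metadata response.
# Prints nothing when the field is null or has no labels array.
label_ids() {
  jq -r '(.purview_sensitivity_labels.labels // [])[] | .label_id' "$1"
}

# Hypothetical helper: print the IDs on stdin that appear in the watchlist.
# -F compares literal strings and -x requires the whole line to match.
watched_labels() {
  grep -Fx -f "$1"
}
```

For example, `label_ids metadata.json | watched_labels watchlist.txt` exits non-zero when nothing matches. No match is not proof that the file lacks a watched label, since a non-empty `labels` list may be incomplete.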

### File Delete Response

- `FileDeleteResponse object`

  Response for deleting a compliance file.

  - `type: optional "claude_file_deleted"`

    Constant string confirming deletion

    default: claude_file_deleted

  - `claude_file_id: string`

    The ID of the file that was deleted

  - `id: string`

    **Deprecated**: Use `claude_file_id` instead; `id` always has the same value.
