---
title: Generated Files
url: https://platform.claude.com/docs/en/api/compliance/apps/chats/generated_files
---

# Generated Files

## Get Claude-generated file metadata

**GET** `/v1/compliance/apps/chats/generated-files/{claude_gen_file_id}`

Returns metadata for a file the assistant created via tool use.

Use the sibling `/content` endpoint to download the bytes.

### Path parameters

- `claude_gen_file_id: string`

  The generated-file id (e.g., `claude_gen_file_abc123`) as returned in `chat_messages[].generated_files[].id` from `GET /v1/compliance/apps/chats/{claude_chat_id}/messages`. Treat it as an opaque string; every id listed there is accepted.
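
To collect valid ids, read them out of a chat's messages. This is a minimal sketch, assuming `jq` is installed and the response has the `chat_messages[].generated_files[].id` shape. The function name `list_generated_file_ids` is hypothetical, and the sketch reads a single response without handling any pagination the messages endpoint may use.

```bash
# Hypothetical helper: prints one generated-file id per line for a chat.
# Assumptions: jq is installed, and one response holds all the messages.
list_generated_file_ids() {
  local chat_id="$1"
  curl --fail --silent --show-error \
      "https://api.anthropic.com/v1/compliance/apps/chats/$chat_id/messages" \
      -H 'anthropic-version: 2026-10-21' \
      -H "Authorization: Bearer $ANTHROPIC_COMPLIANCE_API_KEY" |
    # `[]?` skips messages whose generated_files is null or missing.
    jq -r '.chat_messages[].generated_files[]?.id'
}
```

Call it as `list_generated_file_ids "$CLAUDE_CHAT_ID"` and pass each printed id through unchanged.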

### Headers

- `"anthropic-version": string`

  The version of the Claude API to use. Send an available version on every request. A request that sends any other value, including an empty one, returns a 400 error. This endpoint treats a request that omits this header as version `2023-06-01`; some other Compliance API endpoints return a 400 error instead.

  See [API versions](https://platform.claude.com/docs/en/api/versioning?sdk=http) for the available versions.

- `"x-api-key": optional string`

### Returns

- `id: string`

  Opaque generated-file id, e.g., `claude_gen_file_abc123`.

- `claude_chat_id: string or null`

  The chat this generated file belongs to. When several chats use the file, this is the id of one of them. Null when no chat is recorded for the file.

- `created_at: string or null`

  File creation timestamp. Null when unavailable.

  format: date-time

- `filename: string`

  Display name of the generated file.

- `md5: string or null`

  Lowercase hex MD5 of the stored file. Null when no stored hash is available. The sibling `/content` endpoint also sets a `Content-MD5` header (base64 per RFC 1864) computed over the exact served bytes.

- `mime_type: string or null`

  MIME type of the stored file. Null when unavailable.

- `size_bytes: number or null`

  Size in bytes of the stored file. Null when unavailable.
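
The `md5` field and the `Content-MD5` header encode a 16-byte MD5 digest differently (hex and base64), so they cannot be compared as raw strings. A minimal conversion sketch, assuming a `base64` command that accepts `-d`; the name `content_md5_to_hex` is hypothetical:

```bash
# Hypothetical helper: converts a base64 Content-MD5 value to lowercase hex.
# Assumption: `base64 -d` decodes, as in GNU coreutils.
content_md5_to_hex() {
  # Decode to 16 raw bytes, dump them as hex, then strip spaces and newlines.
  printf '%s' "$1" | base64 -d | od -An -v -tx1 | tr -d ' \n'
}

# The MD5 digest of the 5-byte string "hello".
content_md5_to_hex 'XUFAKrxLKna5cZ2REBfFkg=='
# prints 5d41402abc4b2a76b9719d911017c592
```

The `md5` field describes the stored file and may be null, while `Content-MD5` covers the exact served bytes, so the header is the more direct check for a download.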

### Example

```bash
curl "https://api.anthropic.com/v1/compliance/apps/chats/generated-files/$CLAUDE_GEN_FILE_ID" \
    -H 'anthropic-version: 2026-10-21' \
    -H "Authorization: Bearer $ANTHROPIC_COMPLIANCE_API_KEY"
```

#### Response (200)

```json
{
  "id": "id",
  "claude_chat_id": "claude_chat_id",
  "created_at": "2019-12-27T18:11:19.117Z",
  "filename": "filename",
  "md5": "md5",
  "mime_type": "mime_type",
  "size_bytes": 0
}
```

## Download a Claude-generated file

**GET** `/v1/compliance/apps/chats/generated-files/{claude_gen_file_id}/content`

Downloads the binary content of a file the assistant created via tool use.

### Path parameters

- `claude_gen_file_id: string`

  The generated-file id (e.g., `claude_gen_file_abc123`) as returned in `chat_messages[].generated_files[].id` from `GET /v1/compliance/apps/chats/{claude_chat_id}/messages`. Treat it as an opaque string; every id listed there is accepted.

### Headers

- `"anthropic-version": string`

  The version of the Claude API to use. Send an available version on every request. A request that sends any other value, including an empty one, returns a 400 error. This endpoint treats a request that omits this header as version `2023-06-01`; some other Compliance API endpoints return a 400 error instead.

  See [API versions](https://platform.claude.com/docs/en/api/versioning?sdk=http) for the available versions.

- `"x-api-key": optional string`

### Example

```bash
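# The body is binary, so write it to a file (the output name is arbitrary).
curl "https://api.anthropic.com/v1/compliance/apps/chats/generated-files/$CLAUDE_GEN_FILE_ID/content" \
    -H 'anthropic-version: 2026-10-21' \
    -H "Authorization: Bearer $ANTHROPIC_COMPLIANCE_API_KEY" \
    --output generated-file.bin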
```
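
Because this endpoint sets `Content-MD5` over the served bytes, a download can be checked as soon as it is saved. The following is a sketch under stated assumptions: `md5sum` and `base64 -d` behave as in GNU coreutils, the function name `download_generated_file` is hypothetical, and treating a missing header as a failure is a choice made here rather than documented behavior.

```bash
# Hypothetical helper: downloads a file and verifies it against Content-MD5.
# Assumptions: GNU-style md5sum and `base64 -d` are available.
download_generated_file() {
  local file_id="$1" out="$2" headers expected actual
  headers="$(mktemp)" || return 1
  if ! curl --fail --silent --show-error \
      --dump-header "$headers" --output "$out" \
      "https://api.anthropic.com/v1/compliance/apps/chats/generated-files/$file_id/content" \
      -H 'anthropic-version: 2026-10-21' \
      -H "Authorization: Bearer $ANTHROPIC_COMPLIANCE_API_KEY"; then
    rm -f "$headers"
    return 1
  fi
  # Header names are case-insensitive; header lines end in CRLF.
  expected="$(awk -F: 'tolower($1) == "content-md5" { print $2 }' "$headers" | tr -d ' \r')"
  rm -f "$headers"
  if [ -z "$expected" ]; then
    echo "no Content-MD5 header in response" >&2
    return 1
  fi
  # Convert the base64 digest to hex so it matches md5sum's output format.
  expected="$(printf '%s' "$expected" | base64 -d | od -An -v -tx1 | tr -d ' \n')"
  actual="$(md5sum < "$out" | cut -d' ' -f1)"
  if [ "$expected" != "$actual" ]; then
    echo "checksum mismatch for $out" >&2
    return 1
  fi
}
```

Run it as `download_generated_file "$CLAUDE_GEN_FILE_ID" out.bin`; a zero exit status means the saved bytes match the header.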

## Domain types

### Generated File Retrieve Response

- `GeneratedFileRetrieveResponse object`

  Metadata returned by `GET /v1/compliance/apps/chats/generated-files/{claude_gen_file_id}`.

  Contains metadata only. Use the sibling `/content` endpoint to download
  the bytes. When `claude_chat_id` is set, you can find the message that
  produced the file by fetching
  `/v1/compliance/apps/chats/{claude_chat_id}/messages` and matching on
  `generated_files[].id`.

  - `id: string`

    Opaque generated-file id, e.g., `claude_gen_file_abc123`.

  - `claude_chat_id: string or null`

    The chat this generated file belongs to. When several chats use the file, this is the id of one of them. Null when no chat is recorded for the file.

  - `created_at: string or null`

    File creation timestamp. Null when unavailable.

    format: date-time

  - `filename: string`

    Display name of the generated file.

  - `md5: string or null`

    Lowercase hex MD5 of the stored file. Null when no stored hash is available. The sibling `/content` endpoint also sets a `Content-MD5` header (base64 per RFC 1864) computed over the exact served bytes.

  - `mime_type: string or null`

    MIME type of the stored file. Null when unavailable.

  - `size_bytes: number or null`

    Size in bytes of the stored file. Null when unavailable.
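
The lookup from a file to the message that produced it takes two requests: read `claude_chat_id` from the metadata, then filter that chat's messages. A minimal sketch, assuming `jq` is installed and one response holds all the messages; the name `find_source_message` is hypothetical:

```bash
# Hypothetical helper: prints the message(s) that list the given file id.
# Assumptions: jq is installed, and one response holds all the messages.
find_source_message() {
  local file_id="$1" meta chat_id
  local base="https://api.anthropic.com/v1/compliance/apps/chats"
  meta="$(curl --fail --silent --show-error "$base/generated-files/$file_id" \
      -H 'anthropic-version: 2026-10-21' \
      -H "Authorization: Bearer $ANTHROPIC_COMPLIANCE_API_KEY")" || return 1
  # `// empty` turns a null claude_chat_id into an empty string.
  chat_id="$(printf '%s' "$meta" | jq -r '.claude_chat_id // empty')"
  if [ -z "$chat_id" ]; then
    echo "no chat recorded for $file_id" >&2
    return 1
  fi
  curl --fail --silent --show-error "$base/$chat_id/messages" \
      -H 'anthropic-version: 2026-10-21' \
      -H "Authorization: Bearer $ANTHROPIC_COMPLIANCE_API_KEY" |
    jq --arg id "$file_id" \
      '.chat_messages[] | select(any(.generated_files[]?; .id == $id))'
}
```

Passing the id with `--arg` keeps it an opaque string instead of splicing it into the filter. When several chats use the file, only the chat named in `claude_chat_id` is searched.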