---
title: Get an organization's security posture
url: https://platform.claude.com/docs/en/api/compliance/organizations/security_posture/retrieve
---

# Get an organization's security posture

**GET** `/v1/compliance/organizations/{organization_id}/security_posture`

Get an organization's security controls and their current results.

Returns the organization's security controls, evaluated at the time of the
request. Each control includes its attestation when this endpoint returns one. The
controls come in a single `controls` list, which is not paginated. A control can
have no entry, for example when it is about a feature that the organization cannot
have, so a missing control is not a pass.
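
Because a control can have no entry, a lookup by `id` needs a separate outcome for "no entry". A minimal sketch, assuming the `controls` list has already been reduced to one `id rating` pair per line. The helper `control_rating`, that input format, the `no_entry` label and the ID `example_control` are hypothetical.

```bash
# Hypothetical helper: prints the rating of one control, or "no_entry".
# Assumed input on stdin: one "id rating" pair per line.
control_rating() {
  awk -v id="$1" '
    $1 == id { print $2; found = 1; exit }
    END { if (!found) print "no_entry" }
  '
}

printf 'sso_enabled passed\n' | control_rating sso_enabled      # prints passed
# example_control is a hypothetical ID that has no entry in the input.
printf 'sso_enabled passed\n' | control_rating example_control  # prints no_entry
```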

The `anthropic-version` header is required. The endpoint takes no query
parameters, so there is no filter.

- A request returns 400 when it omits `anthropic-version` or sends a value that is
  not an available version, when it has any query parameter, or when the
  Compliance API is not enabled for the API key's parent organization.
- A request returns 404 when `organization_id` names no organization, names one
  that the API key cannot read, or names one whose security controls are not
  available.
- A request returns 429 when it is over a rate limit.
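
A client might map these status codes to their possible causes when it logs a failure. A minimal sketch, in which the helper `explain_status` and its message wording are hypothetical.

```bash
# Hypothetical helper: prints the possible causes of a 400, 404 or 429.
# The messages are illustrative, not text returned by the API.
explain_status() {
  case "$1" in
    400) echo "bad anthropic-version, a query parameter, or Compliance API not enabled" ;;
    404) echo "organization missing or unreadable, or its controls are not available" ;;
    429) echo "rate limit exceeded" ;;
    *)   echo "not a 400, 404 or 429" ;;
  esac
}

explain_status 429  # prints rate limit exceeded
```

Since 404 covers three cases, it does not show on its own that the organization does not exist.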

One error has an `error_code` in `error.details`: a 503 with
`posture_evaluation_failed` means that the evaluation could not be completed.
Wait for the time given in the `Retry-After` header before trying again. A 504
means that the evaluation did not finish in time, and the request can be retried.
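
The retry behavior for 503 and 504 could be sketched as follows. The helper `get_posture`, the limit of three attempts and the five-second fallback delay are assumptions, as is reading `Retry-After` as a number of seconds.

```bash
# Hypothetical helper: prints the response body on 200 and returns 0.
# Retries a 504, and a 503 whose body contains posture_evaluation_failed.
get_posture() {
  url="https://api.anthropic.com/v1/compliance/organizations/$1/security_posture"
  headers=$(mktemp)
  body=$(mktemp)
  result=1
  for attempt in 1 2 3; do  # assumption: at most three attempts
    code=$(curl -s -D "$headers" -o "$body" -w '%{http_code}' "$url" \
      -H 'anthropic-version: 2026-10-21' \
      -H "Authorization: Bearer $ANTHROPIC_COMPLIANCE_API_KEY")
    case "$code" in
      200)
        cat "$body"
        result=0
        break
        ;;
      503)
        grep -q posture_evaluation_failed "$body" || break
        # Assumption: Retry-After holds a number of seconds.
        delay=$(tr -d '\r' < "$headers" |
          awk 'tolower($1) == "retry-after:" { print $2 }')
        ;;
      504) delay="" ;;
      *) break ;;  # any other status is not retried in this sketch
    esac
    if [ "$attempt" -lt 3 ]; then
      sleep "${delay:-5}"  # assumption: five seconds when no delay is given
    fi
  done
  rm -f "$headers" "$body"
  return "$result"
}
```

Call it as `get_posture "$ORGANIZATION_ID"`. A nonzero exit status means that no attempt returned 200.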

## Path parameters

- `organization_id: string`

  The organization's UUID.

## Headers

- `"anthropic-version": string`

  The version of the Claude API to use. A request that omits this header, or sends a value that is not an available version, returns a 400 error.

  See [API versions](https://platform.claude.com/docs/en/api/versioning?sdk=http) for the available versions.

- `"x-api-key": optional string`

## Returns

- `type: "security_posture"`

  Always `security_posture`.

- `comments_status: "available" or "not_enabled" or "not_permitted" or 2 more`

  Whether attestation comments were read. More values can be added; read an unknown one as `unavailable`.

  - `"available"`

    Comments were read, so a null `comment` means that there is none, or that the attestation was saved moments ago.

  - `"not_enabled"`

    This endpoint does not return comments for the organization, so every `comment` is null.

  - `"not_permitted"`

    The API key holds neither `read:compliance_user_data` nor `read:org_audit`, so every `comment` and every `attested_by` is null.

  - `"requires_organization_key"`

    The API key was not created in the organization, for example because it was created for the parent organization, so no comment is read and every `comment` is null. `attested_by` is returned just as it would be to a key created in the organization. This value does not say whether this endpoint returns comments for the organization. Retrying does not help: only a key created in the organization can read its comments.

  - `"unavailable"`

    Comments could not be read for this response. A later request may succeed, but some causes persist, for example when the organization's customer-managed encryption key cannot be used.

- `controls: array of object`

  The organization's controls, never empty. A control can have no entry, for example when it is about a feature that the organization cannot have, so a missing control is not a pass.

  - `id: string`

    The control's identifier, which is the same for every organization and never changes.

  - `attestation: object or null`

    The attestation of this control. It is still returned after it stops being in effect; see its `state`. Null when nobody has attested, when attestations of this kind are not enabled for the organization, and while the status is `descriptive`, `not_applicable` or `not_evaluated`. It is also null when the attestation stored for the control is of a kind that this endpoint does not return, so null does not prove that nobody has attested.

    - `attested_at: string`

      When the attestation was made.

      format: date-time

    - `attested_by: object or null`

      Who made the attestation. Null when the response's `comments_status` is `not_permitted`, when showing who attested is not enabled for the organization, when the person's account has been deleted, or while Anthropic holds back who attested for every organization.

      - `type: "user_actor"`

        Always `user_actor`.

      - `user_id: string`

        User identifier (tagged ID, prefixed `user_`).

    - `comment: string or null`

      The comment saved with the attestation, at most 2,000 characters long. It is the text of the last save, which can still contain words that an earlier administrator wrote. Null if there is none, or if the response's `comments_status` is not `available`.

    - `state: "check_passing" or "in_force" or "review_due" or "setting_changed" or null`

      Whether the attestation is still in effect. Although the type allows null, the API does not send it. More values can be added; read an unknown one as not in effect.

      - `"check_passing"`

        Not in effect: the automatic check passes.

      - `"in_force"`

        The attestation is in effect.

      - `"review_due"`

        Not in effect: the attestation has reached its end date, also called its review date, so it is due for review.

      - `"setting_changed"`

        Not in effect: the automatic check fails, either on a different value from the one whose risk was accepted, or after the accepted risk was recorded as ended.

  - `current_value: string or null`

    The value read for the control, as display text whose wording can change. It is in English, apart from values taken from the organization's settings, such as its allowed email domains. A list names only the entries that this endpoint recognizes, followed by the number of other entries, if any. Null on a manual control, while the status is `not_evaluated`, and while the status is `not_applicable` because the control applies only when another setting has a certain value.

  - `desired_state: string or null`

    The recommended value, as display text whose wording can change. It is in English, apart from values such as the organization's ID. Null when there is none for this organization.

  - `display_name: string`

    The control's display name, in English.

  - `rating: "descriptive" or "failed" or "not_attested" or "passed"`

    The control's overall result, which follows from `status`. More values can be added; read an unknown one as not passed.

    - `"descriptive"`

      Descriptive: not rated. This includes controls that do not apply or could not be read.

    - `"failed"`

      Failed. A control can have this rating while the Security posture page shows it as Passed, because of an attestation that this endpoint does not return.

    - `"not_attested"`

      Not attested: a manual control with no attestation in effect.

    - `"passed"`

      Passed. This includes a control with an accepted risk in effect, whether automatic or manual.

  - `section: "capabilities" or "chats_desktop_mdm" or "claude_code_admin_console" or 7 more`

    The section that this control belongs to. More values can be added; treat an unknown one as a section of its own.

    - `"capabilities"`

      Capabilities

    - `"chats_desktop_mdm"`

      Chats: desktop device management

    - `"claude_code_admin_console"`

      Claude Code: admin console

    - `"claude_code_managed_settings"`

      Claude Code: managed settings

    - `"connectors_integrations"`

      Connectors and integrations

    - `"cowork_admin_console"`

      Cowork: admin console

    - `"cowork_desktop_mdm"`

      Cowork: desktop device management

    - `"data_privacy"`

      Data and privacy

    - `"healthy_adoption"`

      Healthy adoption

    - `"identity_access"`

      Identity and access

  - `setting_name: string or null`

    The `name` of the entry in the organization's effective settings that this control reads. Null when it reads no such entry.

  - `status: "attestation_not_enabled" or "attested_accepted_risk" or "attested_completed" or 10 more`

    Why the control has its rating. A manual control is one that only a person can check. An automatic control reads a value from the organization, usually one of its settings, and some automatic controls are checked against a recommended value. The recommended values are those of the standard profile, which every organization is rated under. More values can be added; count a control with an unknown one by its `rating`.

    - `"attestation_not_enabled"`

      A manual control that nobody in the organization can attest to.

    - `"attested_accepted_risk"`

      A manual control attested as Accepted risk, with the attestation in effect.

    - `"attested_completed"`

      A manual control attested as Completed, with the attestation in effect.

    - `"descriptive"`

      The control is reported for information only.

    - `"exceeds_baseline"`

      The current value is stricter than the recommended value.

    - `"failed"`

      The current value does not meet the recommended value. An attestation that this endpoint does not return can also give a control this status.

    - `"failed_check_accepted_risk"`

      The automatic check fails, and an accepted risk is in effect.

    - `"matches_profile"`

      The current value equals the recommended value.

    - `"not_applicable"`

      The control does not apply to the organization.

    - `"not_attested"`

      A manual control that can be attested to, with no attestation in effect.

    - `"not_evaluated"`

      The setting behind the control, or another setting that decides whether the control applies, could not be read.

    - `"passed"`

      The current value meets the recommended value.

    - `"review"`

      The current value is looser than the recommended value.

- `evaluated_at: string`

  The time at which every control was evaluated.

  format: date-time

- `organization_id: string`

  The organization's UUID.
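
`comments_status`, `state` and `rating` can each gain new values, and each has a documented reading for an unknown one. A minimal sketch of those fallbacks, assuming the field values have already been extracted from the response. The three helper names and the value `some_future_value` are hypothetical.

```bash
# Hypothetical helper: an unknown comments_status is read as "unavailable".
read_comments_status() {
  case "$1" in
    available|not_enabled|not_permitted|requires_organization_key|unavailable)
      echo "$1" ;;
    *) echo "unavailable" ;;
  esac
}

# Hypothetical helper: succeeds only for in_force, so an unknown state is
# read as not in effect.
attestation_in_effect() { [ "$1" = "in_force" ]; }

# Hypothetical helper: succeeds only for passed, so an unknown rating is
# read as not passed.
control_passed() { [ "$1" = "passed" ]; }

# some_future_value stands in for a value that could be added later.
read_comments_status some_future_value                   # prints unavailable
attestation_in_effect review_due || echo "not in effect" # prints not in effect
control_passed some_future_value || echo "not passed"    # prints not passed
```

Testing for the one positive value, instead of listing the negative ones, keeps these checks correct when values are added.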

## Example

```bash
curl "https://api.anthropic.com/v1/compliance/organizations/$ORGANIZATION_ID/security_posture" \
    -H 'anthropic-version: 2026-10-21' \
    -H "Authorization: Bearer $ANTHROPIC_COMPLIANCE_API_KEY"
```

### Response (200)

```json
{
  "comments_status": "not_enabled",
  "controls": [
    {
      "id": "sso_enabled",
      "attestation": {
        "attested_at": "2025-03-12T18:22:41.123456Z",
        "attested_by": {
          "type": "user_actor",
          "user_id": "user_01WxYzAbCdEfGhJkMnPqRsTu"
        },
        "comment": null,
        "state": "in_force"
      },
      "current_value": "On",
      "desired_state": "On",
      "display_name": "Single sign-on (SSO)",
      "rating": "passed",
      "section": "identity_access",
      "setting_name": "sso_enabled",
      "status": "passed"
    }
  ],
  "evaluated_at": "2025-03-12T18:22:41.123456Z",
  "organization_id": "a1b2c3d4-e5f6-4789-a012-3456789abcde",
  "type": "security_posture"
}
```
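
A response like this one can be summarized by counting its controls per `rating`. A minimal sketch that uses text matching instead of a JSON parser, assuming each `"rating"` key sits on the same line as its value. The helper `count_ratings` and the ID `example_control` are hypothetical, and the sample input keeps only `id` and `rating`.

```bash
# Hypothetical helper: reads a response on stdin, prints "rating count" lines.
# Assumption: each "rating" key is on the same line as its value.
count_ratings() {
  grep -o '"rating" *: *"[^"]*"' |  # one match per control
    cut -d '"' -f 4 |               # keep only the value
    sort | uniq -c |
    awk '{ print $2, $1 }'
}

# Trimmed sample input; example_control is a hypothetical ID.
echo '{"controls":[{"id":"sso_enabled","rating":"passed"},{"id":"example_control","rating":"failed"}]}' |
  count_ratings
# prints:
# failed 1
# passed 1
```

Controls rated `descriptive` are not rated, so a pass rate built from these counts would likely leave them out.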