---
title: Get artifact metadata
url: https://platform.claude.com/docs/en/api/compliance/apps/artifacts/retrieve
---

# Get artifact metadata

**GET** `/v1/compliance/apps/artifacts/{artifact_version_id}`

Returns metadata for an artifact version, without the content body.

Use the sibling `/content` endpoint to fetch the artifact text. The
`md5` and `size_bytes` fields returned here are computed over the UTF-8
encoding of that text, so a data loss prevention (DLP) consumer can
deduplicate artifacts or match hashes without downloading every artifact.
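
To match a known document against these fields, you can compute the same two values locally. The following is a minimal sketch, assuming GNU coreutils (`md5sum`) and input that is already UTF-8 encoded. The `fingerprint` helper is hypothetical and is not part of the API.

```bash
# Hypothetical helper: print "<md5> <size_bytes>" for the bytes on stdin.
# Assumes the input is already UTF-8 and that md5sum is installed.
fingerprint() {
  local tmp md5 size
  tmp=$(mktemp)
  cat > "$tmp"                              # buffer stdin so it can be read twice
  md5=$(md5sum < "$tmp" | cut -d' ' -f1)    # lowercase hex digest
  size=$(wc -c < "$tmp")                    # counts bytes, not characters
  rm -f "$tmp"
  printf '%s %d\n' "$md5" "$size"
}

# printf '%s' avoids the trailing newline that echo would add to the hash.
printf '%s' 'hello' | fingerprint   # 5d41402abc4b2a76b9719d911017c592 5
```

Both values depend on the exact bytes, so a trailing newline or different line endings produce a different fingerprint. A non-ASCII character such as `é` counts as more than one byte.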

## Path parameters

- `artifact_version_id: string`

  The artifact version ID (tagged ID, e.g., `claude_artifact_version_abc123`)

## Headers

- `"anthropic-version": string`

  The version of the Claude API to use. Send an available version on every request. A request that sends any other value, including an empty one, returns a 400 error. This endpoint treats a request that omits this header as version `2023-06-01`; some other Compliance API endpoints return a 400 error instead.

  See [API versions](https://platform.claude.com/docs/en/api/versioning?sdk=http) for the available versions.

- `"x-api-key": optional string`
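
Because a missing or invalid `anthropic-version` header leads to either a default version or a 400 error, a script may want to check the value before sending anything. The following is a minimal sketch under that assumption. The `fetch_artifact_metadata` wrapper and its arguments are hypothetical; the URL, the `Authorization` header, and `ANTHROPIC_COMPLIANCE_API_KEY` come from the example request on this page.

```bash
# Hypothetical wrapper: refuse to send the request without an explicit version.
# Usage: fetch_artifact_metadata <api_version> <artifact_version_id>
fetch_artifact_metadata() {
  local version="${1:-}" artifact_version_id="${2:-}"

  if [ -z "$version" ] || [ -z "$artifact_version_id" ]; then
    echo "usage: fetch_artifact_metadata <api_version> <artifact_version_id>" >&2
    return 2
  fi

  # --fail makes curl exit non-zero on HTTP errors such as a 400 response.
  curl --fail --silent --show-error \
    "https://api.anthropic.com/v1/compliance/apps/artifacts/$artifact_version_id" \
    -H "anthropic-version: $version" \
    -H "Authorization: Bearer $ANTHROPIC_COMPLIANCE_API_KEY"
}
```

The check only rejects empty values. Whether a non-empty version is available is still decided by the server.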

## Returns

- `id: string`

  Artifact ID, e.g., `claude_artifact_abc123`

- `artifact_type: string or null`

  MIME-like artifact type, e.g., `application/vnd.ant.code`

- `claude_chat_id: string`

  ID of the chat this artifact belongs to

- `created_at: string`

  Artifact version creation timestamp

  format: date-time

- `md5: string`

  Lowercase hex MD5 of the artifact content (UTF-8 encoded). Equals the MD5 of the `content` field returned by the sibling `/content` endpoint.

- `size_bytes: number`

  Size in bytes of the artifact content (UTF-8 encoded)

- `title: string or null`

  Artifact title

- `version_id: string`

  Artifact version ID, e.g., `claude_artifact_version_abc123`
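
The `version_id`, `md5`, and `size_bytes` fields are enough to decide which versions are worth downloading. The following is a minimal sketch, assuming you have already collected those three fields as one whitespace-separated row per version. The `unique_versions` helper, the row format, and the sample IDs are hypothetical.

```bash
# Hypothetical helper: read "<version_id> <md5> <size_bytes>" rows on stdin and
# print the first version_id seen for each distinct (md5, size_bytes) pair.
unique_versions() {
  awk '!seen[$2 " " $3]++ { print $1 }'
}

# Hypothetical sample rows: the first two share the same content fingerprint.
printf '%s\n' \
  'claude_artifact_version_a 5d41402abc4b2a76b9719d911017c592 5' \
  'claude_artifact_version_b 5d41402abc4b2a76b9719d911017c592 5' \
  'claude_artifact_version_c d41d8cd98f00b204e9800998ecf8427e 0' |
  unique_versions
# claude_artifact_version_a
# claude_artifact_version_c
```

If `jq` is available, `jq -r '[.version_id, .md5, .size_bytes] | @tsv'` turns a response into such a row. MD5 is not collision resistant, so treat a match as a strong hint and compare the content itself when the inputs may be adversarial.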

## Example

```bash
# Set ARTIFACT_VERSION_ID and ANTHROPIC_COMPLIANCE_API_KEY before running.
curl "https://api.anthropic.com/v1/compliance/apps/artifacts/$ARTIFACT_VERSION_ID" \
    -H 'anthropic-version: 2026-10-21' \
    -H "Authorization: Bearer $ANTHROPIC_COMPLIANCE_API_KEY"
```

### Response (200)

```json
{
  "id": "id",
  "artifact_type": "artifact_type",
  "claude_chat_id": "claude_chat_id",
  "created_at": "2019-12-27T18:11:19.117Z",
  "md5": "md5",
  "size_bytes": 0,
  "title": "title",
  "version_id": "version_id"
}
```