---
title: Get chat messages
url: https://platform.claude.com/docs/en/api/compliance/apps/chats/messages/list
---

# Get chat messages

**GET** `/v1/compliance/apps/chats/{claude_chat_id}/messages`

Retrieves message history and file metadata for a specific chat.

## Path parameters

- `claude_chat_id: string`

  The chat ID (tagged ID, e.g., `claude_chat_abc123`)

## Query parameters

- `after_id: optional string`

  Pagination cursor for retrieving the next page of results. To paginate, pass the `last_id` value from the most recent response. Clients should treat this value as an opaque string and not attempt to parse or interpret its contents, as the format may change without notice.

- `before_id: optional string`

  Pagination cursor for retrieving the previous page of results. To paginate, pass the `first_id` value from the most recent response. Clients should treat this value as an opaque string and not attempt to parse or interpret its contents, as the format may change without notice.

- `created_at: optional object`

  - `gt: optional string`

    Filter messages created after this time (RFC 3339 format)

    format: date-time

  - `gte: optional string`

    Filter messages created at or after this time (RFC 3339 format)

    format: date-time

  - `lt: optional string`

    Filter messages created before this time (RFC 3339 format)

    format: date-time

  - `lte: optional string`

    Filter messages created at or before this time (RFC 3339 format)

    format: date-time

- `limit: optional number`

  Maximum number of messages to return in one response (max: 1000). When omitted, the full result set is returned in one response.

  minimum: 1, maximum: 1000

- `order: optional "asc" or "desc"`

  Sort direction for messages within the response. `asc` (the default) returns oldest-first; `desc` returns newest-first.

  default: asc

  - `"asc"`

  - `"desc"`

- `tool_result_max_chars: optional number`

  Maximum characters returned per tool-result text item. Longer items are shortened and the block's `truncated` field is set to `true`. Pass `-1` to disable the limit.

  default: 10000, minimum: -1

- `tool_use_input_max_chars: optional number`

  Maximum characters of JSON-encoded tool input returned per `tool_use` block. Longer inputs are shortened and the block's `truncated` field is set to `true`. Pass `-1` to disable the limit.

  default: 10000, minimum: -1

- `updated_at: optional object`

  - `gt: optional string`

    Filter messages updated after this time (RFC 3339 format)

    format: date-time

  - `gte: optional string`

    Filter messages updated at or after this time (RFC 3339 format)

    format: date-time

  - `lt: optional string`

    Filter messages updated before this time (RFC 3339 format)

    format: date-time

  - `lte: optional string`

    Filter messages updated at or before this time (RFC 3339 format)

    format: date-time
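
The cursor parameters above can be combined into a forward pagination loop. This is a minimal sketch, not an official client: `messages_url` and `iter_messages` are hypothetical helper names, and `fetch_json` is an assumed callable that performs an authenticated GET and returns the decoded JSON body. The `created_at` and `updated_at` filters are left out because this page does not show how nested objects are encoded in the query string.

```python
from typing import Any, Callable, Iterator
from urllib.parse import quote, urlencode

BASE_URL = "https://api.anthropic.com"


def messages_url(chat_id: str, params: dict[str, Any]) -> str:
    """Hypothetical helper: build the endpoint URL with an encoded query string."""
    path = f"/v1/compliance/apps/chats/{quote(chat_id, safe='')}/messages"
    return f"{BASE_URL}{path}?{urlencode(params)}"


def iter_messages(
    fetch_json: Callable[[str], dict[str, Any]],  # assumed authenticated GET helper
    chat_id: str,
    limit: int = 1000,
) -> Iterator[dict[str, Any]]:
    """Hypothetical helper: yield every message in the chat, oldest first."""
    params: dict[str, Any] = {"limit": limit, "order": "asc"}
    while True:
        page = fetch_json(messages_url(chat_id, params))
        yield from page["chat_messages"]
        # Stop when the server reports no further pages or returns no cursor.
        if not page.get("has_more") or page.get("last_id") is None:
            return
        # Pass the cursor back unchanged; urlencode only escapes it for the URL.
        params["after_id"] = page["last_id"]
```

The cursor is never parsed, only URL-encoded, so the loop keeps working if the cursor format changes.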

## Headers

- `"anthropic-version": string`

  The version of the Claude API to use. Send an available version on every request. A request that sends any other value, including an empty one, returns a 400 error. This endpoint treats a request that omits this header as version `2023-06-01`; some other Compliance API endpoints return a 400 error instead.

  See [API versions](https://platform.claude.com/docs/en/api/versioning?sdk=http) for the available versions.

- `"x-api-key": optional string`
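
A minimal sketch of sending the version header on every request, assuming the `2026-10-21` version and the `Authorization: Bearer` scheme used in this page's curl example. The names `build_request` and `get_json` and the 30-second timeout are hypothetical choices for illustration.

```python
import json
from typing import Any
from urllib.request import Request, urlopen


def build_request(url: str, api_key: str, version: str = "2026-10-21") -> Request:
    """Hypothetical helper: create a GET request that always names an API version."""
    # An empty version returns a 400 error, so reject it before sending.
    if not version:
        raise ValueError("anthropic-version must not be empty")
    headers = {
        "anthropic-version": version,
        # Assumption: bearer authentication, as in the curl example on this page.
        "Authorization": f"Bearer {api_key}",
    }
    return Request(url, headers=headers, method="GET")


def get_json(url: str, api_key: str) -> dict[str, Any]:
    """Hypothetical helper: send the request and decode the JSON response."""
    # The timeout value is an arbitrary choice for this sketch.
    with urlopen(build_request(url, api_key), timeout=30) as response:
        return json.load(response)
```

Setting the header explicitly avoids the silent fallback to `2023-06-01` and lets the same helper serve Compliance API endpoints that reject a missing header.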

## Returns

- `id: string`

  Chat ID

- `chat_messages: array of object`

  Array of chat messages, sorted by `created_at` in the direction set by the `order` parameter

  - `id: string`

    Unique identifier for the message, e.g. 'claude_chat_msg_abcd1234'

  - `artifacts: array of object or null`

    Versioned documents generated or updated by the assistant in this message. Download via `GET /v1/compliance/apps/artifacts/{artifact_version_id}/content`.

    - `id: string`

      Artifact ID, e.g. 'claude_artifact_abc123'

    - `artifact_type: string or null`

      MIME-like artifact type, e.g. 'application/vnd.ant.code'

    - `title: string or null`

      Artifact title

    - `version_id: string`

      Artifact version ID, e.g. 'claude_artifact_version_abc123'

  - `content: array of Text or ToolUse or ToolResult`

    Content blocks within the message

    - `Text object`

      Text content block.

      - `type: "text"`

        default: text

      - `added_as_context: boolean`

        True when this text block was added to a human message as context for the assistant, meaning the user did not type it in the message box. The wording of the app's own notes for the assistant is not exported, so such a block has an empty `text`. Other added text is exported and can include content that the user or their app chose. False does not mean that the user typed the text. Always false on the last text block of a message, on assistant messages, and on messages sent before 2026-10-09, whose notes are exported in full.

        default: false

      - `text: string`

        Text content from the human or the assistant

      - `thinking_redacted: boolean`

        True when content enclosed in the assistant's internal-reasoning tags (or the tag markup itself) was removed from `text` during export. Removal never occurs with this field false. Always false on human messages.

        default: false

      - `truncated: boolean`

        True when `text` was shortened by the server's fixed per-string bound (1 MiB). Always false on chat text blocks.

        default: false

    - `ToolUse object`

      Tool invocation requested by the assistant.

      - `type: "tool_use"`

        default: tool_use

      - `id: string or null`

        Tool-use ID, e.g. 'toolu_01AbC...'

      - `input: string`

        Arguments passed to the tool, as a JSON-encoded string. May be shortened; see the `truncated` field.

      - `integration_name: string or null`

        Name of the integration that provides this tool, when applicable

      - `mcp_server_url: string or null`

        Base URL (scheme, host, and path only) of the MCP server that provides this tool, when applicable

      - `name: string`

        Name of the tool invoked

      - `truncated: boolean`

        True when `input` was shortened. Pass `tool_use_input_max_chars=-1` to request full content, subject to any server-side maximum the endpoint enforces.

        default: false

    - `ToolResult object`

      Result returned by a tool invocation.

      - `type: "tool_result"`

        default: tool_result

      - `content: array of object`

        Text content returned by the tool. Generated files are surfaced via the message's `generated_files` list; other non-text item types (including images and links) are omitted.

        - `type: "text"`

          default: text

        - `text: string`

          Text returned by the tool

      - `integration_name: string or null`

        Name of the integration that provides this tool, when applicable

      - `is_error: boolean`

        True when the tool reported an error

      - `mcp_server_url: string or null`

        Base URL (scheme, host, and path only) of the MCP server that provides this tool, when applicable

      - `name: string`

        Name of the tool that produced this result

      - `tool_use_id: string or null`

        ID of the `tool_use` block this result responds to

      - `truncated: boolean`

        True when one or more text items in `content` were shortened. Pass `tool_result_max_chars=-1` to request full content, subject to any server-side maximum the endpoint enforces.

        default: false

  - `created_at: string`

    Message creation timestamp. For human messages, this is when the user sent the message; for assistant messages, it is when the last content block was completed.

    format: date-time

  - `files: array of object or null`

    Binary file attachments uploaded by the user. Download via `GET /v1/compliance/apps/chats/files/{claude_file_id}/content`.

    - `id: string`

      File ID

    - `created_at: string`

      File creation timestamp

      format: date-time

    - `filename: string`

      Display name of the file

    - `md5: string or null`

      Lowercase hex MD5 of the file's preferred downloadable variant, as recorded at upload time. Null when no stored hash is available.

    - `mime_type: string or null`

      MIME type of the file's preferred downloadable variant (e.g. 'application/pdf')

    - `purview_sensitivity_labels: Found or NotApplicable or Unreadable or NotChecked or null`

      The Microsoft Purview sensitivity labels that the file had when it was uploaded. Null when no answer is available, for example because Anthropic had not enabled this field for the organization when the file was uploaded, and always for a project file. Only `found` with an empty `labels` means that the file had no label. `found` alone does not mean that the file had one, so a rule that looks for labeled files must test the entries of `labels` and not only `type`. Treat a `type` that you do not recognize as an answer that is not known. The values come from unsigned text inside the file, so they are a signal to alert on and not proof of how the file is classified.

      - `Found object`

        The file's labels were read. If `labels` is empty, every place where a file of this type can store a label was read, and the file has no label other than ones marked disabled or removed.

        - `type: optional "found"`

          default: found

        - `labels: optional array of object`

          The labels that the file applies, in no particular order: at most 16, and no two with the same `label_id` and `entra_tenant_id`. If there is at least one, others may exist, because part of the file could not be read, the file names more than 16, or an ID in it is not a GUID.

          - `label_id: string`

            ID of the label in Microsoft Purview, a lowercase GUID.

          - `entra_tenant_id: optional string or null`

            Directory (tenant) ID of the Microsoft Entra tenant that the label belongs to, a lowercase GUID. Null or absent when the file does not name exactly one tenant for the label, or names something that is not a GUID.

          - `has_protection: optional boolean or null`

            Whether the file says that the label encrypts it. Null or absent when the file does not say.

          - `label_name: optional string or null`

            The name that the file gives the label, at most 256 characters. Returned only in file metadata and on the files of chat messages, not in the Activity Feed. It can differ from the label's display name in Microsoft Purview, so use `label_id` to look that up. Null or absent when no name was recorded, for example because the file stores no usable name or was uploaded before Anthropic began recording names.

          - `set_at: optional string or null`

            When the file says the label was applied, in UTC and whole seconds. Null or absent when it gives no time that can be read.

            format: date-time

      - `NotApplicable object`

        Labels are not read from files of this type, whether or not such a file could hold one.

        - `type: optional "not_applicable"`

          default: not_applicable

      - `Unreadable object`

        No label could be read because of the file itself, for example because it is damaged or in an older Office format such as .doc.

        - `type: optional "unreadable"`

          default: unreadable

      - `NotChecked object`

        The read was not made or not completed for a reason that has nothing to do with the file's content, such as a timeout.

        - `type: optional "not_checked"`

          default: not_checked

    - `size_bytes: number or null`

      Size in bytes of the file's preferred downloadable variant, if known. Null for older files uploaded before size was recorded.

  - `generated_files: array of object or null`

    Downloadable files the assistant created via tool use (e.g. PDF, spreadsheet, slide deck). Distinct from `files`, which are uploads attached to the message. Download via `GET /v1/compliance/apps/chats/generated-files/{claude_gen_file_id}/content`.

    - `id: string`

      Generated-file ID, e.g. 'claude_gen_file_abc123'. Treat the whole ID as an opaque string; the encoding may change without notice.

    - `filename: string`

      Display name of the generated file

    - `md5: string or null`

      Lowercase hex MD5 of the generated file, when available. Null when no stored hash is available.

    - `mime_type: string or null`

      MIME type of the file, when known

    - `size_bytes: number or null`

      Size in bytes of the generated file, when available. Null when the file has expired or size is not recorded.

  - `role: "assistant" or "user"`

    Message sender (user or assistant)

    - `"assistant"`

    - `"user"`

- `created_at: string`

  Creation timestamp

  format: date-time

- `deleted_at: string or null`

  Deletion timestamp, or null if the chat has not been deleted

  format: date-time

- `first_id: string or null`

  Opaque pagination cursor for the first message in the current result set. Pass as `before_id` on the next request to page backward. Clients should treat this value as an opaque string and not attempt to parse or interpret its contents, as the format may change without notice.

- `has_more: boolean`

  Whether more chat messages exist beyond the current result set. Use `last_id` as `after_id` in a follow-up request to page forward.

  default: false

- `href: string`

  URL to view this chat in claude.ai

- `last_id: string or null`

  Opaque pagination cursor for the last message in the current result set. Pass as `after_id` on the next request to page forward. Clients should treat this value as an opaque string and not attempt to parse or interpret its contents, as the format may change without notice.

- `model: string or null`

  Model selected for this chat (e.g. 'claude-opus-5'). May be null for legacy chats that never had a model recorded.

- `name: string`

  Chat name. Empty when `deleted_at` is set.

- `organization_uuid: string`

  UUID of the organization this chat belongs to

- `project_id: string or null`

  ID of the project this chat belongs to

- `tags: map[string]`

  The tags set on the chat itself, as each tag key's text mapped to its value's text. A project's tags aren't included. Empty when the chat has no tags, when `deleted_at` is set, while the chat is in a project, or when its tags aren't served, so empty doesn't always mean that the chat has none.

- `updated_at: string`

  Last update timestamp. Updated when the chat receives a new message, is moved into or out of a project, or is deleted in claude.ai. Other edits, such as renaming the chat, are not guaranteed to change it.

  format: date-time

- `user: object or null`

  The user who created the chat. Null when the API key is restricted to one organization and the creator is no longer a member of it.

  - `id: string`

    User identifier

  - `email_address: string`

    User's email address

- `organization_id: string`

  **Deprecated**

  ID of the organization this chat belongs to
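
The file-related fields above carry two rules that are easy to get wrong: each attachment kind has its own download path, and `found` alone does not mean a file was labeled. The sketch below illustrates both. `download_paths` and `label_status` are hypothetical names. It assumes that `{claude_file_id}` and `{claude_gen_file_id}` take the entry's `id`, that `{artifact_version_id}` takes `version_id`, and that an absent `type` or `labels` is best treated as unknown.

```python
from typing import Any, Iterator
from urllib.parse import quote

PREFIX = "/v1/compliance/apps"


def download_paths(message: dict[str, Any]) -> Iterator[str]:
    """Hypothetical helper: yield the content path of each downloadable item."""
    # Each list can be null or absent, so fall back to an empty list.
    for upload in message.get("files") or []:
        yield f"{PREFIX}/chats/files/{quote(upload['id'], safe='')}/content"
    for generated in message.get("generated_files") or []:
        yield f"{PREFIX}/chats/generated-files/{quote(generated['id'], safe='')}/content"
    for artifact in message.get("artifacts") or []:
        # Assumption: artifacts are downloaded by version_id, not by id.
        yield f"{PREFIX}/artifacts/{quote(artifact['version_id'], safe='')}/content"


def label_status(upload: dict[str, Any]) -> str:
    """Hypothetical helper: return 'labeled', 'unlabeled', or 'unknown'."""
    result = upload.get("purview_sensitivity_labels")
    # Null, not_applicable, unreadable, not_checked, and unrecognized types
    # say nothing about whether the file had a label.
    if result is None or result.get("type") != "found":
        return "unknown"
    labels = result.get("labels")
    if labels is None:
        # Assumption: an absent list is treated conservatively as unknown.
        return "unknown"
    # Test the entries, not only the type: an empty list means no label.
    return "labeled" if labels else "unlabeled"
```

Because label values come from unsigned text inside the file, a `labeled` result is suited to raising an alert for review rather than to proving a classification.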

## Example

```bash
curl "https://api.anthropic.com/v1/compliance/apps/chats/$CLAUDE_CHAT_ID/messages" \
    -H 'anthropic-version: 2026-10-21' \
    -H "Authorization: Bearer $ANTHROPIC_COMPLIANCE_API_KEY"
```

### Response (200)

```json
{
  "id": "claude_chat_abc123",
  "name": "Product Requirements Discussion",
  "created_at": "2025-06-07T08:09:10Z",
  "updated_at": "2025-06-07T08:10:05Z",
  "organization_id": "org_abc123",
  "organization_uuid": "abcdef01-2345-6789-abcd-ef0123456789",
  "project_id": "claude_proj_xyz789",
  "model": "claude-opus-5",
  "user": {
    "id": "user_xyz456",
    "email_address": "user@example.com"
  },
  "tags": {},
  "href": "https://claude.ai/chat/abcdef01-2345-6789-abcd-ef0123456789",
  "chat_messages": [
    {
      "id": "claude_chat_msg_abc123",
      "role": "user",
      "created_at": "2025-06-07T08:09:10Z",
      "content": [
        {
          "type": "text",
          "text": "Can you help me draft requirements for our new dashboard feature?",
          "truncated": false,
          "thinking_redacted": false,
          "added_as_context": false
        }
      ],
      "files": [
        {
          "id": "claude_file_xyz789",
          "filename": "dashboard_mockup_v1.pdf",
          "mime_type": "application/pdf",
          "size_bytes": 12345,
          "md5": "5d41402abc4b2a76b9719d911017c592",
          "created_at": "2025-06-07T08:09:10Z"
        }
      ]
    },
    {
      "id": "claude_chat_msg_def456",
      "role": "assistant",
      "created_at": "2025-06-07T08:09:11Z",
      "content": [
        {
          "type": "text",
          "text": "I'd be happy to help you draft requirements for your dashboard feature...",
          "truncated": false,
          "thinking_redacted": false,
          "added_as_context": false
        }
      ],
      "artifacts": [
        {
          "id": "claude_artifact_abc123",
          "version_id": "claude_artifact_version_xyz789",
          "title": "Dashboard Requirements Draft",
          "artifact_type": "text/markdown"
        }
      ]
    },
    {
      "id": "claude_chat_msg_ghi789",
      "role": "user",
      "created_at": "2025-06-07T08:10:00Z",
      "content": [
        {
          "type": "text",
          "text": "Are there any open support tickets about the dashboard?",
          "truncated": false,
          "thinking_redacted": false,
          "added_as_context": false
        }
      ]
    },
    {
      "id": "claude_chat_msg_jkl012",
      "role": "assistant",
      "created_at": "2025-06-07T08:10:05Z",
      "content": [
        {
          "type": "tool_use",
          "id": "toolu_01Abc",
          "name": "search_tickets",
          "input": "{\"query\":\"dashboard\",\"status\":\"open\"}",
          "truncated": false,
          "integration_name": "Example Integration",
          "mcp_server_url": "https://mcp.example.com"
        },
        {
          "type": "tool_result",
          "tool_use_id": "toolu_01Abc",
          "name": "search_tickets",
          "is_error": false,
          "integration_name": "Example Integration",
          "mcp_server_url": "https://mcp.example.com",
          "content": [
            {
              "type": "text",
              "text": "2 open tickets: #1042 Dashboard loads slowly; #1057 Export button missing"
            }
          ],
          "truncated": false
        },
        {
          "type": "text",
          "text": "There are two open tickets: one about slow loading and one about a missing export button.",
          "truncated": false,
          "thinking_redacted": false,
          "added_as_context": false
        }
      ]
    }
  ],
  "has_more": false,
  "first_id": "eyJtc2dfdXVpZCI6ICIwZjcwYjA2Ni0uLi4ifQ==",
  "last_id": "eyJtc2dfdXVpZCI6ICI3YzFlOWQ0Yi0uLi4ifQ=="
}
```
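
In the response above, the last assistant message holds a `tool_use` block and a `tool_result` block linked by `tool_use_id`. One way to pair them is sketched below; `tool_calls` and its output keys are hypothetical. It assumes that a shortened `input` may no longer be valid JSON, so it decodes `input` only when `truncated` is false.

```python
import json
from typing import Any


def tool_calls(chat: dict[str, Any]) -> list[dict[str, Any]]:
    """Hypothetical helper: pair each tool_use block with its tool_result block."""
    blocks = [block for message in chat["chat_messages"] for block in message["content"]]
    # Index results by the tool_use ID they answer; results with a null ID are skipped.
    results = {
        block["tool_use_id"]: block
        for block in blocks
        if block["type"] == "tool_result" and block.get("tool_use_id") is not None
    }
    calls = []
    for use in blocks:
        if use["type"] != "tool_use":
            continue
        result = results.get(use.get("id"))
        output = None
        if result is not None:
            output = "\n".join(item["text"] for item in result["content"])
        calls.append({
            "name": use["name"],
            # Assumption: a shortened input may be invalid JSON, so leave it undecoded.
            "input": None if use.get("truncated") else json.loads(use["input"]),
            "output": output,
            # True when either the input or the result text was shortened.
            "truncated": bool(use.get("truncated") or (result and result.get("truncated"))),
        })
    return calls
```

If any entry reports `truncated`, the request can be repeated with `tool_use_input_max_chars=-1` and `tool_result_max_chars=-1`, subject to any server-side maximum.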