---
title: Get Claude-generated file metadata
url: https://platform.claude.com/docs/en/api/compliance/apps/chats/generated_files/retrieve
---

# Get Claude-generated file metadata

**GET** `/v1/compliance/apps/chats/generated-files/{claude_gen_file_id}`

Returns metadata for a file the assistant created via tool use.

Use the sibling `/content` endpoint to download the bytes.
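
The following is a minimal sketch of such a download. It assumes the sibling endpoint is this endpoint's path with `/content` appended and that it accepts the same headers; check that endpoint's reference to confirm. The function name `download_generated_file` and the `.headers` file suffix are hypothetical.

```bash
# Hypothetical helper: download_generated_file <claude_gen_file_id> <output path>
# Assumption: the download URL is the metadata URL plus "/content".
download_generated_file() {
  local id="$1" out="$2"
  # --fail exits non-zero on HTTP errors instead of saving the error body.
  # --dump-header keeps the response headers in a file next to the download.
  curl --fail --silent --show-error \
    --output "$out" --dump-header "$out.headers" \
    -H 'anthropic-version: 2026-10-21' \
    -H "Authorization: Bearer $ANTHROPIC_COMPLIANCE_API_KEY" \
    "https://api.anthropic.com/v1/compliance/apps/chats/generated-files/$id/content"
}
```

For example, `download_generated_file "$CLAUDE_GEN_FILE_ID" out.bin` would write the bytes to `out.bin` and the response headers, including `Content-MD5`, to `out.bin.headers`.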

## Path parameters

- `claude_gen_file_id: string`

  The generated-file id (e.g., `claude_gen_file_abc123`) as returned in `chat_messages[].generated_files[].id` from `GET /v1/compliance/apps/chats/{claude_chat_id}/messages`. Treat it as an opaque string; every id listed there is accepted.
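
Because the id is opaque, a client should not rely on its prefix or character set. One cautious approach, sketched here, is to percent-encode the id before placing it in the path. The helpers `urlencode` and `metadata_url` are hypothetical, and the need for encoding is a defensive assumption rather than a documented requirement.

```bash
# Hypothetical helper: percent-encode every byte outside the RFC 3986 unreserved set.
urlencode() {
  local LC_ALL=C s="$1" out="" c n i
  for ((i = 0; i < ${#s}; i++)); do
    c="${s:i:1}"
    case "$c" in
      [A-Za-z0-9._~-]) out+="$c" ;;
      *)
        # "'$c" yields the numeric value of the byte; mask it to 0-255.
        printf -v n '%d' "'$c"
        printf -v c '%%%02X' "$((n & 255))"
        out+="$c"
        ;;
    esac
  done
  printf '%s' "$out"
}

# Hypothetical helper: build the metadata URL without parsing the id.
# Assumption: encoding is only defensive; ids like the example pass through unchanged.
metadata_url() {
  printf 'https://api.anthropic.com/v1/compliance/apps/chats/generated-files/%s\n' "$(urlencode "$1")"
}
```

An id such as `claude_gen_file_abc123` contains only unreserved characters, so it appears in the URL unchanged.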

## Headers

- `"anthropic-version": string`

  The version of the Claude API to use. Send an available version on every request. A request that sends any other value, including an empty one, returns a 400 error. This endpoint treats a request that omits this header as version `2023-06-01`; some other Compliance API endpoints return a 400 error instead.

  See [API versions](https://platform.claude.com/docs/en/api/versioning?sdk=http) for the available versions.

- `"x-api-key": optional string`
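
Since endpoints differ in how they handle a missing version header, a script can check for the version before sending any request. The sketch below assumes the version is kept in an `ANTHROPIC_VERSION` environment variable; that variable and the `compliance_get` function are hypothetical names.

```bash
# Hypothetical helper: compliance_get <path>
# Assumption: ANTHROPIC_VERSION holds one of the available API versions.
compliance_get() {
  local version="${ANTHROPIC_VERSION:-}"
  # Stop early rather than send a request without an explicit version.
  if [ -z "$version" ]; then
    echo "ANTHROPIC_VERSION is not set" >&2
    return 2
  fi
  curl --fail --silent --show-error "https://api.anthropic.com$1" \
    -H "anthropic-version: $version" \
    -H "Authorization: Bearer $ANTHROPIC_COMPLIANCE_API_KEY"
}
```

The check matters because curl does not send a `-H` header whose value is empty. Without it, an unset variable would make this endpoint silently fall back to `2023-06-01`.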

## Returns

- `id: string`

  Opaque generated-file id, e.g., `claude_gen_file_abc123`.

- `claude_chat_id: string or null`

  The chat this generated file belongs to. When several chats use the file, this is the id of one of them. Null when no chat is recorded for the file.

- `created_at: string or null`

  File creation timestamp, when available.

  format: date-time

- `filename: string`

  Display name of the generated file.

- `md5: string or null`

  Lowercase hex MD5 of the stored file. Null when no stored hash is available. The sibling `/content` endpoint also sets a `Content-MD5` header (base64 per RFC 1864) computed over the exact served bytes.

- `mime_type: string or null`

  MIME type of the stored file, when available.

- `size_bytes: number or null`

  Size in bytes of the stored file, when available.
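
The `md5` field is lowercase hex, while the `Content-MD5` header is base64, so the two values cannot be compared as strings. The following is a minimal sketch of converting the header to hex and checking a downloaded file against it. It assumes the GNU coreutils `base64`, `od`, and `md5sum` commands; the function names are hypothetical.

```bash
# Hypothetical helper: convert a base64 Content-MD5 value to lowercase hex.
# Assumption: GNU coreutils (base64, od, md5sum) are available.
content_md5_to_hex() {
  # Decode to the 16 raw digest bytes, print them as hex, then drop spacing.
  printf '%s' "$1" | base64 -d | od -An -v -tx1 | tr -d ' \n'
}

# Hypothetical helper: verify_download <file> <Content-MD5 header value>
# Succeeds only when the file's MD5 matches the header.
verify_download() {
  local actual expected
  actual="$(md5sum < "$1" | cut -d' ' -f1)"
  expected="$(content_md5_to_hex "$2")"
  [ "$actual" = "$expected" ]
}

# The base64 MD5 digest of the string "hello", converted to hex.
content_md5_to_hex 'XUFAKrxLKna5cZ2REBfFkg=='
# prints 5d41402abc4b2a76b9719d911017c592
```

The header is the better reference for checking a download because it covers the exact served bytes, whereas `md5` describes the stored file and can be null.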

## Example

```bash
curl "https://api.anthropic.com/v1/compliance/apps/chats/generated-files/$CLAUDE_GEN_FILE_ID" \
    -H 'anthropic-version: 2026-10-21' \
    -H "Authorization: Bearer $ANTHROPIC_COMPLIANCE_API_KEY"
```

### Response (200)

```json
{
  "id": "id",
  "claude_chat_id": "claude_chat_id",
  "created_at": "2019-12-27T18:11:19.117Z",
  "filename": "filename",
  "md5": "md5",
  "mime_type": "mime_type",
  "size_bytes": 0
}
```