---
title: Get Compliance Group
url: https://platform.claude.com/docs/en/api/compliance/groups/retrieve
---

# Get Compliance Group

**GET** `/v1/compliance/groups/{group_id}`

Retrieves a single group by its ID.

## Path parameters

- `group_id: string`

  The group ID (tagged ID, e.g., `rbac_group_abc123`)

## Headers

- `"anthropic-version": string`

  The version of the Claude API to use. Send an available version on every request. A request that sends any other value, including an empty one, returns a 400 error. This endpoint treats a request that omits this header as version `2023-06-01`; some other Compliance API endpoints return a 400 error instead.

  See [API versions](https://platform.claude.com/docs/en/api/versioning?sdk=http) for the available versions.

- `"x-api-key": optional string`
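
Because an empty `anthropic-version` value returns a 400 error, a client may want to catch it before sending the request. The following is a minimal sketch of such a guard. The helper name `get_group` is hypothetical, and it assumes the bearer-token authentication used in the Example section. It only rejects an empty value and does not check whether a non-empty version is available.

```bash
# Hypothetical helper: get_group GROUP_ID API_VERSION
# Assumption: ANTHROPIC_COMPLIANCE_API_KEY holds a key sent as a bearer token.
get_group() {
  group_id="$1"
  api_version="$2"

  # Stop locally instead of sending a request without a usable version.
  if [ -z "$api_version" ]; then
    echo "anthropic-version must not be empty" >&2
    return 2
  fi

  # -sS hides the progress meter but still prints transport errors.
  curl -sS "https://api.anthropic.com/v1/compliance/groups/$group_id" \
    -H "anthropic-version: $api_version" \
    -H "Authorization: Bearer $ANTHROPIC_COMPLIANCE_API_KEY"
}
```

Passing the version explicitly, as in `get_group rbac_group_abc123 2026-10-21`, avoids relying on this endpoint's default, which some other Compliance API endpoints do not share.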

## Returns

- `id: string`

  Group identifier (tagged ID)

- `created_at: string or null`

  Group creation timestamp (RFC 3339)

  format: date-time

- `description: string`

  Group description

- `name: string`

  Group name

- `roles: array of string or null`

  Role IDs assigned to this group

- `source_type: string`

  How the group was created (`direct` or `scim`)

- `updated_at: string or null`

  Group last-updated timestamp (RFC 3339)

  format: date-time
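
Since `created_at`, `updated_at`, and `roles` can be null, code that reads the response should supply fallbacks. The sketch below shows one way to do that, assuming `jq` is installed and that a null `roles` applies to the whole field rather than to individual elements. The helper name `summarize_group` and the `unknown` placeholder are hypothetical.

```bash
# Hypothetical helper: reads one group object on stdin, prints one TSV line:
# id, name, source_type, role count, created_at, updated_at.
# Assumption: jq is available, and a null "roles" can be counted as zero roles.
summarize_group() {
  # The // operator substitutes the right-hand value when the left is null or missing.
  jq -r '[
    .id,
    .name,
    .source_type,
    ((.roles // []) | length),
    (.created_at // "unknown"),
    (.updated_at // "unknown")
  ] | @tsv'
}
```

Counting a null `roles` as zero is a simplification. If the difference between null and an empty array matters to your audit, keep the two cases separate.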

## Example

```bash
# Requires GROUP_ID and ANTHROPIC_COMPLIANCE_API_KEY to be set
curl "https://api.anthropic.com/v1/compliance/groups/$GROUP_ID" \
    -H 'anthropic-version: 2026-10-21' \
    -H "Authorization: Bearer $ANTHROPIC_COMPLIANCE_API_KEY"
```

### Response (200)

```json
{
  "id": "rbac_group_012rppKaSVsmTo6NqRDXQXNF",
  "created_at": "2025-03-12T18:22:41.123456Z",
  "description": "All members of the engineering organization",
  "name": "Engineering Team",
  "roles": [
    "rbac_role_01SGBg3kEnZrdsVR2QmyJbvD",
    "rbac_role_01HtCd4mFoAseWS3RnzKcwE7"
  ],
  "source_type": "scim",
  "updated_at": "2025-03-14T09:05:17.456789Z"
}
```
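
By default, `curl` exits successfully even when the server returns an error status, so a script should confirm it received a 200 before treating the body as a group object. A minimal sketch follows, reusing the URL and headers from the example request. The helper name `fetch_group_checked` is hypothetical, and treating every non-200 status as a failure is an assumption.

```bash
# Hypothetical helper: fetch_group_checked GROUP_ID
# Prints the response body on HTTP 200, otherwise reports the status and fails.
fetch_group_checked() {
  # -w appends the HTTP status code on its own line after the body.
  response=$(curl -sS -w '\n%{http_code}' \
    "https://api.anthropic.com/v1/compliance/groups/$1" \
    -H 'anthropic-version: 2026-10-21' \
    -H "Authorization: Bearer $ANTHROPIC_COMPLIANCE_API_KEY") || return 1

  http_code=$(printf '%s\n' "$response" | tail -n 1) # last line: status code
  body=$(printf '%s\n' "$response" | sed '$d')       # everything before it

  # Assumption: any status other than 200 is treated as a failure.
  if [ "$http_code" != "200" ]; then
    printf 'request failed with HTTP %s: %s\n' "$http_code" "$body" >&2
    return 1
  fi
  printf '%s\n' "$body"
}
```

Errors go to stderr and only the group JSON goes to stdout, so the output of `fetch_group_checked "$GROUP_ID"` can be piped or redirected without mixing in error text.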