---
title: Get Compliance Role
url: https://platform.claude.com/docs/en/api/compliance/organizations/roles/retrieve
---

# Get Compliance Role

**GET** `/v1/compliance/organizations/{org_uuid}/roles/{role_id}`

Retrieve a single role in an organization by its role ID.

## Path parameters

- `org_uuid: string`

  The organization UUID

- `role_id: string`

  The role ID (tagged ID, e.g., `rbac_role_abc123`)
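
A minimal sketch of how the two path parameters slot into the request URL. The `role_url` helper and the all-zero UUID are hypothetical. The `rbac_role_` prefix check is an assumption inferred from the example IDs on this page, not a documented guarantee.

```bash
# Hypothetical helper: print the request URL for one role.
role_url() {
  local org_uuid="$1" role_id="$2"

  # An empty UUID would produce a malformed path, so fail early.
  if [ -z "$org_uuid" ]; then
    echo "org_uuid must not be empty" >&2
    return 1
  fi

  # Assumption: role IDs start with rbac_role_, as in the examples on this page.
  case "$role_id" in
    rbac_role_?*) ;;
    *) echo "unexpected role_id: $role_id" >&2; return 1 ;;
  esac

  printf 'https://api.anthropic.com/v1/compliance/organizations/%s/roles/%s\n' \
    "$org_uuid" "$role_id"
}

# Placeholder UUID, for illustration only.
role_url "00000000-0000-0000-0000-000000000000" "rbac_role_abc123"
```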

## Headers

- `"anthropic-version": string`

  The version of the Claude API to use. Send an available version on every request. A request that sends any other value, including an empty one, returns a 400 error. This endpoint treats a request that omits this header as version `2023-06-01`; some other Compliance API endpoints return a 400 error instead.

  See [API versions](https://platform.claude.com/docs/en/api/versioning?sdk=http) for the available versions.

- `"x-api-key": optional string`
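
One way to follow the versioning rule is to always send `anthropic-version` explicitly and report a 400 separately from other failures. This is a sketch: `get_role` and the `API_VERSION` variable are hypothetical names, `2026-10-21` is the version from this page's example request, and authentication uses the bearer token from this page's example request.

```bash
# Hypothetical helper: print the role JSON on HTTP 200, otherwise return 1.
get_role() {
  local org_uuid="$1" role_id="$2"
  # API_VERSION is a hypothetical variable. ":-" applies the fallback when it
  # is unset or empty.
  local version="${API_VERSION:-2026-10-21}"
  local response status body

  # -w appends the HTTP status code on its own line after the body.
  response="$(curl -sS -w '\n%{http_code}' \
    "https://api.anthropic.com/v1/compliance/organizations/$org_uuid/roles/$role_id" \
    -H "anthropic-version: $version" \
    -H "Authorization: Bearer $ANTHROPIC_COMPLIANCE_API_KEY")" || return 1

  status="$(printf '%s\n' "$response" | tail -n 1)"  # last line
  body="$(printf '%s\n' "$response" | sed '$d')"     # everything before it

  case "$status" in
    200) printf '%s\n' "$body" ;;
    400) echo "HTTP 400 (version sent: $version): $body" >&2; return 1 ;;
    *)   echo "HTTP $status: $body" >&2; return 1 ;;
  esac
}
```

Call it as `get_role "$ORG_UUID" "$ROLE_ID"`. Sending the version explicitly lets the same pattern carry over to the Compliance API endpoints that reject a missing header.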

## Returns

- `id: string`

  Role identifier (tagged ID)

- `created_at: string or null`

  Role creation timestamp (RFC 3339)

  format: date-time

- `description: string`

  Role description

- `name: string`

  Role name

- `updated_at: string or null`

  Role last-updated timestamp (RFC 3339)

  format: date-time
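
Both timestamps can be `null`, so a client needs a fallback before parsing them. A minimal sketch, assuming `jq` is installed and that timestamps are UTC with a trailing `Z`, as in this page's sample response. The `summarize_role` helper and the `unknown` placeholder are hypothetical.

```bash
# Hypothetical helper: read role JSON on stdin and print one tab-separated line:
# id, name, created_at, updated_at (timestamps as Unix seconds).
summarize_role() {
  jq -r '
    # Assumption: timestamps end in Z. Fractional seconds are dropped first
    # because fromdateiso8601 expects the form %Y-%m-%dT%H:%M:%SZ.
    def epoch:
      if . == null then "unknown"
      else sub("\\.[0-9]+Z$"; "Z") | fromdateiso8601
      end;
    [.id, .name, (.created_at | epoch), (.updated_at | epoch)] | @tsv
  '
}
```

Pipe a response body into `summarize_role` to use it. RFC 3339 also permits numeric offsets such as `+02:00`, which this sketch does not handle.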

## Example

```bash
# Requires ORG_UUID, ROLE_ID, and ANTHROPIC_COMPLIANCE_API_KEY to be set.
curl "https://api.anthropic.com/v1/compliance/organizations/$ORG_UUID/roles/$ROLE_ID" \
    -H 'anthropic-version: 2026-10-21' \
    -H "Authorization: Bearer $ANTHROPIC_COMPLIANCE_API_KEY"
```

### Response (200)

```json
{
  "id": "rbac_role_01SGBg3kEnZrdsVR2QmyJbvD",
  "created_at": "2025-03-12T18:22:41.123456Z",
  "description": "Full administrative access to organization settings and members",
  "name": "Organization Admin",
  "updated_at": "2025-03-14T09:05:17.456789Z"
}
```