---
title: Get effective organization settings
url: https://platform.claude.com/docs/en/api/compliance/organizations/settings/retrieve
---

# Get effective organization settings

**GET** `/v1/compliance/organizations/{organization_id}/settings`

Retrieve the effective settings for an organization.

Returns the settings currently in force for the given organization: the
enforced state after all policies are applied, which may differ from what
is configured in the admin console. Limits that come from a member's role
are not reflected.

Settings that an organization's administrators cannot change (for example,
ones controlled by Anthropic policy or not available to the organization)
are omitted from the list. Settings that report a compliance arrangement
with Anthropic are the exception:

- The HIPAA compliance and Access Transparency settings are always included.

- The API zero data retention setting is reported for Claude Console
  organizations.

- The Claude Code zero data retention, customer-managed encryption keys
  (CMEK), and US-only inference settings are reported for Claude Enterprise
  organizations, as are the HIPAA configuration for Claude Code and Cowork
  and the unified HIPAA configuration (`hipaa_full_configuration_enabled`).

Each of these settings reports whether the arrangement is in place at the
organization level; a retention setting on an individual workspace is not
reflected.
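
Because settings can be omitted, a missing setting is not the same as a false one. The following minimal sketch keeps the two cases apart. It assumes a response already parsed into a dictionary; the helper names and the sample values are hypothetical.

```python
from typing import Any, Optional


def find_setting(response: dict[str, Any], name: str) -> Optional[dict[str, Any]]:
    """Hypothetical helper: return the named setting, or None if it was omitted."""
    for setting in response["settings"]:
        if setting["name"] == name:
            return setting
    return None


def describe_flag(response: dict[str, Any], name: str) -> str:
    """Hypothetical helper: report a Boolean setting as on, off, or not reported."""
    setting = find_setting(response, name)
    if setting is None:
        # Omitted settings are reported separately instead of defaulting to false.
        return "not reported"
    return "on" if setting["value"] else "off"


# Hypothetical sample values, trimmed to the `settings` field.
sample = {
    "settings": [
        {"type": "boolean", "name": "hipaa_compliance_enabled", "value": False},
        {"type": "boolean", "name": "access_transparency_enabled", "value": True},
    ]
}

print(describe_flag(sample, "hipaa_compliance_enabled"))  # off
print(describe_flag(sample, "access_transparency_enabled"))  # on
print(describe_flag(sample, "cmek_enabled"))  # not reported
```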

The organization must belong to the API key's organization hierarchy;
unknown organizations and organizations outside the hierarchy return 404.

Some settings have additional conditions:

- The `verified_domains`, `identity_providers`, `organization_creation_blocked`,
  `connector_domain_guard_enabled`, and `centralized_management_enabled`
  settings describe the whole parent organization and are returned only to
  API keys that are not restricted to a single organization.

- The `organization_creation_blocked` and `connector_domain_guard_enabled`
  settings can be true only while the parent organization has a verified
  domain.

- The `compliance_api_logging_enabled` setting reports whether compliance
  logging is on for this organization, and is omitted on plans without the
  Compliance API.

- The `smart_reports_attribution_enabled` setting can be omitted when the API
  key was not created in the requested organization; its absence does not
  mean it is off.
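
An audit script could use these conditions to annotate settings that are missing from a response. This sketch only restates the documented reasons as hints; it cannot confirm the actual cause. The function name and the hint wording are assumptions for illustration.

```python
# Settings that describe the whole parent organization.
PARENT_LEVEL_SETTINGS = frozenset({
    "verified_domains",
    "identity_providers",
    "organization_creation_blocked",
    "connector_domain_guard_enabled",
    "centralized_management_enabled",
})


def explain_missing(expected: list[str], returned: set[str]) -> dict[str, str]:
    """Hypothetical helper: map each omitted setting to a possible reason."""
    hints = {}
    for name in expected:
        if name in returned:
            continue
        if name in PARENT_LEVEL_SETTINGS:
            hints[name] = "key may be restricted to a single organization"
        elif name == "compliance_api_logging_enabled":
            hints[name] = "plan may not include the Compliance API"
        elif name == "smart_reports_attribution_enabled":
            hints[name] = "key may have been created in another organization"
        else:
            # General rule: admins cannot change it, or it is unavailable.
            hints[name] = "setting may not be changeable or available"
    return hints


# Hypothetical input: three expected names, one of which was returned.
hints = explain_missing(
    ["sso_enabled", "verified_domains", "smart_reports_attribution_enabled"],
    {"sso_enabled"},
)
for name, reason in hints.items():
    print(f"{name}: {reason}")
```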

## Path parameters

- `organization_id: string`

  The organization's UUID.
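
Since the parameter is a UUID, a client might validate it locally before building the path. In this sketch, the helper name and the all-zero UUID are hypothetical placeholders.

```python
import uuid


def settings_path(organization_id: str) -> str:
    """Hypothetical helper: build the endpoint path for one organization."""
    # uuid.UUID raises ValueError for malformed input; str() gives the canonical form.
    canonical_id = str(uuid.UUID(organization_id))
    return f"/v1/compliance/organizations/{canonical_id}/settings"


# Placeholder UUID, not a real organization.
print(settings_path("00000000-0000-0000-0000-000000000000"))
```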

## Headers

- `"anthropic-version": string`

  The version of the Claude API to use. Send an available version on every request. A request that sends any other value, including an empty one, returns a 400 error. This endpoint treats a request that omits this header as version `2023-06-01`; some other Compliance API endpoints return a 400 error instead.

  See [API versions](https://platform.claude.com/docs/en/api/versioning?sdk=http) for the available versions.

- `"x-api-key": optional string`
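
A minimal request sketch using only the Python standard library. It sends both headers and translates the documented 404 response into a lookup error. The function names are hypothetical.

```python
import json
import urllib.error
import urllib.request
from typing import Any

BASE_URL = "https://api.anthropic.com"


def build_request(organization_id: str, api_key: str) -> urllib.request.Request:
    """Hypothetical helper: build the GET request with both headers set."""
    return urllib.request.Request(
        f"{BASE_URL}/v1/compliance/organizations/{organization_id}/settings",
        headers={
            # Sent explicitly because some Compliance API endpoints require it.
            "anthropic-version": "2026-10-21",
            "x-api-key": api_key,
        },
        method="GET",
    )


def fetch_settings(organization_id: str, api_key: str) -> dict[str, Any]:
    """Hypothetical helper: send the request and parse the JSON body."""
    request = build_request(organization_id, api_key)
    try:
        with urllib.request.urlopen(request, timeout=30) as response:
            return json.load(response)
    except urllib.error.HTTPError as error:
        if error.code == 404:
            # Unknown organization, or one outside the key's hierarchy.
            raise LookupError(f"organization not found: {organization_id}") from error
        raise
```

Call `fetch_settings` with an organization UUID and an API key loaded from a secret store rather than hard-coded in source.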

## Returns
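
As a rough illustration of how the fields in this section fit together, the sketch here lists the API keys that can still authenticate. The helper name and sample values are hypothetical.

```python
from datetime import datetime, timezone
from typing import Any


def usable_key_names(response: dict[str, Any], now: datetime) -> list[str]:
    """Hypothetical helper: names of keys that are active and not expired."""
    names = []
    for key in response["api_keys"]:
        expires_at = key.get("expires_at")  # absent or null: no expiry
        expired = expires_at is not None and (
            datetime.fromisoformat(expires_at.replace("Z", "+00:00")) <= now
        )
        if key["is_active"] and not expired:
            names.append(key["name"])
    return names


# Hypothetical sample values, trimmed to the fields used above.
sample = {
    "api_keys": [
        {"name": "current", "is_active": True, "expires_at": None},
        {"name": "expired", "is_active": True, "expires_at": "2024-01-01T00:00:00Z"},
        {"name": "disabled", "is_active": False},
    ],
}

now = datetime(2025, 1, 1, tzinfo=timezone.utc)
print(usable_key_names(sample, now))  # ['current']
```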

- `type: optional "effective_organization_settings"`

  default: effective_organization_settings

- `api_keys: array of object`

  Compliance API keys configured for the organization hierarchy, ordered by creation time (oldest first). Key secret values are never included.

  - `type: optional "compliance_api_key"`

    default: compliance_api_key

  - `id: string`

    Unique identifier for the API key.

  - `created_at: string`

    When the key was created.

    format: date-time

  - `created_by_id: string or null`

    Identifier of the user who created the key, or null when the key was created by automation or its creator's account no longer exists.

  - `is_active: boolean`

    Whether the key is currently active. A deactivated key is listed for audit visibility but cannot authenticate requests.

  - `name: string`

    The name given to the API key when it was created.

  - `scopes: array of string`

    The permission scopes granted to the key.

  - `expires_at: optional string or null`

    When the key will stop authenticating, or null when the key does not expire.

    format: date-time

- `organization_id: string`

- `settings: array of Boolean or Integer or String or 11 more`

  - `Boolean object`

    A setting whose enforced value is a single true/false flag.

    The words in quotes after "Admin setting" are the setting's label in organization
    settings. Labels can change, and can differ between organizations.

    - `type: optional "boolean"`

      default: boolean

    - `name: "access_transparency_enabled" or "ai_powered_artifacts_enabled" or "analytics_api_enabled" or 134 more`

      - `"access_transparency_enabled"`

        Whether Access Transparency is on for the whole organization. When false, it can still be on for individual workspaces.

      - `"ai_powered_artifacts_enabled"`

        Whether artifacts can use Claude. Admin setting: "AI-powered artifacts".

      - `"analytics_api_enabled"`

        Whether the Analytics API is on. Admin setting: "Analytics API".

      - `"api_workbench_feedback_collection_enabled"`

        Whether members of a Claude Console organization can rate responses in the Workbench and share that feedback with Anthropic.

      - `"api_zero_data_retention_enabled"`

        Whether Anthropic has turned on zero data retention for the Claude Console organization. This value might not apply to workspaces that have their own retention setting.

      - `"artifact_app_full_access_enabled"`

        Whether artifacts installed as apps can ask members for full access to their computer.

      - `"artifact_app_permissions_enabled"`

        Whether artifacts installed as apps can ask members for permission to use desktop features, such as notifications and keyboard shortcuts.

      - `"artifact_connectors_enabled"`

        Whether artifacts can use connectors. Admin setting: "Enable artifact connectors".

      - `"artifact_external_sharing_enabled"`

        Whether members can share artifacts by public link. When false, an admin can still allow a public link for a single artifact. Admin setting: "External sharing".

      - `"artifact_install_as_app_enabled"`

        Whether members can install artifacts as apps in Claude Desktop.

      - `"artifact_motion_record_enabled"`

        Whether members can record their screen, camera, and microphone and add the recording to a Motion artifact. Admin setting: "Record in Motion".

      - `"artifact_organization_wide_sharing_enabled"`

        Whether members can share artifacts with the whole organization. Admin setting: "Organization-wide sharing".

      - `"artifact_outside_organization_invites_enabled"`

        Whether members can invite people outside the organization to an artifact by email. A separate setting controls invitations within the parent organization. Admin setting: "Email invitations outside your organization".

      - `"artifact_presence_enabled"`

        Whether people can see who is viewing an artifact. Admin setting: "Viewer activity".

      - `"artifact_publishing_enabled"`

        Whether members can create, edit, and share artifacts. When false, some existing artifacts and links still work. Admin setting: "Artifacts".

      - `"artifact_type_dashboards_enabled"`

        Whether members can create artifacts of Anthropic's built-in Data type, such as dashboards. Admin setting: "Data", under "Artifact types".

      - `"artifact_type_design_enabled"`

        Whether members can create artifacts of Anthropic's built-in Design type. For standalone Claude Design, see `claude_design_enabled`. Admin setting: "Design", under "Artifact types".

      - `"artifact_type_docs_enabled"`

        Whether members can create artifacts of Anthropic's built-in Docs type. Admin setting: "Docs", under "Artifact types".

      - `"artifact_type_motion_enabled"`

        Whether members can create artifacts of Anthropic's built-in Motion type. Admin setting: "Motion", under "Artifact types".

      - `"artifact_type_sheets_enabled"`

        Whether members can create artifacts of Anthropic's built-in Sheets type. Admin setting: "Sheets", under "Artifact types".

      - `"artifact_type_slides_enabled"`

        Whether members can create artifacts of Anthropic's built-in Slides type. Admin setting: "Slides", under "Artifact types".

      - `"artifact_type_whiteboard_enabled"`

        Whether members can create artifacts of Anthropic's built-in Whiteboard type. Admin setting: "Whiteboard", under "Artifact types".

      - `"ask_your_org_enabled"`

        Whether members can search across the organization's connected sources. Admin setting: "Ask your org", or the organization's own name for it.

      - `"browser_captcha_attempts_enabled"`

        Whether members can have Claude try to solve CAPTCHAs and other human verification challenges when it works in a browser.

      - `"browser_sign_in_code_lookup_enabled"`

        Whether members can have Claude find and use one-time sign-in codes when it works in a browser.

      - `"built_in_browser_data_import_enabled"`

        Whether members can import cookies and site data from other browsers into the built-in browser. Admin setting: "Import cookies from other browsers".

      - `"built_in_browser_enabled"`

        Whether Claude can use the built-in browser of the Claude desktop app to open websites. Admin setting: "Built-in browser".

      - `"centralized_management_enabled"`

        Whether the parent organization is enrolled in Centralized Management.

      - `"chat_cowork_unified_enabled"`

        Whether unified Chat and Cowork is on. Admin setting: "Chat and Cowork unified".

      - `"chat_enabled"`

        Whether members can use chat. This setting also controls whether they can use projects outside Cowork. Admin setting: "Chat".

      - `"claude_academy_inference_enabled"`

        Whether members can use Claude in Claude Academy. Admin setting: "Claude in Academy".

      - `"claude_ai_ccr_support_sharing_enabled"`

        Whether the Anthropic support access setting for Claude Code sessions is on.

      - `"claude_ai_chat_external_sharing_enabled"`

        Whether members can share chats with people outside the organization.

      - `"claude_ai_chat_org_sharing_enabled"`

        Whether members can share a chat with everyone in the organization, unless another restriction prevents it. Admin setting: "Share chats with everyone in your organization".

      - `"claude_ai_chat_sharing_enabled"`

        Whether members can share chats. Admin setting: "Share chats".

      - `"claude_ai_feedback_collection_enabled"`

        Whether members can rate Claude's responses and share that feedback with Anthropic. Admin setting: "Rate chats".

      - `"claude_ai_integration_sharing_enabled"`

        Whether members can share chats that use connectors. Admin setting: "Share chats that use connectors".

      - `"claude_ai_skill_plugins_scanning_enabled"`

        Whether skills and plugins are scanned for security concerns when they are uploaded. A member's own uploads are not scanned if their custom role does not include scanning.

      - `"claude_code_desktop_bypass_permissions_enabled"`

        A former admin setting for Claude Code's bypass permissions mode. A value of false does not mean that the mode is blocked. To block it, set `permissions.disableBypassPermissionsMode` to `disable` in Claude Code's managed settings.

      - `"claude_code_desktop_enabled"`

        Whether members can use Claude Code in the Claude desktop app. Admin setting: "Desktop", for Claude Code.

      - `"claude_code_fast_mode_enabled"`

        Whether members can use fast mode in Claude Code. Admin setting: "Fast mode".

      - `"claude_code_managed_settings_group_based"`

        Whether groups of members have their own Claude Code managed settings, in place of one configuration for the organization.

      - `"claude_code_metrics_logging_enabled"`

        Whether Claude Code sends usage metrics for the organization's analytics. Admin setting: "Claude Code analytics".

      - `"claude_code_personal_environments_disabled"`

        Whether members are blocked from creating personal Anthropic-hosted environments for Claude Code and from starting cloud sessions or scheduled tasks in them. Admin setting: "Allow members to create personal environments". The value is true when that setting is off.

      - `"claude_code_remote_control_enabled"`

        Whether members can use claude.ai or the Claude mobile app to continue Claude Code sessions that run on their computer. Admin setting: "Remote Control".

      - `"claude_code_review_enabled"`

        Whether Claude can review the organization's pull requests through Code Review. When false, members can still start reviews from Claude Code. Admin setting: "Allow code review".

      - `"claude_code_review_tips_enabled"`

        Whether Claude adds tips about Code Review to pull requests. Admin setting: "Show tips on pull requests".

      - `"claude_code_routines_enabled"`

        Whether members can create scheduled and webhook-triggered tasks that run Claude Code in the cloud. Turning this setting off also turns off Cowork's scheduled tasks in the cloud. Claude Tag's scheduled tasks can still run. Admin setting: "Scheduled tasks".

      - `"claude_code_security_enabled"`

        Whether Claude Security is on. Admin setting: "Turn on for your organization", for Claude Security.

      - `"claude_code_trusted_devices_required"`

        Whether members must verify each new device before it can connect remotely to Claude on their computer. Admin setting: "Require trusted devices".

      - `"claude_code_web_enabled"`

        Whether members can use Claude Code in cloud sessions. Admin setting: "Cloud sessions".

      - `"claude_code_workflows_enabled"`

        Whether members can run dynamic workflows in Claude Code. Admin setting: "Dynamic workflows".

      - `"claude_data_certified_queries_enabled"`

        Whether the organization can certify Claude Data queries and artifacts as trusted. Before queries can be certified, an admin must also choose a plugin to store them. Claude can read the stored queries wherever that plugin is installed, even when this setting is false. Admin setting: "Certified queries", under "Data".

      - `"claude_data_live_sharing_enabled"`

        Whether an editor can let viewers in the organization run a Data artifact's queries with the editor's connector access. Those viewers can see the results without their own access to the data source. Access Transparency or organization-wide zero data retention might block this feature even when the setting is true. Admin setting: "Live sharing", under "Data".

      - `"claude_design_enabled"`

        Whether members can access their projects in standalone Claude Design. For designs that are artifacts, see `artifact_type_design_enabled`. Admin setting: "Enable for your organization", for Claude Design.

      - `"claude_desktop_organization_required"`

        Whether members who also belong to another organization must switch to this one when they sign in to Claude Desktop. Device management or another organization's settings can prevent the switch. This setting does not stop people from signing in with another account. Admin setting: "Require this organization in Claude Desktop".

      - `"claude_enterprise_claude_code_zero_data_retention_enabled"`

        Whether zero data retention applies to Claude Code.

      - `"claude_for_apple_watch_enabled"`

        Whether members can use Claude for Apple Watch. Admin setting: "Claude for Apple Watch".

      - `"claude_in_chrome_enabled"`

        Whether members can use Claude in Chrome. Admin setting: "Claude in Chrome".

      - `"claude_in_slack_direct_messages_enabled"`

        Whether members can send direct messages to Claude Tag. Admin setting: "Allow direct messages", for Claude Tag.

      - `"claude_in_slack_enabled"`

        Whether members can use Claude Tag. Admin setting: "Claude Tag".

      - `"claude_in_slack_verified_domain_required"`

        Whether a member's Slack email address must be on a verified domain before they can connect Slack to their Claude account in this organization. Admin setting: "Restrict to your verified domains", for Claude Tag.

      - `"claude_science_auto_mode_enabled"`

        Whether members can use auto mode in the standalone Claude Science desktop app. In auto mode, Claude approves its own actions.

      - `"claude_science_custom_connectors_enabled"`

        Whether members can add custom connectors in the standalone Claude Science desktop app.

      - `"claude_science_custom_skills_enabled"`

        Whether members can add custom skills in the standalone Claude Science desktop app.

      - `"claude_science_enabled"`

        Whether the standalone Claude Science desktop app is on. Even when false, members might be able to use Claude Science in Claude.

      - `"claude_science_local_work_import_enabled"`

        Whether members can import Claude Science work into their account in the organization. This setting applies to work saved on their computer under another sign-in.

      - `"claude_science_managed_network_allowlist_enabled"`

        Whether the organization manages the network allowlist for the standalone Claude Science desktop app. When false, each member manages their own allowlist.

      - `"claude_science_memory_enabled"`

        Whether memory is on in the standalone Claude Science desktop app.

      - `"claude_science_modal_enabled"`

        Whether members can connect Modal cloud compute in the standalone Claude Science desktop app.

      - `"claude_science_scientific_model_endpoints_enabled"`

        Whether members can use scientific model endpoints in the standalone Claude Science desktop app.

      - `"claude_science_ssh_hosts_enabled"`

        Whether members can use SSH hosts with Claude Science.

      - `"cmek_enabled"`

        Whether the organization uses a customer-managed encryption key (CMEK). Admin setting: "Encryption keys".

      - `"code_execution_enabled"`

        Whether Claude can run code in the cloud and create files in chats. Cowork and Claude Code have their own settings. Admin setting: "Cloud code execution and file creation".

      - `"code_execution_network_egress_enabled"`

        Whether code that Claude runs in chats has network access. The value is false when code execution is off for chats, even if Cowork has network access. Admin setting: "Network access".

      - `"compliance_api_logging_enabled"`

        Whether the organization's activities are recorded for the Compliance API. Admin setting: "Compliance API".

      - `"computer_access_enabled"`

        Whether members can let Claude access their computer's files, apps, and browser from scheduled tasks, Claude on the web, or the Claude mobile apps. For Claude Code Remote Control, see `claude_code_remote_control_enabled`. Admin setting: "Computer access".

      - `"connector_domain_guard_enabled"`

        Whether connecting a service by signing in to it with an email address on a verified domain is limited to the enterprise's Claude accounts. This restriction applies to supported connectors. Admin setting: "Restrict verified-domain connectors to your enterprise".

      - `"connector_file_downloads_enabled"`

        Whether members can get files from connectors.

      - `"connector_file_uploads_enabled"`

        Whether members can send files to connectors.

      - `"connector_requests_enabled"`

        Whether members can ask for connectors that the organization does not have. Admin setting: "Let members request connectors".

      - `"connector_tools_default_always_allow"`

        Whether members can choose "Always allow" for a connector tool. Even when false, connector tools can run without approval in some places, such as scheduled tasks. Some organizations do not have an admin switch for this setting. For Cowork and cloud sessions, see also `cowork_mcp_always_allow_enabled`.

      - `"content_redaction_enabled"`

        Whether content redaction applies to the organization. This does not mean that Claude removes sensitive data from conversations. Admins cannot change this setting directly. It depends on arrangements with Anthropic, such as the HIPAA configuration or organization-wide zero data retention.

      - `"cowork_act_without_asking_mode_enabled"`

        Whether members can let Claude act without asking for approval in Cowork. In unified Chat and Cowork, this setting applies to scheduled tasks and the built-in browser. Admin setting: "Allow 'Skip all approvals' mode".

      - `"cowork_auto_mode_enabled"`

        Whether members can let Claude approve its own actions after a safety check. This setting applies to Cowork and to unified Chat and Cowork. Admin setting: "Allow Auto mode".

      - `"cowork_enabled"`

        Whether members can use Cowork as a separate product. For unified Chat and Cowork, see `chat_cowork_unified_enabled`. Admin setting: "Enable for your organization", for Cowork.

      - `"cowork_live_artifacts_enabled"`

        Whether members can use and share Live Artifacts, which are pages that Cowork saves on a member's computer. Admin setting: "Live Artifacts in Cowork".

      - `"cowork_mcp_always_allow_enabled"`

        Whether members can choose "Always allow" for connector tools that can make changes. This setting applies to Cowork, cloud sessions, and unified Chat and Cowork. Even when false, scheduled tasks can run these tools without approval. Admin setting: "Allow 'Always allow' for connector tools".

      - `"cowork_otlp_export_configured"`

        Whether an OpenTelemetry endpoint is set for Cowork monitoring.

      - `"desktop_extension_allowlist_enabled"`

        Whether members can install only the desktop extensions on the organization's allowlist. Admin setting: "Desktop extension allowlist".

      - `"directory_sync_enabled"`

        Whether directory sync (SCIM) is on.

      - `"discoverability_enabled"`

        Whether people can find the organization by their email domain and either join or ask to join. `discoverable_domains` lists the eligible domains. Admin setting: "Discoverable", in the list of domains.

      - `"efficient_mode_enabled"`

        Whether efficient mode is on for unified Chat and Cowork.

      - `"email_updates_from_anthropic_enabled"`

        Whether the organization allows Anthropic to email its members about new features, tips, and offers. This setting does not apply to Owners and Primary Owners, or to other email, such as account notices and event invitations. The value does not reflect a member's own choice to unsubscribe. Admin setting: "Email updates from Anthropic".

      - `"frontier_data_use_enabled"`

        Whether the frontier services data use setting is on.

      - `"group_skill_sharing_enabled"`

        Whether members can share skills and plugins with groups.

      - `"hipaa_claude_code_cowork_restrictions_enabled"`

        Whether the HIPAA configuration also applies to Claude Code and Cowork in local mode.

      - `"hipaa_compliance_enabled"`

        Whether the organization has the HIPAA configuration. Admin setting: "HIPAA configuration".

      - `"hipaa_full_configuration_enabled"`

        Whether the HIPAA configuration also applies to unified Claude, Claude Code cloud sessions, and other cloud features. The value is false while zero data retention applies to Claude Code. Admin setting: "Unified HIPAA configuration".

      - `"inference_hooks_enabled"`

        Whether Inference hooks are allowed for the organization. To see whether prompts are inspected, check `inference_hooks_configuration`. Admin setting: "Allow for your organization", under "Inference hooks".

      - `"inline_visualizations_enabled"`

        Whether Claude can show interactive charts and diagrams in a conversation. Admin setting: "Inline visualizations".

      - `"invite_link_enabled"`

        Whether people can join with an invite link. Admin setting: "Invite link".

      - `"ip_allowlist_enabled"`

        Whether access is limited to the addresses in `ip_allowlist_ip_ranges`. Admin setting: "IP allowlist".

      - `"join_request_auto_approval_enabled"`

        Whether people can join without an admin's approval when a member invites them or when they find the organization. Admin setting: "New member approval".

      - `"location_metadata_enabled"`

        Whether Claude can use members' approximate location (city or region). Admin setting: "Location metadata".

      - `"managed_mobile_apps_enabled"`

        Whether the organization allows Claude for Intune. A value of true does not mean that the app is set up. Admin setting: "Mobile app restriction".

      - `"member_invites_enabled"`

        Whether members can invite people by email. Admin setting: "Member invites".

      - `"member_usage_dashboard_visible"`

        Whether members can see their own spend by product, model, and skill. Admin setting: "Member analytics".

      - `"member_usage_ring_enabled"`

        Whether members see a ring in the chat and Cowork message box when they are close to their own usage or spend limit. The ring shows how much of that limit they have used. This setting does not apply to the mobile apps. Admin setting: "Usage ring in the message box".

      - `"memory_enabled"`

        Whether Claude remembers context from each member's own past chats. This setting does not apply to searching past chats. Admin setting: "Enable memory for your team".

      - `"office_agents_otlp_export_configured"`

        Whether an OpenTelemetry endpoint is set for Office agents monitoring.

      - `"org_wide_skill_sharing_enabled"`

        Whether members can share skills with the whole organization. If the response has `claude_ai_skill_publish_policy`, use that setting instead.

      - `"organization_creation_blocked"`

        Whether people with an email address on a verified domain are blocked from creating organizations, including personal accounts. Admin setting: "Restrict organization creation".

      - `"organization_instructions_configured"`

        Whether the organization has saved instructions for Claude that apply to every member. The response does not include the instructions. Admin setting: "Organization instructions".

      - `"product_feedback_enabled"`

        Whether the organization allows members to share product feedback with Anthropic and receive user research invitations. Even when true, feedback can be blocked for other reasons, such as a customer-managed encryption key. Admin setting: "Product feedback and research" in Claude Team and Enterprise, and "Product feedback" in the Claude Console. To see whether members can rate Claude's responses, check `claude_ai_feedback_collection_enabled`.

      - `"project_sharing_enabled"`

        Whether members can share projects. Admin setting: "Share projects".

      - `"public_mobile_apps_enabled"`

        Whether the organization allows Claude's mobile apps, such as Claude for iOS and Claude for Android. This value does not apply to Claude for Intune. Admin setting: "Mobile app restriction".

      - `"public_projects_enabled"`

        Whether members can share projects with everyone in the organization. Admin setting: "Public projects".

      - `"scim_welcome_email_enabled"`

        Whether members get a welcome email when directory sync adds them. Admin setting: "Send a welcome email to new members".

      - `"security_posture_page_enabled"`

        Whether the Security Center page in organization settings is on.

      - `"skill_sharing_enabled"`

        Whether members can share skills and plugins with specific people.

      - `"skills_enabled"`

        Whether members can use skills in Claude, and whether Claude Code can sync skills and plugins from Claude. When false, Claude Code can still use skills and plugins on a member's computer, and plugins can still work in some organizations.

      - `"skills_over_mcp_enabled"`

        Whether members can use the skills that connectors serve.

      - `"smart_reports_attribution_enabled"`

        Whether Smart Reports can show which member ran a session. Even when false, a name can appear in a report. The value can be true while Smart Reports are off, because it also applies to earlier reports. Admin setting: "Allow attribution to individual org members".

      - `"smart_reports_enabled"`

        Whether Smart Reports are on. These reports show how the organization uses Claude.

      - `"sso_claude_ai_enforced"`

        Whether single sign-on is required for Claude on every verified domain. Admin setting: "Require SSO for Claude".

      - `"sso_console_enforced"`

        Whether single sign-on is required for the Claude Console on every verified domain. Admin setting: "Require SSO for Console".

      - `"sso_enabled"`

        Whether single sign-on (SSO) is on. Admin setting: "Single sign-on (SSO)".

      - `"sso_seat_tier_assignment_enabled"`

        Whether members get their seat tier from their identity provider groups. Admin setting: "Assign seat tiers to IdP groups".

      - `"support_contact_always_include_admins_owners"`

        Whether admins and owners are automatically included among the members who can contact Anthropic's support team. Admin setting: "Always include admins and owners".

      - `"support_contacts_enabled"`

        Whether designated members can contact Anthropic's support team when the AI support agent cannot help. Admin setting: "Message the Anthropic team".

      - `"third_party_interactive_content_enabled"`

        Whether Claude can show maps, images, and other visual content from third-party services. Admin setting: "Interactive content".

      - `"us_only_inference_enabled"`

        Whether inference runs only in the United States. Admin setting: "US-only inference".

      - `"user_skill_creation_enabled"`

        Whether members can upload or create their own skills and plugins in Claude. This setting does not apply to Claude Code skills and plugins stored on a member's computer. Admin setting: "User-created skills".

      - `"voice_mode_enabled"`

        Whether the organization's setting for voice mode is on.

      - `"web_search_enabled"`

        Whether Claude can search the web in chat and Cowork. This setting does not apply to Claude Code. Admin setting: "Web search".

      - `"work_across_apps_enabled"`

        Whether Claude can share context between apps such as Excel and PowerPoint. Admin setting: "Let Claude work across apps".

    - `value: boolean`

  - `Integer object`

    A setting whose enforced value is a whole number; null means no limit
    or value is in force.

    - `type: optional "integer"`

      default: integer

    - `name: "account_session_duration_seconds" or "claude_code_managed_settings_version" or "claude_in_slack_session_retention_days" or "security_posture_comparison_window_days"`

      - `"account_session_duration_seconds"`

        The number of seconds after which members must sign in again. Admin setting: "Shortened session length".

      - `"claude_code_managed_settings_version"`

        The version number of the organization's Claude Code managed settings. The response does not include the managed settings themselves. Admin setting: "Managed settings".

      - `"claude_in_slack_session_retention_days"`

        The number of days without activity after which Claude Tag sessions can be deleted, even while Claude Tag is off. Some sessions are kept longer. The value is null while this setting is off. Admin setting: "Retention policy", for Claude Tag.

      - `"security_posture_comparison_window_days"`

        How many days of changes Security Center is set to show (7 or 30).

    - `value: number or null`

  - `String object`

    A setting whose enforced value is a single string; null means no value
    is configured.

    - `type: optional "string"`

      default: string

    - `name: "claude_code_default_worker_environment_id" or "claude_code_default_worker_pool_id" or "claude_code_review_level" or 4 more`

      - `"claude_code_default_worker_environment_id"`

        The ID of the default environment for Claude Code cloud sessions. Admin setting: "Default environment".

      - `"claude_code_default_worker_pool_id"`

        The ID of the default pool of self-hosted runners for Claude Code cloud sessions. Admin setting: "Default environment".

      - `"claude_code_review_level"`

        The default level for Claude's code reviews (`low`, `medium`, or `high`). It applies to repositories that do not have their own review level.

      - `"claude_data_certified_queries_plugin_id"`

        The ID of the plugin chosen to store the organization's Claude Data certified queries. The ID is returned even when certified queries are turned off or the plugin has been deleted. The value is null if no plugin is chosen or its ID was not recorded.

      - `"claude_in_chrome_default_site_policy"`

        Whether sites are allowed or blocked by default when Claude uses a browser. With `allow`, Claude can use all sites except those in `claude_in_chrome_blocked_sites`. With `block`, Claude can use only the sites in `claude_in_chrome_allowed_sites`. Admin setting: "Default for all sites".

      - `"claude_in_slack_access_mode"`

        Who can use Claude Tag: anyone in a connected workspace such as Slack (`open`), members who have linked their Claude account (`require_linked`), or members whose role allows it (`require_permission`).

      - `"code_execution_domain_allowlist_template"`

        Which domains code execution can reach in chats and Cowork. `custom` allows the domains in `code_execution_domain_allowlist`. `package_managers` allows those domains and package managers. `full_egress` allows all domains. The value is null while network access is off. Admin setting: "Domain allowlist".

    - `value: string or null`

  - `StringList object`

    A setting whose enforced value is a list of strings.

    - `type: optional "string_list"`

      default: string_list

    - `name: "allowed_invite_domains" or "claude_in_chrome_allowed_sites" or "claude_in_chrome_blocked_sites" or 5 more`

      - `"allowed_invite_domains"`

        The email domains allowed for invitations. Some Claude Console organizations can also invite people from other domains. Admin setting in Claude Team and Enterprise: "Allowed email domains".

      - `"claude_in_chrome_allowed_sites"`

        The sites that Claude's browsers can use while `claude_in_chrome_default_site_policy` is `block`. Admin setting: "Allowed sites".

      - `"claude_in_chrome_blocked_sites"`

        The sites that Claude's browsers cannot use. `claude_in_chrome_default_site_policy` can block other sites too. Admin setting: "Blocked sites".

      - `"code_execution_domain_allowlist"`

        The domains that admins added to the allowlist for code execution in chats and Cowork. This list is empty while network access is off. Admin setting: "Additional allowed domains".

      - `"disabled_admin_request_types"`

        The kinds of requests that members cannot send to their admins, such as `enable_connector`.

      - `"discoverable_domains"`

        The email domains whose users can find the organization. These users can join or ask to join. Admin setting: "Discoverable", in the list of domains.

      - `"ip_allowlist_ip_ranges"`

        The IP addresses and ranges that can access the organization. This list is empty while the allowlist is off. Admin setting: "IP allowlist".

      - `"support_contact_designated_groups"`

        The IDs of the groups whose members can contact Anthropic's support team. Admin setting: "Message the Anthropic team".

    - `value: array of string`

  - `ProvisioningMode object`

    How organization members are provisioned, resolved to the enforced mode.

    A configured mode is reported only while the mechanism that enforces it is
    active: just-in-time modes (`jit_advanced`, `jit_permissive`) require single
    sign-on to be enabled, and SCIM modes (`scim_advanced`, `scim_permissive`)
    require directory sync to be enabled. Otherwise, `login_only` is reported,
    regardless of any stored configuration.

    - `type: optional "provisioning_mode"`

      default: provisioning_mode

    - `value: "jit_advanced" or "jit_permissive" or "login_only" or 2 more`

      How organization members are provisioned under SSO.

      - `"jit_advanced"`

      - `"jit_permissive"`

      - `"login_only"`

      - `"scim_advanced"`

      - `"scim_permissive"`

    - `name: optional "sso_provisioning_mode"`

      default: sso_provisioning_mode

  - `SkillPublishPolicy object`

    What happens when a member publishes a skill or plugin to the organization:
    `open` publishes it without review, `review` holds it for an administrator's
    approval, and `off` refuses it. A member's role can limit this further. Admin
    setting: "Publishing".

    - `type: optional "skill_publish_policy"`

      default: skill_publish_policy

    - `value: "off" or "open" or "review"`

      - `"off"`

      - `"open"`

      - `"review"`

    - `name: optional "claude_ai_skill_publish_policy"`

      default: claude_ai_skill_publish_policy

  - `CoworkOtlpContentCapture object`

    The kinds of content that Cowork's OpenTelemetry export may include. An empty
    list means none. Null means the organization has not saved a list, so each device's
    own configuration applies; a device with no configuration uses Cowork's default.
    `assistantResponses` is always listed when `userPrompts` is.

    - `type: optional "cowork_otlp_content_capture"`

      default: cowork_otlp_content_capture

    - `value: array of "assistantResponses" or "rawApiBodies" or "toolContent" or 2 more or null`

      - `"assistantResponses"`

      - `"rawApiBodies"`

      - `"toolContent"`

      - `"toolDetails"`

      - `"userPrompts"`

    - `name: optional "cowork_otlp_content_capture"`

      default: cowork_otlp_content_capture

  - `DataRetention object`

    The data retention periods in force, keyed by the type of data they
    apply to.

    A key of `all` covers every data type and is exclusive: when present, it
    is the only key. A missing key means that no retention period configured by
    an administrator at the organization level is in force for that data type;
    Anthropic's service defaults may still apply.

    - `type: optional "data_retention"`

      default: data_retention

    - `value: map[Fixed or Indefinite]`

      - `Fixed object`

        A fixed retention window measured from each item's last activity.

        - `type: optional "fixed"`

          default: fixed

        - `duration: number`

          The length of the retention window, in units of `timescale`.

        - `timescale: "day" or "month"`

          - `"day"`

          - `"month"`

      - `Indefinite object`

        An indefinite retention period: data is kept with no time limit.

        - `type: optional "indefinite"`

          default: indefinite

    - `name: optional "data_retention_periods"`

      default: data_retention_periods

  - `InferenceHooksConfiguration object`

    The organization's Inference hooks configuration. Present only while
    `inference_hooks_enabled` is true and an endpoint has been saved. When it is
    absent, no prompt is inspected.

    - `type: optional "inference_hooks_configuration"`

      default: inference_hooks_configuration

    - `value: object`

      How Inference hooks inspect the organization's prompts. Roles excluded from
      inspection are not reflected here. The endpoint address, request headers,
      signing secret and blocked prompt message are never included.

      - `circuit_breaker_tripped: boolean`

        Whether repeated endpoint failures have paused calls to the endpoint. While true, each prompt that would be inspected is handled as one that got no verdict (see `fail_mode`).

      - `deny_message_enabled: boolean`

        Whether the blocked prompt message is turned on. When on, the administrator's message, or a default when none is configured, is added to the error shown for a denied request.

      - `enabled: boolean`

        Whether the organization's endpoint is asked for verdicts. Prompts are inspected only while `validate_prompts` is also true. False while the circuit breaker is tripped.

      - `fail_mode: "fail_closed" or "fail_open"`

        Whether a request that gets no verdict is allowed (`fail_open`) or blocked (`fail_closed`).

        - `"fail_closed"`

        - `"fail_open"`

      - `prompt_verdict_timeout_ms: number`

        The longest wait for a verdict on a prompt, in milliseconds.

      - `rbac_inclusion_enabled: boolean`

        Whether only members of selected custom roles are inspected. While true, requests not tied to a member, such as those made with an API key, are not inspected.

      - `rollout_percentage: number`

        The percentage of requests that are inspected, from 0 to 100.

      - `shadow_mode: boolean`

        Whether verdicts are only recorded. While true, requests are never blocked, regardless of `fail_mode`.

      - `validate_prompts: boolean`

        Whether prompts are inspected while `enabled` is true.

      - `validate_tool_calls: boolean`

        Whether the tool calls of an inspected request also wait for a verdict before they run. False while `validate_prompts` is false.

    - `name: optional "inference_hooks_configuration"`

      default: inference_hooks_configuration

  - `PurviewBlockedSensitivityLabels object`

    The organization's own list of blocked Microsoft Purview sensitivity labels.
    Labels blocked for the same tenant in another way, such as by another organization,
    are not included. Where label blocking is not available, listed labels may not be
    blocked.

    - `type: optional "purview_blocked_sensitivity_labels"`

      default: purview_blocked_sensitivity_labels

    - `value: array of object`

      - `entra_tenant_id: string`

        The ID of the Microsoft Entra tenant that the label belongs to.

      - `label_id: string`

        The label's ID in Microsoft Purview.

    - `name: optional "purview_blocked_sensitivity_labels"`

      default: purview_blocked_sensitivity_labels

  - `VerifiedDomains object`

    The domains verified for the organization's parent organization. The list
    is the same for every organization under that parent and is returned only
    to API keys that are not restricted to a single organization.

    - `type: optional "verified_domains"`

      default: verified_domains

    - `value: array of object`

      - `domain: string`

        The verified domain name.

      - `idp_connection_ids: array of string`

        IDs of the IdP connections this domain routes single sign-on to, in the order they were added to the domain. Each ID matches an `id` in the `identity_providers` setting, and a connection can be used only while its single sign-on is enabled. Empty if the domain routes to none.

      - `sso_claude_ai_enforced: boolean`

        Whether single sign-on is required to sign in to Claude.ai with an email address on this domain.

      - `sso_console_enforced: boolean`

        Whether single sign-on is required to sign in to the Claude Console with an email address on this domain.

    - `name: optional "verified_domains"`

      default: verified_domains

  - `IdentityProviders object`

    The IdP connections of the organization's parent organization, oldest
    first. The list is the same for every organization under that parent and is
    returned only to API keys that are not restricted to a single organization.

    - `type: optional "identity_providers"`

      default: identity_providers

    - `value: array of object`

      - `id: string`

        Unique identifier for the IdP connection.

      - `directory_sync_enabled: boolean`

        Whether directory sync through this IdP connection is enabled.

      - `shown_at_sign_in: boolean`

        Whether the sign-in page lists this IdP connection while its single sign-on is enabled. When false, people can still sign in by starting from the identity provider.

      - `sso_enabled: boolean`

        Whether single sign-on through this IdP connection is enabled.

      - `sso_restricted_to_scim_directory_members: boolean`

        Whether sign-in with this IdP connection is limited to the people its SCIM directory lists as active. Primary owners and parent organization owners are exempt from this limit.

    - `name: optional "identity_providers"`

      default: identity_providers

  - `DefaultModel object`

    The organization-wide default model. A custom role's own default replaces it for
    that role's members, and efficient mode or the model router replaces it in unified
    Chat and Cowork. Even when the default is enforced, the model and effort level that
    a member starts with can also depend on the product and on other settings. This
    setting is omitted when there is no single organization-wide default or when the
    default is not a publicly available model.

    - `type: optional "default_model"`

      default: default_model

    - `value: object`

      The model and effort level that new conversations start with.

      - `api_name: string or null`

        The API name of the default model, or null when the organization uses the model Anthropic recommends.

      - `effort_level: "high" or "low" or "max" or 2 more or null`

        The effort level set for the default model, or null when the model's own default applies.

        - `"high"`

        - `"low"`

        - `"max"`

        - `"medium"`

        - `"xhigh"`

      - `effort_level_enforced: boolean`

        Whether `effort_level` applies to new conversations that use the default model, even if the member previously chose a different level.

      - `enforced: boolean`

        Whether the default model applies to new conversations, even for members who previously chose a different model.

    - `name: optional "default_model"`

      default: default_model

  - `ModelAccess object`

    The organization-wide access setting for each model that is publicly available
    without separate approval. What a member can use also depends on their custom
    roles, on offers the organization redeemed, and on efficient mode and the model
    router in unified Chat and Cowork. Members who have the model router turned on can
    use some models in Chat and Cowork at any effort level, even if this setting turns
    those models off or limits their effort. Other products and features can have
    similar exceptions.

    - `type: optional "model_access"`

      default: model_access

    - `value: array of object`

      - `api_name: string`

        The API name of the model.

      - `enabled: boolean`

        Whether the model is turned on for the organization.

      - `max_effort_level: "high" or "low" or "max" or 2 more or null`

        The organization-wide limit on the effort level for the model, or null when none is set.

        - `"high"`

        - `"low"`

        - `"max"`

        - `"medium"`

        - `"xhigh"`

    - `name: optional "model_access"`

      default: model_access
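
The `inference_hooks_configuration` fields interact, so one possible reading of them is sketched here for a single prompt. The function name `prompt_outcome`, the verdict labels (`allow`, `deny`, `none`), and the order of the checks are assumptions for illustration. The sketch also assumes the prompt already falls within `rollout_percentage` and any role-based selection.

```bash
# Hypothetical helper: prints not_inspected, allowed, or blocked.
# The verdict labels (allow, deny, none) are assumptions, not API values.
# Assumes the prompt is already in scope for rollout and role selection.
prompt_outcome() {
  local enabled="$1" validate_prompts="$2" circuit_breaker_tripped="$3"
  local shadow_mode="$4" fail_mode="$5" verdict="$6"

  # Prompts are inspected only while validate_prompts is true.
  if [ "$validate_prompts" != true ]; then
    echo not_inspected
    return
  fi

  # enabled is false while the breaker is tripped, so check the breaker first.
  if [ "$circuit_breaker_tripped" = true ]; then
    verdict=none
  elif [ "$enabled" != true ]; then
    echo not_inspected
    return
  fi

  # Shadow mode never blocks, regardless of the verdict or fail_mode.
  if [ "$shadow_mode" = true ]; then
    echo allowed
    return
  fi

  case "$verdict" in
    allow) echo allowed ;;
    deny) echo blocked ;;
    *) # No verdict: fail_mode decides.
      if [ "$fail_mode" = fail_open ]; then echo allowed; else echo blocked; fi ;;
  esac
}

# Breaker tripped, shadow mode off, fail_closed.
prompt_outcome false true true false fail_closed none  # prints "blocked"
```

Under this reading, `enabled: false` alone does not show that prompts pass through, because a tripped circuit breaker combined with `fail_closed` can still block them.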

## Example

```bash
# Requires ORGANIZATION_ID and ANTHROPIC_COMPLIANCE_API_KEY to be set.
curl "https://api.anthropic.com/v1/compliance/organizations/$ORGANIZATION_ID/settings" \
    -H 'anthropic-version: 2026-10-21' \
    -H "Authorization: Bearer $ANTHROPIC_COMPLIANCE_API_KEY"
```
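
Unknown organizations and organizations outside the key's hierarchy both return 404, so a script may want to handle that status separately. The following is a minimal sketch around the same request; the function name `get_org_settings` and its exit codes are assumptions for illustration.

```bash
# Hypothetical wrapper: prints the response body on 200.
# Exit codes are assumptions: 2 for a 404, 1 for any other failure.
get_org_settings() {
  local organization_id="$1" response http_status body

  # -w appends the HTTP status code on its own line after the body.
  response=$(curl -sS -w '\n%{http_code}' \
    "https://api.anthropic.com/v1/compliance/organizations/${organization_id}/settings" \
    -H 'anthropic-version: 2026-10-21' \
    -H "Authorization: Bearer ${ANTHROPIC_COMPLIANCE_API_KEY}") || return 1

  # The last line is the status code; everything before it is the body.
  http_status=$(printf '%s\n' "$response" | tail -n 1)
  body=$(printf '%s\n' "$response" | sed '$d')

  case "$http_status" in
    200) printf '%s\n' "$body" ;;
    404) echo "Organization unknown or outside this key's hierarchy" >&2; return 2 ;;
    *) echo "Unexpected HTTP status: $http_status" >&2; return 1 ;;
  esac
}
```

For example, `get_org_settings "$ORGANIZATION_ID" > settings.json` saves the response body when the request succeeds.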

### Response (200)

```json
{
  "api_keys": [
    {
      "id": "id",
      "created_at": "2019-12-27T18:11:19.117Z",
      "created_by_id": "created_by_id",
      "is_active": true,
      "name": "name",
      "scopes": [
        "string"
      ],
      "expires_at": "2019-12-27T18:11:19.117Z",
      "type": "compliance_api_key"
    }
  ],
  "organization_id": "organization_id",
  "settings": [
    {
      "name": "access_transparency_enabled",
      "value": true,
      "type": "boolean"
    }
  ],
  "type": "effective_organization_settings"
}
```
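
A setting can be omitted from `settings` or present with a null value, and the two cases mean different things. This minimal sketch looks up one setting by name and keeps the cases apart. It assumes `jq` is installed; the helper name `setting_value` and its exit code are hypothetical.

```bash
# Hypothetical helper: reads a response on stdin and prints one setting's value as JSON.
setting_value() {
  local value
  # jq prints nothing when no entry matches, and "null" when the value is null.
  value=$(jq -c --arg name "$1" \
    'first(.settings[] | select(.name == $name)) | .value') || return 1

  # Exit code 3 (an arbitrary choice) signals that the setting was omitted.
  [ -n "$value" ] || return 3
  printf '%s\n' "$value"
}

response='{"settings":[{"name":"access_transparency_enabled","value":true,"type":"boolean"}]}'
printf '%s' "$response" | setting_value access_transparency_enabled  # prints true
```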
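
Resolving the retention period for one data type from `data_retention_periods` means checking the exclusive `all` key, then the type's own key, then handling a missing key. A minimal sketch, assuming `jq` is installed; the helper name `retention_for` and its output strings are hypothetical.

```bash
# Hypothetical helper: reads a response on stdin and prints the retention
# period in force for the data type given as the first argument.
retention_for() {
  jq -r --arg data_type "$1" '
    ([.settings[] | select(.name == "data_retention_periods") | .value][0] // {})
    # "all" is exclusive, so it covers every data type when present.
    | (.all // .[$data_type]) as $period
    | if $period == null then "not configured"
      # type is optional, so detect a fixed window by its duration field.
      elif ($period | has("duration")) then "\($period.duration) \($period.timescale)"
      else "indefinite"
      end'
}

# "DATA_TYPE" is a placeholder for a data type key; the sample values are made up.
response='{"settings":[{"name":"data_retention_periods","type":"data_retention",
  "value":{"all":{"type":"fixed","duration":30,"timescale":"day"}}}]}'
printf '%s' "$response" | retention_for DATA_TYPE  # prints "30 day"
```

A result of `not configured` does not imply unlimited retention, because Anthropic's service defaults may still apply.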
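
Each entry in `idp_connection_ids` refers to an `id` in `identity_providers`, and a connection can be used only while its `sso_enabled` is true. One way to join the two settings is sketched below, assuming `jq` is installed; the helper name `usable_idps_by_domain`, the output field `usable_idp_ids`, and the sample IDs and domain are hypothetical.

```bash
# Hypothetical helper: reads a response on stdin and prints, for each verified
# domain, the IdP connections it routes to that have single sign-on enabled.
usable_idps_by_domain() {
  jq -c '
    # Returns the value of a setting, or an empty array when it is omitted.
    def value_of($setting): [.settings[] | select(.name == $setting) | .value][0] // [];
    (value_of("identity_providers") | map(select(.sso_enabled) | .id)) as $enabled_ids
    | value_of("verified_domains")[]
    # a - (a - b) keeps the items of a that are also in b, in their original order.
    | {domain, usable_idp_ids: (.idp_connection_ids - (.idp_connection_ids - $enabled_ids))}'
}

# Made-up sample data, trimmed to the fields the helper reads.
response='{"settings":[
  {"name":"verified_domains","value":[{"domain":"example.com","idp_connection_ids":["idp_a","idp_b"]}]},
  {"name":"identity_providers","value":[{"id":"idp_a","sso_enabled":true},{"id":"idp_b","sso_enabled":false}]}
]}'
printf '%s' "$response" | usable_idps_by_domain
# prints {"domain":"example.com","usable_idp_ids":["idp_a"]}
```

Empty output can also mean that the API key is restricted to a single organization, since both settings are omitted for such keys.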