---
title: Get file metadata
url: https://platform.claude.com/docs/en/api/compliance/apps/chats/files/retrieve
---

# Get file metadata

**GET** `/v1/compliance/apps/chats/files/{claude_file_id}`

Retrieves metadata for a file referenced in chat messages without
downloading its content. To download the bytes, use the sibling
`/content` endpoint.

## Path parameters

- `claude_file_id: string`

  The file ID (a tagged ID, e.g., `claude_file_abc123`). This endpoint also accepts the ID of any `project_file` that a project's attachments endpoint returns.
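
The sketch below shows one way to place the file ID in the request path. The helper `file_urls` is hypothetical, the host comes from the curl example on this page, and the download URL assumes that the sibling `/content` endpoint is this path with `/content` appended.

```python
from urllib.parse import quote

BASE_URL = "https://api.anthropic.com"


def file_urls(claude_file_id: str) -> tuple[str, str]:
    """Hypothetical helper: return (metadata_url, content_url) for a file ID."""
    # Percent-encode the ID so that it stays a single path segment.
    safe_id = quote(claude_file_id, safe="")
    metadata_url = f"{BASE_URL}/v1/compliance/apps/chats/files/{safe_id}"
    # Assumption: the sibling endpoint is the metadata path plus "/content".
    return metadata_url, f"{metadata_url}/content"


metadata_url, content_url = file_urls("claude_file_abc123")
print(metadata_url)
# https://api.anthropic.com/v1/compliance/apps/chats/files/claude_file_abc123
```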

## Headers

- `"anthropic-version": string`

  The version of the Claude API to use. Send an available version on every request; any other value, including an empty one, results in a 400 error. If the header is omitted, this endpoint uses version `2023-06-01`, but some other Compliance API endpoints return a 400 error instead.

  See [API versions](https://platform.claude.com/docs/en/api/versioning?sdk=http) for the available versions.

- `"x-api-key": optional string`

## Returns

- `id: string`

  The file ID.

- `claude_chat_ids: array of string`

  IDs of the chats this file is attached to. A file can be referenced by messages across multiple chats.

- `created_at: string`

  When the file was created.

  format: date-time

- `filename: string or null`

  Display name of the file. Null if none is set.

- `md5: string or null`

  Lowercase hex MD5 of the file's preferred downloadable variant, as recorded at upload time. Null when no stored hash is available. The sibling `/content` endpoint also sets a `Content-MD5` header (base64 per RFC 1864) computed over the exact served bytes; when the two disagree, the header is authoritative.

- `message_ids: array of string`

  IDs of the chat messages this file is attached to. A file can be referenced by multiple messages.

- `mime_type: string or null`

  MIME type of the file's preferred downloadable variant (e.g., `application/pdf`). May be null for files with no downloadable content (e.g., code-interpreter outputs).

- `purview_sensitivity_labels: Found or NotApplicable or Unreadable or NotChecked or null`

  The Microsoft Purview sensitivity labels that the file had when it was uploaded. Null when no answer is available, for example because Anthropic had not enabled this field for the organization at upload time. Always null for a project file.

  Only `found` with an empty `labels` array means that the file had no label. Conversely, `found` alone does not mean that the file had one, so a rule that looks for labeled files must test the entries of `labels`, not only `type`. Treat an unrecognized `type` as an unknown answer.

  The values come from unsigned text inside the file, so use them as a signal to alert on, not as proof of how the file is classified.

  - `Found object`

    The file's labels were read. If `labels` is empty, every location where this file type can store a label was read, and the file has no labels other than any marked disabled or removed.

    - `type: optional "found"`

      default: found

    - `labels: optional array of object`

      The labels applied to the file, in no particular order: at most 16, and no two with the same `label_id` and `entra_tenant_id`. A non-empty list may be incomplete: other labels can exist if part of the file could not be read, the file names more than 16 labels, or an ID in the file is not a GUID.

      - `label_id: string`

        ID of the label in Microsoft Purview, a lowercase GUID.

      - `entra_tenant_id: optional string or null`

        Directory (tenant) ID of the Microsoft Entra tenant that the label belongs to, a lowercase GUID. Null or absent when the file does not name exactly one tenant for the label, or when the value it names is not a GUID.

      - `has_protection: optional boolean or null`

        Whether the file states that this label encrypts the file. Null or absent when the file does not say.

      - `label_name: optional string or null`

        The name that the file gives the label, at most 256 characters. Returned only in file metadata and on the files of chat messages, not in the Activity Feed. It can differ from the label's display name in Microsoft Purview, so use `label_id` to look up the display name. Null or absent when no name was recorded, for example because the file stores no usable name or was uploaded before Anthropic began recording names.

      - `set_at: optional string or null`

        The time at which the file says the label was applied, in UTC and whole seconds. Null or absent when the file gives no readable time.

        format: date-time

  - `NotApplicable object`

    Labels are not read from files of this type, whether or not such a file could hold one.

    - `type: optional "not_applicable"`

      default: not_applicable

  - `Unreadable object`

    No label could be read because of the file itself, for example because it is damaged or in an older Office format such as .doc.

    - `type: optional "unreadable"`

      default: unreadable

  - `NotChecked object`

    The read was not attempted or did not finish for a reason unrelated to the file's content, such as a timeout.

    - `type: optional "not_checked"`

      default: not_checked

- `size_bytes: number or null`

  Size in bytes of the file's preferred downloadable variant. Null if unknown.
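
The rules for `purview_sensitivity_labels` amount to a three-way answer: labeled, unlabeled, or unknown. The sketch below shows one way an alerting rule could apply them to a parsed response. The helpers `label_status` and `has_label`, the status strings, and the sample GUID are hypothetical, and treating a missing `type` or `labels` key as unknown is a cautious assumption.

```python
from typing import Optional


def label_status(metadata: dict) -> str:
    """Hypothetical helper: return "labeled", "unlabeled", or "unknown"."""
    answer = metadata.get("purview_sensitivity_labels")
    # Null, not_applicable, unreadable, not_checked, and unrecognized types
    # give no answer. Assumption: a missing "type" is handled the same way.
    if answer is None or answer.get("type") != "found":
        return "unknown"
    labels = answer.get("labels")
    if labels is None:
        # Assumption: an absent "labels" key is not evidence of "no label".
        return "unknown"
    return "labeled" if labels else "unlabeled"


def has_label(metadata: dict, label_id: str) -> Optional[bool]:
    """Hypothetical helper: True or False when known, None when not."""
    status = label_status(metadata)
    if status == "unknown":
        return None
    if status == "unlabeled":
        return False
    labels = metadata["purview_sensitivity_labels"]["labels"]
    # IDs are returned as lowercase GUIDs, so normalize the input.
    if any(label["label_id"] == label_id.lower() for label in labels):
        return True
    # A non-empty list may be incomplete, so absence is not conclusive.
    return None


# Made-up GUID, for illustration only.
SAMPLE_ID = "11111111-2222-3333-4444-555555555555"
sample = {
    "purview_sensitivity_labels": {
        "type": "found",
        "labels": [{"label_id": SAMPLE_ID}],
    }
}
print(label_status(sample))  # labeled
print(has_label(sample, SAMPLE_ID))  # True
```

Keeping "unknown" separate from "unlabeled" stops a timeout or an unreadable file from being reported as a file with no label.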

## Example

```bash
curl "https://api.anthropic.com/v1/compliance/apps/chats/files/$CLAUDE_FILE_ID" \
    -H 'anthropic-version: 2026-10-21' \
    -H "Authorization: Bearer $ANTHROPIC_COMPLIANCE_API_KEY"
```

### Response (200)

```json
{
  "id": "claude_file_xyz789",
  "filename": "quarterly_report.pdf",
  "mime_type": "application/pdf",
  "size_bytes": 1048576,
  "md5": "5d41402abc4b2a76b9719d911017c592",
  "created_at": "2024-01-15T10:30:00Z",
  "message_ids": [
    "claude_chat_msg_abc123"
  ],
  "claude_chat_ids": [
    "claude_chat_def456"
  ]
}
```
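
The `md5` field is hex, while the `Content-MD5` header from the `/content` endpoint is base64, so the two cannot be compared as strings. The sketch below shows one way to check downloaded bytes, preferring the header because it is authoritative. The helper `verify_download` is hypothetical, and the sample body `b"hello"` is used only because its MD5 matches the placeholder hash in the response above.

```python
import base64
import hashlib
from typing import Optional


def verify_download(
    body: bytes, metadata_md5: Optional[str], content_md5: Optional[str]
) -> Optional[bool]:
    """Hypothetical helper: True or False if a hash is available, else None."""
    digest = hashlib.md5(body).digest()
    if content_md5 is not None:
        # Content-MD5 (base64) covers the exact served bytes, so it wins.
        return base64.b64decode(content_md5) == digest
    if metadata_md5 is not None:
        # Fall back to the lowercase hex hash recorded at upload time.
        return digest.hex() == metadata_md5
    return None


ok = verify_download(
    b"hello", "5d41402abc4b2a76b9719d911017c592", "XUFAKrxLKna5cZ2REBfFkg=="
)
print(ok)  # True
```

MD5 detects accidental corruption in transit, but it is not collision-resistant and should not be treated as proof against tampering.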