---
title: Get project details
url: https://platform.claude.com/docs/en/api/compliance/apps/projects/retrieve
---

# Get project details

**GET** `/v1/compliance/apps/projects/{project_id}`

Get detailed information for a specific project.

## Path parameters

- `project_id: string`

  The project ID, as returned by the list endpoint (e.g., `claude_proj_abc123`)

## Headers

- `"anthropic-version": string`

  The version of the Claude API to use. Send an available version on every request. A request that sends any other value, including an empty one, returns a 400 error. This endpoint treats a request that omits this header as version `2023-06-01`; some other Compliance API endpoints return a 400 error instead.

  See [API versions](https://platform.claude.com/docs/en/api/versioning?sdk=http) for the available versions.

- `"x-api-key": optional string`
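
The version rules above are easy to break when the header value comes from an unset variable. Depending on how the HTTP client handles an empty value, the request could fail with a 400 error or fall back to `2023-06-01`. The following is a minimal sketch of a guard against that. The `get_project` function and the `ANTHROPIC_API_VERSION` variable are hypothetical names, and bearer authentication with `ANTHROPIC_COMPLIANCE_API_KEY` follows this page's curl example.

```bash
# Hypothetical helper: fetch one project, refusing to send a request without a version.
# Assumption: ANTHROPIC_API_VERSION (hypothetical name) holds an available version.
get_project() {
  if [ -z "${ANTHROPIC_API_VERSION:-}" ]; then
    echo "ANTHROPIC_API_VERSION must be set to an available version" >&2
    return 1
  fi
  # --fail makes curl exit non-zero on HTTP errors, such as a 400 for an unavailable version.
  curl --fail --silent --show-error \
    "https://api.anthropic.com/v1/compliance/apps/projects/$1" \
    -H "anthropic-version: $ANTHROPIC_API_VERSION" \
    -H "Authorization: Bearer $ANTHROPIC_COMPLIANCE_API_KEY"
}
```

Call it as `get_project "$PROJECT_ID"`. The guard only rejects an empty value; it does not check that the version is available.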

## Returns

- `id: string`

  Project identifier. Opaque: more than one prefix is in use (`claude_proj_`, `chan_`), so compare identifiers as whole strings and read a project's kind from `is_coordinated`.

- `attachments_count: number`

  Number of attachments in this project

- `chats_count: number`

  Number of conversations in this project: its chats or, when `is_coordinated` is true, its remote sessions, counted up to 5,000

- `created_at: string`

  Project creation timestamp

  format: date-time

- `deleted_at: string or null`

  Timestamp when the project was deleted by an end user, or null otherwise. Always null when `is_coordinated` is true.

  format: date-time

- `description: string`

  Project description

- `href: string or null`

  URL to view this project in claude.ai

- `instructions: string`

  The project's custom instructions (prompt)

- `is_coordinated: boolean`

  If true, the project's conversations are remote sessions; if false, they are chats

- `is_private: boolean`

  If false, the project is visible to all organization members; if true, it is accessible only to the creator and specified collaborators. Always true when `is_coordinated` is true.

- `name: string`

  Project name

- `organization_uuid: string`

  UUID of the organization this project belongs to

- `tags: map[string]`

  The project's tags, as a map from each tag key's text to its value's text. The map is also empty when tags aren't served for the project, so an empty map doesn't always mean the project has no tags.

- `updated_at: string`

  Timestamp of the project's last update. When `is_coordinated` is true, it changes only when the project's own record changes: a message in one of its sessions does not update it.

  format: date-time

- `user: object or null`

  Project creator information, or null if the creator's account has been deleted or the creator is no longer a member of an organization the key may read

  - `id: string`

    User identifier (tagged ID)

  - `email_address: string`

    User's email address

- `organization_id: string`

  **Deprecated**

  Organization identifier (tagged ID)
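
The meaning of `chats_count` depends on `is_coordinated`, not on the `id` prefix. The following is a minimal sketch of labeling the count from those two fields. The `describe_conversations` function is a hypothetical name, and treating a count of 5,000 or more as a lower bound for both project kinds is a cautious assumption.

```bash
# Hypothetical helper: describe_conversations IS_COORDINATED CHATS_COUNT
describe_conversations() {
  # Read the kind from is_coordinated, never from the id prefix.
  if [ "$1" = "true" ]; then
    kind="remote sessions"
  else
    kind="chats"
  fi
  # Assumption: a count at or above 5,000 may be capped, so report it as a lower bound.
  if [ "$2" -ge 5000 ]; then
    echo "at least $2 $kind"
  else
    echo "$2 $kind"
  fi
}

describe_conversations true 14      # prints "14 remote sessions"
describe_conversations true 5000    # prints "at least 5000 remote sessions"
describe_conversations false 3      # prints "3 chats"
```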

## Example

```bash
curl "https://api.anthropic.com/v1/compliance/apps/projects/$PROJECT_ID" \
    -H 'anthropic-version: 2026-10-21' \
    -H "Authorization: Bearer $ANTHROPIC_COMPLIANCE_API_KEY"
```

### Response (200)

```json
{
  "id": "claude_proj_01Nm7PqRsTuVwXyZaBcDeFgH",
  "attachments_count": 3,
  "chats_count": 14,
  "created_at": "2025-03-12T18:22:41.123456Z",
  "deleted_at": "2019-12-27T18:11:19.117Z",
  "description": "Planning and research for the Q3 launch",
  "href": "https://claude.ai/project/3c9d2e1f-7a6b-4c58-9d3e-2f1a7b6c5d48",
  "instructions": "Focus on concise, actionable answers.",
  "is_coordinated": true,
  "is_private": true,
  "name": "Q3 Product Launch",
  "organization_id": "org_015eofRkKpogX7uDKUyvBTph",
  "organization_uuid": "a1b2c3d4-e5f6-4789-a012-3456789abcde",
  "tags": {
    "cost_code": "CC-100"
  },
  "updated_at": "2025-03-14T09:05:17.456789Z",
  "user": {
    "id": "user_01WxYzAbCdEfGhJkMnPqRsTu",
    "email_address": "jane.doe@example.com"
  }
}
```
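
Real responses can be sparser than this one: `href` and `user` may be null, and `tags` may be empty. The following is a minimal sketch of reading those fields safely, assuming `jq` is installed. The `summarize_project` function and the placeholder strings are hypothetical.

```bash
# Hypothetical helper: read a project response on stdin and print one tab-separated line
# with the id, URL, creator email, and tags. Assumption: jq is installed.
# The placeholders ("-", "unavailable", "none reported") are illustrative choices.
summarize_project() {
  jq -r '
    [
      .id,
      (.href // "-"),
      (.user.email_address // "unavailable"),
      (if (.tags | length) == 0
       then "none reported"
       else (.tags | to_entries | map("\(.key)=\(.value)") | join(","))
       end)
    ] | @tsv'
}
```

Pipe the curl output into `summarize_project`. An empty `tags` map prints as "none reported" rather than "none", because it can also mean that tags aren't served for the project.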