---
title: Get project document content
url: https://platform.claude.com/docs/en/api/compliance/apps/projects/documents/retrieve
---

# Get project document content

**GET** `/v1/compliance/apps/projects/documents/{document_id}`

Retrieve a single project document, including its text content, filename, creation timestamp, and creator.

## Path parameters

- `document_id: string`

  The document ID (tagged ID, e.g., `claude_proj_doc_abc123`)
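
A minimal sketch of building the request URL from a document ID. The `document_url` helper is hypothetical.

```bash
# Hypothetical helper: print the request URL for one project document.
document_url() {
  case "$1" in
    ?*) ;;
    *)
      echo "empty document ID" >&2
      return 1
      ;;
  esac
  printf 'https://api.anthropic.com/v1/compliance/apps/projects/documents/%s\n' "$1"
}

document_url claude_proj_doc_abc123
# → https://api.anthropic.com/v1/compliance/apps/projects/documents/claude_proj_doc_abc123
```

A local check like this can catch an empty value before any request is sent.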

## Headers

- `"anthropic-version": string`

  The Claude API version to use. Send one of the available versions on every request; any other value, including an empty one, results in a 400 error. If the header is omitted, this endpoint uses version `2023-06-01`, but some other Compliance API endpoints return a 400 error instead.

  See [API versions](https://platform.claude.com/docs/en/api/versioning?sdk=http) for the available versions.

- `"x-api-key": optional string`
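
One way to follow the versioning rule is to always send the header and check the status code. This is a sketch under stated assumptions: the `get_document` function and the `ANTHROPIC_VERSION` variable are hypothetical, and authentication uses the same `Authorization: Bearer` header as the example on this page.

```bash
# Hypothetical helper: fetch a document and write the response body to a file.
# Usage: get_document DOCUMENT_ID OUTPUT_FILE
get_document() {
  # ANTHROPIC_VERSION is a hypothetical variable holding an available API version.
  if [ -z "${ANTHROPIC_VERSION:-}" ]; then
    echo "ANTHROPIC_VERSION must be set" >&2
    return 1
  fi

  # --output stores the body; --write-out prints only the HTTP status code.
  http_code=$(curl --silent --show-error \
    --output "$2" --write-out '%{http_code}' \
    "https://api.anthropic.com/v1/compliance/apps/projects/documents/$1" \
    -H "anthropic-version: $ANTHROPIC_VERSION" \
    -H "Authorization: Bearer $ANTHROPIC_COMPLIANCE_API_KEY") || return 1

  case "$http_code" in
    200) return 0 ;;
    # An unavailable version is one documented cause of a 400.
    400) echo "HTTP 400: check the anthropic-version value (body in $2)" >&2 ;;
    *)   echo "HTTP $http_code (body in $2)" >&2 ;;
  esac
  return 1
}
```

The emptiness check matters because curl does not send a `-H` header that has nothing after the colon. Without the check, an unset variable would omit the header, and this endpoint would silently fall back to `2023-06-01`.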

## Returns

- `id: string`

  Project document identifier (tagged ID)

- `content: string`

  Document text content

- `created_at: string`

  Document creation timestamp

  format: date-time

- `filename: string`

  Document filename

- `user: object or null`

  Information about the document's creator. `null` if the creator's account has been deleted or the creator is no longer a member of an organization that the API key can read

  - `id: string`

    User identifier (tagged ID)

  - `email_address: string`

    User's email address
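
Because `user` can be `null`, clients should not assume that an email address is present. A minimal sketch, assuming `jq` is installed; the `summarize_document` function and the `(creator unavailable)` placeholder are illustrative and not part of the API.

```bash
# Hypothetical helper: read a response on stdin and print a tab-separated
# summary of id, filename, created_at, and the creator's email address.
# Assumption: jq is available on PATH.
summarize_document() {
  # Indexing null yields null in jq, so `//` supplies the fallback
  # when `user` is null. The placeholder text is illustrative.
  jq -r '[.id, .filename, .created_at,
          (.user.email_address // "(creator unavailable)")] | @tsv'
}

# Usage (response.json is a hypothetical file holding a saved response):
#   summarize_document < response.json
```

The two cases that produce a `null` user (deleted account, or creator outside the organizations the key can read) look identical in this response, so the placeholder does not name a cause.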

## Example

```bash
# Requires DOCUMENT_ID and ANTHROPIC_COMPLIANCE_API_KEY to be set in the shell.
curl "https://api.anthropic.com/v1/compliance/apps/projects/documents/$DOCUMENT_ID" \
    -H 'anthropic-version: 2026-10-21' \
    -H "Authorization: Bearer $ANTHROPIC_COMPLIANCE_API_KEY"
```

### Response (200)

```json
{
  "id": "claude_proj_doc_01Qr8StUvWxYzAbCdEfGhJjK",
  "content": "# Design notes\n\n- Item one\n- Item two\n",
  "created_at": "2025-03-12T18:22:41.123456Z",
  "filename": "design-notes.txt",
  "user": {
    "id": "user_01WxYzAbCdEfGhJkMnPqRsTu",
    "email_address": "jane.doe@example.com"
  }
}
```
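
The `content` field is a JSON string, so characters such as newlines arrive escaped. The sketch here decodes it and writes the text to disk. It assumes `jq` is installed and that the response was saved to a file (for example, by adding `-o response.json` to the curl command). The `save_document` function and its output naming scheme are hypothetical.

```bash
# Hypothetical helper: write a document's decoded text to a directory
# and print the path of the new file.
# Usage: save_document RESPONSE_FILE OUTPUT_DIR
# Assumption: jq is available on PATH.
save_document() {
  doc_id=$(jq -r '.id' "$1") || return 1
  doc_name=$(jq -r '.filename' "$1") || return 1

  # Keep only the last path component so the filename cannot escape OUTPUT_DIR.
  doc_name=${doc_name##*/}
  # Illustrative naming scheme: prefix with the ID to avoid collisions.
  target="$2/${doc_id}_${doc_name}"

  mkdir -p "$2" || return 1
  # -j prints the raw string without appending a newline.
  jq -j '.content' "$1" > "$target" || return 1
  printf '%s\n' "$target"
}
```

With the sample response saved as `response.json`, `save_document response.json export` writes the decoded text to `export/claude_proj_doc_01Qr8StUvWxYzAbCdEfGhJjK_design-notes.txt`.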