---
title: Get project document metadata
url: https://platform.claude.com/docs/en/api/compliance/apps/projects/documents/metadata
---

# Get project document metadata

**GET** `/v1/compliance/apps/projects/documents/{document_id}/metadata`

Returns metadata for a project document, without the content body.

Use the sibling `GET /v1/compliance/apps/projects/documents/{document_id}`
endpoint to fetch the document text. The `md5` and `size_bytes`
fields returned here are computed over the UTF-8 encoding of that text, so a
data loss prevention (DLP) consumer can deduplicate documents or match them
against known hashes without downloading each one.
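
A minimal sketch of hash-based deduplication, assuming the `id`, `md5`, and `size_bytes` values have already been collected into tab-separated lines. The `dedupe_docs` helper, the input layout, and the sample IDs are hypothetical and not part of the API.

```bash
# Hypothetical helper. Assumed input: one "id<TAB>md5<TAB>size_bytes" line per document.
# Prints the ID of the first document seen for each (md5, size_bytes) pair.
dedupe_docs() {
  awk -F '\t' '!seen[$2 FS $3]++ { print $1 }'
}

# Hypothetical sample rows: the first two share the same content ("hello").
printf '%s\t%s\t%s\n' \
  claude_proj_doc_a 5d41402abc4b2a76b9719d911017c592 5 \
  claude_proj_doc_b 5d41402abc4b2a76b9719d911017c592 5 \
  claude_proj_doc_c 7d793037a0760186574b0282f2f435e7 5 | dedupe_docs
# claude_proj_doc_a
# claude_proj_doc_c
```

Only the printed IDs then need to be fetched from the content endpoint. MD5 is not collision resistant, so a match is best treated as a likely duplicate rather than proof of identical content.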

## Path parameters

- `document_id: string`

  The document ID (tagged ID, e.g., `claude_proj_doc_abc123`)

## Headers

- `"anthropic-version": string`

  The version of the Claude API to use. Send an available version on every request. A request that sends any other value, including an empty one, returns a 400 error. This endpoint treats a request that omits this header as version `2023-06-01`; some other Compliance API endpoints return a 400 error instead.

  See [API versions](https://platform.claude.com/docs/en/api/versioning?sdk=http) for the available versions.

- `"x-api-key": optional string`
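
One way to make sure a version is always sent is to reject an empty value before building the request. This is a sketch under that assumption: the `version_header` helper is hypothetical, and it checks only that the value is non-empty, not that it is an available version.

```bash
# Hypothetical helper: prints the anthropic-version header line,
# or fails if no version was given.
version_header() {
  if [ -z "$1" ]; then
    echo "anthropic-version must not be empty" >&2
    return 1
  fi
  printf 'anthropic-version: %s\n' "$1"
}

version_header 2026-10-21
# anthropic-version: 2026-10-21
```

Failing locally catches an unset variable early, instead of surfacing it as a 400 error or a silent fallback to `2023-06-01`.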

## Returns

- `id: string`

  Project document identifier (tagged ID)

- `claude_project_id: string`

  The project this document belongs to

- `created_at: string`

  Document creation timestamp

  format: date-time

- `filename: string`

  Document filename

- `md5: string`

  Lowercase hex MD5 of the document content (UTF-8 encoded). Equals the MD5 of the `content` field returned by the sibling content endpoint.

- `mime_type: "text/plain"`

  MIME type of the document content, always plain text

  default: text/plain

- `size_bytes: number`

  Size in bytes of the document content (UTF-8 encoded)

- `user: object or null`

  Document creator information, or `null` if the creator's account has been deleted or the creator is no longer a member of an organization that the API key can read

  - `id: string`

    User identifier (tagged ID)

  - `email_address: string`

    User's email address
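
A minimal sketch of checking a local copy against `md5` and `size_bytes`, assuming the `content` text was saved as UTF-8 with no added trailing newline and that GNU `md5sum` is installed. The `check_content` helper and the sample text are hypothetical.

```bash
# Hypothetical helper: check_content FILE EXPECTED_MD5 EXPECTED_SIZE_BYTES
# Succeeds only if both the hash and the byte count match.
# Assumes FILE holds the exact UTF-8 bytes of the document content.
check_content() {
  actual_md5=$(md5sum < "$1" | cut -d ' ' -f 1)
  actual_size=$(wc -c < "$1" | tr -d ' ')
  [ "$actual_md5" = "$2" ] && [ "$actual_size" -eq "$3" ]
}

tmp=$(mktemp)
printf 'hello' > "$tmp"  # printf adds no trailing newline
check_content "$tmp" 5d41402abc4b2a76b9719d911017c592 5 && echo match
# match
rm -f "$tmp"
```

The size check uses `wc -c` (bytes) rather than a character count because multi-byte characters make the two differ: `café` is 4 characters but 5 bytes in UTF-8.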

## Example

```bash
# Requires DOCUMENT_ID and ANTHROPIC_COMPLIANCE_API_KEY to be set in the environment.
curl "https://api.anthropic.com/v1/compliance/apps/projects/documents/$DOCUMENT_ID/metadata" \
    -H 'anthropic-version: 2026-10-21' \
    -H "Authorization: Bearer $ANTHROPIC_COMPLIANCE_API_KEY"
```

### Response (200)

```json
{
  "id": "id",
  "claude_project_id": "claude_project_id",
  "created_at": "2019-12-27T18:11:19.117Z",
  "filename": "filename",
  "md5": "md5",
  "mime_type": "text/plain",
  "size_bytes": 0,
  "user": {
    "id": "user_01WxYzAbCdEfGhJkMnPqRsTu",
    "email_address": "jane.doe@example.com"
  }
}
```
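
Because `user` can be null, a consumer should not assume that `user.email_address` is present. A minimal sketch of flattening the response into one tab-separated line, assuming `jq` is installed; the `summarize_metadata` helper and the `unknown` placeholder are hypothetical choices.

```bash
# Hypothetical helper (assumes jq is installed). Reads one metadata response
# on stdin and prints: id, md5, size_bytes, creator email (tab-separated).
# In jq, indexing null yields null, so // substitutes the placeholder
# "unknown" (an arbitrary choice) when user is null.
summarize_metadata() {
  jq -r '[.id, .md5, .size_bytes, (.user.email_address // "unknown")] | @tsv'
}

# Usage: pipe the response body into the helper, for example
#   summarize_metadata < response.json
```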