---
title: Groups
url: https://platform.claude.com/docs/en/api/compliance/groups
---

# Groups

## List Compliance Groups

**GET** `/v1/compliance/groups`

Returns a paginated list of groups, optionally filtered by name prefix.

### Query parameters

- `limit: optional number`

  Maximum results (default: 500, max: 1000)

  default: 500, minimum: 1, maximum: 1000

- `name_prefix: optional string`

  Filter groups by name prefix

  default: ""

- `page: optional string`

  Opaque pagination token from a previous response's `next_page` field. Pass it to retrieve the next page of results. Do not parse or interpret the token; its format may change without notice.
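
The three query parameters can be combined in one request. Below is a minimal sketch; the function name `fetch_groups_page` and its argument order are hypothetical, while the URL, parameter names, and headers come from this page. It URL-encodes every value, which matters because a prefix may contain spaces and the sample `next_page` token ends in `=`.

```bash
# Hypothetical helper: fetch one page of groups.
# Usage: fetch_groups_page NAME_PREFIX LIMIT [PAGE_TOKEN]
fetch_groups_page() {
  local prefix="$1" limit="$2" page="${3:-}"

  # Reuse the positional parameters as the list of query arguments.
  set -- --data-urlencode "name_prefix=$prefix" --data-urlencode "limit=$limit"

  # Send `page` only when continuing from a previous response.
  if [ -n "$page" ]; then
    set -- "$@" --data-urlencode "page=$page"
  fi

  # --get moves the encoded values into the query string of a GET request.
  curl --silent --show-error --fail --get "$@" \
    -H 'anthropic-version: 2026-10-21' \
    -H "Authorization: Bearer $ANTHROPIC_COMPLIANCE_API_KEY" \
    https://api.anthropic.com/v1/compliance/groups
}
```

For example, `fetch_groups_page Engineering 100` requests up to 100 groups whose names start with `Engineering`.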

### Headers

- `"anthropic-version": string`

  The version of the Claude API to use. Send an available version on every request. A request that sends any other value, including an empty one, returns a 400 error. This endpoint treats a request that omits this header as version `2023-06-01`; some other Compliance API endpoints return a 400 error instead.

  See [API versions](https://platform.claude.com/docs/en/api/versioning?sdk=http) for the available versions.

- `"x-api-key": optional string`
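
When the version comes from a shell variable, an empty value needs care: curl does not send a custom header whose value is blank, so this endpoint would fall back to `2023-06-01` without any error. One way to guard against that is sketched below. The function `compliance_get` and the variable `COMPLIANCE_API_VERSION` are hypothetical names, and the default version is the one used in this page's examples.

```bash
# Hypothetical helper: GET a Compliance API path with an explicit version.
# Usage: compliance_get PATH
compliance_get() {
  local path="$1"
  # COMPLIANCE_API_VERSION is an assumed variable name; the default applies only when it is unset.
  local version="${COMPLIANCE_API_VERSION-2026-10-21}"

  # Fail early instead of letting curl drop the blank header.
  if [ -z "$version" ]; then
    echo "compliance_get: API version must not be empty" >&2
    return 2
  fi

  curl --silent --show-error --fail \
    -H "anthropic-version: $version" \
    -H "Authorization: Bearer $ANTHROPIC_COMPLIANCE_API_KEY" \
    "https://api.anthropic.com$path"
}
```

For example, `compliance_get /v1/compliance/groups` lists groups using the default version.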

### Returns

- `data: array of object`

  List of groups

  - `id: string`

    Group identifier (tagged ID)

  - `created_at: string or null`

    Group creation timestamp (RFC 3339)

    format: date-time

  - `description: string`

    Group description

  - `name: string`

    Group name

  - `roles: array of string or null`

    IDs of the roles assigned to this group

  - `source_type: string`

    How the group was created (`direct` or `scim`)

  - `updated_at: string or null`

    Group last-updated timestamp (RFC 3339)

    format: date-time

- `has_more: boolean`

  Whether more records exist beyond the current result set

- `next_page: string or null`

  Token for retrieving the next page. Pass it as the `page` parameter in your next request.

### Example

```bash
curl https://api.anthropic.com/v1/compliance/groups \
    -H 'anthropic-version: 2026-10-21' \
    -H "Authorization: Bearer $ANTHROPIC_COMPLIANCE_API_KEY"
```

#### Response (200)

```json
{
  "data": [
    {
      "id": "rbac_group_012rppKaSVsmTo6NqRDXQXNF",
      "created_at": "2025-03-12T18:22:41.123456Z",
      "description": "All members of the engineering organization",
      "name": "Engineering Team",
      "roles": [
        "rbac_role_01SGBg3kEnZrdsVR2QmyJbvD",
        "rbac_role_01HtCd4mFoAseWS3RnzKcwE7"
      ],
      "source_type": "scim",
      "updated_at": "2025-03-14T09:05:17.456789Z"
    }
  ],
  "has_more": true,
  "next_page": "cGFnZV90b2tlbl9leGFtcGxlXzE3MzQ1Njc4OTA="
}
```
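
A response with `has_more: true` covers only part of the result set. The following minimal sketch follows `next_page` until no pages remain. It assumes `jq` is installed, and `list_all_groups` is a hypothetical name.

```bash
# Hypothetical helper: print "id<TAB>name" for every group. Assumes jq is installed.
list_all_groups() {
  local page="" body
  while :; do
    # Request the documented maximum page size.
    set -- --data-urlencode "limit=1000"
    if [ -n "$page" ]; then
      set -- "$@" --data-urlencode "page=$page"
    fi

    # --fail turns an HTTP error status into a nonzero exit, which stops the loop.
    body=$(curl --silent --show-error --fail --get "$@" \
      -H 'anthropic-version: 2026-10-21' \
      -H "Authorization: Bearer $ANTHROPIC_COMPLIANCE_API_KEY" \
      https://api.anthropic.com/v1/compliance/groups) || return 1

    printf '%s\n' "$body" | jq -r '.data[] | [.id, .name] | @tsv'

    # Yield a token only when has_more is true and next_page is not null.
    page=$(printf '%s\n' "$body" | jq -r 'if .has_more then (.next_page // empty) else empty end')
    [ -n "$page" ] || break
  done
}
```

The token is passed back unchanged, so the loop does not depend on its format.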

## Get Compliance Group

**GET** `/v1/compliance/groups/{group_id}`

Returns a single group by ID.

### Path parameters

- `group_id: string`

  The group ID (tagged ID, e.g., `rbac_group_abc123`)

### Headers

- `"anthropic-version": string`

  The version of the Claude API to use. Send an available version on every request. A request that sends any other value, including an empty one, returns a 400 error. This endpoint treats a request that omits this header as version `2023-06-01`; some other Compliance API endpoints return a 400 error instead.

  See [API versions](https://platform.claude.com/docs/en/api/versioning?sdk=http) for the available versions.

- `"x-api-key": optional string`

### Returns

- `id: string`

  Group identifier (tagged ID)

- `created_at: string or null`

  Group creation timestamp (RFC 3339)

  format: date-time

- `description: string`

  Group description

- `name: string`

  Group name

- `roles: array of string or null`

  IDs of the roles assigned to this group

- `source_type: string`

  How the group was created (`direct` or `scim`)

- `updated_at: string or null`

  Group last-updated timestamp (RFC 3339)

  format: date-time

### Example

```bash
# Set GROUP_ID to a tagged group ID, e.g., rbac_group_abc123
curl "https://api.anthropic.com/v1/compliance/groups/$GROUP_ID" \
    -H 'anthropic-version: 2026-10-21' \
    -H "Authorization: Bearer $ANTHROPIC_COMPLIANCE_API_KEY"
```

#### Response (200)

```json
{
  "id": "rbac_group_012rppKaSVsmTo6NqRDXQXNF",
  "created_at": "2025-03-12T18:22:41.123456Z",
  "description": "All members of the engineering organization",
  "name": "Engineering Team",
  "roles": [
    "rbac_role_01SGBg3kEnZrdsVR2QmyJbvD",
    "rbac_role_01HtCd4mFoAseWS3RnzKcwE7"
  ],
  "source_type": "scim",
  "updated_at": "2025-03-14T09:05:17.456789Z"
}
```
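
The fields `roles`, `created_at`, and `updated_at` may be `null`, so a client should supply fallbacks before using them. A minimal sketch, assuming `jq` is installed; `get_group`, `summarize_group`, and the `unknown` placeholder are hypothetical.

```bash
# Hypothetical helper: fetch one group by its tagged ID.
get_group() {
  curl --silent --show-error --fail \
    -H 'anthropic-version: 2026-10-21' \
    -H "Authorization: Bearer $ANTHROPIC_COMPLIANCE_API_KEY" \
    "https://api.anthropic.com/v1/compliance/groups/$1"
}

# Hypothetical helper: read a group object on stdin and print
# name, source type, comma-separated role IDs, and update time as TSV.
summarize_group() {
  # `// []` substitutes an empty array for null roles, which join cannot iterate.
  jq -r '[.name, .source_type, ((.roles // []) | join(",")), (.updated_at // "unknown")] | @tsv'
}
```

Usage: `get_group "$GROUP_ID" | summarize_group`. This output does not distinguish a `null` role list from an empty one; check `.roles == null` separately if that difference matters.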

## Domain types

### Group Retrieve Response

- `GroupRetrieveResponse object`

  Group information for compliance responses.

  - `id: string`

    Group identifier (tagged ID)

  - `created_at: string or null`

    Group creation timestamp (RFC 3339)

    format: date-time

  - `description: string`

    Group description

  - `name: string`

    Group name

  - `roles: array of string or null`

    IDs of the roles assigned to this group

  - `source_type: string`

    How the group was created (`direct` or `scim`)

  - `updated_at: string or null`

    Group last-updated timestamp (RFC 3339)

    format: date-time

### Group List Response

- `GroupListResponse object`

  Group information for compliance responses.

  - `id: string`

    Group identifier (tagged ID)

  - `created_at: string or null`

    Group creation timestamp (RFC 3339)

    format: date-time

  - `description: string`

    Group description

  - `name: string`

    Group name

  - `roles: array of string or null`

    IDs of the roles assigned to this group

  - `source_type: string`

    How the group was created (`direct` or `scim`)

  - `updated_at: string or null`

    Group last-updated timestamp (RFC 3339)

    format: date-time
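
The sample timestamps carry fractional seconds, while the format documented for jq's `fromdateiso8601` is `%Y-%m-%dT%H:%M:%SZ`. The sketch below converts `updated_at` to Unix seconds by dropping the fraction first. It assumes `jq` is installed and that timestamps use the UTC `Z` suffix, as in the samples; RFC 3339 also allows numeric offsets, which it does not handle. The name `group_updated_epoch` is hypothetical.

```bash
# Hypothetical helper: read a group object on stdin and print updated_at
# as Unix seconds, or "null" when the field is null.
# Assumption: timestamps end in "Z" (UTC); numeric offsets are not handled.
group_updated_epoch() {
  jq -r 'if .updated_at == null then "null"
         else (.updated_at | sub("\\.[0-9]+Z$"; "Z") | fromdateiso8601)
         end'
}
```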

## Groups › Members

### List Compliance Group Members

**GET** `/v1/compliance/groups/{group_id}/members`

Returns a paginated list of the members of a group.

#### Path parameters

- `group_id: string`

  The group ID (tagged ID, e.g., `rbac_group_abc123`)

#### Query parameters

- `limit: optional number`

  Maximum results (default: 500, max: 1000)

  default: 500, minimum: 1, maximum: 1000

- `page: optional string`

  Opaque pagination token from a previous response's `next_page` field. Pass it to retrieve the next page of results. Do not parse or interpret the token; its format may change without notice.

#### Headers

- `"anthropic-version": string`

  The version of the Claude API to use. Send an available version on every request. A request that sends any other value, including an empty one, returns a 400 error. This endpoint treats a request that omits this header as version `2023-06-01`; some other Compliance API endpoints return a 400 error instead.

  See [API versions](https://platform.claude.com/docs/en/api/versioning?sdk=http) for the available versions.

- `"x-api-key": optional string`

#### Returns

- `data: array of object`

  List of group members

  - `created_at: string or null`

    Membership creation timestamp (RFC 3339)

    format: date-time

  - `email: string`

    Member email address

  - `updated_at: string or null`

    Membership last-updated timestamp (RFC 3339)

    format: date-time

  - `user_id: string`

    Member user identifier (tagged ID)

- `has_more: boolean`

  Whether more records exist beyond the current result set

- `next_page: string or null`

  Token for retrieving the next page. Pass it as the `page` parameter in your next request.

#### Example

```bash
# Set GROUP_ID to a tagged group ID, e.g., rbac_group_abc123
curl "https://api.anthropic.com/v1/compliance/groups/$GROUP_ID/members" \
    -H 'anthropic-version: 2026-10-21' \
    -H "Authorization: Bearer $ANTHROPIC_COMPLIANCE_API_KEY"
```

##### Response (200)

```json
{
  "data": [
    {
      "created_at": "2025-03-12T18:22:41.123456Z",
      "email": "jane.doe@example.com",
      "updated_at": "2025-03-14T09:05:17.456789Z",
      "user_id": "user_01WxYzAbCdEfGhJkMnPqRsTu"
    }
  ],
  "has_more": true,
  "next_page": "cGFnZV90b2tlbl9leGFtcGxlXzE3MzQ1Njc4OTA="
}
```
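
Member records do not include the group ID, so an export has to add it. The following minimal sketch writes every member of one group as CSV, following `next_page` across pages. It assumes `jq` is installed; `export_members_csv` and the column layout are hypothetical.

```bash
# Hypothetical helper: print all members of a group as CSV. Assumes jq is installed.
# Usage: export_members_csv GROUP_ID
export_members_csv() {
  local group_id="$1" page="" body
  echo 'group_id,user_id,email,created_at'
  while :; do
    set -- --data-urlencode "limit=1000"
    if [ -n "$page" ]; then
      set -- "$@" --data-urlencode "page=$page"
    fi

    body=$(curl --silent --show-error --fail --get "$@" \
      -H 'anthropic-version: 2026-10-21' \
      -H "Authorization: Bearer $ANTHROPIC_COMPLIANCE_API_KEY" \
      "https://api.anthropic.com/v1/compliance/groups/$group_id/members") || return 1

    # Prepend the group ID; a null created_at becomes an empty string.
    printf '%s\n' "$body" | jq -r --arg gid "$group_id" \
      '.data[] | [$gid, .user_id, .email, (.created_at // "")] | @csv'

    # Stop when has_more is false or next_page is null.
    page=$(printf '%s\n' "$body" | jq -r 'if .has_more then (.next_page // empty) else empty end')
    [ -n "$page" ] || break
  done
}
```

Usage: `export_members_csv "$GROUP_ID" > members.csv`. A nonzero exit status means a request failed and the file may be incomplete.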