---
title: List chats
url: https://platform.claude.com/docs/en/api/compliance/apps/chats/list
---

# List chats

**GET** `/v1/compliance/apps/chats`

Lists chat metadata, with filters for targeted compliance review.
Results are sorted in ascending time order by the `order_by` key, with
ties broken by `id`.

Incremental polling with `order_by=updated_at` returns a chat again
after it receives a new message, is moved into or out of a project, or
is deleted in claude.ai. A chat is not guaranteed to be returned again
after other edits, such as a rename.
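
Because polling can return the same chat more than once, a client
usually needs to upsert by `id` rather than append. A minimal sketch,
assuming `jq` is installed and that response pages are supplied in the
order they were fetched; `latest_chats` is a hypothetical helper name.

```bash
# Hypothetical helper: read response pages on stdin and print one JSON object
# that maps each chat id to the last record seen for it.
# Assumption: pages arrive in fetch order. Results are ascending by updated_at,
# so a later record for the same id overwrites the earlier one.
latest_chats() {
  jq -n 'reduce (inputs | .data[]) as $chat ({}; .[$chat.id] = $chat)'
}
```

For example, `cat page1.json page2.json | latest_chats` (hypothetical
file names). A stored `name` can still be stale, because a rename is not
guaranteed to return the chat again.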

**Deprecation notice:** Combining `user_ids[]` with any `updated_at.*`
filter is deprecated and will be rejected with HTTP 400 after
2026-09-22. For incremental polling by update time, omit `user_ids[]`
and set `order_by=updated_at` with `after_id` cursor pagination. This
returns the same chats across the whole organization in a single
request stream. For per-user listing, use `created_at.*` filters (or
no time filter) with the default `order_by`. Combining `user_ids[]`
with `order_by=updated_at` is already rejected.
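
The two supported request shapes might look like the following sketch.
The function names are hypothetical, and the `created_at.gte=...` query
form is an assumption based on the `created_at.*` notation used on this
page.

```bash
# Hypothetical helper: send a GET request, passing each argument as a query parameter.
chats_get() {
  local param
  # Rewrite the argument list from "k=v ..." to "--data-urlencode k=v ...".
  for param in "$@"; do
    set -- "$@" --data-urlencode "$param"
    shift
  done
  curl -sS --fail -G "https://api.anthropic.com/v1/compliance/apps/chats" \
    -H 'anthropic-version: 2026-10-21' \
    -H "Authorization: Bearer $ANTHROPIC_COMPLIANCE_API_KEY" \
    "$@"
}

# Org-wide polling by update time: no user_ids[], optional saved cursor in $1.
poll_org_updates() {
  if [ -n "${1:-}" ]; then
    chats_get "order_by=updated_at" "after_id=$1"
  else
    chats_get "order_by=updated_at"
  fi
}

# Per-user listing: default order_by with a created_at filter.
# Assumption: the nested filter is sent as created_at.gte.
list_user_chats_since() {
  chats_get "user_ids[]=$1" "created_at.gte=$2"
}
```

For example, `list_user_chats_since user_xyz456 2025-06-01T00:00:00Z`
requests one page of that user's chats created on or after that time.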

## Query parameters

- `after_id: optional string`

  Pagination cursor for retrieving the next page of results. To paginate, pass the `last_id` value from the most recent response. Clients should treat this value as an opaque string and not attempt to parse or interpret its contents, as the format may change without notice.

- `before_id: optional string`

  Pagination cursor for retrieving the previous page of results. To paginate, pass the `first_id` value from the most recent response. Only supported for per-user queries (`user_ids[]` set); org-wide queries do not accept it. Clients should treat this value as an opaque string and not attempt to parse or interpret its contents, as the format may change without notice.

- `created_at: optional object`

  - `gt: optional string`

    Filter chats created after this time (RFC 3339 format)

    format: date-time

  - `gte: optional string`

    Filter chats created at or after this time (RFC 3339 format)

    format: date-time

  - `lt: optional string`

    Filter chats created before this time (RFC 3339 format)

    format: date-time

  - `lte: optional string`

    Filter chats created at or before this time (RFC 3339 format)

    format: date-time

- `limit: optional number`

  Maximum results (default: 100, max: 1000)

  default: 100, minimum: 1, maximum: 1000

- `order_by: optional "created_at" or "updated_at"`

  Sort key for results. `created_at` (default) sorts by chat creation time. `updated_at` sorts by last update time and is only supported for org-wide queries (omit `user_ids[]`). For org-wide queries, any time filter must match the sort key: `created_at.*` filters require `order_by=created_at`, and `updated_at.*` filters require `order_by=updated_at`.

  default: created_at

  - `"created_at"`

  - `"updated_at"`

- `"organization_ids[]": optional array of string`

  Filter by organization IDs (accepts `org_...` or organization UUID). Enumerate IDs via `GET /v1/compliance/organizations`.

- `"project_ids[]": optional array of string`

  Filter by project IDs. Enumerate IDs via `GET /v1/compliance/apps/projects`. A project whose `is_coordinated` is true holds no chats, so its ID adds no results. Requires `user_ids[]`; not supported for org-wide queries.

- `updated_at: optional object`

  - `gt: optional string`

    Filter chats updated after this time (RFC 3339 format). Combining `updated_at` filters with `user_ids[]` is deprecated and will be rejected after 2026-09-22; for `updated_at`-windowed polling, omit `user_ids[]` and use `order_by=updated_at` with `after_id` pagination.

    format: date-time

  - `gte: optional string`

    Filter chats updated at or after this time (RFC 3339 format). Combining `updated_at` filters with `user_ids[]` is deprecated and will be rejected after 2026-09-22; for `updated_at`-windowed polling, omit `user_ids[]` and use `order_by=updated_at` with `after_id` pagination.

    format: date-time

  - `lt: optional string`

    Filter chats updated before this time (RFC 3339 format). Combining `updated_at` filters with `user_ids[]` is deprecated and will be rejected after 2026-09-22; for `updated_at`-windowed polling, omit `user_ids[]` and use `order_by=updated_at` with `after_id` pagination.

    format: date-time

  - `lte: optional string`

    Filter chats updated at or before this time (RFC 3339 format). Combining `updated_at` filters with `user_ids[]` is deprecated and will be rejected after 2026-09-22; for `updated_at`-windowed polling, omit `user_ids[]` and use `order_by=updated_at` with `after_id` pagination.

    format: date-time

- `"user_ids[]": optional array of string`

  Filter to chats created by specific users (max 10 per request). Omit for an org-wide query. Enumerate IDs via `GET /v1/compliance/organizations/{org_uuid}/users`. Passing `user_ids[]` together with any `updated_at.*` filter is deprecated and will be rejected after 2026-09-22. For `updated_at`-windowed polling, omit `user_ids[]` and use `order_by=updated_at` with `after_id` pagination.

  maxItems: 10
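
Several parameters constrain one another, and the rules depend on whether `user_ids[]` is set. This sketch collects the combination rules stated on this page into a client-side pre-check. `check_chat_query` and its messages are hypothetical, the server may enforce further rules, and the deprecated `user_ids[]` plus `updated_at.*` combination is treated as an error.

```bash
# Hypothetical pre-check. Takes key=value arguments, prints "ok" or the first
# problem found, and returns non-zero when a documented rule is broken.
check_chat_query() {
  local users=0 projects=0 before=0 created=0 updated=0 order=created_at param
  for param in "$@"; do
    case "$param" in
      'user_ids[]='*) users=$((users + 1)) ;;
      'project_ids[]='*) projects=1 ;;
      before_id=*) before=1 ;;
      created_at.*) created=1 ;;
      updated_at.*) updated=1 ;;
      order_by=*) order=${param#order_by=} ;;
    esac
  done

  if [ "$users" -gt 0 ]; then
    # Per-user query rules.
    if [ "$users" -gt 10 ]; then
      echo "at most 10 user_ids[]"; return 1
    elif [ "$order" = updated_at ]; then
      echo "order_by=updated_at is org-wide only"; return 1
    elif [ "$updated" -eq 1 ]; then
      echo "updated_at.* with user_ids[] is deprecated"; return 1
    fi
  else
    # Org-wide query rules.
    if [ "$projects" -eq 1 ]; then
      echo "project_ids[] requires user_ids[]"; return 1
    elif [ "$before" -eq 1 ]; then
      echo "before_id requires user_ids[]"; return 1
    elif [ "$created" -eq 1 ] && [ "$order" != created_at ]; then
      echo "created_at.* requires order_by=created_at"; return 1
    elif [ "$updated" -eq 1 ] && [ "$order" != updated_at ]; then
      echo "updated_at.* requires order_by=updated_at"; return 1
    fi
  fi
  echo ok
}
```

For example, `check_chat_query 'updated_at.gt=2025-06-01T00:00:00Z'` fails because `order_by` defaults to `created_at`; adding `order_by=updated_at` makes it pass.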

## Headers

- `"anthropic-version": string`

  The version of the Claude API to use. Send an available version on every request. A request that sends any other value, including an empty one, returns a 400 error. This endpoint treats a request that omits this header as version `2023-06-01`; some other Compliance API endpoints return a 400 error instead.

  See [API versions](https://platform.claude.com/docs/en/api/versioning?sdk=http) for the available versions.

- `"x-api-key": optional string`
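
When the version comes from a shell variable, an unset value is easy to miss: curl does not send a header that has nothing after the colon, so this endpoint would fall back to `2023-06-01`. A minimal sketch that fails early instead; `list_chats` and `ANTHROPIC_VERSION` are hypothetical names.

```bash
# Hypothetical helper: refuse to send the request without an explicit version.
# ANTHROPIC_VERSION is an assumed variable name, not one the API defines.
list_chats() {
  if [ -z "${ANTHROPIC_VERSION:-}" ]; then
    echo "ANTHROPIC_VERSION must be set to an available API version" >&2
    return 2
  fi
  curl -sS --fail "https://api.anthropic.com/v1/compliance/apps/chats" \
    -H "anthropic-version: $ANTHROPIC_VERSION" \
    -H "Authorization: Bearer $ANTHROPIC_COMPLIANCE_API_KEY"
}
```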

## Returns

- `data: array of object`

  List of chat metadata sorted chronologically by the request's `order_by` key (default `created_at`), with ties broken by `id`. A page can hold fewer than `limit` chats, even none, while `has_more` is true.

  - `id: string`

    Chat ID

  - `created_at: string`

    Creation timestamp

    format: date-time

  - `deleted_at: string or null`

    Deletion timestamp, or null if the chat has not been deleted

    format: date-time

  - `href: string`

    URL to view this chat in claude.ai

  - `model: string or null`

    Model selected for this chat (e.g. `claude-opus-5`). May be null for legacy chats that never had a model recorded.

  - `name: string`

    Chat name. Empty when `deleted_at` is set.

  - `organization_uuid: string`

    UUID of the organization this chat belongs to

  - `project_id: string or null`

    ID of the project this chat belongs to, if any

  - `tags: map[string]`

    The tags set on the chat itself, as a map from each tag key's text to its value's text. A project's tags aren't included. Empty when the chat has no tags, when `deleted_at` is set, while the chat is in a project, or when its tags aren't served. An empty map therefore doesn't always mean that the chat has no tags.

  - `updated_at: string`

    Last update timestamp. Updated when the chat receives a new message, is moved into or out of a project, or is deleted in claude.ai. Other edits, such as renaming the chat, are not guaranteed to change it.

    format: date-time

  - `user: object or null`

    The user who created the chat. Null when the API key is restricted to one organization and the creator is no longer a member of it.

    - `id: string`

      User identifier

    - `email_address: string`

      User's email address

  - `organization_id: string`

    **Deprecated**

    ID of the organization this chat belongs to

- `first_id: string or null`

  Opaque pagination cursor for the start of the current result set. Pass as `before_id` on the next request to page backwards. Backward pagination is only supported for per-user queries (`user_ids[]` set); org-wide queries do not accept `before_id`. Clients should treat this value as an opaque string and not attempt to parse or interpret its contents, as the format may change without notice. Set whenever `has_more` is true, even on an empty page.

- `has_more: boolean`

  Whether more records may exist beyond the current result set

- `last_id: string or null`

  Opaque pagination cursor for the end of the current result set. Pass as `after_id` on the next request to page forwards. Clients should treat this value as an opaque string and not attempt to parse or interpret its contents, as the format may change without notice. Set whenever `has_more` is true, even on an empty page.
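
Because a page can be short or empty while more records remain, a paging loop should stop on `has_more`, not on the size of `data`. A minimal forward-paging sketch, assuming `jq` is installed; `list_all_chats` is a hypothetical helper with no retry handling.

```bash
# Hypothetical helper: print every chat as one compact JSON object per line.
list_all_chats() {
  local cursor="" page
  while :; do
    # after_id is sent only once a cursor exists (from the second request on).
    page=$(curl -sS --fail -G "https://api.anthropic.com/v1/compliance/apps/chats" \
      -H 'anthropic-version: 2026-10-21' \
      -H "Authorization: Bearer $ANTHROPIC_COMPLIANCE_API_KEY" \
      --data-urlencode "limit=1000" \
      ${cursor:+--data-urlencode "after_id=$cursor"}) || return 1

    printf '%s\n' "$page" | jq -c '.data[]'

    # An empty page is not the end; only has_more decides whether to continue.
    [ "$(printf '%s\n' "$page" | jq -r '.has_more')" = "true" ] || break

    # last_id is set whenever has_more is true. Pass it back unchanged.
    cursor=$(printf '%s\n' "$page" | jq -r '.last_id')
  done
}
```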

## Example

```bash
curl https://api.anthropic.com/v1/compliance/apps/chats \
    -H 'anthropic-version: 2026-10-21' \
    -H "Authorization: Bearer $ANTHROPIC_COMPLIANCE_API_KEY"
```

### Response (200)

```json
{
  "data": [
    {
      "id": "claude_chat_abc123",
      "name": "Product Requirements Discussion",
      "created_at": "2025-06-07T08:09:10Z",
      "updated_at": "2025-06-07T09:10:11Z",
      "organization_id": "org_abc123",
      "organization_uuid": "abcdef01-2345-6789-abcd-ef0123456789",
      "project_id": "claude_proj_xyz789",
      "model": "claude-opus-5",
      "user": {
        "id": "user_xyz456",
        "email_address": "user@example.com"
      },
      "tags": {},
      "href": "https://claude.ai/chat/abcdef01-2345-6789-abcd-ef0123456789"
    }
  ],
  "has_more": false,
  "first_id": "eyJrIjogImNyZWF0ZWRfYXQiLCAidCI6ICIyMDI1LTA2LTA3VDA4OjA5OjEwKzAwOjAwIiwgImlkIjogImFiY2RlZjAxLTIzNDUtNjc4OS1hYmNkLWVmMDEyMzQ1Njc4OSJ9",
  "last_id": "eyJrIjogImNyZWF0ZWRfYXQiLCAidCI6ICIyMDI1LTA2LTA3VDA4OjA5OjEwKzAwOjAwIiwgImlkIjogImFiY2RlZjAxLTIzNDUtNjc4OS1hYmNkLWVmMDEyMzQ1Njc4OSJ9"
}
```
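
`user`, `model`, and `deleted_at` can each be null, so code that reads a response should allow for that. A sketch of a tab-separated summary, assuming `jq` is installed; `summarize_chats` and the `unknown`, `active`, and `deleted` labels are hypothetical, not values the API returns.

```bash
# Hypothetical helper: read a response on stdin and print
# id, creator email, model, and deletion state, separated by tabs.
# The fallback labels are illustrative choices, not API values.
summarize_chats() {
  jq -r '.data[]
    | [ .id,
        (.user.email_address // "unknown"),
        (.model // "unknown"),
        (if .deleted_at then "deleted" else "active" end) ]
    | @tsv'
}
```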