---
title: List Code Artifacts
url: https://platform.claude.com/docs/en/api/compliance/apps/code/artifacts/list
---

# List Code Artifacts

**GET** `/v1/compliance/apps/code/artifacts`

List Artifacts owned by organizations under the parent organization.

Results are sorted by Artifact identifier, not by creation time. A page
may be short or empty while `next_page` is still set, so continue until
`next_page` is absent. Because of this ordering, an Artifact published
during an export may sort before the current cursor and be omitted; for a
point-in-time-complete export, re-enumerate after publishing quiesces.
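
A minimal sketch of that pagination rule, assuming `curl` and `jq` are
installed and `ANTHROPIC_COMPLIANCE_API_KEY` is set. The function name
`list_all_artifacts` is hypothetical; the headers mirror the request under
Example.

```bash
# Hypothetical helper: print every Artifact as one JSON object per line.
# Assumes curl and jq are on PATH.
list_all_artifacts() {
  local url="https://api.anthropic.com/v1/compliance/apps/code/artifacts"
  local page="" body
  local -a args

  while :; do
    args=(--data-urlencode "limit=100")
    # The token is opaque: send it back unchanged, only URL-encoded.
    if [ -n "$page" ]; then
      args+=(--data-urlencode "page=$page")
    fi

    body=$(curl -fsS -G "$url" \
      -H 'anthropic-version: 2026-10-21' \
      -H "Authorization: Bearer $ANTHROPIC_COMPLIANCE_API_KEY" \
      "${args[@]}") || return 1

    # An empty page prints nothing here and does not end the loop.
    jq -c '.data[]' <<<"$body" || return 1

    # Stop only when next_page is missing or null.
    page=$(jq -r '.next_page // empty' <<<"$body") || return 1
    [ -n "$page" ] || break
  done
}

# Usage: list_all_artifacts > artifacts.ndjson
```

The loop keys on `next_page` rather than on the size of `data`, since a
short or empty page does not mean the listing is finished.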

Artifacts that have been permanently deleted or removed by data
retention are not returned, and neither are Artifacts owned by a
since-deleted child organization. Artifacts listed in a chat message's
`artifacts` field are a separate resource and are not returned here;
download those with
`GET /v1/compliance/apps/artifacts/{artifact_version_id}/content`.
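
A minimal sketch of that separate download, assuming the endpoint accepts
the same headers as the request under Example. The function name
`download_chat_artifact` and its `out_file` argument are hypothetical.

```bash
# Hypothetical helper: save one chat-message Artifact version to a file.
# Assumption: this endpoint takes the same headers as the list request.
download_chat_artifact() {
  local artifact_version_id="$1" out_file="$2"
  curl -fsS \
    "https://api.anthropic.com/v1/compliance/apps/artifacts/${artifact_version_id}/content" \
    -H 'anthropic-version: 2026-10-21' \
    -H "Authorization: Bearer $ANTHROPIC_COMPLIANCE_API_KEY" \
    -o "$out_file"
}

# Usage: download_chat_artifact "$artifact_version_id" artifact.out
```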

## Query parameters

- `limit: optional number`

  Maximum results (default: 20, max: 100)

  default: 20, minimum: 1, maximum: 100

- `"organization_ids[]": optional array of string`

  Filter by organization IDs (accepts `org_...` or organization UUID, up to 500). Enumerate IDs via `GET /v1/compliance/organizations`.

  maxItems: 500

- `page: optional string`

  Opaque pagination token from a previous response's `next_page` field. Pass it to retrieve the next page of results. Do not parse or interpret its contents, as the format may change without notice.

- `updated_at: optional object`

  - `gt: optional string`

    Return only Artifacts updated after this time (RFC 3339 format). See `updated_at.gte` for the completeness caveat.

    format: date-time

  - `gte: optional string`

    Return only Artifacts updated at or after this time (RFC 3339 format). Time filters match against an eventually consistent index, and Artifacts published before this field was recorded never match, so omit the time filter for a compliance-complete enumeration. For incremental export, overlap consecutive windows by a generous margin and deduplicate by `id`: back-to-back windows with no overlap silently miss items whose index update lagged their publication. Folder changes, such as sharing or unsharing a folder or moving an Artifact or folder, can change `read_mode` without changing `updated_at`, so time filters do not pick up those changes. To see an Artifact's current `read_mode`, omit the time filter.

    format: date-time

  - `lt: optional string`

    Return only Artifacts updated before this time (RFC 3339 format). Multiple time operators are combined with AND, so the tightest bound applies. See `updated_at.gte` for the completeness caveat.

    format: date-time

  - `lte: optional string`

    Return only Artifacts updated at or before this time (RFC 3339 format). See `updated_at.gte` for the completeness caveat.

    format: date-time

- `"user_ids[]": optional array of string`

  Filter by owner user IDs (up to 200). Enumerate IDs via `GET /v1/compliance/organizations/{org_uuid}/users`.

  maxItems: 200
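
The incremental-export advice under `updated_at.gte` can be sketched as follows. This is a sketch under several assumptions: GNU `date` is available, nested filters are sent with dotted names such as `updated_at.gte`, and array filters repeat the `organization_ids[]` key once per value. The function names, the six-hour overlap, and the tab-separated row format are hypothetical choices, not values from the API.

```bash
# Hypothetical helper: move an RFC 3339 timestamp back by N seconds (GNU date).
window_start() {
  local end_epoch
  end_epoch=$(date -u -d "$1" +%s) || return 1
  date -u -d "@$((end_epoch - $2))" +%Y-%m-%dT%H:%M:%SZ
}

# Hypothetical helper: fetch the first page of one overlapping window.
# Arguments: previous window end, new window end, then organization IDs.
fetch_window() {
  local prev_end="$1" new_end="$2" start org
  shift 2
  # Assumption: six hours (21600 s) is a generous enough overlap.
  start=$(window_start "$prev_end" 21600) || return 1

  # Assumption: dotted names for nested filters, repeated key for arrays.
  local -a args=(
    --data-urlencode "updated_at.gte=$start"
    --data-urlencode "updated_at.lt=$new_end"
  )
  for org in "$@"; do
    args+=(--data-urlencode "organization_ids[]=$org")
  done

  curl -fsS -G "https://api.anthropic.com/v1/compliance/apps/code/artifacts" \
    -H 'anthropic-version: 2026-10-21' \
    -H "Authorization: Bearer $ANTHROPIC_COMPLIANCE_API_KEY" \
    "${args[@]}"
}

# Hypothetical helper: read tab-separated rows with the id in column 1,
# oldest window first, and keep the last row seen for each id.
dedupe_by_id() {
  awk -F'\t' '{ row[$1] = $0 } END { for (id in row) print row[id] }' | sort
}

window_start 2025-03-14T00:00:00Z 21600   # 2025-03-13T18:00:00Z
```

`fetch_window` returns a single page, so a real export still has to follow `next_page` within each window. Overlap reduces misses caused by index lag, but only an unfiltered listing is complete.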

## Headers

- `"anthropic-version": string`

  The version of the Claude API to use. Send an available version on every request. A request that sends any other value, including an empty one, returns a 400 error. This endpoint treats a request that omits this header as version `2023-06-01`; some other Compliance API endpoints return a 400 error instead.

  See [API versions](https://platform.claude.com/docs/en/api/versioning?sdk=http) for the available versions.

- `"x-api-key": optional string`

## Returns

- `data: array of object`

  Page of Artifacts

  - `id: string`

    Artifact identifier (tagged ID)

  - `artifact_type: "claude_dashboards" or "claude_design" or "claude_design_systems" or 6 more`

    The kind of Artifact. `code` is a page or site that was not made from an Artifact type, whichever Claude product it came from (for example Claude Code, chat or Cowork). Otherwise, the value names the built-in Artifact type it was made from: `claude_docs` (Claude Docs), `claude_slides` (Slides), `claude_design` (Design), `claude_design_systems` (a design system), `claude_motion` (Motion), `claude_dashboards` (Dashboards) or `claude_sheets` (Claude Sheets). `other` is an Artifact made from a built-in type this list does not name yet.

    - `"claude_dashboards"`

    - `"claude_design"`

    - `"claude_design_systems"`

    - `"claude_docs"`

    - `"claude_motion"`

    - `"claude_sheets"`

    - `"claude_slides"`

    - `"code"`

    - `"other"`

  - `name: string or null`

    The Artifact's current title, or null if none is recorded. Unlike `versions[].name`, it never falls back to a version identifier. It holds the title even when `versions` is empty, which is the case for a Claude Doc or a Claude Sheet. If nobody has named the Artifact, it can be a default title. It can differ from the title of the version that `published_version_id` names, and a Doc's title can differ from the first heading in its export.

  - `organization_uuid: string`

    UUID of the organization this Artifact belongs to

  - `owner_user_id: string or null`

    Artifact owner's user identifier (tagged ID), or null for Artifacts published by an agent session rather than a user account. When set, it remains set after the owner's account is deleted or the owner leaves every organization under the parent.

  - `published_version_id: string or null`

    Identifier of the version a non-owner viewer would render when `read_mode` permits them to view it: the version the owner has pinned for non-owner readers if one is pinned, otherwise the owner's latest version. When `read_mode` is `owner`, no non-owner renders any version; the field still reports which version would be served if `read_mode` were widened. Null for a Claude Doc or a Claude Sheet; see `versions`.

  - `read_mode: "org" or "owner" or "public" or "users"`

    Who can view this Artifact: only its owner (`owner`), a named set of users (`users`), every member of its organization (`org`), or anyone on the internet (`public`)

    - `"org"`

    - `"owner"`

    - `"public"`

    - `"users"`

  - `updated_at: string or null`

    When the Artifact was last updated, or null for Artifacts published before this field was recorded

    format: date-time

  - `user: object or null`

    Artifact owner with email, or null if the Artifact was published by an agent session, the owner's account has been deleted, or the owner is no longer a member of an organization the key may read

    - `id: string`

      User identifier (tagged ID)

    - `email_address: string`

      User's email address

  - `versions: array of object`

    Up to roughly 20 of the most recently published versions of this Artifact (older versions are not retained). Entries are metadata only; use `GET /v1/compliance/apps/code/artifacts/{artifact_id}/versions/{version_id}` to download a version's content. Empty for a Claude Doc or a Claude Sheet, because their versions hold only the web page that displays them, not the Doc's text or the Sheet's data. Download a Doc's text or a Sheet's data with `GET /v1/compliance/apps/code/artifacts/{artifact_id}/content?multi_file_format=zip`.

    - `id: string`

      Opaque version identifier

    - `created_at: string or null`

      When this version was published

      format: date-time

    - `name: string`

      Artifact title at this version. Falls back to the version identifier when the title for an older version is no longer retained.

- `has_more: boolean`

  Whether `next_page` is set. May be true even when the next page is empty, so continue until `next_page` is absent.

- `next_page: string or null`

  Token to retrieve the next page. Pass it as the `page` parameter in your next request.
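
The fields above determine which endpoint holds an Artifact's content. A minimal sketch of that choice, assuming you want the version named by `published_version_id` and that a Claude Doc or Claude Sheet is identified by `artifact_type` `claude_docs` or `claude_sheets`. The function name `content_path` is hypothetical.

```bash
# Hypothetical helper: print the download path for one listed Artifact.
# Arguments: id, artifact_type, published_version_id (empty or "null" if unset).
content_path() {
  local id="$1" artifact_type="$2" version_id="$3"
  local base="/v1/compliance/apps/code/artifacts/$id"

  case "$artifact_type" in
    claude_docs|claude_sheets)
      # Docs and Sheets list no versions; fetch their text or data from the content path.
      printf '%s/content?multi_file_format=zip\n' "$base"
      ;;
    *)
      # Other types are fetched per version; fail if no version is known.
      if [ -z "$version_id" ] || [ "$version_id" = "null" ]; then
        return 1
      fi
      printf '%s/versions/%s\n' "$base" "$version_id"
      ;;
  esac
}

content_path cart_01Tu9VwXyZaBcDeFgHiJkLmN code 1741803761-9f3a
# /v1/compliance/apps/code/artifacts/cart_01Tu9VwXyZaBcDeFgHiJkLmN/versions/1741803761-9f3a
```

To archive every retained version instead, call the versions path once for each entry in `versions`.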

## Example

```bash
curl https://api.anthropic.com/v1/compliance/apps/code/artifacts \
    -H 'anthropic-version: 2026-10-21' \
    -H "Authorization: Bearer $ANTHROPIC_COMPLIANCE_API_KEY"
```

### Response (200)

```json
{
  "data": [
    {
      "id": "cart_01Tu9VwXyZaBcDeFgHiJkLmN",
      "artifact_type": "code",
      "name": "Team dashboard",
      "organization_uuid": "a1b2c3d4-e5f6-4789-a012-3456789abcde",
      "owner_user_id": "user_01WxYzAbCdEfGhJkMnPqRsTu",
      "published_version_id": "1741803761-9f3a",
      "read_mode": "org",
      "updated_at": "2025-03-14T09:05:17.456789Z",
      "user": {
        "id": "user_01WxYzAbCdEfGhJkMnPqRsTu",
        "email_address": "jane.doe@example.com"
      },
      "versions": [
        {
          "id": "1741803761-9f3a",
          "created_at": "2025-03-12T18:22:41.123456Z",
          "name": "Team dashboard"
        }
      ]
    }
  ],
  "has_more": true,
  "next_page": "cGFnZV90b2tlbl9leGFtcGxlXzE3MzQ1Njc4OTA="
}
```
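
Several fields in this response are nullable. A minimal sketch of flattening one page into tab-separated rows while handling those nulls, assuming `jq` is installed. The function name `summarize_page` and the placeholder labels are hypothetical.

```bash
# Hypothetical helper: read one response page on stdin and print
# id, read_mode, title, and owner as tab-separated columns.
summarize_page() {
  jq -r '
    .data[]
    | [
        .id,
        .read_mode,
        (.name // "(untitled)"),
        # user may be null while owner_user_id is still set;
        # both are null for an agent-published Artifact.
        (.user.email_address // .owner_user_id // "(agent session)")
      ]
    | @tsv'
}

# Usage: summarize_page < page.json
```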