---
title: List Compliance Group Members
url: https://platform.claude.com/docs/en/api/compliance/groups/members/list
---

# List Compliance Group Members

**GET** `/v1/compliance/groups/{group_id}/members`

Returns a paginated list of the members of the specified group.

## Path parameters

- `group_id: string`

  The tagged ID of the group (e.g., `rbac_group_abc123`)

## Query parameters

- `limit: optional number`

  Maximum results (default: 500, max: 1000)

  default: 500, minimum: 1, maximum: 1000

- `page: optional string`

  Pagination token from a previous response's `next_page` field. Pass it to retrieve the next page of results. Treat the value as an opaque string and do not parse or interpret it, because the format may change without notice.
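
A minimal sketch of sending both query parameters with curl. The function name `fetch_members_page` and its client-side range check are hypothetical additions for illustration; the URL, version, and `Authorization` header are taken from this page's example request.

```bash
# Hypothetical helper: fetch one page of group members.
# Usage: fetch_members_page GROUP_ID LIMIT [PAGE_TOKEN]
fetch_members_page() {
  local group_id="$1" limit="$2" page="${3:-}"

  # Reject anything outside the documented range (1 to 1000) before calling the API.
  case "$limit" in
    ''|*[!0-9]*) echo "limit must be an integer" >&2; return 2 ;;
  esac
  if [ "$limit" -lt 1 ] || [ "$limit" -gt 1000 ]; then
    echo "limit must be between 1 and 1000" >&2
    return 2
  fi

  # Collect the query parameters; send `page` only when a token was given.
  set -- --data-urlencode "limit=$limit"
  if [ -n "$page" ]; then
    set -- "$@" --data-urlencode "page=$page"
  fi

  # -G appends the encoded pairs to the URL and issues a GET request.
  curl -sS -G "https://api.anthropic.com/v1/compliance/groups/$group_id/members" \
    -H 'anthropic-version: 2026-10-21' \
    -H "Authorization: Bearer $ANTHROPIC_COMPLIANCE_API_KEY" \
    "$@"
}
```

For example, `fetch_members_page "$GROUP_ID" 100` requests the first page, and passing the returned `next_page` value as a third argument requests the next one. Because the token is opaque and may contain characters such as `=`, `--data-urlencode` is safer than pasting it into the URL.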

## Headers

- `"anthropic-version": string`

  The version of the Claude API to use. Send an available version on every request; any other value, including an empty one, returns a 400 error. If the header is omitted, this endpoint treats the request as version `2023-06-01`, while some other Compliance API endpoints return a 400 error.

  See [API versions](https://platform.claude.com/docs/en/api/versioning?sdk=http) for the available versions.

- `"x-api-key": optional string`

## Returns

- `data: array of object`

  List of group members

  - `created_at: string or null`

    Membership creation timestamp (RFC 3339)

    format: date-time

  - `email: string`

    Member email address

  - `updated_at: string or null`

    Membership last-updated timestamp (RFC 3339)

    format: date-time

  - `user_id: string`

    Member user identifier (tagged ID)

- `has_more: boolean`

  Whether more records exist beyond the current result set

- `next_page: string or null`

  Token for retrieving the next page. Pass it as the `page` query parameter in your next request
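
Together, `has_more` and `next_page` drive a pagination loop. The sketch here prints every member's email address; `list_member_emails` is a hypothetical name, and the `grep`/`cut` extraction assumes the string values contain no escaped quotes.

```bash
# Hypothetical helper: print the email of every member, following pagination.
# Assumption: string values in the response contain no escaped double quotes.
list_member_emails() {
  local group_id="$1" page="" body
  while :; do
    # Request the largest allowed page; add `page` after the first request.
    set -- --data-urlencode "limit=1000"
    if [ -n "$page" ]; then
      set -- "$@" --data-urlencode "page=$page"
    fi

    # -f makes curl exit non-zero on HTTP errors, which ends the loop.
    body="$(curl -fsS -G "https://api.anthropic.com/v1/compliance/groups/$group_id/members" \
      -H 'anthropic-version: 2026-10-21' \
      -H "Authorization: Bearer $ANTHROPIC_COMPLIANCE_API_KEY" \
      "$@")" || return 1

    # The value is the fourth field when splitting "email": "..." on quotes.
    printf '%s\n' "$body" | grep -o '"email": *"[^"]*"' | cut -d'"' -f4

    # Stop once the API reports no further records.
    printf '%s\n' "$body" | grep -q '"has_more": *true' || break

    # Carry the opaque token forward unchanged.
    page="$(printf '%s\n' "$body" | grep -o '"next_page": *"[^"]*"' | cut -d'"' -f4)"
    if [ -z "$page" ]; then
      echo "has_more is true but next_page is missing" >&2
      return 1
    fi
  done
}
```

The loop reports an error instead of stopping quietly when `has_more` is true but no token is present, so a partial member list is not mistaken for a complete one. A real JSON parser such as `jq` would be more robust than text matching.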

## Example

```bash
curl "https://api.anthropic.com/v1/compliance/groups/$GROUP_ID/members" \
    -H 'anthropic-version: 2026-10-21' \
    -H "Authorization: Bearer $ANTHROPIC_COMPLIANCE_API_KEY"
```

### Response (200)

```json
{
  "data": [
    {
      "created_at": "2025-03-12T18:22:41.123456Z",
      "email": "jane.doe@example.com",
      "updated_at": "2025-03-14T09:05:17.456789Z",
      "user_id": "user_01WxYzAbCdEfGhJkMnPqRsTu"
    }
  ],
  "has_more": true,
  "next_page": "cGFnZV90b2tlbl9leGFtcGxlXzE3MzQ1Njc4OTA="
}
```