---
title: List Compliance Groups
url: https://platform.claude.com/docs/en/api/compliance/groups/list
---

# List Compliance Groups

**GET** `/v1/compliance/groups`

Returns a paginated list of groups, optionally filtered by name prefix.

## Query parameters

- `limit: optional number`

  Maximum results (default: 500, max: 1000)

  default: 500, minimum: 1, maximum: 1000

- `name_prefix: optional string`

  Return only groups whose name starts with this prefix

  default: ""

- `page: optional string`

  Opaque pagination token from a previous response's `next_page` field. Pass it to retrieve the next page of results. Do not parse or interpret its contents, because the format may change without notice.
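
The three query parameters can be combined in one request. The following is a minimal sketch, assuming `curl` is installed and `ANTHROPIC_COMPLIANCE_API_KEY` is set; the headers mirror the request under Example. The `list_groups` function and its client-side range check are hypothetical additions for illustration, not part of the API.

```bash
# Hypothetical helper. Usage: list_groups [LIMIT] [NAME_PREFIX] [PAGE]
# Assumes ANTHROPIC_COMPLIANCE_API_KEY is set in the environment.
list_groups() {
  local limit="${1:-500}" name_prefix="${2:-}" page="${3:-}"

  # Reject values outside the documented 1 to 1000 range before calling the API.
  case "$limit" in
    *[!0-9]*) echo "limit must be an integer" >&2; return 2 ;;
  esac
  if [ "$limit" -lt 1 ] || [ "$limit" -gt 1000 ]; then
    echo "limit must be between 1 and 1000" >&2
    return 2
  fi

  # Collect query arguments, skipping optional parameters that are empty.
  set -- --data-urlencode "limit=$limit"
  if [ -n "$name_prefix" ]; then
    set -- "$@" --data-urlencode "name_prefix=$name_prefix"
  fi
  if [ -n "$page" ]; then
    set -- "$@" --data-urlencode "page=$page"
  fi

  # -G sends the encoded values as a GET query string instead of a POST body.
  curl -sS -G https://api.anthropic.com/v1/compliance/groups \
      -H 'anthropic-version: 2026-10-21' \
      -H "Authorization: Bearer $ANTHROPIC_COMPLIANCE_API_KEY" \
      "$@"
}
```

For example, `list_groups 100 'Engineering'` requests up to 100 groups whose names start with `Engineering`. Using `--data-urlencode` keeps spaces in a prefix and characters such as `=` in a page token from corrupting the query string.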

## Headers

- `"anthropic-version": string`

  The version of the Claude API to use. Send an available version on every request. A request that sends any other value, including an empty one, returns a 400 error. This endpoint treats a request that omits this header as version `2023-06-01`; some other Compliance API endpoints return a 400 error instead.

  See [API versions](https://platform.claude.com/docs/en/api/versioning?sdk=http) for the available versions.

- `"x-api-key": optional string`

## Returns

- `data: array of object`

  List of groups

  - `id: string`

    Group identifier (tagged ID)

  - `created_at: string or null`

    Group creation timestamp (RFC 3339)

    format: date-time

  - `description: string`

    Group description

  - `name: string`

    Group name

  - `roles: array of string or null`

    Role IDs assigned to this group

  - `source_type: string`

    How the group was created (`direct` or `scim`)

  - `updated_at: string or null`

    Group last-updated timestamp (RFC 3339)

    format: date-time

- `has_more: boolean`

  Whether more records exist beyond the current result set

- `next_page: string or null`

  Token for retrieving the next page. Pass it as the `page` query parameter in your next request.
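
Together, `has_more` and `next_page` are enough to walk the full result set. The loop below is a minimal sketch, assuming `curl` and `jq` are installed and `ANTHROPIC_COMPLIANCE_API_KEY` is set; the headers mirror the request under Example. The `list_all_groups` function is hypothetical and does not retry failed requests.

```bash
# Hypothetical helper: prints every group as one compact JSON object per line.
# Assumes curl, jq, and ANTHROPIC_COMPLIANCE_API_KEY are available.
list_all_groups() {
  local page="" body

  while :; do
    # Request the largest allowed page; add the token after the first call.
    set -- --data-urlencode "limit=1000"
    if [ -n "$page" ]; then
      set -- "$@" --data-urlencode "page=$page"
    fi

    # --fail makes curl exit non-zero on HTTP errors, which stops the loop.
    body=$(curl -sS --fail -G https://api.anthropic.com/v1/compliance/groups \
        -H 'anthropic-version: 2026-10-21' \
        -H "Authorization: Bearer $ANTHROPIC_COMPLIANCE_API_KEY" \
        "$@") || return 1

    printf '%s' "$body" | jq -c '.data[]' || return 1

    # Continue only when has_more is true and next_page is not null.
    page=$(printf '%s' "$body" |
      jq -r 'if .has_more then (.next_page // empty) else empty end') || return 1
    [ -n "$page" ] || break
  done
}
```

For example, `list_all_groups > groups.jsonl` writes all groups to a file. The token is passed back unchanged, so the loop does not depend on its format.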

## Example

```bash
curl https://api.anthropic.com/v1/compliance/groups \
    -H 'anthropic-version: 2026-10-21' \
    -H "Authorization: Bearer $ANTHROPIC_COMPLIANCE_API_KEY"
```

### Response (200)

```json
{
  "data": [
    {
      "id": "rbac_group_012rppKaSVsmTo6NqRDXQXNF",
      "created_at": "2025-03-12T18:22:41.123456Z",
      "description": "All members of the engineering organization",
      "name": "Engineering Team",
      "roles": [
        "rbac_role_01SGBg3kEnZrdsVR2QmyJbvD",
        "rbac_role_01HtCd4mFoAseWS3RnzKcwE7"
      ],
      "source_type": "scim",
      "updated_at": "2025-03-14T09:05:17.456789Z"
    }
  ],
  "has_more": true,
  "next_page": "cGFnZV90b2tlbl9leGFtcGxlXzE3MzQ1Njc4OTA="
}
```
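
Because `roles` and `updated_at` can be `null`, code that reads a response like this one should supply fallbacks. The filter below is a small sketch, assuming `jq` is installed; the `summarize_groups` function, the column order, and the `unknown` placeholder are hypothetical choices for illustration.

```bash
# Hypothetical helper: reads one response body on stdin and prints a
# tab-separated row per group (name, source type, role IDs, last update).
# Assumes jq is installed.
summarize_groups() {
  jq -r '
    .data[]
    | [
        .name,
        .source_type,
        # Treat null roles as an empty list, since join fails on null.
        ((.roles // []) | join(",")),
        # "unknown" is an arbitrary placeholder for a null timestamp.
        (.updated_at // "unknown")
      ]
    | @tsv'
}
```

To use it, pipe the output of the `curl` request into `summarize_groups`.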