---
title: List Compliance Role Permissions
url: https://platform.claude.com/docs/en/api/compliance/organizations/roles/permissions/list
---

# List Compliance Role Permissions

**GET** `/v1/compliance/organizations/{org_uuid}/roles/{role_id}/permissions`

Lists the permissions granted to a role in an organization. Results are paginated.

## Path parameters

- `org_uuid: string`

  The organization UUID

- `role_id: string`

  The role ID (tagged ID, e.g., `rbac_role_abc123`)

## Query parameters

- `limit: optional number`

  Maximum number of results to return per page

  default: 500, minimum: 1, maximum: 1000

- `page: optional string`

  Pagination token from a previous response's `next_page` field. Pass it to retrieve the next page of results. Treat the value as an opaque string: do not parse or interpret its contents, because the format may change without notice.
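
A minimal sketch of sending both query parameters, assuming `ORG_UUID`, `ROLE_ID`, and `ANTHROPIC_COMPLIANCE_API_KEY` are set in the environment. The function name `fetch_permissions_page` and the `ANTHROPIC_VERSION` variable are hypothetical names used for illustration.

```bash
# Hypothetical helper: fetch one page of permissions.
# Usage: fetch_permissions_page [limit] [page_token]
fetch_permissions_page() {
  local limit="${1:-500}"  # documented default
  local page="${2:-}"      # empty on the first request

  # Reject values outside the documented 1..1000 range before calling the API.
  if [ "$limit" -lt 1 ] || [ "$limit" -gt 1000 ]; then
    echo "limit must be between 1 and 1000" >&2
    return 2
  fi

  # Collect the query arguments; add `page` only when a token was given.
  set -- --data-urlencode "limit=$limit"
  if [ -n "$page" ]; then
    set -- "$@" --data-urlencode "page=$page"
  fi

  # -G appends the encoded data to the URL and sends a GET request.
  # ANTHROPIC_VERSION is an optional override chosen for this sketch.
  curl -sS -G "https://api.anthropic.com/v1/compliance/organizations/$ORG_UUID/roles/$ROLE_ID/permissions" \
    -H "anthropic-version: ${ANTHROPIC_VERSION:-2026-10-21}" \
    -H "Authorization: Bearer $ANTHROPIC_COMPLIANCE_API_KEY" \
    "$@"
}
```

For example, `fetch_permissions_page 100 "$token"` requests up to 100 results from the page that `$token` identifies. Passing the token through `--data-urlencode` escapes reserved characters such as `=` without inspecting the token's contents.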

## Headers

- `"anthropic-version": string`

  The version of the Claude API to use. Send an available version on every request. A request that sends any other value, including an empty one, returns a 400 error. This endpoint treats a request that omits this header as version `2023-06-01`; some other Compliance API endpoints return a 400 error instead.

  See [API versions](https://platform.claude.com/docs/en/api/versioning?sdk=http) for the available versions.

- `"x-api-key": optional string`
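
Because an unavailable version returns a 400 error, a client may want to check its `anthropic-version` value with a small request first. This is a sketch, assuming the same environment variables as the request example; `check_api_version` is a hypothetical name, and a 400 status can have causes other than the version header.

```bash
# Hypothetical helper: probe the endpoint with a given API version.
# Assumes ORG_UUID, ROLE_ID, and ANTHROPIC_COMPLIANCE_API_KEY are set.
check_api_version() {
  local version="${1:-}"
  local code

  # curl drops a header whose value is empty, so catch that case locally.
  if [ -z "$version" ]; then
    echo "version must not be empty" >&2
    return 2
  fi

  # Discard the body and capture only the HTTP status code.
  code=$(curl -sS -o /dev/null -w '%{http_code}' \
    "https://api.anthropic.com/v1/compliance/organizations/$ORG_UUID/roles/$ROLE_ID/permissions?limit=1" \
    -H "anthropic-version: $version" \
    -H "Authorization: Bearer $ANTHROPIC_COMPLIANCE_API_KEY") || return 1

  case "$code" in
    200) echo "accepted: $version" ;;
    400) echo "400: the version may be unavailable" >&2; return 1 ;;
    *)   echo "unexpected status: $code" >&2; return 1 ;;
  esac
}
```

The empty-value check matters because `curl` would omit the header entirely, and this endpoint would then treat the request as version `2023-06-01` instead of rejecting it.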

## Returns

- `data: array of object`

  List of permissions

  - `action: string`

    Action permitted on the resource

  - `resource_id: string`

    Identifier of the resource the permission applies to

  - `resource_type: string`

    Type of resource the permission applies to

- `has_more: boolean`

  Whether more records exist beyond the current result set

- `next_page: string or null`

  Token to retrieve the next page. Pass it as the `page` query parameter in your next request
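
The `has_more` and `next_page` fields can drive a loop that retrieves every permission for a role. A minimal sketch follows; `list_all_permissions` and `ANTHROPIC_VERSION` are hypothetical names, and the `grep` and `sed` extraction assumes the token contains no JSON escape sequences.

```bash
# Hypothetical helper: print the response body of every page.
# Assumes ORG_UUID, ROLE_ID, and ANTHROPIC_COMPLIANCE_API_KEY are set.
list_all_permissions() {
  local url="https://api.anthropic.com/v1/compliance/organizations/$ORG_UUID/roles/$ROLE_ID/permissions"
  local page=""
  local body

  while :; do
    # The first request has no token; later requests pass it unchanged.
    if [ -n "$page" ]; then
      set -- --data-urlencode "page=$page"
    else
      set --
    fi

    # -f makes curl exit non-zero on HTTP errors, which stops the loop.
    # ANTHROPIC_VERSION is an optional override chosen for this sketch.
    body=$(curl -fsS -G "$url" \
      -H "anthropic-version: ${ANTHROPIC_VERSION:-2026-10-21}" \
      -H "Authorization: Bearer $ANTHROPIC_COMPLIANCE_API_KEY" \
      --data-urlencode "limit=1000" "$@") || return 1
    printf '%s\n' "$body"

    # Stop once has_more is no longer true.
    printf '%s\n' "$body" | grep -Eq '"has_more"[[:space:]]*:[[:space:]]*true' || break

    # Assumption: the token has no JSON escapes. A null next_page yields "".
    page=$(printf '%s\n' "$body" |
      sed -n 's/.*"next_page"[[:space:]]*:[[:space:]]*"\([^"]*\)".*/\1/p')
    [ -n "$page" ] || break
  done
}
```

Checking both fields keeps the loop from requesting the first page again if `next_page` is `null`. A real JSON parser would likely be a safer choice than pattern matching in production code.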

## Example

```bash
# Requires ORG_UUID, ROLE_ID, and ANTHROPIC_COMPLIANCE_API_KEY to be set
curl "https://api.anthropic.com/v1/compliance/organizations/$ORG_UUID/roles/$ROLE_ID/permissions" \
    -H 'anthropic-version: 2026-10-21' \
    -H "Authorization: Bearer $ANTHROPIC_COMPLIANCE_API_KEY"
```

### Response (200)

```json
{
  "data": [
    {
      "action": "claude_code",
      "resource_id": "a1b2c3d4-e5f6-4789-a012-3456789abcde",
      "resource_type": "organization"
    }
  ],
  "has_more": true,
  "next_page": "cGFnZV90b2tlbl9leGFtcGxlXzE3MzQ1Njc4OTA="
}
```