---
title: List Compliance Roles
url: https://platform.claude.com/docs/en/api/compliance/organizations/roles/list
---

# List Compliance Roles

**GET** `/v1/compliance/organizations/{org_uuid}/roles`

Lists the roles in the specified organization, one page of results at a time.

## Path parameters

- `org_uuid: string`

  The organization UUID

## Query parameters

- `limit: optional number`

  Maximum results (default: 500, max: 1000)

  default: 500, minimum: 1, maximum: 1000

- `page: optional string`

  Opaque pagination token from a previous response's `next_page` field. Pass it to retrieve the next page of results. Clients should not parse or interpret its contents, because the format may change without notice.
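
The following is a minimal sketch of sending both query parameters with `curl`. The helper name `fetch_roles_page` is hypothetical. It assumes `ORG_UUID` and `ANTHROPIC_COMPLIANCE_API_KEY` are set and that bearer authentication is used as in this page's example request.

```bash
# Hypothetical helper (not part of any SDK): fetch one page of roles.
# Usage: fetch_roles_page LIMIT [PAGE_TOKEN]
# Assumes ORG_UUID and ANTHROPIC_COMPLIANCE_API_KEY are set.
fetch_roles_page() {
  limit=${1:-}
  page=${2:-}

  # Reject anything that is not an integer in the documented range 1..1000.
  case $limit in
    '' | *[!0-9]*)
      echo "limit must be an integer" >&2
      return 2
      ;;
  esac
  if [ "$limit" -lt 1 ] || [ "$limit" -gt 1000 ]; then
    echo "limit must be between 1 and 1000" >&2
    return 2
  fi

  # Collect the query arguments; `page` is sent only when a token was given.
  set -- --data-urlencode "limit=$limit"
  if [ -n "$page" ]; then
    set -- "$@" --data-urlencode "page=$page"
  fi

  # -G sends the encoded arguments as the query string of a GET request.
  curl -sS -G "https://api.anthropic.com/v1/compliance/organizations/$ORG_UUID/roles" \
      "$@" \
      -H 'anthropic-version: 2026-10-21' \
      -H "Authorization: Bearer $ANTHROPIC_COMPLIANCE_API_KEY"
}
```

Call `fetch_roles_page 100` for the first page and `fetch_roles_page 100 "$token"` for a later one. `--data-urlencode` percent-encodes the token, so characters such as `=` are safe to place in the query string.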

## Headers

- `"anthropic-version": string`

  The version of the Claude API to use. Send an available version on every request. A request that sends any other value, including an empty one, returns a 400 error. This endpoint treats a request that omits this header as version `2023-06-01`; some other Compliance API endpoints return a 400 error instead.

  See [API versions](https://platform.claude.com/docs/en/api/versioning?sdk=http) for the available versions.

- `"x-api-key": optional string`
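
As a rough sketch, a script can check whether the endpoint accepts a given `anthropic-version` value before relying on it. The helper name `check_roles_version` and its messages are hypothetical. It assumes `ORG_UUID` and `ANTHROPIC_COMPLIANCE_API_KEY` are set, that bearer authentication is used as in this page's example request, and that a 400 most likely points at the version header, although other request problems could also produce one.

```bash
# Hypothetical helper (not part of any SDK): test an anthropic-version value.
# Usage: check_roles_version VERSION
# Assumes ORG_UUID and ANTHROPIC_COMPLIANCE_API_KEY are set.
check_roles_version() {
  version=${1:-}

  # curl does not send a header that has nothing after the colon, so an empty
  # variable would silently omit the header. Fail early instead.
  if [ -z "$version" ]; then
    echo "version must not be empty" >&2
    return 2
  fi

  # Discard the body and keep only the HTTP status code.
  code=$(curl -sS -o /dev/null -w '%{http_code}' \
      "https://api.anthropic.com/v1/compliance/organizations/$ORG_UUID/roles?limit=1" \
      -H "anthropic-version: $version" \
      -H "Authorization: Bearer $ANTHROPIC_COMPLIANCE_API_KEY") || return 1

  case $code in
    200) echo "accepted: $version" ;;
    400)
      # Assumption: the version header is the likely cause of this 400.
      echo "400: check that $version is an available version" >&2
      return 1
      ;;
    *)
      echo "unexpected status: $code" >&2
      return 1
      ;;
  esac
}
```

For example, run `check_roles_version 2026-10-21`. Always sending the header explicitly keeps the same script portable to Compliance API endpoints that reject requests without it.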

## Returns

- `data: array of object`

  List of roles

  - `id: string`

    Role identifier (tagged ID, for example `rbac_role_01SGBg3kEnZrdsVR2QmyJbvD`)

  - `created_at: string or null`

    Role creation timestamp (RFC 3339)

    format: date-time

  - `description: string`

    Role description

  - `name: string`

    Role name

  - `updated_at: string or null`

    Role last-updated timestamp (RFC 3339)

    format: date-time

- `has_more: boolean`

  Whether more records exist beyond the current result set

- `next_page: string or null`

  Token for retrieving the next page. Pass it as the `page` query parameter in your next request.
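
`has_more` and `next_page` together drive pagination. One possible loop is sketched below; the helper name `list_all_roles` is hypothetical. It assumes `ORG_UUID` and `ANTHROPIC_COMPLIANCE_API_KEY` are set, that bearer authentication is used, that each key appears on the same line as its value, and that the token contains no JSON escape sequences.

```bash
# Hypothetical helper (not part of any SDK): print every page of roles.
# Assumes ORG_UUID and ANTHROPIC_COMPLIANCE_API_KEY are set.
list_all_roles() {
  url="https://api.anthropic.com/v1/compliance/organizations/$ORG_UUID/roles"
  page=''

  while :; do
    # The first request sends no token; later requests send the previous next_page.
    if [ -n "$page" ]; then
      set -- --data-urlencode "page=$page"
    else
      set --
    fi

    # --fail makes curl exit non-zero on HTTP errors such as 400.
    body=$(curl -sS --fail -G "$url" "$@" \
        -H 'anthropic-version: 2026-10-21' \
        -H "Authorization: Bearer $ANTHROPIC_COMPLIANCE_API_KEY") || return 1
    printf '%s\n' "$body"

    # Stop once has_more is no longer true.
    more=$(printf '%s\n' "$body" |
      sed -n 's/.*"has_more"[[:space:]]*:[[:space:]]*\([a-z]*\).*/\1/p')
    [ "$more" = true ] || return 0

    # Assumption: the token has no JSON escapes, so it is copied verbatim.
    page=$(printf '%s\n' "$body" |
      sed -n 's/.*"next_page"[[:space:]]*:[[:space:]]*"\([^"]*\)".*/\1/p')
    if [ -z "$page" ]; then
      echo "has_more is true but next_page is missing" >&2
      return 1
    fi
  done
}
```

Running `list_all_roles > roles.json` writes one JSON response per page. The `sed` extraction keeps the sketch free of extra dependencies; a JSON parser such as `jq` is the more robust choice for production scripts.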

## Example

```bash
curl "https://api.anthropic.com/v1/compliance/organizations/$ORG_UUID/roles" \
    -H 'anthropic-version: 2026-10-21' \
    -H "Authorization: Bearer $ANTHROPIC_COMPLIANCE_API_KEY"
```

### Response (200)

```json
{
  "data": [
    {
      "id": "rbac_role_01SGBg3kEnZrdsVR2QmyJbvD",
      "created_at": "2025-03-12T18:22:41.123456Z",
      "description": "Full administrative access to organization settings and members",
      "name": "Organization Admin",
      "updated_at": "2025-03-14T09:05:17.456789Z"
    }
  ],
  "has_more": true,
  "next_page": "cGFnZV90b2tlbl9leGFtcGxlXzE3MzQ1Njc4OTA="
}
```