---
title: List local sessions
url: https://platform.claude.com/docs/en/api/compliance/apps/sessions/local/list
---

# List local sessions

**GET** `/v1/compliance/apps/sessions/local`

List local sessions across all organizations the API key may read.

Results are ordered by `created_at` descending. Pagination is
forward-only via `next_page`; there is no reverse cursor.
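
A minimal sketch of forward-only pagination, assuming `curl` and `jq` are installed and `ANTHROPIC_COMPLIANCE_API_KEY` is set. The function name `list_all_local_sessions` is hypothetical; the URL and headers come from this page's example request. Each response's `next_page` is sent back unchanged as `page` until it is null.

```bash
# Hypothetical helper: print every session as one JSON object per line.
# Assumes curl and jq are installed and ANTHROPIC_COMPLIANCE_API_KEY is set.
list_all_local_sessions() {
  page=""
  while :; do
    # Send `page` only after a response has supplied a cursor.
    if [ -n "$page" ]; then
      set -- --data-urlencode "page=$page"
    else
      set --
    fi
    # -G sends the data as a query string; --fail turns HTTP errors into a non-zero exit.
    body=$(curl -sS --fail -G https://api.anthropic.com/v1/compliance/apps/sessions/local \
      -H 'anthropic-version: 2026-10-21' \
      -H "Authorization: Bearer $ANTHROPIC_COMPLIANCE_API_KEY" \
      --data-urlencode 'limit=500' "$@") || return 1
    printf '%s\n' "$body" | jq -c '.data[]'
    # `// empty` prints nothing when next_page is null or absent.
    page=$(printf '%s\n' "$body" | jq -r '.next_page // empty')
    [ -n "$page" ] || break
  done
}
```

For example, `list_all_local_sessions > sessions.jsonl` writes the sessions newest first. Because there is no reverse cursor, a client that needs to revisit earlier pages can keep its own copy of the results.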

## Query parameters

- `created_at: optional object`

  - `gt: optional string`

    Only return sessions whose first inference call is strictly after this time (RFC 3339; a UTC offset is required).

    format: date-time

  - `gte: optional string`

    Only return sessions whose first inference call is at or after this time (RFC 3339; a UTC offset is required).

    format: date-time

  - `lt: optional string`

    Only return sessions whose first inference call is strictly before this time (RFC 3339; a UTC offset is required).

    format: date-time

  - `lte: optional string`

    Only return sessions whose first inference call is at or before this time (RFC 3339; a UTC offset is required).

    format: date-time

- `limit: optional number`

  Maximum number of sessions to return per page (default: 100, max: 500).

  default: 100, minimum: 1, maximum: 500

- `page: optional string`

  Opaque pagination token from a previous response's `next_page` field. Pass it to retrieve the next page of results. Do not parse or interpret its contents; the format may change without notice.

- `updated_at: optional object`

  - `gte: optional string`

    Only return sessions whose last inference call is at or after this time (RFC 3339; a UTC offset is required). Combines with the `created_at` filters and does not change the ordering or pagination. Use it to poll for sessions that have been active since a previous pass: a session that becomes active later can only enter the result, never leave it.

    format: date-time
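
The filters above can be combined in one request. This sketch assumes the nested `created_at` filters use the same dotted spelling as `updated_at.gte` (that is, `created_at.gte` and `created_at.lt`); the function name `list_active_sessions` is hypothetical. It fetches only the first page of sessions created in a half-open window and active since a given time.

```bash
# Hypothetical helper: first page of sessions created in [start, end)
# whose last inference call is at or after `since`.
# Assumption: created_at filters use dotted names, like updated_at.gte.
list_active_sessions() {
  start=$1
  end=$2
  since=$3
  # --data-urlencode keeps a "+" in a UTC offset from being read as a space.
  curl -sS --fail -G https://api.anthropic.com/v1/compliance/apps/sessions/local \
    -H 'anthropic-version: 2026-10-21' \
    -H "Authorization: Bearer $ANTHROPIC_COMPLIANCE_API_KEY" \
    --data-urlencode "created_at.gte=$start" \
    --data-urlencode "created_at.lt=$end" \
    --data-urlencode "updated_at.gte=$since" \
    --data-urlencode 'limit=500'
}
```

For example: `list_active_sessions 2026-07-01T00:00:00Z 2026-08-01T00:00:00Z 2026-07-09T00:00:00+02:00`. Pairing `gte` with `lt` lets adjacent windows share a boundary without overlapping. When polling, one option is to record the time just before each pass, use it as the next `since`, and deduplicate by `id`, since a session that stays active can appear in several passes.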

## Headers

- `"anthropic-version": string`

  The version of the Claude API to use. Send an available version on every request. A request that sends any other value, including an empty one, returns a 400 error. This endpoint treats a request that omits this header as version `2023-06-01`; some other Compliance API endpoints return a 400 error instead.

  See [API versions](https://platform.claude.com/docs/en/api/versioning?sdk=http) for the available versions.

- `"x-api-key": optional string`
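
When the version comes from a variable, a blank value needs care: `curl` does not send a header written as `name:` with nothing after the colon, so this endpoint would fall back to `2023-06-01` without an error. A minimal guard might look like the sketch below, where `get_local_sessions` is a hypothetical name and the bearer header follows this page's example request.

```bash
# Hypothetical helper: request the first page with an explicit API version.
# Assumes ANTHROPIC_COMPLIANCE_API_KEY is set.
get_local_sessions() {
  version=${1:-}
  # Refuse a blank version: curl would omit the header instead of sending it.
  if [ -z "$version" ]; then
    echo 'anthropic-version must not be empty' >&2
    return 2
  fi
  curl -sS --fail https://api.anthropic.com/v1/compliance/apps/sessions/local \
    -H "anthropic-version: $version" \
    -H "Authorization: Bearer $ANTHROPIC_COMPLIANCE_API_KEY"
}
```

For example: `get_local_sessions 2026-10-21`. An unavailable version still reaches the server, and `--fail` turns the resulting 400 into a non-zero exit status.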

## Returns

- `data: array of object`

  Page of local sessions, ordered by `created_at` descending; ties are broken by a fixed server-side order. `updated_at` never participates in the ordering; the `updated_at.gte` query parameter filters on it without changing the order or the pagination cursor.

  - `type: "compliance_local_session"`

    default: compliance_local_session

  - `id: string`

    Local session identifier, prefixed `clls_`. Unique within the parent organization. Treat as an opaque string; the format may change without notice.

  - `created_at: string`

    Timestamp of the session's first retained inference call (RFC 3339, UTC). When a session's activity spans the child organization's retention boundary, calls older than the boundary are no longer reflected, so this value is the timestamp of the earliest retained call: always strictly after the boundary, never the boundary itself.

    format: date-time

  - `organization_uuid: string`

    UUID of the child organization the session belongs to.

  - `product_surface: string or null`

    The product the session ran in: `cowork` (Cowork in Claude Desktop on the user's machine); `claude_code` (Claude Code); `claude_science` (Claude Science); `claude_in_chrome` (the Claude in Chrome browser extension's built-in chat); `office_agents/excel`, `office_agents/powerpoint`, `office_agents/word` or `office_agents/outlook` (Claude for Microsoft 365, by app); `office_agents/google_docs`, `office_agents/google_sheets` or `office_agents/google_slides` (the Claude add-ins for Google Docs, Google Sheets, and Google Slides, by app); or `office_agents` alone (Claude for Microsoft 365 or one of the Google add-ins, app not identified). New values appear as coverage expands; treat unrecognized values as opaque. `null` when the surface was not recorded.

  - `tags: map[string]`

    The tags sent with the session's latest retained inference call, as a map from each tag key's text to its value's text. A tag change appears after the session's next call. Empty when that call had no tags (such as a call made in a project) or when the organization's tags aren't served.

  - `truncated: boolean`

    True when the session has more inference calls than the service can return for one session (100,000). The messages endpoint then returns only the session's earliest calls, up to that many, and ends before the session does; `updated_at` is a lower bound on the latest call and can differ between the list and retrieve endpoints. False for every session within that bound.

    default: false

  - `updated_at: string`

    Timestamp of the session's last retained inference call (RFC 3339, UTC). Always at or after `created_at`. When a session's activity spans the child organization's retention boundary, calls older than the boundary are no longer reflected — but because retention removes only the oldest calls, this value (unlike `created_at`) is unaffected until the entire session has aged out. On the list endpoint this value is a lower bound: for a session still active at a page boundary or the upper end of a `created_at` window it can momentarily lag the session's true last activity. Retrieving the session, or its messages, always reflects the exact latest retained call.

    format: date-time

  - `user: object`

    The authenticated user at the time of the session. Always set; `user.id` is always populated. `user.email_address` is null when the user's account has been deleted or the user is no longer a member of an organization the key may read.

    - `id: string`

      User identifier (tagged ID, prefixed `user_`). Always set, so attribution survives after the user's account is deleted or the user leaves the organizations the key may read.

    - `email_address: string or null`

      User's email address. Null when the user's account has been deleted or the user is no longer a member of an organization the key may read. The messages endpoint does not resolve email addresses; this field is always null there.

  - `workspace_id: string or null`

    Workspace identifier (tagged ID, prefixed `wrkspc_`). Null for sessions not attributed to a workspace.

- `next_page: string or null`

  Opaque pagination cursor (prefixed `page_`) for the next page. Null when there is no further page. Treat as an opaque string; the format may change without notice.
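
Several of these fields are nullable, so a consumer needs a fallback for each. The sketch below, assuming `jq` is installed, flattens one response page into tab-separated rows. The function name `summarize_sessions` and the placeholder labels (`unrecorded`, `none`, `yes`, `no`) are hypothetical, not API values.

```bash
# Hypothetical helper: read one response page on stdin, print one TSV row per session.
# Assumes jq is installed; the placeholder labels are illustrative only.
summarize_sessions() {
  jq -r '.data[] | [
    .id,
    (.product_surface // "unrecorded"),       # null when the surface was not recorded
    (.user.email_address // .user.id),        # user.id is always set
    (.workspace_id // "none"),                # null when not attributed to a workspace
    .updated_at,
    (if .truncated then "yes" else "no" end)  # an absent value is treated as false
  ] | @tsv'
}
```

For example: `summarize_sessions < response.json`. Falling back to `user.id` keeps attribution intact after an account is deleted or the user leaves the organizations the key may read.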

## Example

```bash
curl https://api.anthropic.com/v1/compliance/apps/sessions/local \
    -H 'anthropic-version: 2026-10-21' \
    -H "Authorization: Bearer $ANTHROPIC_COMPLIANCE_API_KEY"
```

### Response (200)

```json
{
  "data": [
    {
      "type": "compliance_local_session",
      "id": "clls_eyJ2IjoxLCJvIjoiOWEx…",
      "organization_uuid": "9a1e0000-0000-0000-0000-000000000000",
      "workspace_id": "wrkspc_01SvYKoWVRVHoEbwESNvzYdR",
      "user": {
        "id": "user_01GpKpLmNoPqRsTuVwXyZaBc",
        "email_address": "engineer@example.com"
      },
      "product_surface": "cowork",
      "created_at": "2026-07-09T14:02:11Z",
      "updated_at": "2026-07-09T15:47:33Z"
    }
  ]
}
```
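
A value such as `"product_surface": "cowork"` in this response can be mapped to a display label. The sketch below groups the documented values and passes unrecognized ones through unchanged, since new values appear as coverage expands. The function name `surface_label` and the label text are hypothetical.

```bash
# Hypothetical helper: map a product_surface value to an illustrative label.
surface_label() {
  case ${1:-} in
    cowork) echo 'Cowork' ;;
    claude_code) echo 'Claude Code' ;;
    claude_science) echo 'Claude Science' ;;
    claude_in_chrome) echo 'Claude in Chrome' ;;
    office_agents/excel | office_agents/powerpoint | office_agents/word | office_agents/outlook)
      echo 'Claude for Microsoft 365' ;;
    office_agents/google_docs | office_agents/google_sheets | office_agents/google_slides)
      echo 'Google add-in' ;;
    office_agents) echo 'Microsoft 365 or Google add-in (app not identified)' ;;
    # `jq -r` prints a JSON null as the word "null".
    '' | null) echo 'Not recorded' ;;
    # Treat unrecognized values as opaque and print them unchanged.
    *) printf '%s\n' "$1" ;;
  esac
}
```

For example, with `jq` installed: `jq -r '.data[].product_surface' response.json | while read -r s; do surface_label "$s"; done`. Listing each known value, rather than matching `office_agents/*`, avoids mislabeling an app added later.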