---
title: List organization members' personal preferences
url: https://platform.claude.com/docs/en/api/compliance/organizations/user_preferences/list
---

# List organization members' personal preferences

**GET** `/v1/compliance/organizations/{org_uuid}/user_preferences`

This endpoint is in beta.

List the personal preferences of an organization's current members.

Returns each member's "Instructions for Claude" and Cowork "Global
instructions" text. Both are account-level settings: the same text is
returned under every Enterprise organization the member belongs to.
A request for any other type of organization, such as a Console
organization or one on the Team plan, returns a 404.

Members are listed in the order they joined the organization, oldest
first; use `limit` and `page` to paginate. Because the server bounds the
work it does per request, a page may hold fewer than `limit` records, or
none at all, without being the last page. Follow `next_page` until it is
`null`.
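
A minimal sketch of that pagination loop, which stops only when `next_page` is `null` and never on a short or empty page. The function name `list_all_preferences` is hypothetical. The sketch assumes `ORG_UUID` and `ANTHROPIC_COMPLIANCE_API_KEY` are set, and that the token contains no JSON escape sequences, so `sed` can extract it.

```bash
# Hypothetical helper: print the response body of every page, in order.
list_all_preferences() {
  local url="https://api.anthropic.com/v1/compliance/organizations/$ORG_UUID/user_preferences"
  local page="" body args
  while true; do
    args=(--data-urlencode "limit=100")
    # The token is opaque: pass it back unchanged, URL-encoded.
    if [ -n "$page" ]; then
      args+=(--data-urlencode "page=$page")
    fi
    body=$(curl -fsS -G "$url" "${args[@]}" \
      -H 'anthropic-version: 2026-10-21' \
      -H "Authorization: Bearer $ANTHROPIC_COMPLIANCE_API_KEY") || return 1
    printf '%s\n' "$body"
    # Assumption: the token has no JSON escapes. A null value does not
    # match the pattern, so page becomes empty and the loop ends.
    page=$(printf '%s\n' "$body" | sed -n 's/.*"next_page": *"\([^"]*\)".*/\1/p')
    [ -n "$page" ] || break
  done
}
```

For example, `list_all_preferences > pages.json` writes every page to one file. A JSON parser is more robust than `sed` if one is available.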

Both values are withheld for a member whose personal account was subject
to a domain claim and who either chose to start fresh or did not respond
to the claim by its deadline. Text the member saved afterward is also
withheld, and the member is treated as having set neither value. The same
applies to a member who started moving their account's data into an
organization before September 1, 2026 (UTC), even if the move didn't
finish.
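
The two withholding conditions can be restated as a small predicate. This is only an illustration of the rule as written, not the server's implementation: the name `is_withheld`, its two inputs, and the outcome labels are hypothetical, and this endpoint does not return them.

```bash
# Hypothetical predicate: exit status 0 means both values are withheld.
is_withheld() {
  local claim_outcome="$1" # Assumed labels: none, start_fresh, no_response, other
  local move_started="$2"  # Assumed format: YYYY-MM-DD in UTC, or empty if no move

  # Condition 1: a domain claim where the member started fresh or missed the deadline.
  case "$claim_outcome" in
    start_fresh | no_response) return 0 ;;
  esac

  # Condition 2: a move that started before the cutoff, finished or not.
  # Dates in YYYY-MM-DD form sort correctly as strings.
  [[ -n "$move_started" && "$move_started" < "2026-09-01" ]]
}
```

Because such a member is treated as having set neither value, they are omitted by default and listed with two `null` values when `include_unset=true`.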

## Path parameters

- `org_uuid: string`

  The organization's UUID

## Query parameters

- `include_unset: optional boolean`

  When true, list every current member, with `null` for each value they have not set. By default only members with at least one value set are listed.

  default: false

- `limit: optional number`

  Maximum number of results per page (default: 20, max: 100)

  default: 20, minimum: 1, maximum: 100

- `page: optional string`

  Opaque pagination token from a previous response's `next_page` field. Pass this to retrieve the next page of results. Clients should treat this value as an opaque string and not attempt to parse or interpret its contents, as the format may change without notice.

- `"user_ids[]": optional array of string`

  Restrict the list to these users (max 10 per request). An entry that does not name a current member of the organization matches nothing. Omit to list every eligible member. Enumerate IDs via `GET /v1/compliance/organizations/{org_uuid}/users`.

  maxItems: 10
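
Because `user_ids[]` accepts at most 10 entries, a longer list has to be split across requests. A minimal sketch that sends the array by repeating the parameter once per ID, assuming that `ORG_UUID` and `ANTHROPIC_COMPLIANCE_API_KEY` are set. The name `fetch_for_users` is hypothetical.

```bash
# Hypothetical helper: request preferences for the given user IDs, 10 at a time.
fetch_for_users() {
  local url="https://api.anthropic.com/v1/compliance/organizations/$ORG_UUID/user_preferences"
  local ids=("$@")
  local i id args
  for ((i = 0; i < ${#ids[@]}; i += 10)); do
    # Also list members who have set neither value.
    args=(--data-urlencode "include_unset=true")
    for id in "${ids[@]:i:10}"; do
      # One user_ids[] parameter per ID.
      args+=(--data-urlencode "user_ids[]=$id")
    done
    curl -fsS -G "$url" "${args[@]}" \
      -H 'anthropic-version: 2026-10-21' \
      -H "Authorization: Bearer $ANTHROPIC_COMPLIANCE_API_KEY" || return 1
    echo # End each response body with a newline.
  done
}
```

This sketch reads only the first page of each batch; a complete client would also follow `next_page` for each batch until it is `null`.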

## Headers

- `"anthropic-version": string`

  The version of the Claude API to use. Send an available version on every request. A request that sends any other value, including an empty one, returns a 400 error. This endpoint treats a request that omits this header as version `2023-06-01`; some other Compliance API endpoints return a 400 error instead.

  See [API versions](https://platform.claude.com/docs/en/api/versioning?sdk=http) for the available versions.

- `"x-api-key": optional string`

## Returns

- `data: array of object`

  Current organization members in the order they joined the organization, oldest first. By default only members with at least one value set are listed; with `include_unset=true`, every current member is listed.

  - `conversation_preferences: string or null`

    The member's "Instructions for Claude" text from their personal settings, with leading and trailing whitespace removed. This field is `null` if the member hasn't set the text or has cleared it. The field is also `null` if the API withholds the text after a domain claim or an account move.

  - `cowork_global_instructions: string or null`

    The member's "Global instructions" text for Cowork, Claude's desktop agent, with leading and trailing whitespace removed. This field is `null` if the member hasn't set the text or has cleared it. The field is also `null` if the API withholds the text after a domain claim or an account move.

  - `user: object`

    The organization member.

    - `id: string`

      User identifier

    - `email_address: string`

      User's current email address

- `has_more: boolean`

  Whether there is a further page to request. A page can hold fewer records than `limit`, or none, and still have more: the server bounds the work it does per request.

- `next_page: string or null`

  Token to retrieve the next page. Pass it as the `page` parameter in your next request. This field is `null` on the last page.
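
Either text field can be `null`, so a client should handle that case explicitly. A minimal sketch, assuming `jq` is installed, that flattens one response into tab-separated rows. The name `summarize_page` and the `(null)` placeholder are hypothetical.

```bash
# Hypothetical helper: read one response on stdin and print one row per member.
summarize_page() {
  # // substitutes the assumed placeholder for null; @tsv escapes embedded
  # tabs and newlines so each member stays on one line.
  jq -r '.data[]
    | [.user.id,
       .user.email_address,
       (.conversation_preferences // "(null)"),
       (.cowork_global_instructions // "(null)")]
    | @tsv'
}
```

The placeholder is deliberately neutral: a `null` can mean the text was never set, was cleared, or is withheld, and none of the fields listed here says which.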

## Example

```bash
# Requires ORG_UUID and ANTHROPIC_COMPLIANCE_API_KEY to be set in the environment.
curl "https://api.anthropic.com/v1/compliance/organizations/$ORG_UUID/user_preferences" \
    -H 'anthropic-version: 2026-10-21' \
    -H "Authorization: Bearer $ANTHROPIC_COMPLIANCE_API_KEY"
```

### Response (200)

```json
{
  "data": [
    {
      "conversation_preferences": "Always answer in British English.",
      "cowork_global_instructions": "Prefer short status updates.",
      "user": {
        "id": "user_01WxYzAbCdEfGhJkMnPqRsTu",
        "email_address": "jane.doe@example.com"
      }
    }
  ],
  "has_more": true,
  "next_page": "cGFnZV90b2tlbl9leGFtcGxlXzE3MzQ1Njc4OTA="
}
```