---
title: List organization users
url: https://platform.claude.com/docs/en/api/compliance/organizations/users/list
---

# List organization users

**GET** `/v1/compliance/organizations/{org_uuid}/users`

List the users who are currently members of an organization.

## Path parameters

- `org_uuid: string`

  The organization UUID

## Query parameters

- `limit: optional number`

  Maximum results (default: 500, max: 1000)

  default: 500, minimum: 1, maximum: 1000

- `page: optional string`

  Opaque pagination token from a previous response's `next_page` field. Pass it unchanged to retrieve the next page of results. Do not parse or interpret the token, as its format may change without notice.
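
A minimal sketch of sending both query parameters with curl. The helper name `fetch_users_page` is hypothetical; the URL, headers, and environment variables are taken from the Example section on this page.

```bash
# Hypothetical helper: fetch_users_page LIMIT [PAGE_TOKEN]
# Assumes ORG_UUID and ANTHROPIC_COMPLIANCE_API_KEY are set.
fetch_users_page() {
  local limit="$1" page="${2:-}"

  # Reject values outside the documented 1 to 1000 range before sending.
  if ! [ "$limit" -ge 1 ] || ! [ "$limit" -le 1000 ]; then
    echo "limit must be between 1 and 1000" >&2
    return 1
  fi

  # Build the query arguments; send `page` only when a token was given.
  set -- --data-urlencode "limit=$limit"
  if [ -n "$page" ]; then
    set -- "$@" --data-urlencode "page=$page"
  fi

  # --get moves the encoded data into the query string.
  curl --silent --show-error --get "$@" \
    "https://api.anthropic.com/v1/compliance/organizations/$ORG_UUID/users" \
    -H 'anthropic-version: 2026-10-21' \
    -H "Authorization: Bearer $ANTHROPIC_COMPLIANCE_API_KEY"
}
```

`--data-urlencode` percent-encodes the token, which matters because a token can contain reserved characters such as the trailing `=` in the sample response.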

## Headers

- `"anthropic-version": string`

  The version of the Claude API to use. Send an available version on every request. A request that sends any other value, including an empty one, returns a 400 error. This endpoint treats a request that omits this header as version `2023-06-01`; some other Compliance API endpoints return a 400 error instead.

  See [API versions](https://platform.claude.com/docs/en/api/versioning?sdk=http) for the available versions.

- `"x-api-key": optional string`
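
One way to check a version string before relying on it is to send a one-result request and inspect the status code. This is a sketch: `check_api_version` is a hypothetical helper, and it assumes that a 400 on an otherwise valid request comes from the version header.

```bash
# Hypothetical helper: check_api_version VERSION
# Assumes ORG_UUID and ANTHROPIC_COMPLIANCE_API_KEY are set.
check_api_version() {
  local version="${1:-}" code

  # curl does not send a header whose value is blank, so refuse empty input.
  if [ -z "$version" ]; then
    echo "version must not be empty" >&2
    return 1
  fi

  # Discard the body and keep only the HTTP status code.
  code=$(curl --silent --output /dev/null --write-out '%{http_code}' \
    "https://api.anthropic.com/v1/compliance/organizations/$ORG_UUID/users?limit=1" \
    -H "anthropic-version: $version" \
    -H "Authorization: Bearer $ANTHROPIC_COMPLIANCE_API_KEY")

  case "$code" in
    200) echo "accepted: $version" ;;
    # Assumption: a 400 here is caused by the version value.
    400) echo "rejected: $version" >&2; return 1 ;;
    *)   echo "unexpected status: $code" >&2; return 1 ;;
  esac
}
```

The empty-input guard matters because this endpoint treats a request without the header as version `2023-06-01`, so a dropped header could look like a successful check.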

## Returns

- `data: array of object`

  Current organization members, sorted by organization join date in ascending order

  - `id: string`

    User identifier (tagged ID)

  - `created_at: string`

    User account creation timestamp

    format: date-time

  - `email: string`

    User's current email address

  - `full_name: string`

    User's current full name

  - `organization_role: "admin" or "billing" or "claude_code_user" or 8 more`

    User's built-in role within the organization. This is distinct from any custom RBAC roles that may also be assigned.

    - `"admin"`

    - `"billing"`

    - `"claude_code_user"`

    - `"developer"`

    - `"managed"`

    - `"membership_admin"`

    - `"owner"`

    - `"parent_org_admin"`

    - `"parent_org_owner"`

    - `"primary_owner"`

    - `"user"`

- `has_more: boolean`

  Whether more records exist beyond the current result set

- `next_page: string or null`

  Token to retrieve the next page. Pass it as the `page` query parameter in your next request
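
Together, `has_more` and `next_page` drive pagination. A minimal sketch that walks every page, assuming `jq` is installed; the helper name `list_all_users` is hypothetical, and the sketch does not retry failed requests.

```bash
# Hypothetical helper: prints every member as one JSON object per line.
# Assumes jq is installed and ORG_UUID and ANTHROPIC_COMPLIANCE_API_KEY are set.
list_all_users() {
  local page="" body

  while :; do
    # The first request has no token; later requests reuse `next_page`.
    set -- --data-urlencode "limit=1000"
    if [ -n "$page" ]; then
      set -- "$@" --data-urlencode "page=$page"
    fi

    # --fail makes curl exit non-zero on HTTP errors, which ends the loop.
    body=$(curl --silent --show-error --fail --get "$@" \
      "https://api.anthropic.com/v1/compliance/organizations/$ORG_UUID/users" \
      -H 'anthropic-version: 2026-10-21' \
      -H "Authorization: Bearer $ANTHROPIC_COMPLIANCE_API_KEY") || return 1

    printf '%s' "$body" | jq -c '.data[]'

    # Stop when no more records exist or no token is returned.
    [ "$(printf '%s' "$body" | jq -r '.has_more')" = "true" ] || break
    page=$(printf '%s' "$body" | jq -r '.next_page // empty')
    [ -n "$page" ] || break
  done
}
```

For example, `list_all_users > members.jsonl` writes the full member list to a file. Requesting the maximum `limit` of 1000 keeps the number of requests low.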

## Example

```bash
curl "https://api.anthropic.com/v1/compliance/organizations/$ORG_UUID/users" \
    -H 'anthropic-version: 2026-10-21' \
    -H "Authorization: Bearer $ANTHROPIC_COMPLIANCE_API_KEY"
```

### Response (200)

```json
{
  "data": [
    {
      "id": "user_01WxYzAbCdEfGhJkMnPqRsTu",
      "created_at": "2025-03-12T18:22:41.123456Z",
      "email": "jane.doe@example.com",
      "full_name": "Jane Doe",
      "organization_role": "admin"
    }
  ],
  "has_more": true,
  "next_page": "cGFnZV90b2tlbl9leGFtcGxlXzE3MzQ1Njc4OTA="
}
```
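
The query parameters do not include a role filter, so a client can filter a response like this one locally. A minimal sketch, assuming `jq` is installed; `users_with_role` is a hypothetical helper name.

```bash
# Hypothetical helper: users_with_role ROLE < response.json
# Assumes jq is installed. Prints "id<TAB>email" for each matching member.
users_with_role() {
  jq -r --arg role "$1" \
    '.data[] | select(.organization_role == $role) | [.id, .email] | @tsv'
}
```

Pipe the curl output into `users_with_role admin` to list the admins on that page. The filter sees only the built-in role, not any custom RBAC roles.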