---
title: List organizations
url: https://platform.claude.com/docs/en/api/compliance/organizations/list
---

# List organizations

**GET** `/v1/compliance/organizations`

List organizations under the parent organization.

Returns organizations sorted by creation date in ascending order. Use
`limit` and `page` to paginate: when a response has `has_more` set to `true`,
pass its `next_page` token as the `page` parameter on the next request.

## Query parameters

- `limit: optional number`

  Maximum results (default: 1000, max: 1000)

  default: 1000, minimum: 1, maximum: 1000

- `page: optional string`

  Opaque pagination token from a previous response's `next_page` field. Pass it to retrieve the next page of results. Do not parse or interpret the token; its format may change without notice.
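
A minimal sketch of passing both parameters on one request. The function name `get_organizations_page` is hypothetical, treating `limit` as a whole number is an assumption, and the URL, version, and authorization header are copied from the curl example on this page.

```bash
# Hypothetical helper: fetch one page of organizations.
# Usage: get_organizations_page LIMIT [PAGE_TOKEN]
get_organizations_page() {
  local limit="${1:-}"
  local page="${2:-}"

  # Assumption: limit is a whole number. Reject anything else locally.
  case "$limit" in
    '' | *[!0-9]*)
      echo "limit must be a whole number" >&2
      return 1
      ;;
  esac
  if ! { [ "$limit" -ge 1 ] && [ "$limit" -le 1000 ]; }; then
    echo "limit must be between 1 and 1000" >&2
    return 1
  fi

  # Collect the query parameters; omit page when no token was given.
  set -- --data-urlencode "limit=$limit"
  if [ -n "$page" ]; then
    set -- "$@" --data-urlencode "page=$page"
  fi

  # -G sends the URL-encoded pairs as the query string of a GET request.
  curl -sS -G https://api.anthropic.com/v1/compliance/organizations "$@" \
      -H 'anthropic-version: 2026-10-21' \
      -H "Authorization: Bearer $ANTHROPIC_COMPLIANCE_API_KEY"
}
```

For example, `get_organizations_page 100` requests the first page, and `get_organizations_page 100 "$token"` requests the page that `$token` identifies. Because the token is opaque and can contain characters such as `=`, the sketch lets curl URL-encode it instead of concatenating it into the URL.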

## Headers

- `"anthropic-version": string`

  The version of the Claude API to use. Send an available version on every request. A request that sends any other value, including an empty one, returns a 400 error. This endpoint treats a request that omits this header as version `2023-06-01`; some other Compliance API endpoints return a 400 error instead.

  See [API versions](https://platform.claude.com/docs/en/api/versioning?sdk=http) for the available versions.

- `"x-api-key": optional string`
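
A minimal sketch of sending an explicit `anthropic-version` on every request and surfacing a rejected value as a failure. The function name `list_organizations_at_version` is hypothetical, and the URL and authorization header are copied from the curl example on this page.

```bash
# Hypothetical helper: list organizations using an explicit API version.
# Usage: list_organizations_at_version VERSION
list_organizations_at_version() {
  local version="${1:-}"

  # Refuse to send the request when no version was supplied.
  if [ -z "$version" ]; then
    echo "anthropic-version is required" >&2
    return 2
  fi

  # --fail makes curl exit non-zero on HTTP 400 and above,
  # which covers the 400 returned for an unavailable version.
  curl -sS --fail https://api.anthropic.com/v1/compliance/organizations \
      -H "anthropic-version: $version" \
      -H "Authorization: Bearer $ANTHROPIC_COMPLIANCE_API_KEY"
}
```

The local check matters with curl in particular: curl does not send a `-H` header that has nothing after the colon, so an empty variable would omit the header and this endpoint would silently use `2023-06-01`.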

## Returns

- `data: array of object`

  List of organizations sorted by creation date, ascending

  - `created_at: string`

    Organization creation time (RFC 3339 format)

  - `name: string`

    Organization name

  - `uuid: string`

    Unique identifier for the organization (UUID format)

  - `organization_type: optional "claude_enterprise" or "claude_platform" or "claude_team" or null`

    The kind of organization: `claude_enterprise` for a claude.ai organization on the Enterprise plan, `claude_team` for a claude.ai organization on the Team plan, or `claude_platform` for a Claude Console organization. Null for an organization of any other kind. More values can be added; treat a value you don't recognize as you would null.

    - `"claude_enterprise"`

    - `"claude_platform"`

    - `"claude_team"`

- `has_more: boolean`

  Whether more records exist beyond the current result set

- `next_page: optional string or null`

  Token to retrieve the next page. Pass it as the `page` parameter in your next request
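
Because more `organization_type` values can be added, a client needs one fallback branch for null, missing, and unrecognized values. A minimal sketch, where the function name `normalize_organization_type`, the label `other`, and the sample value `some_future_type` are all hypothetical:

```bash
# Hypothetical helper: keep the three documented values and map
# everything else (null, missing, or unrecognized) to one fallback label.
normalize_organization_type() {
  case "${1:-}" in
    claude_enterprise | claude_platform | claude_team)
      printf '%s\n' "$1"
      ;;
    *)
      printf '%s\n' other # hypothetical fallback label
      ;;
  esac
}

# some_future_type is a made-up stand-in for a value added later.
for value in claude_team null some_future_type; do
  normalize_organization_type "$value"
done
# Prints, one per line: claude_team, other, other
```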

## Example

```bash
curl https://api.anthropic.com/v1/compliance/organizations \
    -H 'anthropic-version: 2026-10-21' \
    -H "Authorization: Bearer $ANTHROPIC_COMPLIANCE_API_KEY"
```

### Response (200)

```json
{
  "data": [
    {
      "created_at": "2025-03-12T18:22:41.123456+00:00",
      "name": "Acme Corp",
      "uuid": "a1b2c3d4-e5f6-4789-a012-3456789abcde",
      "organization_type": "claude_enterprise"
    }
  ],
  "has_more": true,
  "next_page": "cGFnZV90b2tlbl9leGFtcGxlXzE3MzQ1Njc4OTA="
}
```
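
This response has `has_more` set to `true`, so at least one more request is needed. A minimal sketch that follows `next_page` until no records remain, assuming `jq` is installed; the function name `list_all_organizations` is hypothetical.

```bash
# Hypothetical helper: print every organization as one JSON object per line.
# Assumes jq is installed.
list_all_organizations() {
  local page=""
  local response

  while :; do
    # Omit page on the first request; send the token unmodified afterward.
    set --
    if [ -n "$page" ]; then
      set -- --data-urlencode "page=$page"
    fi

    response="$(curl -sS --fail -G \
        https://api.anthropic.com/v1/compliance/organizations "$@" \
        -H 'anthropic-version: 2026-10-21' \
        -H "Authorization: Bearer $ANTHROPIC_COMPLIANCE_API_KEY")" || return 1

    printf '%s\n' "$response" | jq -c '.data[]' || return 1

    # Stop once the response reports no further records.
    if [ "$(printf '%s\n' "$response" | jq -r '.has_more')" != "true" ]; then
      return 0
    fi

    # Fail instead of refetching the first page if the token is null or absent.
    page="$(printf '%s\n' "$response" | jq -r '.next_page // empty')"
    if [ -z "$page" ]; then
      echo "has_more is true but next_page is empty" >&2
      return 1
    fi
  done
}
```

For example, `list_all_organizations | jq -r '.name'` prints each organization name, oldest first.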