---
title: List project attachments
url: https://platform.claude.com/docs/en/api/compliance/apps/projects/attachments/list
---

# List project attachments

**GET** `/v1/compliance/apps/projects/{project_id}/attachments`

List the files and project documents attached to the project identified by `project_id`.
The response includes the ID of each attached file and each attached project document.

To download the raw binary content of an attached file, use the
`GET /v1/compliance/apps/chats/files/{claude_file_id}/content` endpoint.

To fetch the text content of an attached project document, use the
`GET /v1/compliance/apps/projects/documents/{claude_proj_doc_id}` endpoint.
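
Because files and documents are served by different endpoints, a client has to choose one based on each attachment's `type`. The following is a minimal sketch of that choice. The `attachment_path` helper is hypothetical, and it assumes the attachment's `id` is the value each endpoint expects in its path.

```bash
# Hypothetical helper: print the API path that serves an attachment's content.
# Assumption: the attachment's `id` is the ID each endpoint expects.
attachment_path() {
  local type="$1" id="$2"
  case "$type" in
    project_file) printf '/v1/compliance/apps/chats/files/%s/content\n' "$id" ;;
    project_doc)  printf '/v1/compliance/apps/projects/documents/%s\n' "$id" ;;
    *) echo "unknown attachment type: $type" >&2; return 1 ;;
  esac
}

attachment_path project_file claude_file_abcd
# /v1/compliance/apps/chats/files/claude_file_abcd/content
attachment_path project_doc claude_proj_doc_abcd
# /v1/compliance/apps/projects/documents/claude_proj_doc_abcd
```

The sketch branches on `type` rather than on the ID prefix, since `type` is the documented discriminator and file IDs are opaque.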

## Path parameters

- `project_id: string`

  The project ID, as returned by the list endpoint (e.g., `claude_proj_abc123`)

## Query parameters

- `limit: optional number`

  Maximum results (default: 20, max: 100)

  default: 20, minimum: 1, maximum: 100

- `page: optional string`

  Opaque pagination token from a previous response's `next_page` field. Pass this to retrieve the next page of results. Clients should treat this value as an opaque string and not attempt to parse or interpret its contents, as the format may change without notice.
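
A minimal sketch of passing both query parameters, assuming the same host, version header, and `ANTHROPIC_COMPLIANCE_API_KEY` variable as the request in the Example section. The `fetch_attachments_page` function and its argument order are hypothetical.

```bash
# Hypothetical helper: fetch one page of attachments.
# Usage: fetch_attachments_page PROJECT_ID [LIMIT] [PAGE_TOKEN]
# Assumption: ANTHROPIC_COMPLIANCE_API_KEY is set in the environment.
fetch_attachments_page() {
  local project_id="$1" limit="${2:-20}" page="${3:-}"

  # Reuse the positional parameters to collect the query arguments.
  set -- --data-urlencode "limit=$limit"
  if [ -n "$page" ]; then
    # Send the token unchanged; curl URL-encodes it.
    set -- "$@" --data-urlencode "page=$page"
  fi

  # --get moves the --data-urlencode values into the query string.
  curl --fail --silent --show-error --get \
    "https://api.anthropic.com/v1/compliance/apps/projects/$project_id/attachments" \
    "$@" \
    -H 'anthropic-version: 2026-10-21' \
    -H "Authorization: Bearer $ANTHROPIC_COMPLIANCE_API_KEY"
}
```

For example, `fetch_attachments_page "$PROJECT_ID" 50` requests the first page of up to 50 results. The token is URL-encoded because its format is opaque and could contain reserved characters.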

## Headers

- `"anthropic-version": string`

  The version of the Claude API to use. Send an available version on every request. A request that sends any other value, including an empty one, returns a 400 error. This endpoint treats a request that omits this header as version `2023-06-01`; some other Compliance API endpoints return a 400 error instead.

  See [API versions](https://platform.claude.com/docs/en/api/versioning?sdk=http) for the available versions.

- `"x-api-key": optional string`

## Returns

- `data: array of ProjectFile or ProjectDoc`

  List of attachments, sorted chronologically by `created_at`, with ties broken by `id`

  - `ProjectFile object`

    File attachment reference for compliance responses.

    - `type: "project_file"`

      Discriminator marking this as a binary file

      default: project_file

    - `id: string`

      File identifier (e.g., `claude_file_abcd`). Treat it as opaque. In a project whose `is_coordinated` is true, the identifier starts with `claude_proj_file_`, and each save of the file gives it a new `id` and `created_at`; after a save, the old `id` is no longer found.

    - `created_at: string`

      Creation timestamp (RFC 3339 format)

      format: date-time

    - `filename: string`

      Display name of the file (e.g., `document.pdf`). In a project whose `is_coordinated` is true, this is the file's path from the project's root.

    - `md5: string or null`

      Lowercase hex MD5 of the file's preferred downloadable variant, when recorded. Null otherwise. Use the per-file `/metadata` endpoint for the authoritative value.

    - `mime_type: string`

      MIME type of the file's preferred downloadable variant, when recorded. `application/octet-stream` otherwise. Use the per-file `/metadata` endpoint for the authoritative value.

    - `size_bytes: number or null`

      Size in bytes of the file's preferred downloadable variant, when recorded. Null otherwise. Use the per-file `/metadata` endpoint for the authoritative value.

  - `ProjectDoc object`

    Project document attachment reference for compliance responses.

    - `type: "project_doc"`

      Discriminator marking this as a plain text document

      default: project_doc

    - `id: string`

      Project document identifier (e.g., `claude_proj_doc_abcd`)

    - `created_at: string`

      Creation timestamp (RFC 3339 format)

      format: date-time

    - `filename: string`

      Display name of the document (e.g., `document.txt`)

    - `mime_type: "text/plain"`

      MIME type of the project document, always set to plain text

      default: text/plain

    - `updated_at: string or null`

      Last-modified timestamp of the document. Reserved for future use; currently always null.

      format: date-time

- `has_more: boolean`

  Whether more records exist beyond the current result set

- `next_page: string or null`

  To get the next page, use the 'next_page' from the current response as the 'page' in your next request
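
The `has_more` and `next_page` fields together drive pagination. A minimal sketch of a loop that collects every attachment, assuming `jq` is installed and `ANTHROPIC_COMPLIANCE_API_KEY` is set. The `list_all_attachments` function is hypothetical, and it does not retry failed requests.

```bash
# Hypothetical helper: print every attachment as one JSON object per line.
# Assumptions: jq is installed and ANTHROPIC_COMPLIANCE_API_KEY is set.
list_all_attachments() {
  local project_id="$1" page="" body

  while :; do
    # Request the largest allowed page, plus the token after the first request.
    set -- --data-urlencode "limit=100"
    if [ -n "$page" ]; then
      set -- "$@" --data-urlencode "page=$page"
    fi

    body=$(curl --fail --silent --show-error --get \
      "https://api.anthropic.com/v1/compliance/apps/projects/$project_id/attachments" \
      "$@" \
      -H 'anthropic-version: 2026-10-21' \
      -H "Authorization: Bearer $ANTHROPIC_COMPLIANCE_API_KEY") || return 1

    printf '%s\n' "$body" | jq -c '.data[]'

    # Stop when no records remain or no token is returned.
    [ "$(printf '%s\n' "$body" | jq -r '.has_more')" = "true" ] || break
    page=$(printf '%s\n' "$body" | jq -r '.next_page // empty')
    [ -n "$page" ] || break
  done
}
```

For example, `list_all_attachments "$PROJECT_ID" > attachments.jsonl` writes the full list to a file (the filename is arbitrary). Checking both fields keeps the loop from requesting the first page again if `next_page` is null.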

## Example

```bash
curl "https://api.anthropic.com/v1/compliance/apps/projects/$PROJECT_ID/attachments" \
    -H 'anthropic-version: 2026-10-21' \
    -H "Authorization: Bearer $ANTHROPIC_COMPLIANCE_API_KEY"
```

### Response (200)

```json
{
  "data": [
    {
      "id": "id",
      "created_at": "2019-12-27T18:11:19.117Z",
      "filename": "filename",
      "md5": "md5",
      "mime_type": "mime_type",
      "size_bytes": 0,
      "type": "project_file"
    }
  ],
  "has_more": true,
  "next_page": "next_page"
}
```
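
The `md5` value on a `project_file` entry can serve as a quick integrity check after a download. A minimal sketch, assuming GNU `md5sum` is available and that the downloaded bytes are the file's preferred downloadable variant. The `check_md5` helper and the sample file are hypothetical.

```bash
# Hypothetical helper: compare a local file with the listed md5 value.
# Assumption: the local file holds the preferred downloadable variant.
check_md5() {
  local expected="$1" file="$2" actual

  # md5 is null when no hash was recorded, so there is nothing to compare.
  if [ -z "$expected" ] || [ "$expected" = "null" ]; then
    echo "skipped"
    return 0
  fi

  # md5sum prints lowercase hex, the same form the md5 field uses.
  actual=$(md5sum < "$file" | cut -d ' ' -f 1)
  if [ "$actual" = "$expected" ]; then
    echo "match"
  else
    echo "mismatch"
    return 1
  fi
}

# Hypothetical sample file standing in for a downloaded attachment.
sample=$(mktemp)
printf 'hello' > "$sample"
check_md5 5d41402abc4b2a76b9719d911017c592 "$sample"   # match
check_md5 null "$sample"                               # skipped
rm -f "$sample"
```

On a mismatch, compare against the per-file `/metadata` endpoint, which holds the authoritative value.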