---
title: List project collaborators
url: https://platform.claude.com/docs/en/api/compliance/apps/projects/collaborators/list
---

# List project collaborators

**GET** `/v1/compliance/apps/projects/{project_id}/collaborators`

List the users, groups, and organization-wide grants on a project.

Each entry represents one active role assignment on the project. Principals
are returned as a union discriminated by `type`: an individual user, an
RBAC group, the whole organization, or all holders of an organization-level
role.

## Path parameters

- `project_id: string`

  The project ID, as returned by the project list endpoint (e.g., `claude_proj_abc123`)

## Query parameters

- `limit: optional number`

  Maximum number of results per page (default: 20, max: 100)

  default: 20, minimum: 1, maximum: 100

- `page: optional string`

  Opaque pagination token from a previous response's `next_page` field. Pass it to retrieve the next page of results. Do not parse or interpret its contents, as the format may change without notice.
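
A minimal sketch of sending both query parameters, assuming `curl` is available and `ANTHROPIC_COMPLIANCE_API_KEY` is set. The function name `list_collaborators_page` is hypothetical, and the version and authorization headers are copied from the example request on this page.

```bash
# Hypothetical helper: fetch one page of collaborators.
# Usage: list_collaborators_page PROJECT_ID [LIMIT] [PAGE]
list_collaborators_page() {
  local project_id="$1" limit="${2:-20}" page="${3:-}"

  # Reject values outside the documented 1-100 range before sending.
  case "$limit" in
    *[!0-9]*) echo "limit must be an integer" >&2; return 2 ;;
  esac
  if [ "$limit" -lt 1 ] || [ "$limit" -gt 100 ]; then
    echo "limit must be between 1 and 100" >&2
    return 2
  fi

  # Build the query arguments; --get moves them into the query string.
  set -- --get --data-urlencode "limit=$limit"
  if [ -n "$page" ]; then
    # The token is forwarded without being parsed; curl URL-encodes it.
    set -- "$@" --data-urlencode "page=$page"
  fi

  # Assumption: same version and auth headers as the example request.
  curl --silent --show-error "$@" \
    "https://api.anthropic.com/v1/compliance/apps/projects/$project_id/collaborators" \
    -H 'anthropic-version: 2026-10-21' \
    -H "Authorization: Bearer $ANTHROPIC_COMPLIANCE_API_KEY"
}
```

Because the token format may change, `--data-urlencode` is safer than concatenating the token into the URL: any reserved characters it contains are escaped.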

## Headers

- `"anthropic-version": string`

  The version of the Claude API to use. Send an available version on every request. A request that sends any other value, including an empty one, returns a 400 error. This endpoint treats a request that omits this header as version `2023-06-01`; some other Compliance API endpoints return a 400 error instead.

  See [API versions](https://platform.claude.com/docs/en/api/versioning?sdk=http) for the available versions.

- `"x-api-key": optional string`

## Returns

- `data: array of User or Group or Organization or OrganizationRole`

  List of collaborators sorted chronologically by `granted_at`, with ties broken by the underlying role-assignment UUID

  - `User object`

    An individual user granted a role on a project.

    - `type: "user"`

      Discriminator marking this as an individual user collaborator

      default: user

    - `granted_at: string`

      When this collaborator was granted access (RFC 3339 format)

      format: date-time

    - `role: "admin" or "editor" or "owner" or "viewer"`

      Role granted on the project

      - `"admin"`

      - `"editor"`

      - `"owner"`

      - `"viewer"`

    - `user_id: string or null`

      Identifier of the user granted access (tagged ID), or `null` if the user's account has since been deleted

  - `Group object`

    An RBAC group granted a role on a project.

    - `type: "group"`

      Discriminator marking this as a group collaborator

      default: group

    - `granted_at: string`

      When this collaborator was granted access (RFC 3339 format)

      format: date-time

    - `group_id: string`

      Identifier of the group granted access (tagged ID)

    - `role: "admin" or "editor" or "owner" or "viewer"`

      Role granted on the project

      - `"admin"`

      - `"editor"`

      - `"owner"`

      - `"viewer"`

  - `Organization object`

    An entire organization granted a role on a project.

    - `type: "organization"`

      Discriminator marking this as an organization-wide grant

      default: organization

    - `granted_at: string`

      When this collaborator was granted access (RFC 3339 format)

      format: date-time

    - `organization_uuid: string`

      UUID of the organization granted access

    - `role: "admin" or "editor" or "owner" or "viewer"`

      Role granted on the project

      - `"admin"`

      - `"editor"`

      - `"owner"`

      - `"viewer"`

  - `OrganizationRole object`

    A project role granted to all holders of an organization-level role.

    - `type: "organization_role"`

      Discriminator marking this as a grant to all organization members holding a specific organization-level role

      default: organization_role

    - `granted_at: string`

      When this collaborator was granted access (RFC 3339 format)

      format: date-time

    - `organization_role: string`

      The organization-level role whose holders are granted access

    - `role: "admin" or "editor" or "owner" or "viewer"`

      Role granted on the project

      - `"admin"`

      - `"editor"`

      - `"owner"`

      - `"viewer"`

- `has_more: boolean`

  Whether more records exist beyond the current page

- `next_page: string or null`

  To get the next page, use the 'next_page' from the current response as the 'page' in your next request
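
Each variant names its principal in a different field, so a client branches on `type` before reading it. A minimal sketch, assuming `jq` is available; the function name `describe_collaborators` and the placeholder labels for deleted users and unrecognized types are hypothetical.

```bash
# Hypothetical helper: read a response body on stdin and print one
# tab-separated row per entry: type, principal, role, granted_at.
describe_collaborators() {
  jq -r '
    .data[]
    | (
        # user_id is null when the account has been deleted.
        if .type == "user" then (.user_id // "(deleted user)")
        elif .type == "group" then .group_id
        elif .type == "organization" then .organization_uuid
        elif .type == "organization_role" then .organization_role
        # Assumption: label unrecognized types instead of failing.
        else "(unknown type)"
        end
      ) as $principal
    | [.type, $principal, .role, .granted_at]
    | @tsv
  '
}
```

Pipe a response body into it, for example `describe_collaborators < response.json`, where `response.json` is a hypothetical saved response.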

## Example

```bash
curl "https://api.anthropic.com/v1/compliance/apps/projects/$PROJECT_ID/collaborators" \
    -H 'anthropic-version: 2026-10-21' \
    -H "Authorization: Bearer $ANTHROPIC_COMPLIANCE_API_KEY"
```

### Response (200)

```json
{
  "data": [
    {
      "granted_at": "2019-12-27T18:11:19.117Z",
      "role": "admin",
      "type": "user",
      "user_id": "user_id"
    }
  ],
  "has_more": true,
  "next_page": "next_page"
}
```
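
This response has `has_more` set to `true`, so more requests are needed to collect every collaborator. A minimal sketch of that loop, assuming `curl` and `jq` are available and `ANTHROPIC_COMPLIANCE_API_KEY` is set; the function name `list_all_collaborators` is hypothetical, and the headers match the example request above.

```bash
# Hypothetical helper: print every collaborator as one JSON object per line.
# Usage: list_all_collaborators PROJECT_ID
list_all_collaborators() {
  local project_id="$1" page="" body

  while :; do
    # Request the largest documented page size to reduce round trips.
    set -- --get --data-urlencode "limit=100"
    if [ -n "$page" ]; then
      set -- "$@" --data-urlencode "page=$page"
    fi

    # --fail makes curl exit non-zero on HTTP errors, which stops the loop.
    body=$(curl --silent --show-error --fail "$@" \
      "https://api.anthropic.com/v1/compliance/apps/projects/$project_id/collaborators" \
      -H 'anthropic-version: 2026-10-21' \
      -H "Authorization: Bearer $ANTHROPIC_COMPLIANCE_API_KEY") || return 1

    printf '%s\n' "$body" | jq -c '.data[]'

    # Continue only when has_more is true and a token was returned.
    page=$(printf '%s\n' "$body" |
      jq -r 'if .has_more then (.next_page // "") else "" end')
    [ -n "$page" ] || break
  done
}
```

For example, `list_all_collaborators "$PROJECT_ID" | jq -s 'length'` counts the role assignments across all pages.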