---
title: List projects
url: https://platform.claude.com/docs/en/api/compliance/apps/projects/list
---

# List projects

**GET** `/v1/compliance/apps/projects`

Lists project metadata, with optional filters. Results
are sorted chronologically (oldest first) by `created_at`.

## Query parameters

- `created_at: optional object`

  - `gt: optional string`

    Filter projects created after this time (RFC 3339 format). See `created_at.gte` for polling advice.

    format: date-time

  - `gte: optional string`

    Filter projects created at or after this time (RFC 3339 format). A newly created project can appear earlier in the sort order than projects already returned, so when polling, start each window well before the previous poll began and deduplicate by `id`. A project can also join the list later while carrying older timestamps; omit the time filters to list those projects too.

    format: date-time

  - `lt: optional string`

    Filter projects created before this time (RFC 3339 format).

    format: date-time

  - `lte: optional string`

    Filter projects created at or before this time (RFC 3339 format).

    format: date-time

- `limit: optional number`

  Maximum results (default: 20, max: 100)

  default: 20, minimum: 1, maximum: 100

- `"organization_ids[]": optional array of string`

  Filter by organization IDs (accepts `org_...` or organization UUID). Enumerate IDs via `GET /v1/compliance/organizations`.

- `page: optional string`

  Pagination token from a previous response's `next_page` field. Pass it to retrieve the next page of results. Treat the value as an opaque string and do not parse or interpret it, because its format may change without notice.

- `updated_at: optional object`

  - `gt: optional string`

    Filter projects updated after this time (RFC 3339 format)

    format: date-time

  - `gte: optional string`

    Filter projects updated at or after this time (RFC 3339 format)

    format: date-time

  - `lt: optional string`

    Filter projects updated before this time (RFC 3339 format)

    format: date-time

  - `lte: optional string`

    Filter projects updated at or before this time (RFC 3339 format)

    format: date-time

- `"user_ids[]": optional array of string`

  Filter by user IDs. Enumerate IDs via `GET /v1/compliance/organizations/{org_uuid}/users`.
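
The polling advice under `created_at.gte` has two parts: an overlapping window and deduplication by `id`. A minimal sketch of both, assuming GNU `date`; the helper names `window_start` and `emit_new_ids`, the one-hour default overlap, and the plain-text file of seen IDs are illustrative assumptions, not part of the API.

```bash
# Hypothetical helper: print an RFC 3339 value for created_at.gte.
# $1 = Unix time when the previous poll began.
# $2 = overlap in seconds (3600 is an assumed default; tune it to your needs).
window_start() {
  local prev_poll_start="$1" overlap="${2:-3600}"
  # "-d @SECONDS" is GNU date syntax.
  date -u -d "@$((prev_poll_start - overlap))" +%Y-%m-%dT%H:%M:%SZ
}

# Hypothetical helper: read project IDs on stdin, print only unseen ones,
# and record each new ID in the file named by $1.
emit_new_ids() {
  local seen_file="$1" id
  touch "$seen_file"
  while IFS= read -r id; do
    # -x matches the whole line and -F disables regex, so IDs compare as whole strings.
    if ! grep -qxF -- "$id" "$seen_file"; then
      printf '%s\n' "$id"
      printf '%s\n' "$id" >> "$seen_file"
    fi
  done
}
```

The overlap deliberately re-fetches some projects, and the seen-ID file filters them out. Overlap alone does not catch projects that join the list with older timestamps, so an occasional unfiltered listing passed through the same deduplication step covers that case.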

## Headers

- `"anthropic-version": string`

  The version of the Claude API to use. Send an available version on every request. A request that sends any other value, including an empty one, returns a 400 error. This endpoint treats a request that omits this header as version `2023-06-01`; some other Compliance API endpoints return a 400 error instead.

  See [API versions](https://platform.claude.com/docs/en/api/versioning?sdk=http) for the available versions.

- `"x-api-key": optional string`
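
Because this endpoint treats a missing `anthropic-version` header as `2023-06-01`, an unset shell variable can change the version silently: curl does not send a `-H "Name: "` header whose value is empty. A minimal guard, where the function name and the `ANTHROPIC_VERSION` variable are assumptions and the authentication header follows the Example section:

```bash
# Hypothetical wrapper; ANTHROPIC_VERSION is an assumed variable name.
list_projects_pinned() {
  # Fail locally rather than let curl drop the empty header.
  if [ -z "${ANTHROPIC_VERSION:-}" ]; then
    echo 'ANTHROPIC_VERSION is empty; refusing to send an unpinned request' >&2
    return 1
  fi
  curl -sS https://api.anthropic.com/v1/compliance/apps/projects \
    -H "anthropic-version: $ANTHROPIC_VERSION" \
    -H "Authorization: Bearer $ANTHROPIC_COMPLIANCE_API_KEY"
}
```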

## Returns

- `data: array of object`

  List of projects, sorted by `created_at` in ascending order. A page can hold fewer than `limit` projects, or none at all, while `has_more` is true.

  - `id: string`

    Project identifier. Opaque: more than one prefix is in use (`claude_proj_`, `chan_`), so compare identifiers as whole strings and read a project's kind from `is_coordinated`.

  - `created_at: string`

    Project creation timestamp

    format: date-time

  - `deleted_at: string or null`

    Timestamp when an end user deleted the project, or null if no end user has deleted it. Always null when `is_coordinated` is true.

    format: date-time

  - `href: string or null`

    URL to view this project in claude.ai

  - `is_coordinated: boolean`

    If true, the project's conversations are remote sessions; if false, they are chats.

  - `is_private: boolean`

    If false, the project is visible to all organization members; if true, it is accessible only to the creator and specified collaborators. Always true when `is_coordinated` is true.

  - `name: string`

    Project name

  - `organization_uuid: string`

    UUID of the organization this project belongs to

  - `updated_at: string`

    Timestamp of the project's last update. When `is_coordinated` is true, it changes only when the project's own record changes; a message in one of its sessions does not change it.

    format: date-time

  - `user: object or null`

    Project creator information. Null if the creator's account has been deleted or the creator is no longer a member of an organization that the API key can read.

    - `id: string`

      User identifier (tagged ID)

    - `email_address: string`

      User's email address

  - `organization_id: string`

    **Deprecated**

    Organization identifier (tagged ID)

- `has_more: boolean`

  Whether more records exist beyond the current result set

- `next_page: string or null`

  Token for retrieving the next page. Pass it as the `page` parameter in your next request.
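
Since a short or empty page does not mean the listing is finished, a client should stop on `has_more` rather than on the size of `data`. A minimal pagination sketch, assuming `jq` is installed; the function name is hypothetical and the headers are copied from the Example section.

```bash
# Hypothetical helper: print every project as one compact JSON line (requires jq).
list_all_projects() {
  local page='' body
  while :; do
    # -G sends the encoded fields as a query string; page is omitted on the first call.
    body=$(curl -sS --fail -G https://api.anthropic.com/v1/compliance/apps/projects \
      -H 'anthropic-version: 2026-10-21' \
      -H "Authorization: Bearer $ANTHROPIC_COMPLIANCE_API_KEY" \
      --data-urlencode 'limit=100' \
      ${page:+--data-urlencode "page=$page"}) || return 1

    # Prints nothing for an empty page, and the loop keeps going.
    printf '%s\n' "$body" | jq -c '.data[]'

    [ "$(printf '%s\n' "$body" | jq -r '.has_more')" = 'true' ] || break

    # Pass the token back unchanged; fail if it is missing to avoid looping forever.
    page=$(printf '%s\n' "$body" | jq -r '.next_page // empty')
    [ -n "$page" ] || return 1
  done
}
```

The token goes through `--data-urlencode` because an opaque value can contain characters such as `=` that need escaping in a query string.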

## Example

```bash
curl https://api.anthropic.com/v1/compliance/apps/projects \
    -H 'anthropic-version: 2026-10-21' \
    -H "Authorization: Bearer $ANTHROPIC_COMPLIANCE_API_KEY"
```
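
The same request can be narrowed with filters. This sketch assumes nested time filters are serialized in dotted form (`created_at.gte=...`), as they are written in the parameter descriptions, and that an array value is sent as `organization_ids[]=...`; the function name is hypothetical.

```bash
# Hypothetical helper. $1 = inclusive start, $2 = exclusive end (RFC 3339), $3 = organization ID.
list_projects_filtered() {
  # Assumption: dotted names for nested filters and a [] suffix for array values.
  curl -sS -G https://api.anthropic.com/v1/compliance/apps/projects \
    -H 'anthropic-version: 2026-10-21' \
    -H "Authorization: Bearer $ANTHROPIC_COMPLIANCE_API_KEY" \
    --data-urlencode "created_at.gte=$1" \
    --data-urlencode "created_at.lt=$2" \
    --data-urlencode "organization_ids[]=$3" \
    --data-urlencode 'limit=100'
}
```

For example, `list_projects_filtered 2025-06-01T00:00:00Z 2025-07-01T00:00:00Z org_abc123` requests projects created in June 2025. Encoding the values keeps a `+` in a time zone offset from being read as a space.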

### Response (200)

```json
{
  "data": [
    {
      "id": "claude_proj_abc123",
      "name": "Q4 Product Planning",
      "created_at": "2025-06-01T10:00:00Z",
      "updated_at": "2025-06-15T14:30:00Z",
      "deleted_at": null,
      "is_coordinated": false,
      "is_private": true,
      "organization_id": "org_abc123",
      "organization_uuid": "abc12345-6789-0abc-def0-123456789abc",
      "user": {
        "id": "user_xyz456",
        "email_address": "user@example.com"
      },
      "href": "https://claude.ai/project/abcdef01-2345-6789-abcd-ef0123456789"
    }
  ],
  "has_more": true,
  "next_page": "page_eyJjcmVhdGVkX2F0IjoiMjAyNS0wNi0wMVQxMDowMDowMFoiLCJ1dWlkIjoiYWJjMTIzIn0="
}
```
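
One way to consume a response like this is to read each project's kind from `is_coordinated` (never from the `id` prefix) and to allow for the nullable `user` and `deleted_at` fields. A minimal sketch, assuming `jq` is installed; the function name and the placeholder labels `unknown` and `active` are illustrative.

```bash
# Hypothetical helper: read one response body on stdin and print
# tab-separated id, kind, creator email, and deletion time (requires jq).
summarize_projects() {
  jq -r '.data[] | [
    .id,
    # Kind comes from is_coordinated, not from the id prefix.
    (if .is_coordinated then "remote sessions" else "chats" end),
    # "unknown" and "active" are assumed placeholder labels for null values.
    (.user.email_address // "unknown"),
    (.deleted_at // "active")
  ] | @tsv'
}
```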