---
title: List remote sessions
url: https://platform.claude.com/docs/en/api/compliance/apps/sessions/remote/list
---

# List remote sessions

**GET** `/v1/compliance/apps/sessions/remote`

List remote sessions (Cowork sessions that run in Anthropic-managed
cloud environments) across the organizations the key may read.

Each entry carries session metadata only; retrieve a session's
transcript from the messages endpoint.

By default the list spans every organization the key may read; pass up
to 500 `organization_ids[]` values to narrow it. Pass 1 to 10
`user_ids[]` values to scope the list to specific users. That filter
matches the session's owning user, so agent-owned sessions are excluded
whenever it is set. Bound results in time with the `created_at` range
parameters (`created_at.gte`, `created_at.gt`, `created_at.lt`,
`created_at.lte`; RFC 3339). To list sessions with transcript activity
since a given time, use `order_by=updated_at` with `updated_at.gte` or
`updated_at.gt`.
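
A minimal sketch of how these filters could be combined into a request URL. `build_list_url` is a hypothetical helper, and it assumes that array filters are sent by repeating the bracketed key once per value.

```python
from urllib.parse import urlencode

BASE_URL = "https://api.anthropic.com/v1/compliance/apps/sessions/remote"


def build_list_url(organization_ids=(), user_ids=(), created_gte=None, created_lt=None):
    """Hypothetical helper: build a list URL from a few of the filters."""
    if len(organization_ids) > 500:
        raise ValueError("at most 500 organization_ids[] values")
    if len(user_ids) > 10:
        raise ValueError("at most 10 user_ids[] values")

    # Assumption: array filters repeat the bracketed key once per value.
    params = [("organization_ids[]", org) for org in organization_ids]
    params += [("user_ids[]", user) for user in user_ids]

    # Time bounds are RFC 3339 strings, sent under dotted parameter names.
    if created_gte is not None:
        params.append(("created_at.gte", created_gte))
    if created_lt is not None:
        params.append(("created_at.lt", created_lt))

    # urlencode percent-encodes the brackets and the colons in timestamps.
    return f"{BASE_URL}?{urlencode(params)}" if params else BASE_URL
```

Pairing `created_at.gte` with `created_at.lt` gives half-open windows, so adjacent windows do not share a boundary instant.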

Results are sorted newest first by `created_at`; with
`order_by=updated_at`, they are sorted least recently active first. Each
page holds at most `limit` sessions (default 100, maximum 500).
Pagination is forward-only: pass the response's `next_page` value back
as `page` to retrieve the next page, and stop when `next_page` is null.
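
The pagination loop can be sketched as follows. `fetch_page` and `iter_sessions` are hypothetical names, the headers are copied from the curl example on this page, and resending the same filters on every page is an assumption (the reference states that requirement only for the `updated_at` bound).

```python
import json
import os
from urllib.parse import urlencode
from urllib.request import Request, urlopen

BASE_URL = "https://api.anthropic.com/v1/compliance/apps/sessions/remote"


def fetch_page(params):
    """Hypothetical helper: GET one page and return the decoded JSON body."""
    request = Request(
        f"{BASE_URL}?{urlencode(params)}",
        headers={
            "anthropic-version": "2026-10-21",
            "Authorization": f"Bearer {os.environ['ANTHROPIC_COMPLIANCE_API_KEY']}",
        },
    )
    with urlopen(request, timeout=30) as response:
        return json.load(response)


def iter_sessions(filters=(), fetch=fetch_page):
    """Hypothetical helper: yield every session, following next_page."""
    page = None
    while True:
        # Assumption: the original filters are resent with every page token.
        params = list(filters)
        if page is not None:
            params.append(("page", page))  # passed back unchanged, never parsed
        body = fetch(params)
        yield from body["data"]
        page = body["next_page"]
        if page is None:  # a null token marks the last page
            return
```

For example, `iter_sessions([("limit", 500)])` requests the largest pages allowed.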

Returns 403, with `error_code` set to `organization_compliance_restricted`
in `error.details`, when the compliance settings of an organization the
request covers, or of the key's own organization, do not allow that
organization's remote sessions to be listed through the Compliance API.
No sessions are returned, and the error does not identify the
organization.
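
Because the error does not name the organization, one possible workaround is to probe organizations one at a time. In this sketch, the function names and the `fetch` callable are hypothetical, and it assumes that `error.details` is an object with an `error_code` key.

```python
RESTRICTED = "organization_compliance_restricted"


def is_restricted(status, body):
    """Hypothetical helper: True for the compliance-restriction 403."""
    if status != 403:
        return False
    # Assumption: the body looks like {"error": {"details": {"error_code": ...}}}.
    details = (body.get("error") or {}).get("details") or {}
    return details.get("error_code") == RESTRICTED


def find_restricted(organization_ids, fetch):
    """Hypothetical helper: return the organizations whose probe is refused.

    fetch(params) is assumed to return (HTTP status, decoded JSON body).
    """
    restricted = []
    for org in organization_ids:
        # One organization and one row per probe keeps each request small.
        status, body = fetch([("organization_ids[]", org), ("limit", 1)])
        if is_restricted(status, body):
            restricted.append(org)
    return restricted
```

If every probe is refused, the cause may be the key's own organization rather than the organizations being probed.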

## Query parameters

- `created_at: optional object`

  - `gt: optional string`

    Filter remote sessions created after this time (RFC 3339 format). See `created_at.gte` for polling advice.

    format: date-time

  - `gte: optional string`

    Filter remote sessions created at or after this time (RFC 3339 format). A session can appear in the list some time after its `created_at`, behind sessions that were already returned. When polling, start each window well before the previous poll began and deduplicate by `id`. An overlap does not catch every late-arriving session; omit the time filters to list those too.

    format: date-time

  - `lt: optional string`

    Filter remote sessions created before this time (RFC 3339 format)

    format: date-time

  - `lte: optional string`

    Filter remote sessions created at or before this time (RFC 3339 format)

    format: date-time

- `limit: optional number`

  Maximum number of sessions per page (default: 100, max: 500)

  default: 100, minimum: 1, maximum: 500

- `order_by: optional "created_at" or "updated_at"`

  Sort key. `created_at` (default) lists the newest sessions first. `updated_at` lists the least recently active sessions first. Sorting by `updated_at` requires `updated_at.gte` or `updated_at.gt` on every page; on the first page, that time must fall within the last 30 days. It allows no other filter except `organization_ids[]`.

  default: created_at

  - `"created_at"`

  - `"updated_at"`

- `"organization_ids[]": optional array of string`

  Filter to specific child organization identifiers. Omit to enumerate every child organization the key may read.

  maxItems: 500

- `page: optional string`

  Opaque pagination token from a previous response's `next_page` field. Pass it to retrieve the next page of results. Do not parse or interpret its contents, as the format may change without notice.

- `"project_ids[]": optional array of string`

  Filter to the sessions of up to 10 projects. Accepts only IDs of projects whose `is_coordinated` is true; any other project ID returns a 400 error. The request also returns a 400 error when the projects hold more than 5,000 sessions in total. Requires exactly one organization and cannot be combined with `user_ids[]`.

  maxItems: 10

- `updated_at: optional object`

  - `gt: optional string`

    Filter to sessions with transcript activity after this time (RFC 3339 format). Results can also include sessions with activity shortly before it. Requires `order_by=updated_at`.

    format: date-time

  - `gte: optional string`

    Filter to sessions with transcript activity at or after this time (RFC 3339 format). Results can also include sessions with activity shortly before it. Requires `order_by=updated_at`.

    format: date-time

- `"user_ids[]": optional array of string`

  Filter to sessions owned by specific users (max 10 per request). Agent-owned sessions are excluded when this filter is set.

  maxItems: 10
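
Several of these parameters constrain one another, so a client may want to check a combination before sending it. `check_filters` is a hypothetical helper that covers only the rules visible from the request itself.

```python
from datetime import datetime, timedelta, timezone


def check_filters(params, now=None):
    """Hypothetical helper: return the combination rules that params breaks.

    params maps query keys to values; array filters map to lists.
    """
    errors = []
    since = params.get("updated_at.gte") or params.get("updated_at.gt")

    if params.get("order_by") == "updated_at":
        if since is None:
            errors.append("order_by=updated_at needs updated_at.gte or updated_at.gt")
        elif "page" not in params:  # the 30-day limit applies to the first page
            now = now or datetime.now(timezone.utc)
            start = datetime.fromisoformat(since.replace("Z", "+00:00"))
            if start < now - timedelta(days=30):
                errors.append("updated_at bound is older than 30 days")
        # organization_ids[] is the only other filter this sort allows.
        if any(
            key.startswith("created_at.") or key in ("user_ids[]", "project_ids[]")
            for key in params
        ):
            errors.append("order_by=updated_at allows only organization_ids[]")
    elif since is not None:
        errors.append("updated_at filters need order_by=updated_at")

    if "project_ids[]" in params:
        if len(params.get("organization_ids[]", [])) > 1:
            errors.append("project_ids[] needs exactly one organization")
        if "user_ids[]" in params:
            errors.append("project_ids[] cannot be combined with user_ids[]")

    return errors
```

The `is_coordinated` requirement and the 5,000-session limit depend on server-side data, so this check leaves them out.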

## Headers

- `"anthropic-version": string`

  The version of the Claude API to use. Send an available version on every request. A request that sends any other value, including an empty one, returns a 400 error. This endpoint treats a request that omits this header as version `2023-06-01`; some other Compliance API endpoints return a 400 error instead.

  See [API versions](https://platform.claude.com/docs/en/api/versioning?sdk=http) for the available versions.

- `"x-api-key": optional string`
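
A small sketch of sending an explicit version on every request. `build_headers` is a hypothetical helper; the default version and the bearer scheme are copied from the curl example on this page, and the version is assumed to be one of the available ones.

```python
def build_headers(api_key, version="2026-10-21"):
    """Hypothetical helper: headers for one Compliance API request."""
    # An empty version returns a 400 error, so fail before sending it.
    if not version:
        raise ValueError("anthropic-version must not be empty")
    return {
        # Assumption: this version is listed on the API versions page.
        "anthropic-version": version,
        "Authorization": f"Bearer {api_key}",
    }
```

Always setting the header avoids depending on the `2023-06-01` fallback, which some other Compliance API endpoints do not provide.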

## Returns

- `data: array of object`

  - `id: string`

    Remote session identifier

  - `agent_id: string or null`

    Identifier of the automated agent that owns the session. Null for user-owned sessions. At most one of `user` and `agent_id` is set.

  - `claude_project_id: string or null`

    ID of the project the session is bound to, as the projects endpoints return it. Null when the session has no project binding.

  - `created_at: string`

    When the session was created (RFC 3339, UTC)

    format: date-time

  - `organization_uuid: string`

    UUID of the organization the session belongs to

  - `product_surface: string or null`

    The Claude product the session was created from. Current values are `cowork_remote` (Cowork sessions started on claude.ai web or mobile), `claude_tag` (Claude Tag sessions started in Slack), `claude_in_slack_legacy` (sessions of the earlier Claude in Slack app), and `claude_projects` (sessions of a project whose `is_coordinated` is true). More values will appear as other surfaces launch, so treat any unrecognized value as an unclassified surface rather than an error. Null for sessions created before this field was recorded, for surfaces that do not set it, and for unrecognized tag values.

  - `scheduled_task_id: string or null`

    ID of the scheduled task whose run started the session, prefixed `trig_`. The task may no longer exist. Null when no task is recorded, even if a task started or ran in the session.

  - `scheduled_task_trigger: "api" or "github_event" or "on_demand" or "scheduled" or null`

    What triggered the scheduled task run that created the session: its schedule (`scheduled`), a GitHub event (`github_event`), a call to the task's endpoint (`api`), or a request to run it now (`on_demand`). More values may be added. Set only on sessions returned as the user's chat. Null when not known, and always null on the list endpoint.

    - `"api"`

    - `"github_event"`

    - `"on_demand"`

    - `"scheduled"`

  - `slack: object or null`

    The Slack conversation of a Claude Tag session. This is the thread, channel, or direct message that the session serves now (null while that is a thread with no first message yet); otherwise, the most recent thread it served; otherwise, the whole channel it was created for. A whole direct message is no longer named once its session stops serving it.

    Null for a session whose `product_surface` is not `claude_tag`, for every session while the list is not narrowed to the products that it serves, and when no conversation is recorded, so null does not prove that the session served no conversation. The value can change, or become null, while the session exists, and that change alone does not move `updated_at`. Always null on the messages endpoint.

    - `channel_id: string`

      Slack's identifier of the channel, e.g. `C0456EFGH`, or of the direct message, e.g. `D0789JKLM`.

    - `thread_id: string or null`

      Slack's identifier of the thread: the `ts` of its first message, e.g. `1700000000.000100`, which Slack and the Activity Feed name `thread_ts`. It is unique only within `channel_id`. Null when the conversation is a whole channel or direct message.

    - `workspace_id: string or null`

      Slack's identifier of the workspace, e.g. `T0123ABCD`, or of the Slack Enterprise Grid, e.g. `E0123ABCD`, where the conversation is recorded under the Grid and not one of its workspaces. Some older workspace identifiers also begin with `E`. Null when neither is recorded.

  - `started_by_user: object or null`

    The user who initiated an agent-owned session (for example, by mentioning Claude in Slack or via a scheduled trigger). Null for user-owned sessions, which the session's `user` started, and for agent sessions with no human initiator. If the initiator is no longer a member of an organization the key may read, the object is still populated, with `email_address` null.

    - `id: string`

      User identifier

    - `email_address: string or null`

      User's email address. Null when the user is no longer a member of an organization the key may read; `id` remains set so attribution is preserved. Always null on the messages endpoint, which does not resolve email addresses.

  - `status: string`

    Session lifecycle state. One of `active`, `paused`, `archived`, or `failed` (the lifecycle states the owning product surface exposes), or `pending`, a brief transient state that resolves before any transcript content exists. The list endpoint includes `pending` sessions; the messages endpoint returns 404 for them. Neither endpoint returns deleted sessions. Treat unrecognized values as an unknown state rather than an error.

  - `tags: map[string]`

    The tags set on the session itself, as a map from each tag key's text to its value's text. Empty when the session has no tags, while it is in a project, or when its tags aren't served. It can also be empty if the session is stored under a customer-managed key or if the organization's data is kept for a limited time, so an empty map doesn't always mean that the session has no tags.

  - `updated_at: string`

    When the session was last modified (RFC 3339, UTC)

    format: date-time

  - `user: object or null`

    The user who owns the session. Null for sessions owned by an automated agent rather than a user. At most one of `user` and `agent_id` is set. If the user is no longer a member of an organization the key may read, the object is still populated, with `email_address` null.

    - `id: string`

      User identifier

    - `email_address: string or null`

      User's email address. Null when the user is no longer a member of an organization the key may read; `id` remains set so attribution is preserved. Always null on the messages endpoint, which does not resolve email addresses.

- `next_page: string or null`

  Opaque page token; pass it as `page` to retrieve the next page. Null when this is the last page. Do not parse the token or store it long-term, as the format may change without notice.
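
The null and unknown-value rules for these fields can be sketched as one defensive reader. `summarize`, its output keys, and the `unclassified` and `unknown` labels are hypothetical choices for illustration, not part of the API.

```python
KNOWN_SURFACES = {"cowork_remote", "claude_tag", "claude_in_slack_legacy", "claude_projects"}
KNOWN_STATUSES = {"active", "paused", "archived", "failed", "pending"}


def summarize(session):
    """Hypothetical helper: reduce one data[] entry to a few safe fields."""
    user = session.get("user")
    agent_id = session.get("agent_id")

    # At most one of user and agent_id is set, so both may also be null.
    if user is not None:
        owner, initiator = ("user", user["id"]), user
    elif agent_id is not None:
        owner, initiator = ("agent", agent_id), session.get("started_by_user")
    else:
        owner, initiator = None, None

    # thread_id is unique only within channel_id, so key threads on both.
    slack = session.get("slack")
    thread = None
    if slack is not None and slack.get("thread_id") is not None:
        thread = (slack["channel_id"], slack["thread_id"])

    surface = session.get("product_surface")
    status = session["status"]
    return {
        "owner": owner,
        # Attribute by id, because email_address can be null.
        "initiator_id": initiator["id"] if initiator else None,
        # Hypothetical labels; null and unrecognized surfaces share one bucket.
        "surface": surface if surface in KNOWN_SURFACES else "unclassified",
        "status": status if status in KNOWN_STATUSES else "unknown",
        "slack_thread": thread,
        # The messages endpoint returns 404 for pending sessions.
        "fetch_transcript": status != "pending",
    }
```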

## Example

```bash
curl https://api.anthropic.com/v1/compliance/apps/sessions/remote \
    -H 'anthropic-version: 2026-10-21' \
    -H "Authorization: Bearer $ANTHROPIC_COMPLIANCE_API_KEY"
```

### Response (200)

```json
{
  "data": [
    {
      "id": "cse_01A0000000000000000000000",
      "organization_uuid": "00000000-0000-0000-0000-000000000000",
      "user": {
        "id": "user_01A0000000000000000000000",
        "email_address": "user@example.com"
      },
      "status": "active",
      "created_at": "2026-01-02T03:04:05.000000Z",
      "updated_at": "2026-01-02T03:04:05.000000Z",
      "product_surface": "cowork_remote",
      "claude_project_id": "claude_proj_01Nm7PqRsTuVwXyZaBcDeFgH",
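      "scheduled_task_id": "trig_01A0000000000000000000000",
      "scheduled_task_trigger": null,
      "agent_id": null,
      "started_by_user": null,
      "slack": null,
      "tags": {}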
    }
  ],
  "next_page": "page_AAE..."
}
```
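
The polling advice under `created_at.gte` (overlap the windows, deduplicate by `id`, and sometimes omit the time filters) can be sketched against entries shaped like this response. `SessionPoller` and its `list_sessions` callable are hypothetical, and the one-hour overlap is an assumed value, since the reference says only "well before".

```python
from datetime import datetime, timedelta, timezone

# Assumption: one hour of overlap; the reference does not give a number.
OVERLAP = timedelta(hours=1)


class SessionPoller:
    """Hypothetical poller that reports each session id once."""

    def __init__(self, list_sessions, start):
        # list_sessions(params) is assumed to yield sessions across all pages.
        self._list_sessions = list_sessions
        self._previous_start = start  # timezone-aware datetime
        self._seen = set()

    def poll(self, full=False, now=None):
        started = now or datetime.now(timezone.utc)
        params = {}
        if not full:  # a full sweep omits the time filter
            since = (self._previous_start - OVERLAP).astimezone(timezone.utc)
            params["created_at.gte"] = since.strftime("%Y-%m-%dT%H:%M:%SZ")

        # Keying by id drops repeats within this poll and across polls.
        fresh = {
            session["id"]: session
            for session in self._list_sessions(params)
            if session["id"] not in self._seen
        }

        # State changes only after a complete listing, so a failed poll can be retried.
        self._seen.update(fresh)
        self._previous_start = started
        return list(fresh.values())
```

An occasional `poll(full=True)` picks up late-arriving sessions that the overlap misses.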