---
title: Local
url: https://platform.claude.com/docs/en/api/compliance/apps/sessions/local
---

# Local

## List local sessions

**GET** `/v1/compliance/apps/sessions/local`

List local sessions across the organizations the key may read.

Results are ordered by `created_at` descending. Pagination is
forward-only via `next_page`; there is no reverse cursor.
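
A minimal sketch of a forward-only walk, assuming `curl` and `jq` are installed. The function name `list_all_local_sessions` is hypothetical, and resending `limit` with each cursor is an assumption.

```bash
# Hypothetical helper: prints every readable session as one JSON object per line.
list_all_local_sessions() {
  local page="" body
  while :; do
    # The page parameter is sent only once a cursor exists, and is passed back verbatim.
    # Assumption: limit is resent on every request.
    body=$(curl -sS --fail --get https://api.anthropic.com/v1/compliance/apps/sessions/local \
      -H 'anthropic-version: 2026-10-21' \
      -H "Authorization: Bearer $ANTHROPIC_COMPLIANCE_API_KEY" \
      --data-urlencode 'limit=500' \
      ${page:+--data-urlencode "page=$page"}) || return 1
    printf '%s\n' "$body" | jq -c '.data[]'
    # A null next_page becomes an empty string and ends the walk.
    page=$(printf '%s\n' "$body" | jq -r '.next_page // empty')
    [ -n "$page" ] || break
  done
}
```

Because there is no reverse cursor, revisiting earlier results means starting a new walk without `page`.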

### Query parameters

- `created_at: optional object`

  - `gt: optional string`

    Only return sessions whose first inference call is strictly after this time (RFC 3339; a UTC offset is required).

    format: date-time

  - `gte: optional string`

    Only return sessions whose first inference call is at or after this time (RFC 3339; a UTC offset is required).

    format: date-time

  - `lt: optional string`

    Only return sessions whose first inference call is strictly before this time (RFC 3339; a UTC offset is required).

    format: date-time

  - `lte: optional string`

    Only return sessions whose first inference call is at or before this time (RFC 3339; a UTC offset is required).

    format: date-time

- `limit: optional number`

  Maximum results (default: 100, max: 500)

  default: 100, minimum: 1, maximum: 500

- `page: optional string`

  Opaque pagination token from a previous response's `next_page` field. Pass this to retrieve the next page of results. Clients should treat this value as an opaque string and not attempt to parse or interpret its contents, as the format may change without notice.

- `updated_at: optional object`

  - `gte: optional string`

    Only return sessions whose last inference call is at or after this time (RFC 3339; a UTC offset is required). Combines with the `created_at` filters and does not change the ordering or pagination. Use it to poll for sessions that have been active since a previous pass: a session that becomes active later can only enter the result, never leave it.

    format: date-time
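
One way to poll with `updated_at.gte` is sketched here, assuming `curl` and `jq`. The function name `poll_active_local_sessions` and the state file holding the previous pass's timestamp are hypothetical, and resending the filter alongside each cursor is an assumption.

```bash
# Hypothetical helper. $1: state file containing an RFC 3339 timestamp with an offset.
# Prints the id of each session active at or after that time.
poll_active_local_sessions() {
  local state="$1" since started page="" body
  since=$(cat "$state") || return 1
  # Record the new watermark before reading so activity during the walk is seen next pass.
  started=$(date -u +%Y-%m-%dT%H:%M:%SZ)
  while :; do
    # --data-urlencode escapes a "+" in the offset. Assumption: the filter is resent per page.
    body=$(curl -sS --fail --get https://api.anthropic.com/v1/compliance/apps/sessions/local \
      -H 'anthropic-version: 2026-10-21' \
      -H "Authorization: Bearer $ANTHROPIC_COMPLIANCE_API_KEY" \
      --data-urlencode "updated_at.gte=$since" \
      ${page:+--data-urlencode "page=$page"}) || return 1
    printf '%s\n' "$body" | jq -r '.data[].id'
    page=$(printf '%s\n' "$body" | jq -r '.next_page // empty')
    [ -n "$page" ] || break
  done
  # Advance the watermark only after every page was fetched.
  printf '%s\n' "$started" > "$state"
}
```

A session that stays active appears in several passes, so deduplicate on `id`. The watermark comes from the local clock, so subtracting a small overlap may be prudent.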

### Headers

- `"anthropic-version": string`

  The version of the Claude API to use. Send an available version on every request. A request that sends any other value, including an empty one, returns a 400 error. This endpoint treats a request that omits this header as version `2023-06-01`; some other Compliance API endpoints return a 400 error instead.

  See [API versions](https://platform.claude.com/docs/en/api/versioning?sdk=http) for the available versions.

- `"x-api-key": optional string`

### Returns

- `data: array of object`

  Page of local sessions, ordered by `created_at` descending; ties are broken by a fixed server-side order. `updated_at` never participates in the ordering; the `updated_at.gte` query parameter filters on it without changing the order or the pagination cursor.

  - `type: "compliance_local_session"`

    default: compliance_local_session

  - `id: string`

    Local session identifier, prefixed `clls_`. Unique within the parent organization. Treat as an opaque string; the format may change without notice.

  - `created_at: string`

    Timestamp of the session's first retained inference call (RFC 3339, UTC). When a session's activity spans the child organization's retention boundary, calls older than the boundary are no longer reflected, so this value is the timestamp of the earliest retained call: always strictly after the boundary, never the boundary itself.

    format: date-time

  - `organization_uuid: string`

    UUID of the child organization the session belongs to

  - `product_surface: string or null`

    The product the session ran in: `cowork` (Cowork in Claude Desktop on the user's machine); `claude_code` (Claude Code); `claude_science` (Claude Science); `claude_in_chrome` (the Claude in Chrome browser extension's built-in chat); `office_agents/excel`, `office_agents/powerpoint`, `office_agents/word` or `office_agents/outlook` (Claude for Microsoft 365, by app); `office_agents/google_docs`, `office_agents/google_sheets` or `office_agents/google_slides` (the Claude add-ins for Google Docs, Google Sheets, and Google Slides, by app); or `office_agents` alone (Claude for Microsoft 365 or one of the Google add-ins, app not identified). New values appear as coverage expands; treat unrecognized values as opaque. `null` when the surface was not recorded.

  - `tags: map[string]`

    The tags sent with the session's latest retained inference call, as a map from each tag key's text to its value's text. A tag change appears after the session's next call. Empty when that call had no tags (for example, a call made in a project) or when the organization's tags aren't served.

  - `truncated: boolean`

    True when the session has more inference calls than the service can return for one session (100,000). The messages endpoint then returns only the session's earliest calls, up to that many, and ends before the session does; `updated_at` is a lower bound on the latest call and can differ between the list and retrieve endpoints. False for every session within that bound.

    default: false

  - `updated_at: string`

    Timestamp of the session's last retained inference call (RFC 3339, UTC). Always at or after `created_at`. When a session's activity spans the child organization's retention boundary, calls older than the boundary are no longer reflected — but because retention removes only the oldest calls, this value (unlike `created_at`) is unaffected until the entire session has aged out. On the list endpoint this value is a lower bound: for a session still active at a page boundary or the upper end of a `created_at` window it can momentarily lag the session's true last activity. Retrieving the session, or its messages, always reflects the exact latest retained call.

    format: date-time

  - `user: object`

    The authenticated user at the time of the session. Always set; `user.id` is always populated. `user.email_address` is null when the user's account has been deleted or the user is no longer a member of an organization the key may read.

    - `id: string`

      User identifier (tagged ID, prefixed `user_`). Always set, so attribution survives after the user's account is deleted or the user leaves the organizations the key may read.

    - `email_address: string or null`

      User's email address. Null when the user's account has been deleted or the user is no longer a member of an organization the key may read. The messages endpoint does not resolve email addresses; this field is always null there.

  - `workspace_id: string or null`

    Workspace identifier (tagged ID, prefixed `wrkspc_`). Null for sessions not attributed to a workspace.

- `next_page: string or null`

  Opaque pagination cursor (prefixed `page_`) for the next page. Null when there is no further page. Treat as an opaque string; the format may change without notice.
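
Several of these fields are nullable. The following sketch, assuming `jq`, shows one way to flatten a page into a report without losing attribution. The function name `summarize_local_sessions` and the labels `unrecorded`, `none`, and `within_limit` are hypothetical, not API values.

```bash
# Hypothetical helper: reads one list response on stdin, prints one tab-separated row per session.
# Falls back to user.id (always set) when email_address is null.
# The labels "unrecorded", "none", and "within_limit" are illustrative, not API values.
summarize_local_sessions() {
  jq -r '.data[] | [
      .id,
      (.user.email_address // .user.id),
      (.product_surface // "unrecorded"),
      (.workspace_id // "none"),
      (if .truncated then "truncated" else "within_limit" end)
    ] | @tsv'
}
```

`product_surface` is printed as received rather than matched against a fixed list, so new values pass through unchanged.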

### Example

```bash
curl https://api.anthropic.com/v1/compliance/apps/sessions/local \
    -H 'anthropic-version: 2026-10-21' \
    -H "Authorization: Bearer $ANTHROPIC_COMPLIANCE_API_KEY"
```

#### Response (200)

```json
{
  "data": [
    {
      "type": "compliance_local_session",
      "id": "clls_eyJ2IjoxLCJvIjoiOWEx…",
      "organization_uuid": "9a1e0000-0000-0000-0000-000000000000",
      "workspace_id": "wrkspc_01SvYKoWVRVHoEbwESNvzYdR",
      "user": {
        "id": "user_01GpKpLmNoPqRsTuVwXyZaBc",
        "email_address": "engineer@example.com"
      },
      "product_surface": "cowork",
      "tags": {},
      "truncated": false,
      "created_at": "2026-07-09T14:02:11Z",
      "updated_at": "2026-07-09T15:47:33Z"
    }
  ],
  "next_page": null
}
```

## Retrieve a local session

**GET** `/v1/compliance/apps/sessions/local/{local_session_id}`

Retrieve one local session.

The response is the same session object the list endpoint returns,
with `user.email_address` resolved the same way. Retention is
enforced when the response is served: a session whose every
inference call has aged out returns 404.
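
A session seen in an earlier list can age out before it is retrieved, so a client may want to treat 404 separately from other failures. This is a minimal sketch: the function name `get_local_session` and its exit codes are hypothetical, and it assumes the session ID needs no URL escaping.

```bash
# Hypothetical helper. $1: local session id (assumed safe to place in a URL path).
# Exit codes (illustrative): 0 found, 2 not available (404), 1 any other failure.
get_local_session() {
  local resp code
  # -w appends the HTTP status code as the last line of the output.
  resp=$(curl -sS -w '\n%{http_code}' \
    "https://api.anthropic.com/v1/compliance/apps/sessions/local/$1" \
    -H 'anthropic-version: 2026-10-21' \
    -H "Authorization: Bearer $ANTHROPIC_COMPLIANCE_API_KEY") || return 1
  code=$(printf '%s\n' "$resp" | tail -n 1)
  case "$code" in
    200) printf '%s\n' "$resp" | sed '$d' ;; # drop the status line, keep the body
    404) echo "session $1 is not available (404)" >&2; return 2 ;;
    *)   echo "unexpected HTTP status $code" >&2; return 1 ;;
  esac
}
```

Retention is one documented cause of a 404, so the message above does not assume it is the only one.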

### Path parameters

- `local_session_id: string`

### Headers

- `"anthropic-version": string`

  The version of the Claude API to use. Send an available version on every request. A request that sends any other value, including an empty one, returns a 400 error. This endpoint treats a request that omits this header as version `2023-06-01`; some other Compliance API endpoints return a 400 error instead.

  See [API versions](https://platform.claude.com/docs/en/api/versioning?sdk=http) for the available versions.

- `"x-api-key": optional string`

### Returns

- `type: "compliance_local_session"`

  default: compliance_local_session

- `id: string`

  Local session identifier, prefixed `clls_`. Unique within the parent organization. Treat as an opaque string; the format may change without notice.

- `created_at: string`

  Timestamp of the session's first retained inference call (RFC 3339, UTC). When a session's activity spans the child organization's retention boundary, calls older than the boundary are no longer reflected, so this value is the timestamp of the earliest retained call: always strictly after the boundary, never the boundary itself.

  format: date-time

- `organization_uuid: string`

  UUID of the child organization the session belongs to

- `product_surface: string or null`

  The product the session ran in: `cowork` (Cowork in Claude Desktop on the user's machine); `claude_code` (Claude Code); `claude_science` (Claude Science); `claude_in_chrome` (the Claude in Chrome browser extension's built-in chat); `office_agents/excel`, `office_agents/powerpoint`, `office_agents/word` or `office_agents/outlook` (Claude for Microsoft 365, by app); `office_agents/google_docs`, `office_agents/google_sheets` or `office_agents/google_slides` (the Claude add-ins for Google Docs, Google Sheets, and Google Slides, by app); or `office_agents` alone (Claude for Microsoft 365 or one of the Google add-ins, app not identified). New values appear as coverage expands; treat unrecognized values as opaque. `null` when the surface was not recorded.

- `tags: map[string]`

  The tags sent with the session's latest retained inference call, as a map from each tag key's text to its value's text. A tag change appears after the session's next call. Empty when that call had no tags (for example, a call made in a project) or when the organization's tags aren't served.

- `truncated: boolean`

  True when the session has more inference calls than the service can return for one session (100,000). The messages endpoint then returns only the session's earliest calls, up to that many, and ends before the session does; `updated_at` is a lower bound on the latest call and can differ between the list and retrieve endpoints. False for every session within that bound.

  default: false

- `updated_at: string`

  Timestamp of the session's last retained inference call (RFC 3339, UTC). Always at or after `created_at`. When a session's activity spans the child organization's retention boundary, calls older than the boundary are no longer reflected — but because retention removes only the oldest calls, this value (unlike `created_at`) is unaffected until the entire session has aged out. On the list endpoint this value is a lower bound: for a session still active at a page boundary or the upper end of a `created_at` window it can momentarily lag the session's true last activity. Retrieving the session, or its messages, always reflects the exact latest retained call.

  format: date-time

- `user: object`

  The authenticated user at the time of the session. Always set; `user.id` is always populated. `user.email_address` is null when the user's account has been deleted or the user is no longer a member of an organization the key may read.

  - `id: string`

    User identifier (tagged ID, prefixed `user_`). Always set, so attribution survives after the user's account is deleted or the user leaves the organizations the key may read.

  - `email_address: string or null`

    User's email address. Null when the user's account has been deleted or the user is no longer a member of an organization the key may read. The messages endpoint does not resolve email addresses; this field is always null there.

- `workspace_id: string or null`

  Workspace identifier (tagged ID, prefixed `wrkspc_`). Null for sessions not attributed to a workspace.
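
To confirm a session's last activity, retrieve it and read `updated_at` together with `truncated`. A minimal sketch, assuming `curl` and `jq`; the function name `latest_local_activity` and the labels `exact` and `lower_bound` are hypothetical.

```bash
# Hypothetical helper. $1: local session id.
# Prints updated_at and an illustrative label for how far it can be trusted.
latest_local_activity() {
  local body
  body=$(curl -sS --fail \
    "https://api.anthropic.com/v1/compliance/apps/sessions/local/$1" \
    -H 'anthropic-version: 2026-10-21' \
    -H "Authorization: Bearer $ANTHROPIC_COMPLIANCE_API_KEY") || return 1
  # For a truncated session, updated_at is only a lower bound on the latest call.
  printf '%s\n' "$body" |
    jq -r '[.updated_at, (if .truncated then "lower_bound" else "exact" end)] | join(" ")'
}
```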

### Example

```bash
curl "https://api.anthropic.com/v1/compliance/apps/sessions/local/$LOCAL_SESSION_ID" \
    -H 'anthropic-version: 2026-10-21' \
    -H "Authorization: Bearer $ANTHROPIC_COMPLIANCE_API_KEY"
```

#### Response (200)

```json
{
  "type": "compliance_local_session",
  "id": "clls_eyJ2IjoxLCJvIjoiOWEx…",
  "organization_uuid": "9a1e0000-0000-0000-0000-000000000000",
  "workspace_id": "wrkspc_01SvYKoWVRVHoEbwESNvzYdR",
  "user": {
    "id": "user_01GpKpLmNoPqRsTuVwXyZaBc",
    "email_address": "engineer@example.com"
  },
  "product_surface": "cowork",
  "tags": {},
  "truncated": false,
  "created_at": "2026-07-09T14:02:11Z",
  "updated_at": "2026-07-09T15:47:33Z"
}
```

## Domain types

### Local Retrieve Response

- `LocalRetrieveResponse object`

  A session that a user ran on their own computer in a Claude app while
  signed in with their organization account.

  - `type: "compliance_local_session"`

    default: compliance_local_session

  - `id: string`

    Local session identifier, prefixed `clls_`. Unique within the parent organization. Treat as an opaque string; the format may change without notice.

  - `created_at: string`

    Timestamp of the session's first retained inference call (RFC 3339, UTC). When a session's activity spans the child organization's retention boundary, calls older than the boundary are no longer reflected, so this value is the timestamp of the earliest retained call: always strictly after the boundary, never the boundary itself.

    format: date-time

  - `organization_uuid: string`

    UUID of the child organization the session belongs to

  - `product_surface: string or null`

    The product the session ran in: `cowork` (Cowork in Claude Desktop on the user's machine); `claude_code` (Claude Code); `claude_science` (Claude Science); `claude_in_chrome` (the Claude in Chrome browser extension's built-in chat); `office_agents/excel`, `office_agents/powerpoint`, `office_agents/word` or `office_agents/outlook` (Claude for Microsoft 365, by app); `office_agents/google_docs`, `office_agents/google_sheets` or `office_agents/google_slides` (the Claude add-ins for Google Docs, Google Sheets, and Google Slides, by app); or `office_agents` alone (Claude for Microsoft 365 or one of the Google add-ins, app not identified). New values appear as coverage expands; treat unrecognized values as opaque. `null` when the surface was not recorded.

  - `tags: map[string]`

    The tags sent with the session's latest retained inference call, as a map from each tag key's text to its value's text. A tag change appears after the session's next call. Empty when that call had no tags (for example, a call made in a project) or when the organization's tags aren't served.

  - `truncated: boolean`

    True when the session has more inference calls than the service can return for one session (100,000). The messages endpoint then returns only the session's earliest calls, up to that many, and ends before the session does; `updated_at` is a lower bound on the latest call and can differ between the list and retrieve endpoints. False for every session within that bound.

    default: false

  - `updated_at: string`

    Timestamp of the session's last retained inference call (RFC 3339, UTC). Always at or after `created_at`. When a session's activity spans the child organization's retention boundary, calls older than the boundary are no longer reflected — but because retention removes only the oldest calls, this value (unlike `created_at`) is unaffected until the entire session has aged out. On the list endpoint this value is a lower bound: for a session still active at a page boundary or the upper end of a `created_at` window it can momentarily lag the session's true last activity. Retrieving the session, or its messages, always reflects the exact latest retained call.

    format: date-time

  - `user: object`

    The authenticated user at the time of the session. Always set; `user.id` is always populated. `user.email_address` is null when the user's account has been deleted or the user is no longer a member of an organization the key may read.

    - `id: string`

      User identifier (tagged ID, prefixed `user_`). Always set, so attribution survives after the user's account is deleted or the user leaves the organizations the key may read.

    - `email_address: string or null`

      User's email address. Null when the user's account has been deleted or the user is no longer a member of an organization the key may read. The messages endpoint does not resolve email addresses; this field is always null there.

  - `workspace_id: string or null`

    Workspace identifier (tagged ID, prefixed `wrkspc_`). Null for sessions not attributed to a workspace.

### Local List Response

- `LocalListResponse object`

  A session that a user ran on their own computer in a Claude app while
  signed in with their organization account.

  - `type: "compliance_local_session"`

    default: compliance_local_session

  - `id: string`

    Local session identifier, prefixed `clls_`. Unique within the parent organization. Treat as an opaque string; the format may change without notice.

  - `created_at: string`

    Timestamp of the session's first retained inference call (RFC 3339, UTC). When a session's activity spans the child organization's retention boundary, calls older than the boundary are no longer reflected, so this value is the timestamp of the earliest retained call: always strictly after the boundary, never the boundary itself.

    format: date-time

  - `organization_uuid: string`

    UUID of the child organization the session belongs to

  - `product_surface: string or null`

    The product the session ran in: `cowork` (Cowork in Claude Desktop on the user's machine); `claude_code` (Claude Code); `claude_science` (Claude Science); `claude_in_chrome` (the Claude in Chrome browser extension's built-in chat); `office_agents/excel`, `office_agents/powerpoint`, `office_agents/word` or `office_agents/outlook` (Claude for Microsoft 365, by app); `office_agents/google_docs`, `office_agents/google_sheets` or `office_agents/google_slides` (the Claude add-ins for Google Docs, Google Sheets, and Google Slides, by app); or `office_agents` alone (Claude for Microsoft 365 or one of the Google add-ins, app not identified). New values appear as coverage expands; treat unrecognized values as opaque. `null` when the surface was not recorded.

  - `tags: map[string]`

    The tags sent with the session's latest retained inference call, as a map from each tag key's text to its value's text. A tag change appears after the session's next call. Empty when that call had no tags (for example, a call made in a project) or when the organization's tags aren't served.

  - `truncated: boolean`

    True when the session has more inference calls than the service can return for one session (100,000). The messages endpoint then returns only the session's earliest calls, up to that many, and ends before the session does; `updated_at` is a lower bound on the latest call and can differ between the list and retrieve endpoints. False for every session within that bound.

    default: false

  - `updated_at: string`

    Timestamp of the session's last retained inference call (RFC 3339, UTC). Always at or after `created_at`. When a session's activity spans the child organization's retention boundary, calls older than the boundary are no longer reflected — but because retention removes only the oldest calls, this value (unlike `created_at`) is unaffected until the entire session has aged out. On the list endpoint this value is a lower bound: for a session still active at a page boundary or the upper end of a `created_at` window it can momentarily lag the session's true last activity. Retrieving the session, or its messages, always reflects the exact latest retained call.

    format: date-time

  - `user: object`

    The authenticated user at the time of the session. Always set; `user.id` is always populated. `user.email_address` is null when the user's account has been deleted or the user is no longer a member of an organization the key may read.

    - `id: string`

      User identifier (tagged ID, prefixed `user_`). Always set, so attribution survives after the user's account is deleted or the user leaves the organizations the key may read.

    - `email_address: string or null`

      User's email address. Null when the user's account has been deleted or the user is no longer a member of an organization the key may read. The messages endpoint does not resolve email addresses; this field is always null there.

  - `workspace_id: string or null`

    Workspace identifier (tagged ID, prefixed `wrkspc_`). Null for sessions not attributed to a workspace.

## Local › Messages

### Retrieve local session messages

**GET** `/v1/compliance/apps/sessions/local/{local_session_id}/messages`

Read one local session's transcript, oldest-first by default.
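
One possible way to render a page of this transcript as plain text, assuming `jq`. The function name `render_transcript_page`, the output layout, and the label `verified` (standing in for a null `provenance`) are hypothetical.

```bash
# Hypothetical helper: reads one messages response on stdin.
# Prints "role (provenance): content" for each content block.
# "verified" is an illustrative label for a null provenance, not an API value.
render_transcript_page() {
  jq -r '.data[]
    | (.provenance.type // "verified") as $p
    | .role as $r
    | if (.content | length) == 0 then
        "\($r) (\($p)): [no content]"
      else
        .content[] | "\($r) (\($p)): " + (
          if .type == "text" then .text
          elif .type == "tool_use" then "[tool_use \(.name)] \(.input)"
          elif .type == "tool_result" then
            "[tool_result \(.name)] " + ([.content[].text] | join("\n"))
          else "[\(.type)]" end)
      end'
}
```

Printing the provenance next to the role keeps client-asserted history and synthetic markers from being read as verified content.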

Retention is enforced at read time: turns at or before the child
organization's retention boundary are never returned. A session
that straddles the boundary carries one leading
`content_unavailable` placeholder (`reason: "retention_elapsed"`)
in place of those turns. The boundary is pinned on the walk's first
page and honored for 24 hours. A cursor older than that is rejected
with an explicit 400; restart the walk to read under the current
boundary.
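
To see which gaps a saved transcript has, one could tally its `content_unavailable` messages by `reason`. A minimal sketch, assuming `jq` and saved response pages on standard input; the function name `unavailable_turns_by_reason` is hypothetical.

```bash
# Hypothetical helper: reads one or more messages responses on stdin.
# Prints "reason count" for each reason seen, sorted by reason.
# Reasons are not matched against a fixed list, so unrecognized values are counted too.
unavailable_turns_by_reason() {
  jq -rs '[.[].data[]
      | select(.provenance.type == "content_unavailable")
      | .provenance.reason]
    | group_by(.)
    | .[]
    | "\(.[0]) \(length)"'
}
```

The count for `retention_elapsed` is a count of placeholders, not of withheld turns, since one placeholder stands in for every pre-boundary turn.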

On a very large session, some pages are too large to read and return a
400; retrying does not help. If the request used `order=desc`, read the
session oldest first from its first page instead (omit `order` and
`page`, then follow `next_page`). Rarely, an oldest-first page returns
this 400 too; contact Anthropic support and quote the `request-id`
response header.
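
The fallback from `order=desc` to an oldest-first walk can be sketched as follows, assuming `curl` and `jq`. The function names and exit code 4 are hypothetical, and treating every 400 as a reason to restart is a simplifying assumption.

```bash
# Hypothetical helper. $1: session id, $2: order ("" omits the parameter), $3: output file.
# Returns 4 (illustrative) on a 400 response.
walk_transcript() {
  local page="" resp code body
  : > "$3" # discard any partial output from an earlier walk
  while :; do
    resp=$(curl -sS --get -w '\n%{http_code}' \
      "https://api.anthropic.com/v1/compliance/apps/sessions/local/$1/messages" \
      -H 'anthropic-version: 2026-10-21' \
      -H "Authorization: Bearer $ANTHROPIC_COMPLIANCE_API_KEY" \
      ${2:+--data-urlencode "order=$2"} \
      ${page:+--data-urlencode "page=$page"}) || return 1
    code=$(printf '%s\n' "$resp" | tail -n 1)
    case "$code" in
      200) ;;
      400) return 4 ;;
      *)   return 1 ;;
    esac
    body=$(printf '%s\n' "$resp" | sed '$d')
    printf '%s\n' "$body" | jq -c '.data[]' >> "$3"
    page=$(printf '%s\n' "$body" | jq -r '.next_page // empty')
    [ -n "$page" ] || return 0
  done
}

# Hypothetical helper. $1: session id, $2: output file.
read_transcript_newest_first() {
  local rc=0
  walk_transcript "$1" desc "$2" || rc=$?
  [ "$rc" -eq 4 ] || return "$rc"
  # Assumption: any 400 warrants one restart, oldest first, with no order and no page.
  echo "400 with order=desc; restarting oldest first" >&2
  walk_transcript "$1" "" "$2"
}
```

After a fallback the file holds messages oldest first. If the second walk also returns 400, rerunning the failing request with curl's `-D` option saves the response headers, including `request-id`.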

#### Path parameters

- `local_session_id: string`

#### Query parameters

- `limit: optional number`

  Maximum results (default: 100, max: 1000)

  default: 100, minimum: 1, maximum: 1000

- `order: optional "asc" or "desc"`

  Sort direction. `asc` (oldest-first, default) or `desc`. On very large sessions some pages are too large to read and return a 400, far more often with `desc`; read those sessions with `asc`, starting again from the first page.

  default: asc

  - `"asc"`

  - `"desc"`

- `page: optional string`

  Opaque pagination token from a previous response's `next_page` field. Pass this to retrieve the next page of results. Clients should treat this value as an opaque string and not attempt to parse or interpret its contents, as the format may change without notice.

- `tool_result_max_bytes: optional number`

  Truncate each text item inside a tool result to at most this many bytes (cut on a code-point boundary). Pass `-1` to request the server maximum (approximately 1 MiB); larger values are clamped to it. `0` is not a valid value.

  default: 10000, minimum: -1, maximum: 2147483647

- `tool_use_input_max_bytes: optional number`

  Truncate each tool-use input to at most this many bytes (cut on a code-point boundary so the result is valid UTF-8). Pass `-1` to request the server maximum (approximately 1 MiB); larger values are clamped to it. `0` is not a valid value.

  default: 10000, minimum: -1, maximum: 2147483647
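
Even at the server maximum a tool-use input can be cut mid-document, so it is safer to check `truncated` before parsing. A minimal sketch for the first page only, assuming `curl` and `jq`; the function name `first_page_tool_inputs` is hypothetical.

```bash
# Hypothetical helper. $1: local session id. Reads only the first page.
first_page_tool_inputs() {
  local body
  # -1 requests the server maximum (approximately 1 MiB) per tool-use input.
  body=$(curl -sS --fail --get \
    "https://api.anthropic.com/v1/compliance/apps/sessions/local/$1/messages" \
    -H 'anthropic-version: 2026-10-21' \
    -H "Authorization: Bearer $ANTHROPIC_COMPLIANCE_API_KEY" \
    --data-urlencode 'tool_use_input_max_bytes=-1') || return 1
  # Parse complete inputs as JSON; keep truncated ones as raw strings.
  printf '%s\n' "$body" | jq -c '.data[].content[]
    | select(.type == "tool_use")
    | {name, truncated, input: (if .truncated then .input else (.input | fromjson) end)}'
}
```

`tool_result_max_bytes=-1` requests the same maximum for the text items of tool results.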

#### Headers

- `"anthropic-version": string`

  The version of the Claude API to use. Send an available version on every request. A request that sends any other value, including an empty one, returns a 400 error. This endpoint treats a request that omits this header as version `2023-06-01`; some other Compliance API endpoints return a 400 error instead.

  See [API versions](https://platform.claude.com/docs/en/api/versioning?sdk=http) for the available versions.

- `"x-api-key": optional string`

#### Returns

- `data: array of object`

  Transcript turns for this page, in call order: oldest call first by default, newest call first with `order=desc`. The messages of one call carry the call's timestamp and follow each other in transcript order; a page boundary can fall between them.

  - `type: "compliance_local_session_message"`

    default: compliance_local_session_message

  - `id: string`

    Message identifier, prefixed `clsm_`. Stable for as long as the message's turn is retained: identifiers of retained turns do not change as older turns age out of the organization's retention period. The `retention_elapsed` placeholder's identifier is distinct from every retained turn's and changes only when further turns age out.

  - `content: array of Text or ToolUse or ToolResult`

    Content blocks within the message, discriminated on `type` (`text` / `tool_use` / `tool_result`: the same discriminator values as the claude.ai chat-messages endpoint; the tool variants omit `integration_name` and `mcp_server_url`, and `text` carries `truncated`).

    Extended-thinking content is never included. The request's `system` field is never included; a presence-only marker message is emitted when it was set. The request's `tools[]` definitions are never included as transcript messages.

    Project-level instructions (such as CLAUDE.md files) appear in the message stream as a user-role context block and are included. Empty when `provenance.type` is `content_unavailable`.

    - `Text object`

      Text content block.

      - `type: "text"`

        default: text

      - `text: string`

        Text content from the user or the assistant

      - `truncated: boolean`

        True in any of these cases: `text` was shortened by the server's fixed per-string bound (approximately 1 MiB); ancillary content the block carried (such as citations) was omitted; this block stands in for a non-text block whose content is not shown; or this block is an explanatory marker the server inserted (its text is enclosed in square brackets, e.g. a marker prefacing client-asserted history). No request parameter raises the per-string bound.

        default: false

    - `ToolUse object`

      Tool invocation requested by the assistant.

      - `type: "tool_use"`

        default: tool_use

      - `id: string or null`

        Tool-use ID, e.g. `toolu_01AbC...`

      - `input: string`

        Arguments passed to the tool, as a JSON-encoded string. May be shortened (see the `truncated` field); a truncated value is cut mid-document and is not valid JSON.

      - `name: string`

        Name of the tool invoked

      - `truncated: boolean`

        True when `input` was shortened. Pass `tool_use_input_max_bytes=-1` to request the server maximum.

        default: false

    - `ToolResult object`

      Result returned by a tool invocation.

      - `type: "tool_result"`

        default: tool_result

      - `content: array of object`

        Text content returned by the tool. Non-text items are omitted; the omission is signaled by `truncated` and an in-band item-count marker.

        - `type: "text"`

          default: text

        - `text: string`

          Text returned by the tool

      - `is_error: boolean`

        True when the tool reported an error

      - `name: string`

        Name of the tool that produced this result

      - `tool_use_id: string or null`

        ID of the `tool_use` block this result responds to

      - `truncated: boolean`

        True when one or more text items in `content` were shortened or non-text items were omitted. Pass `tool_result_max_bytes=-1` to request the server maximum.

        default: false

  - `created_at: string`

    When the message was recorded (RFC 3339, UTC)

    format: date-time

  - `model: string or null`

    The model that served this assistant turn, as reported in the `model` field of the underlying Messages API response. Null on user messages and on any assistant message whose `provenance` is set: client-asserted history and synthetic markers were not produced by a model during this session, and for unavailable content the serving model is not known.

  - `provenance: ContentUnavailable or ClientAsserted or SyntheticMarker or null`

    Where this turn's content came from, discriminated on `type`. Null (the common case) means verified content: on an assistant message, content Claude produced during this session; on a user message, content the client sent in a user turn, not necessarily written by a person.

    `content_unavailable`: the turn's content cannot be returned and `content` is empty; `reason` says why.

    `client_asserted`: assistant content the client supplied as conversation history; `content` shows what the model received but its authorship is not verified; never on user-role messages.

    `synthetic_marker`: a transcript marker the endpoint generated rather than content either party sent during the session.

    Both `client_asserted` and `synthetic_marker` can result from normal request or client processing, not only client modification. Callers should tolerate unrecognized `type` values.

    - `ContentUnavailable object`

      The turn's content cannot be returned; `content` is empty.

      - `type: "content_unavailable"`

        default: content_unavailable

      - `reason: string`

        Why this turn's content cannot be returned. Callers should tolerate unrecognized values. Example values:

        - `not_captured`: the content was not captured for compliance retrieval.

        - `client_aborted`: the client closed the connection or canceled the request before the response completed, so the response was not captured for this turn. Any partial output already streamed to the client is not included. Assistant-role turns only.

        - `cmek_key_revoked`: the content is encrypted under the organization's customer-managed key and that key is unavailable.

        - `retention_elapsed`: the content lies past the organization's retention boundary. Set on the placeholder standing in for every pre-boundary turn.

        - `oversize`: the message exceeds the server's per-message size bound even after per-block truncation.

        - `not_yet_available`: the turn was recorded less than about four hours ago and storage did not return its content, for example because it has not arrived yet.

        The content of a `not_yet_available` turn is not guaranteed to arrive: a later read may return its content or a different reason, and a turn still missing after about four hours reads `not_captured`. To check again, reread the session from its first page; a page cursor you already hold may not return this turn again. When the content arrives, its messages can have different `id`s from this placeholder.

        `not_captured` is not proof that no record was stored: content that the storage layer's access policies withhold also reads `not_captured`, or `not_yet_available` while the turn is recent.

    - `ClientAsserted object`

      Assistant content the client supplied as conversation history, not
      content Claude produced during this session. `content` shows
      what the model received but its authorship is not verified; this can
      result from normal request or client processing, not only client
      modification. Never on user-role messages.

      - `type: "client_asserted"`

        default: client_asserted

    - `SyntheticMarker object`

      A transcript marker generated by the endpoint rather than sent by
      either party during the session. A marker message indicates one of
      three things: the prompt history diverged from what was captured; the
      request's `system` field was present but is not shown; or earlier
      turns that a request re-sent as history were withheld because they
      cannot be dated against the child organization's data-retention
      period. The last case applies only to organizations with a finite
      retention period and does not affect the request's new user input
      after its last assistant turn. The marker's text names the cause.
      Markers that report a mismatch with captured history can result from
      normal request or client processing, not only client modification.

      - `type: "synthetic_marker"`

        default: synthetic_marker

  - `role: "assistant" or "user"`

    Message role (`user` or `assistant`)

    - `"assistant"`

    - `"user"`

- `next_page: string or null`

  Opaque pagination cursor (prefixed `page_`) for the next page. Null when there is no further page. Treat as an opaque string; the format may change without notice.

- `session: object`

  The local session the messages belong to. `user.email_address` is always null on this endpoint; the messages endpoint does not resolve email addresses.

  - `type: "compliance_local_session"`

    default: compliance_local_session

  - `id: string`

    Local session identifier, prefixed `clls_`. Unique within the parent organization. Treat as an opaque string; the format may change without notice.

  - `created_at: string`

    Timestamp of the session's first retained inference call (RFC 3339, UTC). When a session's activity spans the child organization's retention boundary, calls older than the boundary are no longer reflected, so this value is the timestamp of the earliest retained call: always strictly after the boundary, never the boundary itself.

    format: date-time

  - `organization_uuid: string`

    UUID of the child organization the session belongs to.

  - `product_surface: string or null`

    The product the session ran in:

    - `cowork`: Cowork in Claude Desktop on the user's machine.
    - `claude_code`: Claude Code.
    - `claude_science`: Claude Science.
    - `claude_in_chrome`: the Claude in Chrome browser extension's built-in chat.
    - `office_agents/excel`, `office_agents/powerpoint`, `office_agents/word`, or `office_agents/outlook`: Claude for Microsoft 365, by app.
    - `office_agents/google_docs`, `office_agents/google_sheets`, or `office_agents/google_slides`: the Claude add-ins for Google Docs, Google Sheets, and Google Slides, by app.
    - `office_agents` alone: Claude for Microsoft 365 or one of the Google add-ins, app not identified.

    New values appear as coverage expands; treat unrecognized values as opaque. `null` when the surface was not recorded.

  - `tags: map[string]`

    The tags sent with the session's latest retained inference call, as a map from each tag key's text to its value's text. A tag change appears after the session's next call. Empty when that call had no tags (such as a call made in a project) or when the organization's tags aren't served.

  - `truncated: boolean`

    True when the session has more inference calls than the service can return for one session (100,000). In that case the messages endpoint returns only the session's earliest calls, up to that limit, and ends before the session does; `updated_at` is then a lower bound on the latest call and can differ between the list and retrieve endpoints. False for every session within the limit.

    default: false

  - `updated_at: string`

    Timestamp of the session's last retained inference call (RFC 3339, UTC). Always at or after `created_at`. When a session's activity spans the child organization's retention boundary, calls older than the boundary are no longer reflected; because retention removes only the oldest calls, this value (unlike `created_at`) is unaffected until the entire session has aged out. On the list endpoint this value is a lower bound: for a session still active at a page boundary or at the upper end of a `created_at` window, it can momentarily lag the session's true last activity. Retrieving the session or its messages reflects the exact latest retained call, unless `truncated` is true, in which case the value is a lower bound.

    format: date-time

  - `user: object`

    The authenticated user at the time of the session. Always set; `user.id` is always populated. `user.email_address` is null when the user's account has been deleted or the user is no longer a member of an organization the key may read.

    - `id: string`

      User identifier (tagged ID, prefixed `user_`). Always set, so attribution survives after the user's account is deleted or the user leaves the organizations the key may read.

    - `email_address: string or null`

      User's email address. Null when the user's account has been deleted or the user is no longer a member of an organization the key may read. The messages endpoint does not resolve email addresses; this field is always null there.

  - `workspace_id: string or null`

    Workspace identifier (tagged ID, prefixed `wrkspc_`). Null for sessions not attributed to a workspace.
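
Both the unavailable-content reason and `product_surface` are open-ended value sets, so client code needs a fallback branch. The following is a minimal sketch of one way to handle them. The function names and the output labels (`recheck`, `record`, `microsoft_365`, and so on) are hypothetical; only the input values come from this reference.

```bash
# Hypothetical helper: suggest a follow-up for an unavailable-content reason.
next_step_for_reason() {
  case "$1" in
    # Content may still arrive: re-read the session from its first page later.
    not_yet_available)
      echo "recheck" ;;
    # Other documented reasons: store the reason with the placeholder.
    not_captured | client_aborted | cmek_key_revoked | retention_elapsed | oversize)
      echo "record" ;;
    # Tolerate values added later instead of failing.
    *)
      echo "record-unrecognized" ;;
  esac
}

# Hypothetical helper: group product_surface values into illustrative families.
surface_family() {
  case "$1" in
    cowork | claude_code | claude_science | claude_in_chrome)
      printf '%s\n' "$1" ;;
    office_agents/excel | office_agents/powerpoint | office_agents/word | office_agents/outlook)
      echo "microsoft_365" ;;
    office_agents/google_docs | office_agents/google_sheets | office_agents/google_slides)
      echo "google_add_in" ;;
    # Could be either suite; the app was not identified.
    office_agents)
      echo "office_unidentified" ;;
    # Assumption: a JSON null reaches this function as "null" or an empty string.
    null | "")
      echo "not_recorded" ;;
    # Keep unrecognized values verbatim and treat them as opaque.
    *)
      printf 'opaque:%s\n' "$1" ;;
  esac
}
```

The sketch matches exact values rather than an `office_agents/*` prefix, so a new app added later falls through to the opaque branch instead of being assigned to the wrong suite.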

#### Example

```bash
curl "https://api.anthropic.com/v1/compliance/apps/sessions/local/$LOCAL_SESSION_ID/messages" \
    -H 'anthropic-version: 2026-10-21' \
    -H "Authorization: Bearer $ANTHROPIC_COMPLIANCE_API_KEY"
```
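
The request above returns a single page. A minimal sketch for reading a whole session follows `next_page` until it is null. It assumes `jq` is installed and that this endpoint accepts the cursor in a `page` query parameter, as the list endpoint does; the function name is hypothetical.

```bash
# Hypothetical helper: print every message in a session, one JSON object per line.
# Assumptions: jq is installed, and the cursor is passed as the "page" parameter.
fetch_all_messages() {
  local url="https://api.anthropic.com/v1/compliance/apps/sessions/local/$1/messages"
  local page=""
  local body
  while :; do
    # Send the cursor only when one is set, URL-encoded and otherwise untouched.
    body=$(curl --silent --show-error --fail --get "$url" \
      ${page:+--data-urlencode "page=$page"} \
      -H 'anthropic-version: 2026-10-21' \
      -H "Authorization: Bearer $ANTHROPIC_COMPLIANCE_API_KEY") || return 1

    printf '%s' "$body" | jq -c '.data[]' || return 1

    # A null next_page becomes an empty string, which ends the loop.
    page=$(printf '%s' "$body" | jq -r '.next_page // empty') || return 1
    [ -n "$page" ] || break
  done
}
```

For example, `fetch_all_messages "$LOCAL_SESSION_ID" > messages.jsonl` writes the messages to a file. Each call starts without a cursor, which matches the guidance to re-read from the first page when checking `not_yet_available` turns.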

##### Response (200)

```json
{
  "data": [
    {
      "id": "clsm_eyJ2IjoxLCJsIjoi…",
      "content": [
        {
          "text": "text",
          "truncated": true,
          "type": "text"
        }
      ],
      "created_at": "2025-03-12T18:22:41.123456Z",
      "model": "claude-opus-5",
      "provenance": null,
      "role": "assistant",
      "type": "compliance_local_session_message"
    }
  ],
  "next_page": "page_eyJ2IjoxLCJmIjoibSIs…",
  "session": {
    "id": "clls_eyJ2IjoxLCJvIjoiOWEx…",
    "created_at": "2025-03-12T18:22:41.123456Z",
    "organization_uuid": "a1b2c3d4-e5f6-4789-a012-3456789abcde",
    "product_surface": "cowork",
    "tags": {
      "foo": "string"
    },
    "truncated": true,
    "type": "compliance_local_session",
    "updated_at": "2025-03-12T18:22:41.123456Z",
    "user": {
      "id": "user_01WxYzAbCdEfGhJkMnPqRsTu",
      "email_address": "jane.doe@example.com"
    },
    "workspace_id": "wrkspc_01SvYKoWVRVHoEbwESNvzYdR"
  }
}
```
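
A page can be incomplete in ways the HTTP status does not show: the session may be truncated, or some turns may still be pending. This minimal sketch summarizes one response page and flags both cases. It assumes `jq` is installed and that the unavailable-content reason is exposed as `provenance.reason`; the function name and the output wording are hypothetical.

```bash
# Hypothetical helper: read one response page on stdin and print a summary.
# Assumptions: jq is installed, and the reason field is provenance.reason.
summarize_page() {
  jq -r '
    # Warn when only the earliest calls of the session are returned.
    (if .session.truncated then "session truncated: earliest calls only" else empty end),

    # One tab-separated row per message: id, role, provenance type.
    (.data[] | [.id, .role, (.provenance.type // "none")] | @tsv),

    # Count placeholders whose content may still arrive; print only if nonzero.
    ([.data[] | select(.provenance.reason == "not_yet_available")]
      | length
      | select(. > 0)
      | "pending messages: \(.)")
  '
}
```

For example, run `summarize_page < page.json` on a saved response. Because the arriving messages can have different `id`s from their placeholder, comparing the pending count across reads is likely more reliable than looking up a placeholder by `id`.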