---
title: Members
url: https://platform.claude.com/docs/en/api/compliance/groups/members
---

# Members

## List Compliance Group Members

**GET** `/v1/compliance/groups/{group_id}/members`

Returns a paginated list of the members of the group identified by `group_id`.

### Path parameters

- `group_id: string`

  The group ID (tagged ID, e.g., `rbac_group_abc123`)

### Query parameters

- `limit: optional number`

  Maximum results (default: 500, max: 1000)

  default: 500, minimum: 1, maximum: 1000

- `page: optional string`

  Opaque pagination token from a previous response's `next_page` field. Pass it to retrieve the next page of results. Clients should not parse or interpret the token's contents, because its format may change without notice.
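
The following is a minimal sketch of one way to send both query parameters, assuming Bash and `curl`. The helper name `fetch_members_page` is hypothetical, and the base URL, version, and `Authorization` header are copied from the example request on this page.

```bash
# Hypothetical helper: fetch a single page of group members.
# Usage: fetch_members_page GROUP_ID [LIMIT] [PAGE_TOKEN]
# Assumes ANTHROPIC_COMPLIANCE_API_KEY is set in the environment.
fetch_members_page() {
  local group_id="$1" limit="${2:-500}" page="${3:-}"

  # Reject values outside the documented 1-1000 range before sending anything.
  if ! [[ "$limit" =~ ^[1-9][0-9]{0,3}$ ]] || (( limit > 1000 )); then
    echo "limit must be an integer from 1 to 1000" >&2
    return 2
  fi

  local -a args=(--data-urlencode "limit=$limit")
  # Omit `page` for the first page; otherwise forward the token unparsed.
  if [[ -n "$page" ]]; then
    args+=(--data-urlencode "page=$page")
  fi

  # --get moves the URL-encoded pairs into the query string of a GET request.
  curl --silent --show-error --fail --get "${args[@]}" \
    -H 'anthropic-version: 2026-10-21' \
    -H "Authorization: Bearer $ANTHROPIC_COMPLIANCE_API_KEY" \
    "https://api.anthropic.com/v1/compliance/groups/$group_id/members"
}
```

For example, `fetch_members_page "$GROUP_ID" 100` requests the first page with up to 100 members. URL-encoding the token matters because it can contain reserved characters, such as the trailing `=` in the sample response.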

### Headers

- `"anthropic-version": string`

  The version of the Claude API to use. Send an available version on every request. A request that sends any other value, including an empty one, returns a 400 error. This endpoint treats a request that omits this header as version `2023-06-01`; some other Compliance API endpoints return a 400 error instead.

  See [API versions](https://platform.claude.com/docs/en/api/versioning?sdk=http) for the available versions.

- `"x-api-key": optional string`
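
To check whether a version string is accepted before relying on it, you can send a small request and inspect the status code. This is a minimal sketch, assuming Bash and `curl`; the helper name `check_members_version` and its messages are hypothetical, and the base URL and `Authorization` header come from the example request on this page.

```bash
# Hypothetical helper: report whether the endpoint accepts a version string.
# Usage: check_members_version GROUP_ID VERSION
# Assumes ANTHROPIC_COMPLIANCE_API_KEY is set in the environment.
check_members_version() {
  local group_id="$1" version="${2:-}" status

  # Refuse an empty version locally instead of sending an ambiguous request.
  if [[ -z "$version" ]]; then
    echo "version must not be empty" >&2
    return 2
  fi

  # Discard the body and capture only the HTTP status code.
  status=$(curl --silent --show-error --output /dev/null --write-out '%{http_code}' \
    --get --data-urlencode 'limit=1' \
    -H "anthropic-version: $version" \
    -H "Authorization: Bearer $ANTHROPIC_COMPLIANCE_API_KEY" \
    "https://api.anthropic.com/v1/compliance/groups/$group_id/members") || return 1

  case "$status" in
    200) echo "accepted" ;;
    # Assumption: a 400 can have other causes, so the message stays tentative.
    400) echo "rejected (400): the version may be unavailable"; return 1 ;;
    *)   echo "unexpected status: $status"; return 1 ;;
  esac
}
```

The local check matters because `curl` skips a `-H` header that has nothing after the colon. An empty variable would therefore omit the header, and this endpoint would fall back to `2023-06-01` rather than return an error.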

### Returns

- `data: array of object`

  List of group members

  - `created_at: string or null`

    Membership creation timestamp (RFC 3339)

    format: date-time

  - `email: string`

    Member email address

  - `updated_at: string or null`

    Membership last-updated timestamp (RFC 3339)

    format: date-time

  - `user_id: string`

    Member user identifier (tagged ID)

- `has_more: boolean`

  Whether more records exist beyond the current result set

- `next_page: string or null`

  Token for retrieving the next page. Pass it as the `page` query parameter in your next request.
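
Together, `has_more` and `next_page` let a client walk through every member of a group. The loop below is a minimal sketch, assuming Bash, `curl`, and `jq`; the helper name `list_all_members` is hypothetical, the request headers come from the example request on this page, and retries are left out.

```bash
# Hypothetical helper: print every member of a group, one JSON object per line.
# Usage: list_all_members GROUP_ID
# Assumes jq is installed and ANTHROPIC_COMPLIANCE_API_KEY is set.
list_all_members() {
  local group_id="$1" page="" body
  local -a args

  while true; do
    # Request the largest documented page size to reduce round trips.
    args=(--data-urlencode "limit=1000")
    if [[ -n "$page" ]]; then
      args+=(--data-urlencode "page=$page")
    fi

    body=$(curl --silent --show-error --fail --get "${args[@]}" \
      -H 'anthropic-version: 2026-10-21' \
      -H "Authorization: Bearer $ANTHROPIC_COMPLIANCE_API_KEY" \
      "https://api.anthropic.com/v1/compliance/groups/$group_id/members") || return 1

    # Emit this page's members as compact JSON lines.
    jq -c '.data[]' <<<"$body" || return 1

    # Stop once the response reports no further records.
    [[ "$(jq -r '.has_more' <<<"$body")" == "true" ]] || break

    # A null token becomes an empty string.
    page=$(jq -r '.next_page // empty' <<<"$body")
    if [[ -z "$page" ]]; then
      # Assumption: treat a missing token as an error rather than refetching page one.
      echo "has_more is true but next_page is missing" >&2
      return 1
    fi
  done
}
```

For example, `list_all_members "$GROUP_ID" | jq -r '.email'` prints one email address per line. Writing each page as it arrives keeps only one page in memory at a time.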

### Example

```bash
curl "https://api.anthropic.com/v1/compliance/groups/$GROUP_ID/members" \
    -H 'anthropic-version: 2026-10-21' \
    -H "Authorization: Bearer $ANTHROPIC_COMPLIANCE_API_KEY"
```

#### Response (200)

```json
{
  "data": [
    {
      "created_at": "2025-03-12T18:22:41.123456Z",
      "email": "jane.doe@example.com",
      "updated_at": "2025-03-14T09:05:17.456789Z",
      "user_id": "user_01WxYzAbCdEfGhJkMnPqRsTu"
    }
  ],
  "has_more": true,
  "next_page": "cGFnZV90b2tlbl9leGFtcGxlXzE3MzQ1Njc4OTA="
}
```

## Domain types

### Member List Response

- `MemberListResponse object`

  A group member, as returned in compliance responses.

  - `created_at: string or null`

    Membership creation timestamp (RFC 3339)

    format: date-time

  - `email: string`

    Member email address

  - `updated_at: string or null`

    Membership last-updated timestamp (RFC 3339)

    format: date-time

  - `user_id: string`

    Member user identifier (tagged ID)
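
Because `created_at` and `updated_at` can be `null`, code that reads these objects needs a fallback for both fields. This is a minimal sketch, assuming Bash and `jq`; the helper name `members_to_tsv` and the `-` placeholder are illustrative choices, not part of the API.

```bash
# Hypothetical helper: read a list response on stdin and print one
# tab-separated row per member: user_id, email, created_at, updated_at.
# Assumes jq is installed.
members_to_tsv() {
  # `//` substitutes the placeholder "-" (an arbitrary choice) for a null timestamp.
  jq -r '.data[]
    | [.user_id, .email, (.created_at // "-"), (.updated_at // "-")]
    | @tsv'
}
```

For example, `members_to_tsv < response.json` converts a saved response body (here a hypothetical `response.json`) into rows. An explicit placeholder makes a missing timestamp easier to spot than an empty column.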