---
title: Messages
url: https://platform.claude.com/docs/en/api/compliance/apps/chats/messages
---

# Messages

## Get chat messages

**GET** `/v1/compliance/apps/chats/{claude_chat_id}/messages`

Retrieves message history and file metadata for a specific chat.

### Path parameters

- `claude_chat_id: string`

  The chat ID (a tagged ID, e.g. `claude_chat_abc123`)

### Query parameters

- `after_id: optional string`

  Pagination cursor for retrieving the next page of results. To paginate, pass the `last_id` value from the most recent response. Clients should treat this value as an opaque string and not attempt to parse or interpret its contents, as the format may change without notice.

- `before_id: optional string`

  Pagination cursor for retrieving the previous page of results. To paginate, pass the `first_id` value from the most recent response. Clients should treat this value as an opaque string and not attempt to parse or interpret its contents, as the format may change without notice.

- `created_at: optional object`

  - `gt: optional string`

    Filter messages created after this time (RFC 3339 format)

    format: date-time

  - `gte: optional string`

    Filter messages created at or after this time (RFC 3339 format)

    format: date-time

  - `lt: optional string`

    Filter messages created before this time (RFC 3339 format)

    format: date-time

  - `lte: optional string`

    Filter messages created at or before this time (RFC 3339 format)

    format: date-time

- `limit: optional number`

  Maximum number of messages to return, up to 1000. When omitted, the full result set is returned in one response.

  minimum: 1, maximum: 1000

- `order: optional "asc" or "desc"`

  Sort direction for messages within the response. `asc` (the default) returns oldest-first; `desc` returns newest-first.

  default: asc

  - `"asc"`

  - `"desc"`

- `tool_result_max_chars: optional number`

  Maximum number of characters returned per tool-result text item. Longer items are shortened, and the block's `truncated` field is set to true. Pass -1 to disable the limit.

  default: 10000, minimum: -1

- `tool_use_input_max_chars: optional number`

  Maximum number of characters of JSON-encoded tool input returned per `tool_use` block. Longer inputs are shortened, and the block's `truncated` field is set to true. Pass -1 to disable the limit.

  default: 10000, minimum: -1

- `updated_at: optional object`

  - `gt: optional string`

    Filter messages updated after this time (RFC 3339 format)

    format: date-time

  - `gte: optional string`

    Filter messages updated at or after this time (RFC 3339 format)

    format: date-time

  - `lt: optional string`

    Filter messages updated before this time (RFC 3339 format)

    format: date-time

  - `lte: optional string`

    Filter messages updated at or before this time (RFC 3339 format)

    format: date-time
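
The scalar query parameters above can be combined into a request URL as in this minimal sketch. `build_messages_url` and its `full_tool_content` flag are hypothetical names, and the host is taken from the curl example on this page. The `created_at` and `updated_at` filters are left out because this page does not show how nested parameters are encoded.

```python
from urllib.parse import quote, urlencode

BASE_URL = "https://api.anthropic.com"  # host used in the curl example


def build_messages_url(chat_id, *, limit=None, order="asc", after_id=None,
                       before_id=None, full_tool_content=False):
    """Hypothetical helper: build the URL for one page of chat messages."""
    if limit is not None and not 1 <= limit <= 1000:
        raise ValueError("limit must be between 1 and 1000")
    if order not in ("asc", "desc"):
        raise ValueError("order must be 'asc' or 'desc'")

    params = {"order": order}
    if limit is not None:
        params["limit"] = limit  # omitting it returns the full result set
    if after_id is not None:
        params["after_id"] = after_id  # opaque cursor, passed through unchanged
    if before_id is not None:
        params["before_id"] = before_id
    if full_tool_content:
        # -1 disables the default 10000-character limit on both fields.
        params["tool_result_max_chars"] = -1
        params["tool_use_input_max_chars"] = -1

    path = f"/v1/compliance/apps/chats/{quote(chat_id, safe='')}/messages"
    return f"{BASE_URL}{path}?{urlencode(params)}"


url = build_messages_url("claude_chat_abc123", limit=100, full_tool_content=True)
print(url)
```

Using `urlencode` matters for cursors: they are opaque and can contain characters such as `=` that are safest to send percent-encoded.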

### Headers

- `"anthropic-version": string`

  The version of the Claude API to use. Send an available version on every request. A request that sends any other value, including an empty one, returns a 400 error. This endpoint treats a request that omits this header as version `2023-06-01`; some other Compliance API endpoints return a 400 error instead.

  See [API versions](https://platform.claude.com/docs/en/api/versioning?sdk=http) for the available versions.

- `"x-api-key": optional string`
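
The version rule above can be enforced on the client before a request is sent. This minimal sketch assumes bearer authentication and the version value shown in the curl example on this page; `build_request` and the placeholder key are hypothetical.

```python
from urllib.request import Request


def build_request(url, api_key, version):
    """Hypothetical helper: build a GET request with explicit headers."""
    if not version:
        # An empty anthropic-version value returns a 400 error, so fail early.
        raise ValueError("anthropic-version must not be empty")
    return Request(
        url,
        method="GET",
        headers={
            "anthropic-version": version,
            # Assumption: bearer authentication, as in the curl example.
            "Authorization": f"Bearer {api_key}",
        },
    )


request = build_request(
    "https://api.anthropic.com/v1/compliance/apps/chats/claude_chat_abc123/messages",
    api_key="placeholder-key",  # hypothetical value, not a real key
    version="2026-10-21",
)
```

Always sending the header, rather than relying on the `2023-06-01` fallback, lets the same helper work with Compliance API endpoints that reject a missing version.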

### Returns

- `id: string`

  Chat ID

- `chat_messages: array of object`

  Chat messages sorted by `created_at`, in the direction set by the `order` parameter

  - `id: string`

    Unique identifier for the message, e.g. 'claude_chat_msg_abcd1234'

  - `artifacts: array of object or null`

    Versioned documents generated or updated by the assistant in this message. Download via `GET /v1/compliance/apps/artifacts/{artifact_version_id}/content`.

    - `id: string`

      Artifact ID, e.g. 'claude_artifact_abc123'

    - `artifact_type: string or null`

      MIME-like artifact type, e.g. 'application/vnd.ant.code'

    - `title: string or null`

      Artifact title

    - `version_id: string`

      Artifact version ID, e.g. 'claude_artifact_version_abc123'

  - `content: array of Text or ToolUse or ToolResult`

    Content blocks within the message

    - `Text object`

      Text content block.

      - `type: "text"`

        default: text

      - `added_as_context: boolean`

        True when this text block was added to a human message as context for the assistant: the user did not type it in the message box. The wording of the app's own notes for the assistant is not exported: such a block has an empty `text`. Other added text is exported and can include content that the user or their app chose. False does not mean that the user typed the text. Always false on the last text block of a message, on assistant messages, and on messages sent before 2026-10-09, whose notes are exported in full.

        default: false

      - `text: string`

        Text content from the user or the assistant

      - `thinking_redacted: boolean`

        True when content enclosed in the assistant's internal-reasoning tags (or the tag markup itself) was removed from `text` during export. When this field is false, no such content was removed. Always false on human messages.

        default: false

      - `truncated: boolean`

        True when `text` was shortened by the server's fixed per-string bound (1 MiB). Always false on chat text blocks.

        default: false

    - `ToolUse object`

      Tool invocation requested by the assistant.

      - `type: "tool_use"`

        default: tool_use

      - `id: string or null`

        Tool-use ID, e.g. 'toolu_01AbC...'

      - `input: string`

        Arguments passed to the tool, as a JSON-encoded string. May be shortened; see the `truncated` field.

      - `integration_name: string or null`

        Name of the integration that provides this tool, when applicable

      - `mcp_server_url: string or null`

        Base URL (scheme, host, and path only) of the MCP server that provides this tool, when applicable

      - `name: string`

        Name of the tool invoked

      - `truncated: boolean`

        True when `input` was shortened. Set `tool_use_input_max_chars` to -1 to request the full content, subject to any server-side maximum the endpoint enforces.

        default: false

    - `ToolResult object`

      Result returned by a tool invocation.

      - `type: "tool_result"`

        default: tool_result

      - `content: array of object`

        Text content returned by the tool. Generated files are surfaced via the message's `generated_files` list; other non-text item types (including images and links) are omitted.

        - `type: "text"`

          default: text

        - `text: string`

          Text returned by the tool

      - `integration_name: string or null`

        Name of the integration that provides this tool, when applicable

      - `is_error: boolean`

        True when the tool reported an error

      - `mcp_server_url: string or null`

        Base URL (scheme, host, and path only) of the MCP server that provides this tool, when applicable

      - `name: string`

        Name of the tool that produced this result

      - `tool_use_id: string or null`

        ID of the `tool_use` block this result responds to

      - `truncated: boolean`

        True when one or more text items in `content` were shortened. Set `tool_result_max_chars` to -1 to request the full content, subject to any server-side maximum the endpoint enforces.

        default: false

  - `created_at: string`

    Message creation timestamp. For a user message, when the user sent it; for an assistant message, when the assistant completed the last content block.

    format: date-time

  - `files: array of object or null`

    Binary file attachments uploaded by the user. Download via `GET /v1/compliance/apps/chats/files/{claude_file_id}/content`.

    - `id: string`

      File ID

    - `created_at: string`

      File creation timestamp

      format: date-time

    - `filename: string`

      Display name of the file

    - `md5: string or null`

      Lowercase hex MD5 of the file's preferred downloadable variant, as recorded at upload time. Null when no stored hash is available.

    - `mime_type: string or null`

      MIME type of the file's preferred downloadable variant (e.g. 'application/pdf')

    - `purview_sensitivity_labels: Found or NotApplicable or Unreadable or NotChecked or null`

      The Microsoft Purview sensitivity labels that the file had when it was uploaded. Null when no answer is available (for example, because Anthropic had not enabled this field for the organization when the file was uploaded), and always null for a project file. Only `found` with an empty `labels` means that the file had no label. `found` alone does not mean that the file had one, so a rule that looks for labeled files must test the entries of `labels`, not only `type`. Treat a `type` that you do not recognize as an unknown answer. The values come from unsigned text inside the file, so they are a signal to alert on, not proof of how the file is classified.

      - `Found object`

        The file's labels were read. If `labels` is empty, every place where a file of this type can store a label was read, and the file has no label other than ones marked disabled or removed.

        - `type: optional "found"`

          default: found

        - `labels: optional array of object`

          The labels that the file applies, in no particular order: at most 16, and no two with the same `label_id` and `entra_tenant_id`. A non-empty list may be incomplete, because part of the file could not be read, the file names more than 16 labels, or an ID in it is not a GUID.

          - `label_id: string`

            ID of the label in Microsoft Purview, a lowercase GUID.

          - `entra_tenant_id: optional string or null`

            Directory (tenant) ID of the Microsoft Entra tenant that the label belongs to, a lowercase GUID. Null or absent when the file does not name exactly one tenant for the label, or names something that is not a GUID.

          - `has_protection: optional boolean or null`

            Whether the file says that the label encrypts it. Null or absent when the file does not say.

          - `label_name: optional string or null`

            The name that the file gives the label, at most 256 characters. Returned only in file metadata and on the files of chat messages, not in the Activity Feed. It can differ from the label's display name in Microsoft Purview, so use `label_id` to look that up. Null or absent when no name was recorded, for example because the file stores no usable name or was uploaded before Anthropic began recording names.

          - `set_at: optional string or null`

            The time at which the file says the label was applied, in UTC and whole seconds. Null or absent when the file gives no readable time.

            format: date-time

      - `NotApplicable object`

        Labels are not read from files of this type, whether or not such a file could hold one.

        - `type: optional "not_applicable"`

          default: not_applicable

      - `Unreadable object`

        No label could be read because of the file itself, for example because it is damaged or in an older Office format such as .doc.

        - `type: optional "unreadable"`

          default: unreadable

      - `NotChecked object`

        The read was not attempted or did not complete for a reason unrelated to the file's content, such as a timeout.

        - `type: optional "not_checked"`

          default: not_checked

    - `size_bytes: number or null`

      Size in bytes of the file's preferred downloadable variant, if known. Null for older files uploaded before size was recorded.

  - `generated_files: array of object or null`

    Downloadable files the assistant created via tool use (e.g. PDF, spreadsheet, slide deck). Distinct from `files`, which are uploads attached to the message. Download via `GET /v1/compliance/apps/chats/generated-files/{claude_gen_file_id}/content`.

    - `id: string`

      Generated-file ID, e.g. 'claude_gen_file_abc123'. Treat the whole ID as an opaque string; the encoding may change without notice.

    - `filename: string`

      Display name of the generated file

    - `md5: string or null`

      Lowercase hex MD5 of the generated file, when available. Null when no stored hash is available.

    - `mime_type: string or null`

      MIME type of the file, when known

    - `size_bytes: number or null`

      Size in bytes of the generated file, when available. Null when the file has expired or size is not recorded.

  - `role: "assistant" or "user"`

    Message sender (user or assistant)

    - `"assistant"`

    - `"user"`

- `created_at: string`

  Creation timestamp

  format: date-time

- `deleted_at: string or null`

  Deletion timestamp. Null if the chat has not been deleted.

  format: date-time

- `first_id: string or null`

  Opaque pagination cursor for the first message in the current result set. Pass as `before_id` on the next request to page backward. Clients should treat this value as an opaque string and not attempt to parse or interpret its contents, as the format may change without notice.

- `has_more: boolean`

  Whether more chat messages exist beyond the current result set. Use `last_id` as `after_id` in a follow-up request to page forward.

  default: false

- `href: string`

  URL to view this chat in claude.ai

- `last_id: string or null`

  Opaque pagination cursor for the last message in the current result set. Pass as `after_id` on the next request to page forward. Clients should treat this value as an opaque string and not attempt to parse or interpret its contents, as the format may change without notice.

- `model: string or null`

  Model selected for this chat (e.g. 'claude-opus-5'). May be null for legacy chats that never had a model recorded.

- `name: string`

  Chat name. Empty when `deleted_at` is set.

- `organization_uuid: string`

  UUID of the organization this chat belongs to

- `project_id: string or null`

  ID of the project this chat belongs to

- `tags: map[string]`

  The tags set on the chat itself, as a map from each tag key's text to its value's text. A project's tags aren't included. Empty when the chat has no tags, when `deleted_at` is set, while the chat is in a project, or when its tags aren't served, so an empty map doesn't always mean that the chat has no tags.

- `updated_at: string`

  Last update timestamp. Updated when the chat receives a new message, is moved into or out of a project, or is deleted in claude.ai. Other edits, such as renaming the chat, are not guaranteed to change it.

  format: date-time

- `user: object or null`

  The user who created the chat. Null when the API key is restricted to one organization and the creator is no longer a member of it.

  - `id: string`

    User identifier

  - `email_address: string`

    User's email address

- `organization_id: string`

  **Deprecated**

  ID of the organization this chat belongs to
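
The `has_more` and `last_id` fields drive forward pagination. This minimal sketch assumes a hypothetical `fetch_page` callable that sends one request with the given query parameters and returns the decoded JSON body; `iter_chat_messages`, the stub pages, and their cursor values are also hypothetical.

```python
def iter_chat_messages(fetch_page, limit=100):
    """Hypothetical helper: yield every message, following last_id cursors."""
    after_id = None
    while True:
        params = {"limit": limit}
        if after_id is not None:
            params["after_id"] = after_id  # opaque cursor, never parsed
        page = fetch_page(params)
        yield from page["chat_messages"]
        after_id = page.get("last_id")
        # Stop on the last page, or if there is no cursor to continue from.
        if not page.get("has_more") or after_id is None:
            return


# Hypothetical stub standing in for the HTTP call, keyed by after_id.
STUB_PAGES = {
    None: {"chat_messages": [{"id": "m1"}, {"id": "m2"}],
           "has_more": True, "last_id": "cursor-1"},
    "cursor-1": {"chat_messages": [{"id": "m3"}],
                 "has_more": False, "last_id": "cursor-2"},
}


def stub_fetch(params):
    return STUB_PAGES[params.get("after_id")]


ids = [message["id"] for message in iter_chat_messages(stub_fetch, limit=2)]
print(ids)  # ['m1', 'm2', 'm3']
```

A generator keeps only one page in memory at a time, which suits long chats.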

### Example

```bash
# Requires CLAUDE_CHAT_ID and ANTHROPIC_COMPLIANCE_API_KEY in the environment
curl "https://api.anthropic.com/v1/compliance/apps/chats/$CLAUDE_CHAT_ID/messages" \
    -H 'anthropic-version: 2026-10-21' \
    -H "Authorization: Bearer $ANTHROPIC_COMPLIANCE_API_KEY"
```

#### Response (200)

```json
{
  "id": "claude_chat_abc123",
  "name": "Product Requirements Discussion",
  "created_at": "2025-06-07T08:09:10Z",
  "updated_at": "2025-06-07T08:10:05Z",
  "organization_id": "org_abc123",
  "organization_uuid": "abcdef01-2345-6789-abcd-ef0123456789",
  "project_id": "claude_proj_xyz789",
  "model": "claude-opus-5",
  "user": {
    "id": "user_xyz456",
    "email_address": "user@example.com"
  },
  "tags": {},
  "href": "https://claude.ai/chat/abcdef01-2345-6789-abcd-ef0123456789",
  "chat_messages": [
    {
      "id": "claude_chat_msg_abc123",
      "role": "user",
      "created_at": "2025-06-07T08:09:10Z",
      "content": [
        {
          "type": "text",
          "text": "Can you help me draft requirements for our new dashboard feature?",
          "truncated": false,
          "thinking_redacted": false,
          "added_as_context": false
        }
      ],
      "files": [
        {
          "id": "claude_file_xyz789",
          "filename": "dashboard_mockup_v1.pdf",
          "mime_type": "application/pdf",
          "size_bytes": 12345,
          "md5": "5d41402abc4b2a76b9719d911017c592",
          "created_at": "2025-06-07T08:09:10Z"
        }
      ]
    },
    {
      "id": "claude_chat_msg_def456",
      "role": "assistant",
      "created_at": "2025-06-07T08:09:11Z",
      "content": [
        {
          "type": "text",
          "text": "I'd be happy to help you draft requirements for your dashboard feature...",
          "truncated": false,
          "thinking_redacted": false,
          "added_as_context": false
        }
      ],
      "artifacts": [
        {
          "id": "claude_artifact_abc123",
          "version_id": "claude_artifact_version_xyz789",
          "title": "Dashboard Requirements Draft",
          "artifact_type": "text/markdown"
        }
      ]
    },
    {
      "id": "claude_chat_msg_ghi789",
      "role": "user",
      "created_at": "2025-06-07T08:10:00Z",
      "content": [
        {
          "type": "text",
          "text": "Are there any open support tickets about the dashboard?",
          "truncated": false,
          "thinking_redacted": false,
          "added_as_context": false
        }
      ]
    },
    {
      "id": "claude_chat_msg_jkl012",
      "role": "assistant",
      "created_at": "2025-06-07T08:10:05Z",
      "content": [
        {
          "type": "tool_use",
          "id": "toolu_01Abc",
          "name": "search_tickets",
          "input": "{\"query\":\"dashboard\",\"status\":\"open\"}",
          "truncated": false,
          "integration_name": "Example Integration",
          "mcp_server_url": "https://mcp.example.com"
        },
        {
          "type": "tool_result",
          "tool_use_id": "toolu_01Abc",
          "name": "search_tickets",
          "is_error": false,
          "integration_name": "Example Integration",
          "mcp_server_url": "https://mcp.example.com",
          "content": [
            {
              "type": "text",
              "text": "2 open tickets: #1042 Dashboard loads slowly; #1057 Export button missing"
            }
          ],
          "truncated": false
        },
        {
          "type": "text",
          "text": "There are two open tickets: one about slow loading and one about a missing export button.",
          "truncated": false,
          "thinking_redacted": false,
          "added_as_context": false
        }
      ]
    }
  ],
  "has_more": false,
  "first_id": "eyJtc2dfdXVpZCI6ICIwZjcwYjA2Ni0uLi4ifQ==",
  "last_id": "eyJtc2dfdXVpZCI6ICI3YzFlOWQ0Yi0uLi4ifQ=="
}
```
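
In a response like the one above, each `tool_result` block links to its `tool_use` block through `tool_use_id`. This minimal sketch pairs them; `collect_tool_calls` and the keys of the records it returns are hypothetical, and it assumes each result appears after its call (the default `asc` order) and that an untruncated `input` is valid JSON.

```python
import json


def collect_tool_calls(chat):
    """Hypothetical helper: pair tool_use blocks with their tool_result blocks."""
    calls, by_id = [], {}
    for message in chat["chat_messages"]:
        for block in message["content"]:
            if block["type"] == "tool_use":
                # A shortened input may be incomplete JSON, so skip parsing it.
                args = None if block["truncated"] else json.loads(block["input"])
                call = {"name": block["name"], "args": args, "output": None,
                        "is_error": None, "truncated": block["truncated"]}
                calls.append(call)
                if block["id"] is not None:  # the ID is nullable
                    by_id[block["id"]] = call
            elif block["type"] == "tool_result":
                call = by_id.get(block["tool_use_id"])
                if call is None:
                    continue  # null ID, or no matching call in this response
                call["output"] = "\n".join(item["text"] for item in block["content"])
                call["is_error"] = block["is_error"]
                call["truncated"] = call["truncated"] or block["truncated"]
    return calls


# Abridged from the sample response.
chat = {"chat_messages": [{"role": "assistant", "content": [
    {"type": "tool_use", "id": "toolu_01Abc", "name": "search_tickets",
     "input": "{\"query\":\"dashboard\",\"status\":\"open\"}", "truncated": False},
    {"type": "tool_result", "tool_use_id": "toolu_01Abc", "is_error": False,
     "content": [{"type": "text", "text": "2 open tickets"}], "truncated": False},
]}]}

calls = collect_tool_calls(chat)
print(calls[0]["args"])  # {'query': 'dashboard', 'status': 'open'}
```

A record with `truncated` set to true marks a call worth re-fetching with `tool_use_input_max_chars` and `tool_result_max_chars` set to -1.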

## Domain types

### Message List Response

- `MessageListResponse object`

  A single message in a chat conversation.

  When the chat's `deleted_at` is set, `content` is an empty list and `files`,
  `generated_files` and `artifacts` are null.

  - `id: string`

    Unique identifier for the message, e.g. 'claude_chat_msg_abcd1234'

  - `artifacts: array of object or null`

    Versioned documents generated or updated by the assistant in this message. Download via `GET /v1/compliance/apps/artifacts/{artifact_version_id}/content`.

    - `id: string`

      Artifact ID, e.g. 'claude_artifact_abc123'

    - `artifact_type: string or null`

      MIME-like artifact type, e.g. 'application/vnd.ant.code'

    - `title: string or null`

      Artifact title

    - `version_id: string`

      Artifact version ID, e.g. 'claude_artifact_version_abc123'

  - `content: array of Text or ToolUse or ToolResult`

    Content blocks within the message

    - `Text object`

      Text content block.

      - `type: "text"`

        default: text

      - `added_as_context: boolean`

        True when this text block was added to a human message as context for the assistant: the user did not type it in the message box. The wording of the app's own notes for the assistant is not exported: such a block has an empty `text`. Other added text is exported and can include content that the user or their app chose. False does not mean that the user typed the text. Always false on the last text block of a message, on assistant messages, and on messages sent before 2026-10-09, whose notes are exported in full.

        default: false

      - `text: string`

        Text content from the user or the assistant

      - `thinking_redacted: boolean`

        True when content enclosed in the assistant's internal-reasoning tags (or the tag markup itself) was removed from `text` during export. When this field is false, no such content was removed. Always false on human messages.

        default: false

      - `truncated: boolean`

        True when `text` was shortened by the server's fixed per-string bound (1 MiB). Always false on chat text blocks.

        default: false

    - `ToolUse object`

      Tool invocation requested by the assistant.

      - `type: "tool_use"`

        default: tool_use

      - `id: string or null`

        Tool-use ID, e.g. 'toolu_01AbC...'

      - `input: string`

        Arguments passed to the tool, as a JSON-encoded string. May be shortened; see the `truncated` field.

      - `integration_name: string or null`

        Name of the integration that provides this tool, when applicable

      - `mcp_server_url: string or null`

        Base URL (scheme, host, and path only) of the MCP server that provides this tool, when applicable

      - `name: string`

        Name of the tool invoked

      - `truncated: boolean`

        True when `input` was shortened. Set `tool_use_input_max_chars` to -1 to request the full content, subject to any server-side maximum the endpoint enforces.

        default: false

    - `ToolResult object`

      Result returned by a tool invocation.

      - `type: "tool_result"`

        default: tool_result

      - `content: array of object`

        Text content returned by the tool. Generated files are surfaced via the message's `generated_files` list; other non-text item types (including images and links) are omitted.

        - `type: "text"`

          default: text

        - `text: string`

          Text returned by the tool

      - `integration_name: string or null`

        Name of the integration that provides this tool, when applicable

      - `is_error: boolean`

        True when the tool reported an error

      - `mcp_server_url: string or null`

        Base URL (scheme, host, and path only) of the MCP server that provides this tool, when applicable

      - `name: string`

        Name of the tool that produced this result

      - `tool_use_id: string or null`

        ID of the `tool_use` block this result responds to

      - `truncated: boolean`

        True when one or more text items in `content` were shortened. Set `tool_result_max_chars` to -1 to request the full content, subject to any server-side maximum the endpoint enforces.

        default: false

  - `created_at: string`

    Message creation timestamp. For a user message, when the user sent it; for an assistant message, when the assistant completed the last content block.

    format: date-time

  - `files: array of object or null`

    Binary file attachments uploaded by the user. Download via `GET /v1/compliance/apps/chats/files/{claude_file_id}/content`.

    - `id: string`

      File ID

    - `created_at: string`

      File creation timestamp

      format: date-time

    - `filename: string`

      Display name of the file

    - `md5: string or null`

      Lowercase hex MD5 of the file's preferred downloadable variant, as recorded at upload time. Null when no stored hash is available.

    - `mime_type: string or null`

      MIME type of the file's preferred downloadable variant (e.g. 'application/pdf')

    - `purview_sensitivity_labels: Found or NotApplicable or Unreadable or NotChecked or null`

      The Microsoft Purview sensitivity labels that the file had when it was uploaded. Null when no answer is available (for example, because Anthropic had not enabled this field for the organization when the file was uploaded), and always null for a project file. Only `found` with an empty `labels` means that the file had no label. `found` alone does not mean that the file had one, so a rule that looks for labeled files must test the entries of `labels`, not only `type`. Treat a `type` that you do not recognize as an unknown answer. The values come from unsigned text inside the file, so they are a signal to alert on, not proof of how the file is classified.

      - `Found object`

        The file's labels were read. If `labels` is empty, every place where a file of this type can store a label was read, and the file has no label other than ones marked disabled or removed.

        - `type: optional "found"`

          default: found

        - `labels: optional array of object`

          The labels that the file applies, in no particular order: at most 16, and no two with the same `label_id` and `entra_tenant_id`. A non-empty list may be incomplete, because part of the file could not be read, the file names more than 16 labels, or an ID in it is not a GUID.

          - `label_id: string`

            ID of the label in Microsoft Purview, a lowercase GUID.

          - `entra_tenant_id: optional string or null`

            Directory (tenant) ID of the Microsoft Entra tenant that the label belongs to, a lowercase GUID. Null or absent when the file does not name exactly one tenant for the label, or names something that is not a GUID.

          - `has_protection: optional boolean or null`

            Whether the file says that the label encrypts it. Null or absent when the file does not say.

          - `label_name: optional string or null`

            The name that the file gives the label, at most 256 characters. Returned only in file metadata and on the files of chat messages, not in the Activity Feed. It can differ from the label's display name in Microsoft Purview, so use `label_id` to look that up. Null or absent when no name was recorded, for example because the file stores no usable name or was uploaded before Anthropic began recording names.

          - `set_at: optional string or null`

            The time at which the file says the label was applied, in UTC and whole seconds. Null or absent when the file gives no readable time.

            format: date-time

      - `NotApplicable object`

        Labels are not read from files of this type, whether or not such a file could hold one.

        - `type: optional "not_applicable"`

          default: not_applicable

      - `Unreadable object`

        No label could be read because of the file itself, for example because it is damaged or in an older Office format such as .doc.

        - `type: optional "unreadable"`

          default: unreadable

      - `NotChecked object`

        The read was not attempted or did not complete for a reason unrelated to the file's content, such as a timeout.

        - `type: optional "not_checked"`

          default: not_checked

    - `size_bytes: number or null`

      Size in bytes of the file's preferred downloadable variant, if known. Null for older files uploaded before size was recorded.

  - `generated_files: array of object or null`

    Downloadable files the assistant created via tool use (e.g. PDF, spreadsheet, slide deck). Distinct from `files`, which are uploads attached to the message. Download via `GET /v1/compliance/apps/chats/generated-files/{claude_gen_file_id}/content`.

    - `id: string`

      Generated-file ID, e.g. 'claude_gen_file_abc123'. Treat the whole ID as an opaque string; the encoding may change without notice.

    - `filename: string`

      Display name of the generated file

    - `md5: string or null`

      Lowercase hex MD5 of the generated file, when available. Null when no stored hash is available.

    - `mime_type: string or null`

      MIME type of the file, when known

    - `size_bytes: number or null`

      Size in bytes of the generated file, when available. Null when the file has expired or size is not recorded.

  - `role: "assistant" or "user"`

    Message sender (user or assistant)

    - `"assistant"`

    - `"user"`
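
Two checks on an entry of `files` follow from the field descriptions above: interpreting `purview_sensitivity_labels` and comparing downloaded bytes with `md5`. This is a minimal sketch; `label_status`, `md5_matches`, the three status strings, and the sample label ID are hypothetical, and treating a missing `type` or missing `labels` as unknown is an assumption.

```python
import hashlib


def label_status(file):
    """Hypothetical helper: return 'labeled', 'unlabeled', or 'unknown'."""
    answer = file.get("purview_sensitivity_labels")
    # Null, not_applicable, unreadable, not_checked, and unrecognized types
    # say nothing about whether the file had a label.
    # Assumption: a missing type is also treated as unknown.
    if answer is None or answer.get("type") != "found":
        return "unknown"
    labels = answer.get("labels")
    if labels is None:
        return "unknown"  # assumption: a missing list is not proof of no label
    # Only found with an empty list means that the file had no label.
    return "labeled" if labels else "unlabeled"


def md5_matches(file, data):
    """Hypothetical helper: compare downloaded bytes with the recorded hash.

    Returns None when the API has no stored hash for the file.
    """
    expected = file.get("md5")
    if expected is None:
        return None
    return hashlib.md5(data).hexdigest() == expected  # both are lowercase hex


labeled_file = {"purview_sensitivity_labels": {
    "type": "found",
    "labels": [{"label_id": "00000000-0000-0000-0000-000000000000"}],  # placeholder
}}
print(label_status(labeled_file))  # labeled
```

Keeping `unknown` separate from `unlabeled` prevents a timeout or an unreadable file from being reported as a file with no label.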