---
title: Messages
url: https://platform.claude.com/docs/en/api/compliance/apps/sessions/local/messages
---

# Messages

## Retrieve local session messages

**GET** `/v1/compliance/apps/sessions/local/{local_session_id}/messages`

Read one local session's transcript, oldest-first by default.

Retention is enforced at read time: turns at or before the child
organization's retention boundary are never returned. A session
that straddles the boundary carries one leading
`content_unavailable` placeholder (`reason: "retention_elapsed"`)
in their place. The boundary is pinned on the first page of a
paginated walk and honored for 24 hours. A cursor older than that is
rejected with an explicit 400; restart the walk from its first page
to read under the current boundary.
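
A minimal sketch of a walk that follows `next_page` and starts over when its cursor expires. `read_transcript`, `fetch_page`, `BadRequest`, and `max_walks` are hypothetical names. Because a 400 can have other causes, the sketch assumes a 400 means an expired cursor only when more than 24 hours have passed since the walk's first page.

```python
import time
from typing import Callable, Optional

CURSOR_TTL_SECONDS = 24 * 60 * 60  # the pinned boundary is honored for 24 hours


class BadRequest(Exception):
    """Hypothetical error that fetch_page raises on an HTTP 400."""


def read_transcript(
    fetch_page: Callable[[Optional[str]], dict],  # hypothetical: cursor -> parsed response
    now: Callable[[], float] = time.time,
    max_walks: int = 2,
) -> list:
    """Read every page, restarting if the cursor appears to have expired."""
    for _ in range(max_walks):
        # Each walk starts empty: earlier pages were read under the old boundary.
        messages, cursor, started = [], None, now()
        try:
            while True:
                page = fetch_page(cursor)
                messages.extend(page["data"])
                cursor = page["next_page"]
                if cursor is None:
                    return messages
        except BadRequest:
            # Assumption: a 400 signals expiry only mid-walk and after the TTL.
            if cursor is None or now() - started <= CURSOR_TTL_SECONDS:
                raise
    raise RuntimeError("cursor expired on every walk")
```

Discarding the partial result on restart avoids mixing pages read under two different retention boundaries.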

On a very large session, some pages are too large to read and return a
400; retrying does not help. If the request used `order=desc`, read the
session oldest first from its first page instead (omit `order` and
`page`, then follow `next_page`). Rarely, an oldest-first page returns
this 400 too; contact Anthropic support and quote the `request-id`
response header.
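
One way to apply this fallback while still producing a newest-first view is sketched here. `walk`, `read_newest_first`, `fetch_page`, and `BadRequest` are hypothetical names. The sketch assumes that `order` is re-sent with each `page` token and that adjacent messages sharing a `created_at` value belong to the same call.

```python
from itertools import groupby
from typing import Callable, Optional


class BadRequest(Exception):
    """Hypothetical error that fetch_page raises on an HTTP 400."""


def walk(fetch_page: Callable[[dict], dict], order: Optional[str]) -> list:
    """Follow next_page from the first page, with an optional sort order."""
    messages = []
    params = {"order": order} if order else {}
    while True:
        page = fetch_page(params)
        messages.extend(page["data"])
        if page["next_page"] is None:
            return messages
        # Assumption: the original order is re-sent alongside the cursor.
        params = {**params, "page": page["next_page"]}


def read_newest_first(fetch_page: Callable[[dict], dict]) -> list:
    try:
        return walk(fetch_page, "desc")
    except BadRequest:
        # Retrying desc does not help; restart with order and page omitted.
        # A 400 raised here propagates to the caller.
        oldest_first = walk(fetch_page, None)
    # Assumption: adjacent messages with equal created_at come from one call.
    calls = [list(group) for _, group in groupby(oldest_first, key=lambda m: m["created_at"])]
    # Reverse the calls, but keep transcript order inside each call.
    return [message for call in reversed(calls) for message in call]
```

Grouping happens after all pages are collected, since a page boundary can fall between the messages of one call.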

### Path parameters

- `local_session_id: string`

### Query parameters

- `limit: optional number`

  Maximum number of results per page (default: 100, max: 1000).

  default: 100, minimum: 1, maximum: 1000

- `order: optional "asc" or "desc"`

  Sort direction. `asc` (oldest-first, default) or `desc`. On very large sessions some pages are too large to read and return a 400, far more often with `desc`; read those sessions with `asc`, starting again from the first page.

  default: asc

  - `"asc"`

  - `"desc"`

- `page: optional string`

  Opaque pagination token from a previous response's `next_page` field. Pass this to retrieve the next page of results. Clients should treat this value as an opaque string and not attempt to parse or interpret its contents, as the format may change without notice.

- `tool_result_max_bytes: optional number`

  Truncate each text item inside a tool result to at most this many bytes (cut on a code-point boundary). Pass `-1` to request the server maximum (approximately 1 MiB); larger values are clamped to it. `0` is not a valid value.

  default: 10000, minimum: -1, maximum: 2147483647

- `tool_use_input_max_bytes: optional number`

  Truncate each tool-use input to at most this many bytes (cut on a code-point boundary so the result is valid UTF-8). Pass `-1` to request the server maximum (approximately 1 MiB); larger values are clamped to it. `0` is not a valid value.

  default: 10000, minimum: -1, maximum: 2147483647
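
The constraints on these parameters can be checked before sending a request. A minimal sketch, where `build_query` is a hypothetical helper and client-side validation is optional:

```python
from typing import Optional
from urllib.parse import urlencode

MAX_BYTES_PARAM = 2147483647


def build_query(  # hypothetical helper, not part of any SDK
    limit: int = 100,
    order: Optional[str] = None,
    page: Optional[str] = None,
    tool_result_max_bytes: Optional[int] = None,
    tool_use_input_max_bytes: Optional[int] = None,
) -> str:
    if not 1 <= limit <= 1000:
        raise ValueError("limit must be between 1 and 1000")
    if order not in (None, "asc", "desc"):
        raise ValueError("order must be 'asc' or 'desc'")
    byte_limits = {
        "tool_result_max_bytes": tool_result_max_bytes,
        "tool_use_input_max_bytes": tool_use_input_max_bytes,
    }
    for name, value in byte_limits.items():
        # -1 requests the server maximum; 0 is not a valid value.
        if value is not None and value != -1 and not 1 <= value <= MAX_BYTES_PARAM:
            raise ValueError(f"{name} must be -1 or between 1 and {MAX_BYTES_PARAM}")
    params = {"limit": limit, "order": order, "page": page, **byte_limits}
    # Omit unset parameters so the server defaults apply; page is passed through unparsed.
    return urlencode({key: value for key, value in params.items() if value is not None})


print(build_query(limit=1000, tool_result_max_bytes=-1, tool_use_input_max_bytes=-1))
# limit=1000&tool_result_max_bytes=-1&tool_use_input_max_bytes=-1
```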

### Headers

- `"anthropic-version": string`

  The version of the Claude API to use. Send an available version on every request. A request that sends any other value, including an empty one, returns a 400 error. This endpoint treats a request that omits this header as version `2023-06-01`; some other Compliance API endpoints return a 400 error instead.

  See [API versions](https://platform.claude.com/docs/en/api/versioning?sdk=http) for the available versions.

- `"x-api-key": optional string`

### Returns

- `data: array of object`

  Transcript turns for this page, in call order: oldest call first by default, newest call first with `order=desc`. The messages of one call carry the call's timestamp and follow each other in transcript order; a page boundary can fall between them.

  - `type: "compliance_local_session_message"`

    default: compliance_local_session_message

  - `id: string`

    Message identifier, prefixed `clsm_`. Stable for as long as the message's turn is retained: identifiers of retained turns do not change as older turns age out of the organization's retention period. The `retention_elapsed` placeholder's identifier is distinct from every retained turn's and changes only when further turns age out.

  - `content: array of Text or ToolUse or ToolResult`

    Content blocks within the message, discriminated on `type` (`text` / `tool_use` / `tool_result`). These are the same discriminator values as the claude.ai chat-messages endpoint; the tool variants omit `integration_name` and `mcp_server_url`, and `text` carries `truncated`. Empty when `provenance.type` is `content_unavailable`.

    Extended-thinking content is never included. The request's `system` field is never included; a presence-only marker message is emitted when it was set. The request's `tools[]` definitions are never included as transcript messages. Project-level instructions (such as CLAUDE.md files) are included and appear in the message stream as a user-role context block.

    - `Text object`

      Text content block.

      - `type: "text"`

        default: text

      - `text: string`

        Text content from the user or the assistant

      - `truncated: boolean`

        True in any of these cases:

        - `text` was shortened by the server's fixed per-string bound (approximately 1 MiB).

        - Ancillary content the block carried (such as citations) was omitted.

        - The block stands in for a non-text block whose content is not shown.

        - The block is an explanatory marker the server inserted (its text enclosed in square brackets, e.g. prefacing client-asserted history).

        No request parameter raises the per-string bound.

        default: false

    - `ToolUse object`

      Tool invocation requested by the assistant.

      - `type: "tool_use"`

        default: tool_use

      - `id: string or null`

        Tool-use ID, e.g. `toolu_01AbC...`

      - `input: string`

        Arguments passed to the tool, as a JSON-encoded string. May be shortened (see the `truncated` field); a truncated value is cut mid-document and is not valid JSON.

      - `name: string`

        Name of the tool invoked

      - `truncated: boolean`

        True when `input` was shortened. Pass `tool_use_input_max_bytes=-1` to request the server maximum.

        default: false

    - `ToolResult object`

      Result returned by a tool invocation.

      - `type: "tool_result"`

        default: tool_result

      - `content: array of object`

        Text content returned by the tool. Non-text items are omitted; the omission is signaled by `truncated` and by an in-band marker that gives the item count.

        - `type: "text"`

          default: text

        - `text: string`

          Text returned by the tool

      - `is_error: boolean`

        True when the tool reported an error

      - `name: string`

        Name of the tool that produced this result

      - `tool_use_id: string or null`

        ID of the `tool_use` block this result responds to

      - `truncated: boolean`

        True when one or more text items in `content` were shortened or non-text items were omitted. Pass `tool_result_max_bytes=-1` to request the server maximum.

        default: false

  - `created_at: string`

    When the message was recorded (RFC 3339, UTC)

    format: date-time

  - `model: string or null`

    The model that served this assistant turn, as reported in the `model` field of the underlying Messages API response. Null on user messages and on any assistant message whose `provenance` is set: client-asserted history and synthetic markers were not produced by a model during this session, and for unavailable content the serving model is not known.

  - `provenance: ContentUnavailable or ClientAsserted or SyntheticMarker or null`

    Where this turn's content came from, discriminated on `type`. Null (the common case) means verified content: on an assistant message, content Claude produced during this session; on a user message, content the client sent in a user turn, not necessarily written by a person. Otherwise:

    - `content_unavailable`: the turn's content cannot be returned and `content` is empty; `reason` says why.

    - `client_asserted`: assistant content the client supplied as conversation history; `content` shows what the model received, but its authorship is not verified. Never on user-role messages.

    - `synthetic_marker`: a transcript marker the endpoint generated rather than content either party sent during the session.

    Both `client_asserted` and `synthetic_marker` can result from normal request or client processing, not only client modification. Callers should tolerate unrecognized `type` values.

    - `ContentUnavailable object`

      The turn's content cannot be returned; `content` is empty.

      - `type: "content_unavailable"`

        default: content_unavailable

      - `reason: string`

        Why this turn's content cannot be returned. Values include:

        - `not_captured`: the content was not captured for compliance retrieval.

        - `client_aborted`: the client closed the connection or cancelled the request before the response completed, so the response was not captured for this turn. Any partial output already streamed to the client is not included. Assistant-role turns only.

        - `cmek_key_revoked`: the content is encrypted under the organization's customer-managed key and that key is unavailable.

        - `retention_elapsed`: the content lies past the organization's retention boundary. Set on the placeholder standing in for every pre-boundary turn.

        - `oversize`: the message exceeds the server's per-message size bound even after per-block truncation.

        - `not_yet_available`: the turn was recorded less than about four hours ago and storage did not return its content, for example because it has not arrived yet.

        Callers should tolerate unrecognized values.

        The content of a `not_yet_available` turn is not guaranteed to arrive: a later read may return its content or a different reason, and a turn still missing after about four hours reads `not_captured`. To check again, re-read the session from its first page; a page cursor you already hold may not return this turn again. When the content arrives, its messages can have different `id`s from this placeholder.

        `not_captured` is not proof that no record was stored: content that the storage layer's access policies withhold also reads `not_captured`, or `not_yet_available` while the turn is recent.

    - `ClientAsserted object`

      Assistant content the client supplied as conversation history
      rather than produced by Claude during this session. `content` shows
      what the model received but its authorship is not verified; this can
      result from normal request or client processing, not only client
      modification. Never on user-role messages.

      - `type: "client_asserted"`

        default: client_asserted

    - `SyntheticMarker object`

      A transcript marker generated by the endpoint rather than sent by
      either party during the session. Marker messages indicate that the
      prompt history diverged from what was captured, that the request's
      `system` field was present but is not shown, or that earlier turns
      that a request re-sent as history were withheld because they cannot
      be dated against the child organization's data-retention period
      (only for organizations with a finite retention period; the request's
      new user input after its last assistant turn is not affected). The
      marker's text names the cause. Markers that report a mismatch with
      captured history can result from normal request or client processing,
      not only client modification.

      - `type: "synthetic_marker"`

        default: synthetic_marker

  - `role: "assistant" or "user"`

    Message role (`user` or `assistant`)

    - `"assistant"`

    - `"user"`

- `next_page: string or null`

  Opaque pagination cursor (prefixed `page_`) for the next page. Null when there is no further page. Treat as an opaque string; the format may change without notice.

- `session: object`

  The local session the messages belong to. `user.email_address` is always null on this endpoint; the messages endpoint does not resolve email addresses.

  - `type: "compliance_local_session"`

    default: compliance_local_session

  - `id: string`

    Local session identifier, prefixed `clls_`. Unique within the parent organization. Treat as an opaque string; the format may change without notice.

  - `created_at: string`

    Timestamp of the session's first retained inference call (RFC 3339, UTC). When a session's activity spans the child organization's retention boundary, calls older than the boundary are no longer reflected, so this value is the timestamp of the earliest retained call: always strictly after the boundary, never the boundary itself.

    format: date-time

  - `organization_uuid: string`

    UUID of the child organization the session belongs to

  - `product_surface: string or null`

    The product the session ran in:

    - `cowork`: Cowork in Claude Desktop on the user's machine.

    - `claude_code`: Claude Code.

    - `claude_science`: Claude Science.

    - `claude_in_chrome`: the Claude in Chrome browser extension's built-in chat.

    - `office_agents/excel`, `office_agents/powerpoint`, `office_agents/word`, or `office_agents/outlook`: Claude for Microsoft 365, by app.

    - `office_agents/google_docs`, `office_agents/google_sheets`, or `office_agents/google_slides`: the Claude add-ins for Google Docs, Google Sheets, and Google Slides, by app.

    - `office_agents` alone: Claude for Microsoft 365 or one of the Google add-ins, app not identified.

    New values appear as coverage expands; treat unrecognized values as opaque. `null` when the surface was not recorded.

  - `tags: map[string]`

    The tags sent with the session's latest retained inference call, as a map from each tag key's text to its value's text. A tag change appears after the session's next call. Empty when that call had no tags (such as a call made in a project) or when the organization's tags aren't served.

  - `truncated: boolean`

    True when the session has more inference calls than the service can return for one session (100,000). The messages endpoint then returns only the session's earliest calls, up to that many, and ends before the session does; `updated_at` is a lower bound on the latest call and can differ between the list and retrieve endpoints. False for every session within that bound.

    default: false

  - `updated_at: string`

    Timestamp of the session's last retained inference call (RFC 3339, UTC). Always at or after `created_at`. When a session's activity spans the child organization's retention boundary, calls older than the boundary are no longer reflected — but because retention removes only the oldest calls, this value (unlike `created_at`) is unaffected until the entire session has aged out. On the list endpoint this value is a lower bound: for a session still active at a page boundary or the upper end of a `created_at` window it can momentarily lag the session's true last activity. Retrieving the session, or its messages, always reflects the exact latest retained call.

    format: date-time

  - `user: object`

    The authenticated user at the time of the session. Always set; `user.id` is always populated. `user.email_address` is null when the user's account has been deleted or the user is no longer a member of an organization the key may read.

    - `id: string`

      User identifier (tagged ID, prefixed `user_`). Always set, so attribution survives after the user's account is deleted or the user leaves the organizations the key may read.

    - `email_address: string or null`

      User's email address. Null when the user's account has been deleted or the user is no longer a member of an organization the key may read. The messages endpoint does not resolve email addresses; this field is always null there.

  - `workspace_id: string or null`

    Workspace identifier (tagged ID, prefixed `wrkspc_`). Null for sessions not attributed to a workspace.
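
To show how `content` and `provenance` combine when reading `data`, here is a minimal sketch that renders one message as plain text and tolerates unrecognized `type` values. `render_block`, `render_message`, and the output format are hypothetical.

```python
def render_block(block: dict) -> str:  # hypothetical helper
    kind = block.get("type")
    if kind == "text":
        body = block["text"]
    elif kind == "tool_use":
        # input is a JSON-encoded string; show it as-is because it may be cut short.
        body = f"call {block['name']}({block['input']})"
    elif kind == "tool_result":
        status = "error" if block["is_error"] else "ok"
        text = "\n".join(item["text"] for item in block["content"])
        body = f"{block['name']} -> {status}: {text}"
    else:
        return f"<unrecognized block type {kind!r}>"
    return body + (" [truncated]" if block.get("truncated") else "")


def render_message(message: dict) -> str:  # hypothetical helper
    role, provenance = message["role"], message["provenance"]
    if provenance is None:
        label = role  # verified content
    elif provenance.get("type") == "content_unavailable":
        # content is empty for this type, so only the reason is shown.
        return f"{role} [unavailable: {provenance.get('reason')}]"
    else:
        # client_asserted, synthetic_marker, or a type added later.
        label = f"{role} [{provenance.get('type')}]"
    return f"{label}: " + "\n".join(render_block(b) for b in message["content"])
```

Keeping the provenance label next to the text prevents client-asserted history or endpoint markers from being read as verified model output.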

### Example

```bash
curl "https://api.anthropic.com/v1/compliance/apps/sessions/local/$LOCAL_SESSION_ID/messages" \
    -H 'anthropic-version: 2026-10-21' \
    -H "Authorization: Bearer $ANTHROPIC_COMPLIANCE_API_KEY"
```

#### Response (200)

```json
{
  "data": [
    {
      "id": "clsm_eyJ2IjoxLCJsIjoi…",
      "content": [
        {
          "text": "text",
          "truncated": true,
          "type": "text"
        }
      ],
      "created_at": "2025-03-12T18:22:41.123456Z",
      "model": "claude-opus-5",
      "provenance": null,
      "role": "assistant",
      "type": "compliance_local_session_message"
    }
  ],
  "next_page": "page_eyJ2IjoxLCJmIjoibSIs…",
  "session": {
    "id": "clls_eyJ2IjoxLCJvIjoiOWEx…",
    "created_at": "2025-03-12T18:22:41.123456Z",
    "organization_uuid": "a1b2c3d4-e5f6-4789-a012-3456789abcde",
    "product_surface": "cowork",
    "tags": {
      "foo": "string"
    },
    "truncated": true,
    "type": "compliance_local_session",
    "updated_at": "2025-03-12T18:22:41.123456Z",
    "user": {
      "id": "user_01WxYzAbCdEfGhJkMnPqRsTu",
      "email_address": "jane.doe@example.com"
    },
    "workspace_id": "wrkspc_01SvYKoWVRVHoEbwESNvzYdR"
  }
}
```
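
A null `next_page` does not by itself mean the transcript is complete: the session may be truncated, or some turns may be unavailable. A minimal sketch that summarizes these gaps across the parsed pages of one walk; `summarize_gaps` and its output keys are hypothetical.

```python
from collections import Counter


def summarize_gaps(pages: list) -> dict:  # hypothetical helper and output keys
    reasons = Counter()
    session_truncated = False
    for page in pages:
        # True when the session has more calls than the service can return.
        session_truncated = session_truncated or page["session"]["truncated"]
        for message in page["data"]:
            provenance = message["provenance"]
            if provenance and provenance.get("type") == "content_unavailable":
                # Count every reason, including unrecognized ones.
                reasons[provenance.get("reason")] += 1
    return {
        "session_truncated": session_truncated,
        "unavailable_by_reason": dict(reasons),
        # Recent turns may arrive later; checking means starting from the first page.
        "reread_from_first_page": reasons["not_yet_available"] > 0,
    }
```

After a re-read, replace the earlier result rather than merging by `id`, since arriving content can carry different identifiers than its placeholder.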

## Domain types

### Message List Response

- `MessageListResponse object`

  A single user or assistant turn in a local session transcript.

  - `type: "compliance_local_session_message"`

    default: compliance_local_session_message

  - `id: string`

    Message identifier, prefixed `clsm_`. Stable for as long as the message's turn is retained: identifiers of retained turns do not change as older turns age out of the organization's retention period. The `retention_elapsed` placeholder's identifier is distinct from every retained turn's and changes only when further turns age out.

  - `content: array of Text or ToolUse or ToolResult`

    Content blocks within the message, discriminated on `type` (`text` / `tool_use` / `tool_result`). These are the same discriminator values as the claude.ai chat-messages endpoint; the tool variants omit `integration_name` and `mcp_server_url`, and `text` carries `truncated`. Empty when `provenance.type` is `content_unavailable`.

    Extended-thinking content is never included. The request's `system` field is never included; a presence-only marker message is emitted when it was set. The request's `tools[]` definitions are never included as transcript messages. Project-level instructions (such as CLAUDE.md files) are included and appear in the message stream as a user-role context block.

    - `Text object`

      Text content block.

      - `type: "text"`

        default: text

      - `text: string`

        Text content from the user or the assistant

      - `truncated: boolean`

        True in any of these cases:

        - `text` was shortened by the server's fixed per-string bound (approximately 1 MiB).

        - Ancillary content the block carried (such as citations) was omitted.

        - The block stands in for a non-text block whose content is not shown.

        - The block is an explanatory marker the server inserted (its text enclosed in square brackets, e.g. prefacing client-asserted history).

        No request parameter raises the per-string bound.

        default: false

    - `ToolUse object`

      Tool invocation requested by the assistant.

      - `type: "tool_use"`

        default: tool_use

      - `id: string or null`

        Tool-use ID, e.g. `toolu_01AbC...`

      - `input: string`

        Arguments passed to the tool, as a JSON-encoded string. May be shortened (see the `truncated` field); a truncated value is cut mid-document and is not valid JSON.

      - `name: string`

        Name of the tool invoked

      - `truncated: boolean`

        True when `input` was shortened. Pass `tool_use_input_max_bytes=-1` to request the server maximum.

        default: false

    - `ToolResult object`

      Result returned by a tool invocation.

      - `type: "tool_result"`

        default: tool_result

      - `content: array of object`

        Text content returned by the tool. Non-text items are omitted; the omission is signaled by `truncated` and by an in-band marker that gives the item count.

        - `type: "text"`

          default: text

        - `text: string`

          Text returned by the tool

      - `is_error: boolean`

        True when the tool reported an error

      - `name: string`

        Name of the tool that produced this result

      - `tool_use_id: string or null`

        ID of the `tool_use` block this result responds to

      - `truncated: boolean`

        True when one or more text items in `content` were shortened or non-text items were omitted. Pass `tool_result_max_bytes=-1` to request the server maximum.

        default: false

  - `created_at: string`

    When the message was recorded (RFC 3339, UTC)

    format: date-time

  - `model: string or null`

    The model that served this assistant turn, as reported in the `model` field of the underlying Messages API response. Null on user messages and on any assistant message whose `provenance` is set: client-asserted history and synthetic markers were not produced by a model during this session, and for unavailable content the serving model is not known.

  - `provenance: ContentUnavailable or ClientAsserted or SyntheticMarker or null`

    Where this turn's content came from, discriminated on `type`. Null (the common case) means verified content: on an assistant message, content Claude produced during this session; on a user message, content the client sent in a user turn, not necessarily written by a person. Otherwise:

    - `content_unavailable`: the turn's content cannot be returned and `content` is empty; `reason` says why.

    - `client_asserted`: assistant content the client supplied as conversation history; `content` shows what the model received, but its authorship is not verified. Never on user-role messages.

    - `synthetic_marker`: a transcript marker the endpoint generated rather than content either party sent during the session.

    Both `client_asserted` and `synthetic_marker` can result from normal request or client processing, not only client modification. Callers should tolerate unrecognized `type` values.

    - `ContentUnavailable object`

      The turn's content cannot be returned; `content` is empty.

      - `type: "content_unavailable"`

        default: content_unavailable

      - `reason: string`

        Why this turn's content cannot be returned. Values include:

        - `not_captured`: the content was not captured for compliance retrieval.

        - `client_aborted`: the client closed the connection or cancelled the request before the response completed, so the response was not captured for this turn. Any partial output already streamed to the client is not included. Assistant-role turns only.

        - `cmek_key_revoked`: the content is encrypted under the organization's customer-managed key and that key is unavailable.

        - `retention_elapsed`: the content lies past the organization's retention boundary. Set on the placeholder standing in for every pre-boundary turn.

        - `oversize`: the message exceeds the server's per-message size bound even after per-block truncation.

        - `not_yet_available`: the turn was recorded less than about four hours ago and storage did not return its content, for example because it has not arrived yet.

        Callers should tolerate unrecognized values.

        The content of a `not_yet_available` turn is not guaranteed to arrive: a later read may return its content or a different reason, and a turn still missing after about four hours reads `not_captured`. To check again, re-read the session from its first page; a page cursor you already hold may not return this turn again. When the content arrives, its messages can have different `id`s from this placeholder.

        `not_captured` is not proof that no record was stored: content that the storage layer's access policies withhold also reads `not_captured`, or `not_yet_available` while the turn is recent.

    - `ClientAsserted object`

      Assistant content the client supplied as conversation history
      rather than produced by Claude during this session. `content` shows
      what the model received but its authorship is not verified; this can
      result from normal request or client processing, not only client
      modification. Never on user-role messages.

      - `type: "client_asserted"`

        default: client_asserted

    - `SyntheticMarker object`

      A transcript marker generated by the endpoint rather than sent by
      either party during the session. Marker messages indicate that the
      prompt history diverged from what was captured, that the request's
      `system` field was present but is not shown, or that earlier turns
      that a request re-sent as history were withheld because they cannot
      be dated against the child organization's data-retention period
      (only for organizations with a finite retention period; the request's
      new user input after its last assistant turn is not affected). The
      marker's text names the cause. Markers that report a mismatch with
      captured history can result from normal request or client processing,
      not only client modification.

      - `type: "synthetic_marker"`

        default: synthetic_marker

  - `role: "assistant" or "user"`

    Message role (`user` or `assistant`)

    - `"assistant"`

    - `"user"`
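
Tool calls span two blocks linked by `id` and `tool_use_id`, and a truncated `input` is not valid JSON. A minimal sketch that pairs calls with their results, assuming the messages were read oldest-first; `pair_tool_calls` and its output keys are hypothetical.

```python
import json


def pair_tool_calls(messages: list) -> list:  # hypothetical helper and output keys
    calls, by_id = [], {}
    # Assumption: oldest-first order, so each tool_use precedes its tool_result.
    for message in messages:
        for block in message["content"]:
            if block["type"] == "tool_use":
                call = {
                    "name": block["name"],
                    # A truncated input is cut mid-document, so skip parsing it.
                    "args": None if block["truncated"] else json.loads(block["input"]),
                    "raw_input": block["input"],
                    "result": None,
                }
                calls.append(call)
                if block["id"] is not None:  # id is nullable
                    by_id[block["id"]] = call
            elif block["type"] == "tool_result" and block["tool_use_id"] in by_id:
                by_id[block["tool_use_id"]]["result"] = block
    return calls
```

When `args` comes back as `None`, re-reading with `tool_use_input_max_bytes=-1` may return the full input if it fits within the server maximum.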