---
title: Messages
url: https://platform.claude.com/docs/en/api/compliance/apps/sessions/remote/messages
---

# Messages

## Retrieve remote session messages

**GET** `/v1/compliance/apps/sessions/remote/{claude_remote_session_id}/messages`

Retrieve one remote session's transcript: user prompts, assistant
responses, and tool calls and results. Thinking blocks and images are
not included. Claude's apps can add notes for the assistant to a user's
message without showing them to the user. Some of these notes are withheld:
the `text` block is returned empty with `added_as_context: true`. Other added
text is returned in full.
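
As a minimal sketch, the following finds messages that contain a withheld note by reading the flag rather than checking for empty text. It assumes `jq` is installed; the function name is hypothetical.

```bash
# Hypothetical helper (assumes jq). Reads one response page on standard input
# and prints the ID of each message with a text block withheld as added context.
withheld_context_ids() {
  jq -r '.data[]
    | select(any(.content[]; .type == "text" and .added_as_context))
    | .id'
}
```

For example, run `withheld_context_ids < page.json`, where `page.json` is a hypothetical saved response.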

For some products, a session is instead returned as the messages of the user's
chat. Message text that the product did not show the user is left out; see
`truncated` and `content_unavailable`. An entry can also stand for input from
outside the chat, such as a task or a reaction. For a voice call, only what was
saved to the chat is returned. Such a session can gain messages without its
`updated_at` changing, so read it again periodically.
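
One way to detect new messages without relying on `updated_at` is to compare message IDs against an earlier read. This sketch assumes `jq` is installed and that a message keeps its `id` between reads; the function name is hypothetical.

```bash
# Hypothetical helper (assumes jq, and that IDs are stable between reads).
# $1: file holding one or more previously fetched response pages.
# Reads a freshly fetched page on standard input and prints each entry
# whose ID does not appear in the earlier pages.
new_entries() {
  jq -c --slurpfile old "$1" '
    [$old[].data[].id] as $seen
    | .data[]
    | select(.id as $id | any($seen[]; . == $id) | not)'
}
```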

Such a session can also hold the assistant's tool calls, whether or not the
user saw them. A call is an `assistant` entry with `tool_use` blocks; it holds
the arguments that the assistant asked for, before any change by the user. Its
result is a `user` entry with `tool_result` blocks and a null
`sent_by_user_id`, and can include sensitive data and other people's messages.
A block whose arguments or result are withheld carries `truncated: true`, and
an `assistant` entry with `content_unavailable: true` can stand for withheld
calls. Entries whose `role` is `control` hold permission requests and answers.
The record of calls and approvals can be incomplete, and neither an `allow` nor
a result proves that a call ran.
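
A rough sketch of matching calls to results through `tool_use_id` follows. It assumes `jq` is installed; the function name and the output labels are hypothetical.

```bash
# Hypothetical helper (assumes jq). Reads one or more response pages on
# standard input and prints, per tool_use block: ID, tool name, whether a
# matching tool_result was returned, and whether the input is truncated.
pair_tool_calls() {
  jq -rs '
    [.[].data[].content[]] as $blocks
    | [$blocks[] | select(.type == "tool_result") | .tool_use_id] as $answered
    | $blocks[]
    | select(.type == "tool_use")
    | .id as $id
    | [ ($id // "-"),
        .name,
        (if $id != null and any($answered[]; . == $id)
         then "result_returned" else "no_result_returned" end),
        (if .truncated then "truncated" else "not_truncated" end) ]
    | @tsv'
}
```

The helper reads every page at once because a result may fall on a different page than its call. The labels describe only what the endpoint returned, not whether the call ran.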

Messages are returned oldest first by default; pass `order=desc` to
reverse. Pagination uses the same `page`/`next_page` scheme as the
list endpoint, with at most `limit` messages per page (default 100,
maximum 1000); keep paginating until `next_page` is null.
`tool_use_input_max_bytes` and `tool_result_max_bytes` cap how many
bytes of each tool-use input and each tool-result text item are
returned; a block shortened by either cap carries `truncated: true`.
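
The pagination loop might look like the following minimal sketch. It assumes `curl` and `jq` are installed and reuses the headers and key variable from this page's curl example; the function name is hypothetical, and retries are left out.

```bash
# Hypothetical helper (assumes curl and jq). Prints every entry of a session's
# transcript as one JSON object per line, oldest first.
fetch_all_messages() {
  session_id=$1
  page=
  while :; do
    # Build the query arguments; send page only after the first request.
    set -- --data-urlencode "limit=1000"
    if [ -n "$page" ]; then
      set -- "$@" --data-urlencode "page=$page"
    fi
    # --get moves the URL-encoded arguments into the query string.
    body=$(curl --silent --show-error --fail --get "$@" \
      -H 'anthropic-version: 2026-10-21' \
      -H "Authorization: Bearer $ANTHROPIC_COMPLIANCE_API_KEY" \
      "https://api.anthropic.com/v1/compliance/apps/sessions/remote/$session_id/messages") || return 1
    printf '%s\n' "$body" | jq -c '.data[]'
    # A null next_page yields an empty string, which ends the loop.
    page=$(printf '%s\n' "$body" | jq -r '.next_page // empty')
    [ -n "$page" ] || break
  done
}
```

The token is URL-encoded and passed back unchanged because its format is opaque. Entries are printed in the order received, without re-sorting by `created_at`.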

The response embeds the session's metadata under `session` alongside
the paginated `data` array. On this endpoint `session.user.email_address`,
`session.started_by_user`, `session.claude_project_id`, and `session.slack`
are always null; read them from the list endpoint instead.
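
The owner's identifier is still available here, since at most one of `session.user` and `session.agent_id` is set. This sketch assumes `jq` is installed; the function name and output format are hypothetical.

```bash
# Hypothetical helper (assumes jq). Reads one response page on standard input
# and prints the session owner by ID, since the email address is always null.
session_owner() {
  jq -r '.session
    | if .user != null then "user:\(.user.id)"
      elif .agent_id != null then "agent:\(.agent_id)"
      else "unknown" end'
}
```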

Returns 404 while the session is still `pending`, for deleted sessions,
and for sessions outside the organizations the key may read. A
malformed session identifier returns 400.

Returns 403, with the `error_code` `organization_compliance_restricted` in
`error.details`, when the compliance settings of the session's organization,
or of the key's own organization, do not allow its remote sessions to be
read through the Compliance API. Retrying does not help until those
settings change.
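
A client might map these responses to actions as in the sketch below. It assumes `jq` is installed and that `error.details` is an object with an `error_code` key; the function name and the labels it prints are hypothetical.

```bash
# Hypothetical helper (assumes jq). $1: HTTP status code.
# Reads the error response body on standard input and prints a label.
classify_error() {
  case $1 in
    400) echo "fix_request" ;;
    # Pending, deleted and out-of-scope sessions all return 404.
    404) echo "pending_deleted_or_out_of_scope" ;;
    403)
      # Assumption: error.details is an object holding error_code.
      error_code=$(jq -r '.error.details.error_code? // empty' 2>/dev/null) || error_code=
      if [ "$error_code" = "organization_compliance_restricted" ]; then
        echo "do_not_retry"
      else
        echo "forbidden"
      fi
      ;;
    *) echo "other" ;;
  esac
}
```

Because the list endpoint includes `pending` sessions, checking it can help distinguish a temporary 404 from a lasting one.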

### Path parameters

- `claude_remote_session_id: string`

  The remote session identifier (`cse_...`) to retrieve

### Query parameters

- `limit: optional number`

  Maximum number of messages per page (default: 100, max: 1000)

  default: 100, minimum: 1, maximum: 1000

- `order: optional "asc" or "desc"`

  Sort direction: `asc` (oldest first) or `desc` (newest first).

  default: asc

  - `"asc"`

  - `"desc"`

- `page: optional string`

  Opaque pagination token from a previous response's `next_page` field. Pass it to retrieve the next page of results. Do not parse or interpret its contents, as the format may change without notice.

- `tool_result_max_bytes: optional number`

  Truncate each text item inside a tool result to at most this many bytes (cut on a code-point boundary). Pass `-1` to request the server maximum. `0` is not a valid value.

  default: 10000, minimum: -1, maximum: 2147483647

- `tool_use_input_max_bytes: optional number`

  Truncate each tool-use input to at most this many bytes (cut on a code-point boundary so the result is valid UTF-8). Pass `-1` to request the server maximum. `0` is not a valid value.

  default: 10000, minimum: -1, maximum: 2147483647
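
One possible pattern is to fetch with the default caps, then request the server maximum only for pages with truncated tool blocks. This sketch assumes `jq` is installed; the function name is hypothetical.

```bash
# Hypothetical helper (assumes jq). Reads one response page on standard input
# and prints the query parameters that lift the caps for its truncated tool
# blocks. Prints an empty line when no tool block is truncated.
full_content_params() {
  jq -r '[ .data[].content[]
           | select(.truncated)
           | if .type == "tool_use" then "tool_use_input_max_bytes=-1"
             elif .type == "tool_result" then "tool_result_max_bytes=-1"
             else empty end ]
         | unique
         | join("&")'
}
```

Repeat the request once at most: a block stays truncated when its content is withheld or exceeds the server maximum.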

### Headers

- `"anthropic-version": string`

  The version of the Claude API to use. Send an available version on every request. A request that sends any other value, including an empty one, returns a 400 error. This endpoint treats a request that omits this header as version `2023-06-01`; some other Compliance API endpoints return a 400 error instead.

  See [API versions](https://platform.claude.com/docs/en/api/versioning?sdk=http) for the available versions.

- `"x-api-key": optional string`

### Returns

- `data: array of object`

  Transcript turns for this page, ordered by transcript position. `created_at` is a commit timestamp and may tie or invert under concurrent writes; do not re-sort by it.

  - `id: string`

    Unique identifier for the message, e.g. `csev_abc123`

  - `content: array of Text or ToolUse or ToolResult or Control`

    Content blocks within the message

    - `Text object`

      Text content block.

      - `type: "text"`

        default: text

      - `added_as_context: boolean`

        True when the server recognized this text block, by its exact wording, as a note that a Claude app adds to a user's message for the assistant, and withheld it: `text` is then empty. The match is on the text alone, so it does not prove that an app wrote the block. False does not mean that the user typed the text: other added text, including some of the apps' notes, is exported in full. Always false on assistant messages.

        default: false

      - `text: string`

        Text content from the user or the assistant. Empty when the text is withheld: see `added_as_context`.

      - `truncated: boolean`

        True when `text` exceeded the server-defined maximum (approximately 1 MiB) and was shortened, or is Claude Code's placeholder for content too large to store. On a session that is returned as the messages of the user's chat, also true when part of the message is left out: for example its files, the words before an edit, or wording that an app added for the assistant. In such a `user` message, a paragraph that is exactly `[…]` can stand for words left out. Not every omission has this mark, and a user can type it, so rely on this field rather than the mark. False does not prove that the text is all that the assistant received.

        default: false

    - `ToolUse object`

      Tool invocation requested by the assistant.

      - `type: "tool_use"`

        default: tool_use

      - `id: string or null`

        Tool-use ID, e.g. `toolu_01AbC...`

      - `input: string`

        Arguments passed to the tool, as a JSON-encoded string. May be shortened; see the `truncated` field.

      - `name: string`

        Name of the tool invoked

      - `truncated: boolean`

        True when `input` was shortened. Pass `tool_use_input_max_bytes=-1` to request full content, subject to the server-side maximum. Also true when the arguments are withheld, whatever limit the request sets.

        default: false

    - `ToolResult object`

      Result returned by a tool invocation.

      - `type: "tool_result"`

        default: tool_result

      - `content: array of object`

        Text content returned by the tool. Non-text item types are omitted.

        - `type: "text"`

          default: text

        - `text: string`

          Text returned by the tool

      - `is_error: boolean`

        True when the tool reported an error

      - `name: string`

        Name of the tool that produced this result

      - `tool_use_id: string or null`

        ID of the `tool_use` block this result responds to

      - `truncated: boolean`

        True when one or more text items in `content` were shortened, or `content` is Claude Code's placeholder for content too large to store. Pass `tool_result_max_bytes=-1` to request the full content of shortened items, subject to the server-side maximum. Also true when the result is withheld, whatever limit the request sets.

        default: false

    - `Control object`

      A control event in a remote session, such as a permission request for a tool
      call, an answer to one, or a request about a tool call on the user's own computer.
      Carries identifiers and decisions only, not the tool's input or output. More
      values may be added to `subtype`, `decided_by`, `scope`, `reason`,
      `approval_basis`, `caller_permission_mode` and `code`.

      - `type: "control"`

        default: control

      - `approval_basis: string or null`

        For `remote_tool_call`: how the request was allowed. `attested` (the server matched the call to an approval from the user's Claude app), `carried` (it was sent as allowed on another basis, which does not show whether a person approved the call) or `ask` (it was not sent as allowed; this includes a request to decline a call or to report its outcome). Null when the server sent the request as the session wrote it; `decision` and `caller_permission_mode` are then null too.

      - `caller_permission_mode: string or null`

        For `remote_tool_call`: the permission mode that the server sent with the request, e.g. `default`, `plan` or `acceptEdits`. It can differ from the session's own. A session that bypasses permissions shows `auto` or a stricter mode.

      - `code: string or null`

        For `remote_tool_result`: why the server refused the request. `no_approval` (it found no matching approval); `policy_refused` (a policy, setting or limit does not allow it); `trusted_device_required` (it did not confirm that the session is on a trusted device); `unbound` (it did not confirm that the session has a linked computer); `tool_host_no_live_grant`, `bind_surface` or `not_served` (it could not send the request by this route, and the session can have another route); `serving_disabled` (it was not sending requests at the time, or the request was canceled); or `invalid_request` or `unsupported_protocol` (it could not read the request).

      - `decided_by: "none" or "service" or "user" or null`

        For `permission_response`: who answered. `user` (sent from the session owner's signed-in Claude app, which does not show that a person was present), `service` (Anthropic decided) or `none` (nobody answered). Null when not known.

        - `"none"`

        - `"service"`

        - `"user"`

      - `decision: "allow" or "deny" or null`

        For `permission_response`: `allow` or `deny`, or null when the server cannot tell what the answer decided. For `remote_tool_call`: `allow` when the request was sent as allowed, `deny` when the session reported that the call was declined, and otherwise null. Null on other events.

        - `"allow"`

        - `"deny"`

      - `host: string or null`

        For `remote_tool_call` and `remote_tool_result`: the name of the computer that the call was for, as the session reported it, or `unknown` on a `remote_tool_result` whose request named none.

      - `input_sha256: string or null`

        For `remote_tool_call`: a SHA-256 hash of the arguments sent with the request, in hexadecimal. Equal arguments have equal hashes. A request to report a call's outcome may not carry that call's arguments, so its hash can differ.

      - `reason: "error" or "expired" or "no_user_present" or 3 more or null`

        For `permission_response`: why the call was denied. `expired` (nobody answered in time), `no_user_present` (nobody was there to ask), `error` (the request could not be shown or answered), `policy` (a rule or setting refused the call), `stopped` (the turn was stopped) or `other`. Null on an allow, and when not known.

        - `"error"`

        - `"expired"`

        - `"no_user_present"`

        - `"other"`

        - `"policy"`

        - `"stopped"`

      - `replay: boolean or null`

        True on a copy of an earlier event. Null otherwise, or when not known.

      - `request_id: string or null`

        Identifier shared by a request and its answers. Null when not known or withheld.

      - `scope: "always" or "once" or "other" or 2 more or null`

        For `permission_response`: how far an allow reaches. `once` (this call), `session` (later calls of the tool in this session), `site` (later calls for one website), `always` (the user's other sessions too) or `other` (more than this call, in another way). Null on a deny, and when not known.

        - `"always"`

        - `"once"`

        - `"other"`

        - `"session"`

        - `"site"`

      - `subtype: string`

        `permission_request` (a request for permission to call a tool), `permission_response` (an answer to one), `remote_tool_call` (the server sent the user's computer a request to make a tool call, to decline it, or to report its outcome) or `remote_tool_result` (the server refused such a request). A call can have several `remote_tool_call` and `remote_tool_result` events, and none shows whether the computer ran it. A block with another value can have further fields; keep such a block rather than treating it as an error.

      - `tool_name: string or null`

        Name of the tool the event concerns. On a `remote_tool_call`, it is the name on the computer, which can differ from the `tool_use` block's `name`. Null when not known or withheld.

      - `tool_use_id: string or null`

        ID of the `tool_use` block this event concerns, e.g. `toolu_01AbC...`. That block may not be returned. Null when not known or withheld.

      - `truncated: boolean`

        Always false. Every content block has this field.

        default: false

  - `content_unavailable: boolean`

    True when the stored content could not be returned because it could not be decrypted or it exceeded the server's per-event size bound. `content` is empty in that case; this field distinguishes "no content" from "content withheld". Also true on an entry that is not a message and stands in for stored records this endpoint does not return. On a session that is returned as the messages of the user's chat, also true on a message whose text is withheld and on an entry that stands for withheld tool calls.

    default: false

  - `created_at: string`

    When the message was recorded (RFC 3339, UTC)

    format: date-time

  - `delivery: PollEvent or SessionNotice or QueuedNotification or Unknown or null`

    Set on a message the session received outside its own turns, except as noted below; null on every other entry. This is the attribution for a delivered message: key on these fields, not on the message's first text line, which is written for people reading the transcript. An entry that holds several events has one text block per event; `delivery` describes the first event that names a sender.

    A delivered message whose content is withheld for size keeps its `delivery`. If its content could not be read, a `poll_event` has a null `delivery`. Other types then carry only `type`, with every other field null, or may have a null `delivery` if stored before 2026-08-17 UTC.

    Every value was recorded by the server when it delivered the message, never taken from the message text. More types may be added; treat a `type` you do not recognize as `unknown`.

    - `PollEvent object`

      An event delivered to the session, with or without a Poll tool call: another
      person's Slack message, another bot's post, a wake-up, or an event from a
      source the session subscribed to.

      - `type: "poll_event"`

        default: poll_event

      - `authority: "human_other" or "human_principal" or "peer_agent" or "world_event" or null`

        How the session treats the event, as the server classed it. It does not say who sent the event: a Claude session's Slack post is `world_event`. The values are `human_principal` (a person the server trusts to direct the session on its user's behalf), `human_other` (a person not treated as directing the session for this event), `peer_agent` (treated as another agent) and `world_event` (treated as something the session observed rather than was sent). Null when the server recorded none, or a class this version of the API does not list.

        - `"human_other"`

        - `"human_principal"`

        - `"peer_agent"`

        - `"world_event"`

      - `event_kind: string or null`

        What kind of event was delivered, for example `slack_message`.

      - `sender: SlackUser or SlackBot or SubscribedSource or 2 more or null`

        Who sent the event. Null when the server recorded no single sender: for example a wake-up, reactions from several people, or some bot posts.

        - `SlackUser object`

          A Slack user account: usually a person, though an app's bot user has one too.
          On an edit or deletion, it is the message's author.

          - `type: "slack_user"`

            default: slack_user

          - `user_id: string`

            The account's Slack user ID.

        - `SlackBot object`

          A bot on Slack.

          - `type: "slack_bot"`

            default: slack_bot

          - `bot_id: string`

            The bot's Slack ID.

        - `SubscribedSource object`

          A source the session subscribed to.

          - `type: "subscribed_source"`

            default: subscribed_source

          - `name: string`

            The source's name.

        - `Server object`

          The server itself sent the event.

          - `type: "server"`

            default: server

        - `Unknown object`

          A sender this version of the API does not describe yet.

          - `type: "unknown"`

            default: unknown

      - `sent_at: string or null`

        When the event was sent (RFC 3339, as the server recorded it): when the Slack message was posted, or when an event from a subscribed source was delivered. Null when the server recorded no time.

    - `SessionNotice object`

      A notice from another remote session or from the server.

      - `type: "session_notice"`

        default: session_notice

      - `notice_class: string or null`

        What kind of notice it is, for example `session_message`.

      - `sender_session_id: string or null`

        The sending remote session's identifier, prefixed `cse_`. Null when the server recorded no sender or the recorded sender is not a session identifier.

    - `QueuedNotification object`

      A notification placed in the session's notification queue, such as a
      pull-request comment, whether or not the session has read it.

      - `type: "queued_notification"`

        default: queued_notification

      - `origin: string or null`

        Where the notification came from, for example `github_webhook`.

      - `queued_at: string or null`

        When the notification was queued (RFC 3339, as the server recorded it). Null when the server recorded no time.

    - `Unknown object`

      A message delivered in a way this version of the API does not describe yet.

      - `type: "unknown"`

        default: unknown

  - `role: "assistant" or "control" or "user"`

    Entry role: `user`, `assistant`, or `control` for a control event, such as a permission request, an answer to one, or a request about a tool call on the user's own computer. A `control` entry can hold other blocks too.

    - `"assistant"`

    - `"control"`

    - `"user"`

  - `sent_by_user_id: string or null`

    Identifier of the human account that sent this turn on an agent-owned session. Often null on user-owned sessions, where null does not mean that the session's `user` sent the turn. On an agent-owned session, where several people may take part, it can also be null when the turn cannot be attributed to one human account (for example, no sender was recorded). On an entry for a permission request or answer, set only where `decided_by` is `user`.

- `next_page: string or null`

  Opaque page token; pass as `page` to retrieve the next page. Null when no rows exist after this page. Treat this value as opaque; do not parse or store it long-term, as the format may change without notice.

- `session: object`

  Session metadata. `started_by_user`, `user.email_address`, `claude_project_id`, and `slack` are always null on this endpoint.

  - `id: string`

    Remote session identifier

  - `agent_id: string or null`

    Identifier of the automated agent that owns the session. Null for user-owned sessions. At most one of `user` and `agent_id` is set.

  - `claude_project_id: string or null`

    ID of the project the session is bound to, as the projects endpoints return it. Null when the session has no project binding. Always null on the messages endpoint.

  - `created_at: string`

    When the session was created (RFC 3339, UTC)

    format: date-time

  - `organization_uuid: string`

    UUID of the organization the session belongs to

  - `product_surface: string or null`

    The Claude product the session was created from. Currently `cowork_remote` (Cowork sessions started on claude.ai web or mobile), `claude_tag` (Claude Tag sessions started in Slack), `claude_in_slack_legacy` (sessions of the earlier Claude in Slack app) or `claude_projects` (sessions of a project whose `is_coordinated` is true). More values will appear as other surfaces launch, so treat any unrecognized value as an unclassified surface rather than an error. Null for sessions created before this field was recorded, for surfaces that do not stamp it, and for unrecognized tag values.

  - `scheduled_task_id: string or null`

    ID of the scheduled task whose run started the session, prefixed `trig_`. The task may no longer exist. Null when no task is recorded, even if a task started or ran in the session.

  - `scheduled_task_trigger: "api" or "github_event" or "on_demand" or "scheduled" or null`

    What started the scheduled task's run that created the session: its schedule (`scheduled`), a GitHub event (`github_event`), a call to the task's endpoint (`api`) or a request to run it now (`on_demand`). More values may be added. Set only on sessions returned as the user's chat. Null when not known, and always on the list endpoint.

    - `"api"`

    - `"github_event"`

    - `"on_demand"`

    - `"scheduled"`

  - `slack: object or null`

    A Claude Tag session's Slack conversation, chosen in this order: the thread, channel or direct message that the session serves now (null while that is a thread with no first message yet); otherwise the most recent thread that it served; otherwise the whole channel that it was created for. A whole direct message is no longer named once its session stops serving it. Null for a session whose `product_surface` is not `claude_tag`, for every session while the list is not narrowed to the products that it serves, and where no conversation is recorded, so null does not prove that the session served none. The value can change, or become null, while the session exists, and that change alone does not update `updated_at`. Always null on the messages endpoint.

    - `channel_id: string`

      Slack's identifier of the channel, e.g. `C0456EFGH`, or of the direct message, e.g. `D0789JKLM`.

    - `thread_id: string or null`

      Slack's identifier of the thread: the `ts` of its first message, e.g. `1700000000.000100`, which Slack and the Activity Feed name `thread_ts`. It is unique only within `channel_id`. Null when the conversation is a whole channel or direct message.

    - `workspace_id: string or null`

      Slack's identifier of the workspace, e.g. `T0123ABCD`, or of the Slack Enterprise Grid, e.g. `E0123ABCD`, where the conversation is recorded under the Grid and not one of its workspaces. Some older workspace identifiers also begin with `E`. Null when neither is recorded.

  - `started_by_user: object or null`

    The user who initiated an agent-owned session (for example, by mentioning Claude in Slack or via a scheduled trigger). Null for user-owned sessions (where the session's `user` started it) and for agent sessions with no human initiator. For an initiator who is no longer a member of an organization the key may read, the object is populated with `email_address` null. Always null on the messages endpoint.

    - `id: string`

      User identifier

    - `email_address: string or null`

      User's email address. Null when the user is no longer a member of an organization the key may read; `id` remains set so attribution is preserved. The messages endpoint does not resolve email addresses, so this field is always null there.

  - `status: string`

    Session lifecycle state. One of `active`, `paused`, `archived`, or `failed` (the lifecycle states the owning product surface exposes), or `pending`, a brief transient state that resolves before any transcript content exists. The list endpoint includes `pending` sessions; the messages endpoint returns 404 for them. Deleted sessions are not returned on either endpoint. Treat unrecognized values as an unknown state rather than an error.

  - `tags: map[string]`

    The tags set on the session itself, as a map from each tag key's text to its value's text. Empty when the session has no tags, while it is in a project, or when its tags are not served. It can also be empty for a session stored under a customer-managed key, or if the organization's data is kept for a limited time, so an empty map does not always mean that the session has no tags.

  - `updated_at: string`

    When the session was last modified (RFC 3339, UTC)

    format: date-time

  - `user: object or null`

    The user who owns the session. Null for sessions owned by an automated agent rather than a user. At most one of `user` and `agent_id` is set. For a user who is no longer a member of an organization the key may read, the object is populated with `email_address` null.

    - `id: string`

      User identifier

    - `email_address: string or null`

      User's email address. Null when the user is no longer a member of an organization the key may read; `id` remains set so attribution is preserved. The messages endpoint does not resolve email addresses, so this field is always null there.
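
As a sketch of reading the `control` fields above, the following joins each permission request to its answers through `request_id`. It assumes `jq` is installed and that skipping `replay` copies loses nothing, which holds only when the original events are also in the input; the function name and output labels are hypothetical.

```bash
# Hypothetical helper (assumes jq). Reads one or more response pages on
# standard input and prints, per permission request: the tool name and its
# answers as decision/decided_by pairs.
permission_answers() {
  jq -rs '
    # Assumption: the original of each replayed event is also in the input.
    [.[].data[].content[]
     | select(.type == "control" and .replay != true)] as $events
    | $events[]
    | select(.subtype == "permission_request")
    | . as $req
    | [$events[]
       | select(.subtype == "permission_response"
                and .request_id != null
                and .request_id == $req.request_id)
       | "\(.decision // "unknown")/\(.decided_by // "unknown")"] as $answers
    | [ ($req.tool_name // "-"),
        (if ($answers | length) == 0 then "no_answer_returned"
         else ($answers | join(",")) end) ]
    | @tsv'
}
```

A null `request_id` is never matched, because two withheld identifiers need not belong to the same request.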

### Example

```bash
curl "https://api.anthropic.com/v1/compliance/apps/sessions/remote/$CLAUDE_REMOTE_SESSION_ID/messages" \
    -H 'anthropic-version: 2026-10-21' \
    -H "Authorization: Bearer $ANTHROPIC_COMPLIANCE_API_KEY"
```

#### Response (200)

```json
{
  "data": [
    {
      "id": "id",
      "content": [
        {
          "added_as_context": true,
          "text": "text",
          "truncated": true,
          "type": "text"
        }
      ],
      "content_unavailable": true,
      "created_at": "2019-12-27T18:11:19.117Z",
      "delivery": {
        "authority": "human_other",
        "event_kind": "event_kind",
        "sender": {
          "type": "slack_user",
          "user_id": "user_id"
        },
        "sent_at": "sent_at",
        "type": "poll_event"
      },
      "role": "assistant",
      "sent_by_user_id": "sent_by_user_id"
    }
  ],
  "next_page": "next_page",
  "session": {
    "id": "id",
    "agent_id": "agent_id",
    "claude_project_id": "claude_project_id",
    "created_at": "2019-12-27T18:11:19.117Z",
    "organization_uuid": "organization_uuid",
    "product_surface": "product_surface",
    "scheduled_task_id": "scheduled_task_id",
    "scheduled_task_trigger": "api",
    "slack": {
      "channel_id": "channel_id",
      "thread_id": "thread_id",
      "workspace_id": "workspace_id"
    },
    "started_by_user": {
      "id": "id",
      "email_address": "email_address"
    },
    "status": "status",
    "tags": {
      "foo": "string"
    },
    "updated_at": "2019-12-27T18:11:19.117Z",
    "user": {
      "id": "id",
      "email_address": "email_address"
    }
  }
}
```
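
To attribute delivered messages in a response like this one, key on `delivery` rather than on the message text. This is a minimal sketch that assumes `jq` is installed; the function name and output columns are hypothetical.

```bash
# Hypothetical helper (assumes jq). Reads one response page on standard input
# and prints, per delivered message: ID, delivery type, and recorded source.
describe_deliveries() {
  jq -r '.data[]
    | select(.delivery != null)
    | .id as $id
    | .delivery
    | if .type == "poll_event" then
        # Use the identifier the sender variant carries, else its type.
        [$id, .type, (.sender.user_id // .sender.bot_id // .sender.name
                      // .sender.type // "-")]
      elif .type == "session_notice" then
        [$id, .type, (.sender_session_id // "-")]
      elif .type == "queued_notification" then
        [$id, .type, (.origin // "-")]
      else
        # Treat any unrecognized type as unknown.
        [$id, "unknown", "-"]
      end
    | @tsv'
}
```

For the sample response, this prints `id`, `poll_event` and `user_id`, separated by tabs.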

## Domain types

### Message List Response

- `MessageListResponse object`

  A single entry in a remote session transcript.

  `content` is a discriminated union of `text`, `tool_use`, `tool_result`
  and `control` blocks.

  - `id: string`

    Unique identifier for the message, e.g. `csev_abc123`

  - `content: array of Text or ToolUse or ToolResult or Control`

    Content blocks within the message

    - `Text object`

      Text content block.

      - `type: "text"`

        default: text

      - `added_as_context: boolean`

        True when the server recognized this text block, by its exact wording, as a note that a Claude app adds to a user's message for the assistant, and withheld it: `text` is then empty. The match is on the text alone, so it does not prove that an app wrote the block. False does not mean that the user typed the text: other added text, including some of the apps' notes, is exported in full. Always false on assistant messages.

        default: false

      - `text: string`

        Text content from the user or the assistant. Empty when the text is withheld: see `added_as_context`.

      - `truncated: boolean`

        True when `text` exceeded the server-defined maximum (approximately 1 MiB) and was shortened, or is Claude Code's placeholder for content too large to store. On a session that is returned as the messages of the user's chat, also true when part of the message is left out: for example its files, the words before an edit, or wording that an app added for the assistant. In such a `user` message, a paragraph that is exactly `[…]` can stand for words left out. Not every omission has this mark, and a user can type it, so rely on this field rather than the mark. False does not prove that the text is all that the assistant received.

        default: false

    - `ToolUse object`

      Tool invocation requested by the assistant.

      - `type: "tool_use"`

        default: tool_use

      - `id: string or null`

        Tool-use ID, e.g. `toolu_01AbC...`

      - `input: string`

        Arguments passed to the tool, as a JSON-encoded string. May be shortened; see the `truncated` field.

      - `name: string`

        Name of the tool invoked

      - `truncated: boolean`

        True when `input` was shortened. Pass `tool_use_input_max_bytes=-1` to request full content, subject to the server-side maximum. Also true when the arguments are withheld, whatever limit the request sets.

        default: false

    - `ToolResult object`

      Result returned by a tool invocation.

      - `type: "tool_result"`

        default: tool_result

      - `content: array of object`

        Text content returned by the tool. Non-text item types are omitted.

        - `type: "text"`

          default: text

        - `text: string`

          Text returned by the tool

      - `is_error: boolean`

        True when the tool reported an error

      - `name: string`

        Name of the tool that produced this result

      - `tool_use_id: string or null`

        ID of the `tool_use` block this result responds to

      - `truncated: boolean`

        True when one or more text items in `content` were shortened, or `content` is Claude Code's placeholder for content too large to store. Pass `tool_result_max_bytes=-1` to request the full content of shortened items, subject to the server-side maximum. Also true when the result is withheld, whatever limit the request sets.

        default: false

    - `Control object`

      A control event in a remote session, such as a permission request for a tool
      call, an answer to one, or a request about a tool call on the user's own computer.
      Carries identifiers and decisions only, not the tool's input or output. More
      values may be added to `subtype`, `decided_by`, `scope`, `reason`,
      `approval_basis`, `caller_permission_mode` and `code`.

      - `type: "control"`

        default: control

      - `approval_basis: string or null`

        For `remote_tool_call`: how the request was allowed. `attested` (the server matched the call to an approval from the user's Claude app), `carried` (it was sent as allowed on another basis, which does not show whether a person approved the call) or `ask` (it was not sent as allowed; this includes a request to decline a call or to report its outcome). Null when the server sent the request as the session wrote it; `decision` and `caller_permission_mode` are then null too.

      - `caller_permission_mode: string or null`

        For `remote_tool_call`: the permission mode that the server sent with the request, e.g. `default`, `plan` or `acceptEdits`. It can differ from the session's own. A session that bypasses permissions shows `auto` or a stricter mode.

      - `code: string or null`

        For `remote_tool_result`: why the server refused the request. `no_approval` (it found no matching approval); `policy_refused` (a policy, setting or limit does not allow it); `trusted_device_required` (it did not confirm that the session is on a trusted device); `unbound` (it did not confirm that the session has a linked computer); `tool_host_no_live_grant`, `bind_surface` or `not_served` (it could not send the request by this route, though the session may have another route); `serving_disabled` (it was not sending requests at the time, or the request was canceled); or `invalid_request` or `unsupported_protocol` (it could not read the request).

      - `decided_by: "none" or "service" or "user" or null`

        For `permission_response`: who answered. `user` (sent from the session owner's signed-in Claude app, which does not show that a person was present), `service` (Anthropic decided) or `none` (nobody answered). Null when not known.

        - `"none"`

        - `"service"`

        - `"user"`

      - `decision: "allow" or "deny" or null`

        For `permission_response`: `allow` or `deny`, or null when the server cannot tell what the answer decided. For `remote_tool_call`: `allow` when the request was sent as allowed, `deny` when the session reported that the call was declined, and otherwise null. Null on other events.

        - `"allow"`

        - `"deny"`

      - `host: string or null`

        For `remote_tool_call` and `remote_tool_result`: the name of the computer that the call was for, as the session reported it, or `unknown` on a `remote_tool_result` whose request named none.

      - `input_sha256: string or null`

        For `remote_tool_call`: a hexadecimal SHA-256 hash of the arguments sent with the request. Equal arguments have equal hashes. A request to say what became of a call might not carry that call's arguments.

      - `reason: "error" or "expired" or "no_user_present" or 3 more or null`

        For `permission_response`: why the call was denied. `expired` (nobody answered in time), `no_user_present` (nobody was there to ask), `error` (the request could not be shown or answered), `policy` (a rule or setting refused the call), `stopped` (the turn was stopped) or `other`. Null on an allow, and when not known.

        - `"error"`

        - `"expired"`

        - `"no_user_present"`

        - `"other"`

        - `"policy"`

        - `"stopped"`

      - `replay: boolean or null`

        True on a copy of an earlier event. Null otherwise, or when not known.

      - `request_id: string or null`

        Identifier shared by a request and its answers. Null when not known or withheld.

      - `scope: "always" or "once" or "other" or 2 more or null`

        For `permission_response`: how far an allow reaches. `once` (this call), `session` (later calls of the tool in this session), `site` (later calls for one website), `always` (the user's other sessions too) or `other` (more than this call, in another way). Null on a deny, and when not known.

        - `"always"`

        - `"once"`

        - `"other"`

        - `"session"`

        - `"site"`

      - `subtype: string`

        `permission_request` (a request for permission to call a tool), `permission_response` (an answer to one), `remote_tool_call` (the server sent the user's computer a request to make a tool call, to decline it, or to say what became of it) or `remote_tool_result` (the server refused such a request). One call can have several `remote_tool_call` and `remote_tool_result` events, and none of them shows whether the computer ran the call. A block with another `subtype` value can have further fields; keep such a block rather than treating it as an error.

      - `tool_name: string or null`

        Name of the tool the event concerns. On a `remote_tool_call`, it is the name on the computer, which can differ from the `tool_use` block's `name`. Null when not known or withheld.

      - `tool_use_id: string or null`

        ID of the `tool_use` block this event concerns, e.g. `toolu_01AbC...`. That block might not be returned. Null when not known or withheld.

      - `truncated: boolean`

        Always false. Every content block has this field.

        default: false
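
      To read permission history, a client can group control blocks by `request_id` and then summarize each answer from `decision`, `scope`, `reason` and `decided_by`. A minimal sketch follows. The `ControlBlock` type covers only some fields, and `groupByRequest`, `describeAnswer` and the output wording are hypothetical.

      ```typescript
      // Hypothetical type: a subset of the Control fields. Fields that may gain
      // values are typed as string so new values still pass through.
      interface ControlBlock {
        type: "control";
        subtype: string;
        request_id: string | null;
        decision: "allow" | "deny" | null;
        decided_by: string | null;
        scope: string | null;
        reason: string | null;
      }

      // Hypothetical helper: groups blocks that share a request_id, in input order.
      // Blocks without an ID are kept separately, and no subtype is dropped.
      function groupByRequest(blocks: ControlBlock[]) {
        const byRequest = new Map<string, ControlBlock[]>();
        const unmatched: ControlBlock[] = [];
        for (const block of blocks) {
          if (block.request_id === null) {
            unmatched.push(block);
            continue;
          }
          const group = byRequest.get(block.request_id);
          if (group) group.push(block);
          else byRequest.set(block.request_id, [block]);
        }
        return { byRequest, unmatched };
      }

      // Hypothetical helper: summarizes a permission_response block.
      // scope applies to an allow and reason applies to a deny.
      function describeAnswer(block: ControlBlock): string {
        const by = block.decided_by ?? "unknown";
        if (block.decision === "allow") {
          return `allow (scope: ${block.scope ?? "unknown"}, by: ${by})`;
        }
        if (block.decision === "deny") {
          return `deny (reason: ${block.reason ?? "unknown"}, by: ${by})`;
        }
        return `undetermined (by: ${by})`;
      }
      ```

      The sketch keeps replayed events in their groups, since a null `replay` does not prove that an event is an original. An `allow` in the summary records a decision, not that the call ran.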

  - `content_unavailable: boolean`

    True when the stored content could not be returned because it could not be decrypted or it exceeded the server's per-event size bound. `content` is empty in that case, so this field distinguishes 'no content' from 'content withheld'. Also true on an entry that is not a message and stands in for stored records this endpoint does not return. On a session that is returned as the messages of the user's chat, it is also true on a message whose text is withheld and on an entry that stands for withheld tool calls.

    default: false
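
    An empty `content` array means different things depending on this flag, so check the flag first. The sketch below combines it with the block-level `truncated` field; the `EntryContent` type, the `contentState` helper and its labels are hypothetical.

    ```typescript
    // Hypothetical type: only the fields needed to judge what was returned.
    interface EntryContent {
      content: { truncated: boolean }[];
      content_unavailable: boolean;
    }

    // Hypothetical labels for the four cases.
    type ContentState = "unavailable" | "empty" | "truncated" | "returned";

    function contentState(entry: EntryContent): ContentState {
      // Checked first: an unavailable entry can also have an empty content array.
      if (entry.content_unavailable) return "unavailable";
      if (entry.content.length === 0) return "empty";
      // At least one block was shortened or withheld.
      if (entry.content.some((block) => block.truncated)) return "truncated";
      return "returned";
    }
    ```

    The last label is `returned` rather than `complete` because thinking blocks and images are never included.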

  - `created_at: string`

    When the message was recorded (RFC 3339, UTC).

    format: date-time

  - `delivery: PollEvent or SessionNotice or QueuedNotification or Unknown or null`

    Set on a message the session received outside its own turns, except as noted below; null on every other entry. This is the attribution for a delivered message: rely on these fields, not on the message's first text line, which is written for people reading the transcript. Every value was recorded by the server when it delivered the message and is never taken from the message text. An entry that holds several events has one text block per event; `delivery` describes the first event that names a sender.

    A delivered message whose content is withheld for size keeps its `delivery`. If the content could not be read, a `poll_event` has `delivery` null. Other types then carry only `type`, with every other field null, or may have `delivery` null if they were stored before 2026-08-17 UTC. More types may be added; treat a `type` you do not recognize as `unknown`.

    - `PollEvent object`

      An event delivered to the session, with or without a Poll tool call: another
      person's Slack message, another bot's post, a wake-up, or an event from a
      source the session subscribed to.

      - `type: "poll_event"`

        default: poll_event

      - `authority: "human_other" or "human_principal" or "peer_agent" or "world_event" or null`

        How the session treats the event, as the server classified it. It does not say who sent the event: for example, a Claude session's Slack post is `world_event`. The values are `human_principal` (a person the server trusts to direct the session on its user's behalf), `human_other` (a person not treated as directing the session for this event), `peer_agent` (treated as another agent) and `world_event` (treated as something the session observed rather than something it was sent). Null when the server recorded no class, or recorded a class this version of the API does not list.

        - `"human_other"`

        - `"human_principal"`

        - `"peer_agent"`

        - `"world_event"`

      - `event_kind: string or null`

        What kind of event was delivered, for example `slack_message`.

      - `sender: SlackUser or SlackBot or SubscribedSource or 2 more or null`

        Who sent the event. Null when the server recorded no single sender: for example a wake-up, reactions from several people, or some bot posts.

        - `SlackUser object`

          A Slack user account: usually a person, though an app's bot user has one too.
          On an edit or deletion, it is the message's author.

          - `type: "slack_user"`

            default: slack_user

          - `user_id: string`

            The account's Slack user ID.

        - `SlackBot object`

          A bot on Slack.

          - `type: "slack_bot"`

            default: slack_bot

          - `bot_id: string`

            The bot's Slack ID.

        - `SubscribedSource object`

          A source the session subscribed to.

          - `type: "subscribed_source"`

            default: subscribed_source

          - `name: string`

            The source's name.

        - `Server object`

          The server itself sent the event.

          - `type: "server"`

            default: server

        - `Unknown object`

          A sender this version of the API does not describe yet.

          - `type: "unknown"`

            default: unknown

      - `sent_at: string or null`

        When the event was sent (RFC 3339, as the server recorded it): when the Slack message was posted, or when an event from a subscribed source was delivered. Null when the server recorded no time.

    - `SessionNotice object`

      A notice from another remote session or from the server.

      - `type: "session_notice"`

        default: session_notice

      - `notice_class: string or null`

        What kind of notice it is, for example `session_message`.

      - `sender_session_id: string or null`

        The sending remote session's identifier, prefixed `cse_`. Null when the server recorded no sender or the recorded sender is not a session identifier.

    - `QueuedNotification object`

      A notification placed in the session's notification queue, such as a
      pull-request comment, whether or not the session has read it.

      - `type: "queued_notification"`

        default: queued_notification

      - `origin: string or null`

        Where the notification came from, for example `github_webhook`.

      - `queued_at: string or null`

        When the notification was queued (RFC 3339, as the server recorded it). Null when the server recorded no time.

    - `Unknown object`

      A message delivered in a way this version of the API does not describe yet.

      - `type: "unknown"`

        default: unknown
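
    One way to attribute a delivered message is to switch on `delivery.type`, then on `sender.type`, and fall back to `unknown` for any value you do not recognize. This is a sketch with hand-written types that cover only the fields it reads; `describeSender`, `describeDelivery` and the label format are hypothetical.

    ```typescript
    // Hypothetical types: subsets of the sender and delivery schemas.
    type Sender =
      | { type: "slack_user"; user_id: string }
      | { type: "slack_bot"; bot_id: string }
      | { type: "subscribed_source"; name: string }
      | { type: "server" }
      | { type: "unknown" };

    type Delivery =
      | { type: "poll_event"; sender: Sender | null }
      | { type: "session_notice"; sender_session_id: string | null }
      | { type: "queued_notification"; origin: string | null }
      | { type: "unknown" };

    function describeSender(sender: Sender | null): string {
      if (sender === null) return "no single sender";
      switch (sender.type) {
        case "slack_user":
          return `slack_user:${sender.user_id}`;
        case "slack_bot":
          return `slack_bot:${sender.bot_id}`;
        case "subscribed_source":
          return `subscribed_source:${sender.name}`;
        case "server":
          return "server";
        default:
          return "unknown"; // also covers sender types not listed above
      }
    }

    // Returns null when the entry has no delivery record to attribute.
    function describeDelivery(delivery: Delivery | null): string | null {
      if (delivery === null) return null;
      switch (delivery.type) {
        case "poll_event":
          return describeSender(delivery.sender);
        case "session_notice":
          return `session:${delivery.sender_session_id ?? "unknown"}`;
        case "queued_notification":
          return `notification:${delivery.origin ?? "unknown"}`;
        default:
          return "unknown"; // also covers delivery types added later
      }
    }
    ```

    The sketch does not read `authority`, because that field describes how the session treats an event, not who sent it. A null result does not prove the entry was one of the session's own turns, since an unreadable `poll_event` also has `delivery` null.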

  - `role: "assistant" or "control" or "user"`

    Entry role: `user`, `assistant`, or `control` for a control event, such as a permission request, an answer to one, or a request about a tool call on the user's own computer. A `control` entry can hold other blocks too.

    - `"assistant"`

    - `"control"`

    - `"user"`

  - `sent_by_user_id: string or null`

    Identifier of the human account that sent this turn on an agent-owned session. Often null on user-owned sessions, and null there does not mean that the session's `user` sent the turn. Can also be null on an agent-owned session, where several people may take part, when the turn cannot be attributed to one human account (for example, no sender was recorded). On an entry for a permission request or answer, set only where `decided_by` is `user`.
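
    Since a null value is not evidence of who sent a turn, a client should not fall back to the session's `user`. A minimal sketch of that rule follows; the `TurnEntry` type, the `attributeTurn` helper and its `kind` labels are hypothetical.

    ```typescript
    // Hypothetical type: only the fields used for attribution.
    interface TurnEntry {
      role: "assistant" | "control" | "user";
      sent_by_user_id: string | null;
      content: { type: string }[];
    }

    // Hypothetical result labels.
    type Attribution =
      | { kind: "assistant" }
      | { kind: "human"; userId: string }
      | { kind: "tool_result" }
      | { kind: "unattributed" };

    function attributeTurn(entry: TurnEntry): Attribution {
      if (entry.role === "assistant") return { kind: "assistant" };
      // Name a person only when the API recorded one.
      if (entry.sent_by_user_id !== null) {
        return { kind: "human", userId: entry.sent_by_user_id };
      }
      // On a session returned as the user's chat, a tool result is a user entry with sent_by_user_id null.
      if (entry.role === "user" && entry.content.some((b) => b.type === "tool_result")) {
        return { kind: "tool_result" };
      }
      // sent_by_user_id is null; do not assume the session's user.
      return { kind: "unattributed" };
    }
    ```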