---
title: Organizations
url: https://platform.claude.com/docs/en/api/compliance/organizations
---

# Organizations

## List organizations

**GET** `/v1/compliance/organizations`

List organizations under the parent organization.

Returns organizations sorted by creation date in ascending order. Use
`limit` and `page` to paginate: each response includes `has_more` and a
`next_page` token to pass on the next request.
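
A minimal sketch of that pagination loop, assuming `jq` is installed. The function name `list_all_organizations` is hypothetical; the URL, headers, and field names are the ones documented on this page.

```bash
# Hypothetical helper: print every organization, one JSON object per line.
# Assumption: jq is installed.
list_all_organizations() {
  local page="" body
  while :; do
    # -G puts the --data-urlencode values in the query string.
    # The page parameter is sent only once a token is available.
    body=$(curl -fsS -G https://api.anthropic.com/v1/compliance/organizations \
        -H 'anthropic-version: 2026-10-21' \
        -H "Authorization: Bearer $ANTHROPIC_COMPLIANCE_API_KEY" \
        --data-urlencode 'limit=1000' \
        ${page:+--data-urlencode "page=$page"}) || return 1
    printf '%s\n' "$body" | jq -c '.data[]'
    # Keep the token only while has_more is true; otherwise stop.
    page=$(printf '%s\n' "$body" |
        jq -r 'if .has_more then (.next_page // empty) else empty end')
    [ -n "$page" ] || break
  done
}
```

The token is passed back unmodified. `--data-urlencode` escapes characters such as the trailing `=` in the sample token.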

### Query parameters

- `limit: optional number`

  Maximum results (default: 1000, max: 1000)

  default: 1000, minimum: 1, maximum: 1000

- `page: optional string`

  Opaque pagination token from a previous response's `next_page` field. Pass it unchanged to retrieve the next page of results. Don't parse or interpret its contents; the format may change without notice.

### Headers

- `"anthropic-version": string`

  The version of the Claude API to use. Send an available version on every request. A request that sends any other value, including an empty one, returns a 400 error. This endpoint treats a request that omits this header as version `2023-06-01`; some other Compliance API endpoints return a 400 error instead.

  See [API versions](https://platform.claude.com/docs/en/api/versioning?sdk=http) for the available versions.

- `"x-api-key": optional string`
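
One way to send a version on every request is to route calls through a small wrapper. This is a sketch: the function name `compliance_get` and the variable `ANTHROPIC_VERSION` are hypothetical, and the wrapper checks only that the version is non-empty, not that it is an available version.

```bash
# Hypothetical helper: GET a Compliance API path with an explicit version.
# ANTHROPIC_VERSION is a hypothetical variable that the caller sets.
compliance_get() {
  if [ -z "${ANTHROPIC_VERSION:-}" ]; then
    # Fail locally instead of sending a request without a usable version.
    echo 'ANTHROPIC_VERSION is unset or empty' >&2
    return 2
  fi
  curl -fsS "https://api.anthropic.com$1" \
      -H "anthropic-version: $ANTHROPIC_VERSION" \
      -H "Authorization: Bearer $ANTHROPIC_COMPLIANCE_API_KEY"
}
```

For example, run `compliance_get /v1/compliance/organizations` after setting `ANTHROPIC_VERSION`. Sending the header every time avoids relying on the `2023-06-01` fallback, which some other Compliance API endpoints don't offer.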

### Returns

- `data: array of object`

  List of organizations sorted by creation date, ascending

  - `created_at: string`

    Organization creation time (RFC 3339 format)

  - `name: string`

    Organization name

  - `uuid: string`

    Unique identifier for the organization (UUID format)

  - `organization_type: optional "claude_enterprise" or "claude_platform" or "claude_team" or null`

    The kind of organization: `claude_enterprise` for a claude.ai organization on the Enterprise plan, `claude_team` for a claude.ai organization on the Team plan, or `claude_platform` for a Claude Console organization. The value is `null` for an organization of any other kind. More values can be added; treat a value you don't recognize as you would `null`.

    - `"claude_enterprise"`

    - `"claude_platform"`

    - `"claude_team"`

- `has_more: boolean`

  Whether more records exist beyond the current result set

- `next_page: optional string or null`

  Token to retrieve the next page. Pass it as the `page` parameter in your next request.
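
Because `organization_type` can gain new values, a client can map anything it doesn't recognize to `null`. A minimal sketch; the function name and the `claude_future_plan` input are hypothetical.

```bash
# Hypothetical helper: echo a known organization_type, or "null" otherwise.
normalize_organization_type() {
  case "${1:-}" in
    claude_enterprise | claude_platform | claude_team) printf '%s\n' "$1" ;;
    *) echo null ;; # null, missing, or a value added later
  esac
}

normalize_organization_type claude_team        # prints claude_team
normalize_organization_type claude_future_plan # hypothetical value, prints null
```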

### Example

```bash
curl https://api.anthropic.com/v1/compliance/organizations \
    -H 'anthropic-version: 2026-10-21' \
    -H "Authorization: Bearer $ANTHROPIC_COMPLIANCE_API_KEY"
```

#### Response (200)

```json
{
  "data": [
    {
      "created_at": "2025-03-12T18:22:41.123456+00:00",
      "name": "Acme Corp",
      "uuid": "a1b2c3d4-e5f6-4789-a012-3456789abcde",
      "organization_type": "claude_enterprise"
    }
  ],
  "has_more": true,
  "next_page": "cGFnZV90b2tlbl9leGFtcGxlXzE3MzQ1Njc4OTA="
}
```

## Domain types

### Organization List Response

- `OrganizationListResponse object`

  Information about an organization.

  - `created_at: string`

    Organization creation time (RFC 3339 format)

  - `name: string`

    Organization name

  - `uuid: string`

    Unique identifier for the organization (UUID format)

  - `organization_type: optional "claude_enterprise" or "claude_platform" or "claude_team" or null`

    The kind of organization: `claude_enterprise` for a claude.ai organization on the Enterprise plan, `claude_team` for a claude.ai organization on the Team plan, or `claude_platform` for a Claude Console organization. The value is `null` for an organization of any other kind. More values can be added; treat a value you don't recognize as you would `null`.

    - `"claude_enterprise"`

    - `"claude_platform"`

    - `"claude_team"`

## Organizations › Users

### List organization users

**GET** `/v1/compliance/organizations/{org_uuid}/users`

List current user members of an organization.

#### Path parameters

- `org_uuid: string`

  The organization UUID

#### Query parameters

- `limit: optional number`

  Maximum results (default: 500, max: 1000)

  default: 500, minimum: 1, maximum: 1000

- `page: optional string`

  Opaque pagination token from a previous response's `next_page` field. Pass it unchanged to retrieve the next page of results. Don't parse or interpret its contents; the format may change without notice.

#### Headers

- `"anthropic-version": string`

  The version of the Claude API to use. Send an available version on every request. A request that sends any other value, including an empty one, returns a 400 error. This endpoint treats a request that omits this header as version `2023-06-01`; some other Compliance API endpoints return a 400 error instead.

  See [API versions](https://platform.claude.com/docs/en/api/versioning?sdk=http) for the available versions.

- `"x-api-key": optional string`

#### Returns

- `data: array of object`

  List of current organization members sorted by organization join date, ascending

  - `id: string`

    User identifier (tagged ID)

  - `created_at: string`

    User account creation timestamp

    format: date-time

  - `email: string`

    User's current email address

  - `full_name: string`

    User's current full name

  - `organization_role: "admin" or "billing" or "claude_code_user" or 8 more`

    User's built-in role within the organization. This is distinct from any custom RBAC roles that may also be assigned.

    - `"admin"`

    - `"billing"`

    - `"claude_code_user"`

    - `"developer"`

    - `"managed"`

    - `"membership_admin"`

    - `"owner"`

    - `"parent_org_admin"`

    - `"parent_org_owner"`

    - `"primary_owner"`

    - `"user"`

- `has_more: boolean`

  Whether more records exist beyond the current result set

- `next_page: string or null`

  Token to retrieve the next page. Pass it as the `page` parameter in your next request.

#### Example

```bash
curl "https://api.anthropic.com/v1/compliance/organizations/$ORG_UUID/users" \
    -H 'anthropic-version: 2026-10-21' \
    -H "Authorization: Bearer $ANTHROPIC_COMPLIANCE_API_KEY"
```

##### Response (200)

```json
{
  "data": [
    {
      "id": "user_01WxYzAbCdEfGhJkMnPqRsTu",
      "created_at": "2025-03-12T18:22:41.123456Z",
      "email": "jane.doe@example.com",
      "full_name": "Jane Doe",
      "organization_role": "admin"
    }
  ],
  "has_more": true,
  "next_page": "cGFnZV90b2tlbl9leGFtcGxlXzE3MzQ1Njc4OTA="
}
```
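
As a sketch of how this response might be used, the following counts members per built-in role. It assumes `jq` is installed, and the function name `count_by_role` is hypothetical.

```bash
# Hypothetical helper: read one users response on stdin and print
# "<organization_role><TAB><count>" per role, sorted by role name.
# Assumption: jq is installed.
count_by_role() {
  jq -r '.data
    | group_by(.organization_role)
    | .[]
    | "\(.[0].organization_role)\t\(length)"'
}
```

Pipe the `curl` output into `count_by_role`. The counts cover a single page and only built-in roles, not custom RBAC roles.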

## Organizations › User Preferences

### List organization members' personal preferences

**GET** `/v1/compliance/organizations/{org_uuid}/user_preferences`

This endpoint is in beta.

List the personal preferences of an organization's current members.

Returns each member's "Instructions for Claude" and Cowork "Global
instructions" text. Both are account-level settings: the same text is
returned under every Enterprise organization the member belongs to.
A request for any other kind of organization, such as a Console
organization or one on the Team plan, returns a 404.

Members are listed in the order they joined the organization, oldest
first; use `limit` and `page` to paginate. A page may hold fewer than
`limit` rows, or none at all, without being the last page, because the
server bounds the work it does per request. Follow `next_page` until it
is `null`.

Both values are withheld for a member whose personal account was subject
to a domain claim and who chose to start fresh or did not respond to the
claim by its deadline. This includes text they saved later. The member is
treated as having set neither value. The same applies to a member who
started moving their account's data into an organization before
September 1, 2026 (UTC), even if the move didn't finish.
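
A withheld value looks the same as one the member never set, so a report shouldn't label `null` as simply "unset". A sketch, assuming `jq` is installed; the function name and the `set` and `unset_or_withheld` labels are hypothetical.

```bash
# Hypothetical helper: read one user_preferences response on stdin and print
# email, "Instructions for Claude" state, and Cowork state, tab-separated.
# Assumptions: jq is installed; the state labels are illustrative.
preference_states() {
  jq -r '
    def state: if . == null then "unset_or_withheld" else "set" end;
    .data[]
    | [.user.email_address,
       (.conversation_preferences | state),
       (.cowork_global_instructions | state)]
    | @tsv'
}
```

Members with both values withheld appear only when the request sets `include_unset=true`, because they are treated as having set neither value.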

#### Path parameters

- `org_uuid: string`

  The organization's UUID

#### Query parameters

- `include_unset: optional boolean`

  When true, list every current member, with `null` for each value they have not set. By default only members with at least one value set are listed.

  default: false

- `limit: optional number`

  Maximum results (default: 20, max: 100)

  default: 20, minimum: 1, maximum: 100

- `page: optional string`

  Opaque pagination token from a previous response's `next_page` field. Pass it unchanged to retrieve the next page of results. Don't parse or interpret its contents; the format may change without notice.

- `"user_ids[]": optional array of string`

  Restrict the list to these users (max 10 per request). An entry that does not name a current member of the organization matches nothing. Omit to list every eligible member. Enumerate IDs via `GET /v1/compliance/organizations/{org_uuid}/users`.

  maxItems: 10
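
To look up more than 10 users, split the IDs into batches. This sketch assumes the array is sent by repeating `user_ids[]` (percent-encoded as `user_ids%5B%5D`) once per ID, and that the IDs contain only URL-safe characters, as in the samples on this page. Both function names are hypothetical.

```bash
# Hypothetical helper: print one query string per batch of up to 10 IDs.
# Assumptions: arrays are sent as repeated user_ids[] parameters,
# and IDs need no percent-encoding.
user_ids_queries() {
  local n=0 query="" id
  for id in "$@"; do
    query="${query:+$query&}user_ids%5B%5D=$id"
    n=$((n + 1))
    if [ "$n" -eq 10 ]; then
      printf '%s\n' "$query"
      query=""
      n=0
    fi
  done
  # Flush the final partial batch, if there is one.
  if [ -n "$query" ]; then printf '%s\n' "$query"; fi
}

# Hypothetical helper: print the first response page for each batch.
# Usage: fetch_preferences_for "$ORG_UUID" user_id...
fetch_preferences_for() {
  local org_uuid="$1" query
  shift
  user_ids_queries "$@" | while read -r query; do
    curl -fsS \
        "https://api.anthropic.com/v1/compliance/organizations/$org_uuid/user_preferences?$query" \
        -H 'anthropic-version: 2026-10-21' \
        -H "Authorization: Bearer $ANTHROPIC_COMPLIANCE_API_KEY" || return 1
    echo
  done
}
```

The sketch fetches only the first page of each batch. A complete client would still follow `next_page` for each batch until it is `null`.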

#### Headers

- `"anthropic-version": string`

  The version of the Claude API to use. Send an available version on every request. A request that sends any other value, including an empty one, returns a 400 error. This endpoint treats a request that omits this header as version `2023-06-01`; some other Compliance API endpoints return a 400 error instead.

  See [API versions](https://platform.claude.com/docs/en/api/versioning?sdk=http) for the available versions.

- `"x-api-key": optional string`

#### Returns

- `data: array of object`

  Current organization members in the order they joined the organization, oldest first. By default, only members with at least one value set are listed; with `include_unset=true`, every member is listed.

  - `conversation_preferences: string or null`

    The member's "Instructions for Claude" text from their personal settings, with leading and trailing whitespace removed. This field is `null` if the member hasn't set the text or has cleared it. The field is also `null` if the API withholds the text after a domain claim or an account move.

  - `cowork_global_instructions: string or null`

    The member's "Global instructions" text for Cowork, Claude's desktop agent, with leading and trailing whitespace removed. This field is `null` if the member hasn't set the text or has cleared it. The field is also `null` if the API withholds the text after a domain claim or an account move.

  - `user: object`

    The organization member.

    - `id: string`

      User identifier

    - `email_address: string`

      User's current email address

- `has_more: boolean`

  Whether there is a further page to request. A page can hold fewer records than `limit`, or none, and still have more: the server bounds the work it does per request.

- `next_page: string or null`

  Token to retrieve the next page. Pass it as the `page` parameter in your next request. The value is `null` on the last page.

#### Example

```bash
curl "https://api.anthropic.com/v1/compliance/organizations/$ORG_UUID/user_preferences" \
    -H 'anthropic-version: 2026-10-21' \
    -H "Authorization: Bearer $ANTHROPIC_COMPLIANCE_API_KEY"
```

##### Response (200)

```json
{
  "data": [
    {
      "conversation_preferences": "Always answer in British English.",
      "cowork_global_instructions": "Prefer short status updates.",
      "user": {
        "id": "user_01WxYzAbCdEfGhJkMnPqRsTu",
        "email_address": "jane.doe@example.com"
      }
    }
  ],
  "has_more": true,
  "next_page": "cGFnZV90b2tlbl9leGFtcGxlXzE3MzQ1Njc4OTA="
}
```

## Organizations › Roles

### List Compliance Roles

**GET** `/v1/compliance/organizations/{org_uuid}/roles`

List the roles in an organization.

#### Path parameters

- `org_uuid: string`

  The organization UUID

#### Query parameters

- `limit: optional number`

  Maximum results (default: 500, max: 1000)

  default: 500, minimum: 1, maximum: 1000

- `page: optional string`

  Opaque pagination token from a previous response's `next_page` field. Pass it unchanged to retrieve the next page of results. Don't parse or interpret its contents; the format may change without notice.

#### Headers

- `"anthropic-version": string`

  The version of the Claude API to use. Send an available version on every request. A request that sends any other value, including an empty one, returns a 400 error. This endpoint treats a request that omits this header as version `2023-06-01`; some other Compliance API endpoints return a 400 error instead.

  See [API versions](https://platform.claude.com/docs/en/api/versioning?sdk=http) for the available versions.

- `"x-api-key": optional string`

#### Returns

- `data: array of object`

  List of roles

  - `id: string`

    Role identifier (tagged ID)

  - `created_at: string or null`

    Role creation timestamp (RFC 3339)

    format: date-time

  - `description: string`

    Role description

  - `name: string`

    Role name

  - `updated_at: string or null`

    Role last-updated timestamp (RFC 3339)

    format: date-time

- `has_more: boolean`

  Whether more records exist beyond the current result set

- `next_page: string or null`

  Token to retrieve the next page. Pass it as the `page` parameter in your next request.

#### Example

```bash
curl "https://api.anthropic.com/v1/compliance/organizations/$ORG_UUID/roles" \
    -H 'anthropic-version: 2026-10-21' \
    -H "Authorization: Bearer $ANTHROPIC_COMPLIANCE_API_KEY"
```

##### Response (200)

```json
{
  "data": [
    {
      "id": "rbac_role_01SGBg3kEnZrdsVR2QmyJbvD",
      "created_at": "2025-03-12T18:22:41.123456Z",
      "description": "Full administrative access to organization settings and members",
      "name": "Organization Admin",
      "updated_at": "2025-03-14T09:05:17.456789Z"
    }
  ],
  "has_more": true,
  "next_page": "cGFnZV90b2tlbl9leGFtcGxlXzE3MzQ1Njc4OTA="
}
```

### Get Compliance Role

**GET** `/v1/compliance/organizations/{org_uuid}/roles/{role_id}`

Retrieve a single role in an organization by its ID.

#### Path parameters

- `org_uuid: string`

  The organization UUID

- `role_id: string`

  The role ID (tagged ID, e.g., `rbac_role_abc123`)

#### Headers

- `"anthropic-version": string`

  The version of the Claude API to use. Send an available version on every request. A request that sends any other value, including an empty one, returns a 400 error. This endpoint treats a request that omits this header as version `2023-06-01`; some other Compliance API endpoints return a 400 error instead.

  See [API versions](https://platform.claude.com/docs/en/api/versioning?sdk=http) for the available versions.

- `"x-api-key": optional string`

#### Returns

- `id: string`

  Role identifier (tagged ID)

- `created_at: string or null`

  Role creation timestamp (RFC 3339)

  format: date-time

- `description: string`

  Role description

- `name: string`

  Role name

- `updated_at: string or null`

  Role last-updated timestamp (RFC 3339)

  format: date-time

#### Example

```bash
curl "https://api.anthropic.com/v1/compliance/organizations/$ORG_UUID/roles/$ROLE_ID" \
    -H 'anthropic-version: 2026-10-21' \
    -H "Authorization: Bearer $ANTHROPIC_COMPLIANCE_API_KEY"
```

##### Response (200)

```json
{
  "id": "rbac_role_01SGBg3kEnZrdsVR2QmyJbvD",
  "created_at": "2025-03-12T18:22:41.123456Z",
  "description": "Full administrative access to organization settings and members",
  "name": "Organization Admin",
  "updated_at": "2025-03-14T09:05:17.456789Z"
}
```

## Organizations › Roles › Permissions

### List Compliance Role Permissions

**GET** `/v1/compliance/organizations/{org_uuid}/roles/{role_id}/permissions`

List the permissions of a role in an organization.

#### Path parameters

- `org_uuid: string`

  The organization UUID

- `role_id: string`

  The role ID (tagged ID, e.g., `rbac_role_abc123`)

#### Query parameters

- `limit: optional number`

  Maximum results (default: 500, max: 1000)

  default: 500, minimum: 1, maximum: 1000

- `page: optional string`

  Opaque pagination token from a previous response's `next_page` field. Pass it unchanged to retrieve the next page of results. Don't parse or interpret its contents; the format may change without notice.

#### Headers

- `"anthropic-version": string`

  The version of the Claude API to use. Send an available version on every request. A request that sends any other value, including an empty one, returns a 400 error. This endpoint treats a request that omits this header as version `2023-06-01`; some other Compliance API endpoints return a 400 error instead.

  See [API versions](https://platform.claude.com/docs/en/api/versioning?sdk=http) for the available versions.

- `"x-api-key": optional string`

#### Returns

- `data: array of object`

  List of permissions

  - `action: string`

    Action permitted on the resource

  - `resource_id: string`

    Identifier of the resource the permission applies to

  - `resource_type: string`

    Type of resource the permission applies to

- `has_more: boolean`

  Whether more records exist beyond the current result set

- `next_page: string or null`

  Token to retrieve the next page. Pass it as the `page` parameter in your next request.

#### Example

```bash
curl "https://api.anthropic.com/v1/compliance/organizations/$ORG_UUID/roles/$ROLE_ID/permissions" \
    -H 'anthropic-version: 2026-10-21' \
    -H "Authorization: Bearer $ANTHROPIC_COMPLIANCE_API_KEY"
```

##### Response (200)

```json
{
  "data": [
    {
      "action": "claude_code",
      "resource_id": "a1b2c3d4-e5f6-4789-a012-3456789abcde",
      "resource_type": "organization"
    }
  ],
  "has_more": true,
  "next_page": "cGFnZV90b2tlbl9leGFtcGxlXzE3MzQ1Njc4OTA="
}
```
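
Permissions are listed one role at a time, so an organization-wide view combines this endpoint with the roles list. A minimal sketch, assuming `jq` is installed; `fetch_all` and `role_permission_report` are hypothetical names.

```bash
# Hypothetical helper: print every item from a paginated path, one per line.
# Assumption: jq is installed.
fetch_all() {
  local page="" body
  while :; do
    body=$(curl -fsS -G "https://api.anthropic.com$1" \
        -H 'anthropic-version: 2026-10-21' \
        -H "Authorization: Bearer $ANTHROPIC_COMPLIANCE_API_KEY" \
        ${page:+--data-urlencode "page=$page"}) || return 1
    printf '%s\n' "$body" | jq -c '.data[]'
    page=$(printf '%s\n' "$body" |
        jq -r 'if .has_more then (.next_page // empty) else empty end')
    [ -n "$page" ] || break
  done
}

# Hypothetical helper: print role ID, resource type, resource ID, and action,
# tab-separated, for every permission of every role.
# Usage: role_permission_report "$ORG_UUID"
role_permission_report() {
  local base="/v1/compliance/organizations/$1/roles" role_id
  fetch_all "$base" | jq -r '.id' | while read -r role_id; do
    fetch_all "$base/$role_id/permissions" |
      jq -r --arg role "$role_id" \
        '[$role, .resource_type, .resource_id, .action] | @tsv'
  done
}
```

A failed request prints a `curl` error, but the sketch doesn't stop the report on it, so check standard error before treating the output as complete.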

## Organizations › Settings

### Get effective organization settings

**GET** `/v1/compliance/organizations/{organization_id}/settings`

Retrieve the effective settings for an organization.

Returns the settings currently in force for the given organization: the
enforced state after all policies are applied, which may differ from what
is configured in the admin console. Limits from a member's role are not
reflected. Settings an organization's administrators cannot change (for
example, ones controlled by Anthropic policy or not available to the
organization) are omitted from the list.

Settings that report a compliance arrangement with Anthropic are the
exception:

- The HIPAA compliance and Access Transparency settings are always included.

- The API zero data retention setting is reported for Claude Console
  organizations.

- The Claude Code zero data retention, customer-managed encryption keys
  (CMEK), and US-only inference settings are reported for Claude Enterprise
  organizations, as are the HIPAA configuration for Claude Code and Cowork
  and the unified HIPAA configuration (`hipaa_full_configuration_enabled`).

Each reports whether the arrangement is in place at the organization level;
a retention setting on an individual workspace is not reflected.

The organization must belong to the API key's organization hierarchy;
unknown organizations and organizations outside the hierarchy return 404.

The `verified_domains`, `identity_providers`, `organization_creation_blocked`,
`connector_domain_guard_enabled`, and `centralized_management_enabled`
settings describe the whole parent organization and are returned only to API
keys that are not restricted to a single organization. The
`organization_creation_blocked` and `connector_domain_guard_enabled` settings
are true only while the parent organization has a verified domain.

The `compliance_api_logging_enabled` setting reports whether compliance
logging is on for this organization, and is omitted on plans without the
Compliance API. The `smart_reports_attribution_enabled` setting can be
omitted when the API key was not created in the requested organization; its
absence does not mean it is off.
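
Because a setting can be omitted without being off, a lookup has three outcomes: true, false, or not reported. A minimal sketch, assuming `jq` is installed and that each entry in `settings` carries its enforced value in a field named `value`. The function name and the `not_reported` label are hypothetical.

```bash
# Hypothetical helper: read a settings response on stdin and print
# true, false, or not_reported for the named boolean setting.
# Assumptions: jq is installed; the enforced value is in a "value" field.
boolean_setting() {
  jq -r --arg name "$1" '
    [.settings[] | select(.name == $name)]
    | if length == 0 then "not_reported" else (.[0].value | tostring) end'
}
```

For example, pipe the response into `boolean_setting smart_reports_attribution_enabled`. The sketch checks `length` instead of using jq's `//` operator, because `//` treats `false` like a missing value and would merge two of the three outcomes.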

#### Path parameters

- `organization_id: string`

  The organization's UUID

#### Headers

- `"anthropic-version": string`

  The version of the Claude API to use. Send an available version on every request. A request that sends any other value, including an empty one, returns a 400 error. This endpoint treats a request that omits this header as version `2023-06-01`; some other Compliance API endpoints return a 400 error instead.

  See [API versions](https://platform.claude.com/docs/en/api/versioning?sdk=http) for the available versions.

- `"x-api-key": optional string`

#### Returns

- `type: optional "effective_organization_settings"`

  default: effective_organization_settings

- `api_keys: array of object`

  Compliance API keys configured for the organization hierarchy, ordered by creation time ascending. Key secret values are never included.

  - `type: optional "compliance_api_key"`

    default: compliance_api_key

  - `id: string`

    Unique identifier for the API key.

  - `created_at: string`

    When the key was created.

    format: date-time

  - `created_by_id: string or null`

    Identifier of the user who created the key, or null when the key was created by automation or its creator's account no longer exists.

  - `is_active: boolean`

    Whether the key is currently active. A deactivated key is listed for audit visibility but cannot authenticate requests.

  - `name: string`

    The name given to the API key when it was created.

  - `scopes: array of string`

    The permission scopes granted to the key.

  - `expires_at: optional string or null`

    When the key will stop authenticating, or null when the key does not expire.

    format: date-time

- `organization_id: string`

- `settings: array of Boolean or Integer or String or 11 more`

  - `Boolean object`

    A setting whose enforced value is a single true/false flag.

    The words in quotes after "Admin setting" are the setting's label in organization
    settings. Labels can change, and can differ between organizations.

    - `type: optional "boolean"`

      default: boolean

    - `name: "access_transparency_enabled" or "ai_powered_artifacts_enabled" or "analytics_api_enabled" or 134 more`

      - `"access_transparency_enabled"`

        Whether Access Transparency is on for the whole organization. When false, it can still be on for individual workspaces.

      - `"ai_powered_artifacts_enabled"`

        Whether artifacts can use Claude. Admin setting: "AI-powered artifacts".

      - `"analytics_api_enabled"`

        Whether the Analytics API is on. Admin setting: "Analytics API".

      - `"api_workbench_feedback_collection_enabled"`

        Whether members of a Claude Console organization can rate responses in the Workbench and share that feedback with Anthropic.

      - `"api_zero_data_retention_enabled"`

        Whether Anthropic has turned on zero data retention for the Claude Console organization. This value might not apply to workspaces that have their own retention setting.

      - `"artifact_app_full_access_enabled"`

        Whether artifacts installed as apps can ask members for full access to their computer.

      - `"artifact_app_permissions_enabled"`

        Whether artifacts installed as apps can ask members for permission to use desktop features, such as notifications and keyboard shortcuts.

      - `"artifact_connectors_enabled"`

        Whether artifacts can use connectors. Admin setting: "Enable artifact connectors".

      - `"artifact_external_sharing_enabled"`

        Whether members can share artifacts by public link. When false, an admin can still allow a public link for a single artifact. Admin setting: "External sharing".

      - `"artifact_install_as_app_enabled"`

        Whether members can install artifacts as apps in Claude Desktop.

      - `"artifact_motion_record_enabled"`

        Whether members can record their screen, camera, and microphone and add the recording to a Motion artifact. Admin setting: "Record in Motion".

      - `"artifact_organization_wide_sharing_enabled"`

        Whether members can share artifacts with the whole organization. Admin setting: "Organization-wide sharing".

      - `"artifact_outside_organization_invites_enabled"`

        Whether members can invite people outside the organization to an artifact by email. A separate setting controls invitations within the parent organization. Admin setting: "Email invitations outside your organization".

      - `"artifact_presence_enabled"`

        Whether people can see who is viewing an artifact. Admin setting: "Viewer activity".

      - `"artifact_publishing_enabled"`

        Whether members can create, edit, and share artifacts. When false, some existing artifacts and links still work. Admin setting: "Artifacts".

      - `"artifact_type_dashboards_enabled"`

        Whether members can create artifacts of Anthropic's built-in Data type, such as dashboards. Admin setting: "Data", under "Artifact types".

      - `"artifact_type_design_enabled"`

        Whether members can create artifacts of Anthropic's built-in Design type. For standalone Claude Design, see `claude_design_enabled`. Admin setting: "Design", under "Artifact types".

      - `"artifact_type_docs_enabled"`

        Whether members can create artifacts of Anthropic's built-in Docs type. Admin setting: "Docs", under "Artifact types".

      - `"artifact_type_motion_enabled"`

        Whether members can create artifacts of Anthropic's built-in Motion type. Admin setting: "Motion", under "Artifact types".

      - `"artifact_type_sheets_enabled"`

        Whether members can create artifacts of Anthropic's built-in Sheets type. Admin setting: "Sheets", under "Artifact types".

      - `"artifact_type_slides_enabled"`

        Whether members can create artifacts of Anthropic's built-in Slides type. Admin setting: "Slides", under "Artifact types".

      - `"artifact_type_whiteboard_enabled"`

        Whether members can create artifacts of Anthropic's built-in Whiteboard type. Admin setting: "Whiteboard", under "Artifact types".

      - `"ask_your_org_enabled"`

        Whether members can search across the organization's connected sources. Admin setting: "Ask your org", or the organization's own name for it.

      - `"browser_captcha_attempts_enabled"`

        Whether members can have Claude try to solve CAPTCHAs and other human verification challenges when it works in a browser.

      - `"browser_sign_in_code_lookup_enabled"`

        Whether members can have Claude find and use one-time sign-in codes when it works in a browser.

      - `"built_in_browser_data_import_enabled"`

        Whether members can import cookies and site data from other browsers into the built-in browser. Admin setting: "Import cookies from other browsers".

      - `"built_in_browser_enabled"`

        Whether Claude can use the built-in browser of the Claude desktop app to open websites. Admin setting: "Built-in browser".

      - `"centralized_management_enabled"`

        Whether the parent organization is enrolled in Centralized Management.

      - `"chat_cowork_unified_enabled"`

        Whether unified Chat and Cowork is on. Admin setting: "Chat and Cowork unified".

      - `"chat_enabled"`

        Whether members can use chat. This setting also controls whether they can use projects outside Cowork. Admin setting: "Chat".

      - `"claude_academy_inference_enabled"`

        Whether members can use Claude in Claude Academy. Admin setting: "Claude in Academy".

      - `"claude_ai_ccr_support_sharing_enabled"`

        Whether the Anthropic support access setting for Claude Code sessions is on.

      - `"claude_ai_chat_external_sharing_enabled"`

        Whether members can share chats with people outside the organization.

      - `"claude_ai_chat_org_sharing_enabled"`

        Whether members can share a chat with everyone in the organization, unless another restriction prevents it. Admin setting: "Share chats with everyone in your organization".

      - `"claude_ai_chat_sharing_enabled"`

        Whether members can share chats. Admin setting: "Share chats".

      - `"claude_ai_feedback_collection_enabled"`

        Whether members can rate Claude's responses and share that feedback with Anthropic. Admin setting: "Rate chats".

      - `"claude_ai_integration_sharing_enabled"`

        Whether members can share chats that use connectors. Admin setting: "Share chats that use connectors".

      - `"claude_ai_skill_plugins_scanning_enabled"`

        Whether skills and plugins are scanned for security concerns when they are uploaded. A member's own uploads are not scanned if their custom role does not include scanning.

      - `"claude_code_desktop_bypass_permissions_enabled"`

        A former admin setting for Claude Code's bypass permissions mode. A value of false does not mean that the mode is blocked. To block it, set `permissions.disableBypassPermissionsMode` to `disable` in Claude Code's managed settings.

      - `"claude_code_desktop_enabled"`

        Whether members can use Claude Code in the Claude desktop app. Admin setting: "Desktop", for Claude Code.

      - `"claude_code_fast_mode_enabled"`

        Whether members can use fast mode in Claude Code. Admin setting: "Fast mode".

      - `"claude_code_managed_settings_group_based"`

        Whether groups of members have their own Claude Code managed settings, in place of one configuration for the organization.

      - `"claude_code_metrics_logging_enabled"`

        Whether Claude Code sends usage metrics for the organization's analytics. Admin setting: "Claude Code analytics".

      - `"claude_code_personal_environments_disabled"`

        Whether members are blocked from creating personal Anthropic-hosted environments for Claude Code and from starting cloud sessions or scheduled tasks in them. Admin setting: "Allow members to create personal environments". The value is true when that setting is off.

      - `"claude_code_remote_control_enabled"`

        Whether members can use claude.ai or the Claude mobile app to continue Claude Code sessions that run on their computer. Admin setting: "Remote Control".

      - `"claude_code_review_enabled"`

        Whether Claude can review the organization's pull requests through Code Review. When false, members can still start reviews from Claude Code. Admin setting: "Allow code review".

      - `"claude_code_review_tips_enabled"`

        Whether Claude adds tips about Code Review to pull requests. Admin setting: "Show tips on pull requests".

      - `"claude_code_routines_enabled"`

        Whether members can create scheduled and webhook-triggered tasks that run Claude Code in the cloud. Turning this setting off also turns off Cowork's scheduled tasks in the cloud. Claude Tag's scheduled tasks can still run. Admin setting: "Scheduled tasks".

      - `"claude_code_security_enabled"`

        Whether Claude Security is on. Admin setting: "Turn on for your organization", for Claude Security.

      - `"claude_code_trusted_devices_required"`

        Whether members must verify each new device before it can connect remotely to Claude on their computer. Admin setting: "Require trusted devices".

      - `"claude_code_web_enabled"`

        Whether members can use Claude Code in cloud sessions. Admin setting: "Cloud sessions".

      - `"claude_code_workflows_enabled"`

        Whether members can run dynamic workflows in Claude Code. Admin setting: "Dynamic workflows".

      - `"claude_data_certified_queries_enabled"`

        Whether the organization can certify Claude Data queries and artifacts as trusted. Before queries can be certified, an admin must also choose a plugin to store them. Claude can read the stored queries wherever that plugin is installed, even when this setting is false. Admin setting: "Certified queries", under "Data".

      - `"claude_data_live_sharing_enabled"`

        Whether an editor can let viewers in the organization run a Data artifact's queries with the editor's connector access. Those viewers can see the results without their own access to the data source. Access Transparency or organization-wide zero data retention might block this feature even when the setting is true. Admin setting: "Live sharing", under "Data".

      - `"claude_design_enabled"`

        Whether members can access the projects that they have in standalone Claude Design. For designs that are artifacts, see `artifact_type_design_enabled`. Admin setting: "Enable for your organization", for Claude Design.

      - `"claude_desktop_organization_required"`

        Whether members who also belong to another organization must switch to this one when they sign in to Claude Desktop. Device management or another organization's settings can prevent the switch. This setting does not stop people from signing in with another account. Admin setting: "Require this organization in Claude Desktop".

      - `"claude_enterprise_claude_code_zero_data_retention_enabled"`

        Whether zero data retention applies to Claude Code.

      - `"claude_for_apple_watch_enabled"`

        Whether members can use Claude for Apple Watch. Admin setting: "Claude for Apple Watch".

      - `"claude_in_chrome_enabled"`

        Whether members can use Claude in Chrome. Admin setting: "Claude in Chrome".

      - `"claude_in_slack_direct_messages_enabled"`

        Whether members can send direct messages to Claude Tag. Admin setting: "Allow direct messages", for Claude Tag.

      - `"claude_in_slack_enabled"`

        Whether members can use Claude Tag. Admin setting: "Claude Tag".

      - `"claude_in_slack_verified_domain_required"`

        Whether a member's Slack email address must be on a verified domain before they can connect Slack to their Claude account in this organization. Admin setting: "Restrict to your verified domains", for Claude Tag.

      - `"claude_science_auto_mode_enabled"`

        Whether members can use auto mode in the standalone Claude Science desktop app. In auto mode, Claude approves its own actions.

      - `"claude_science_custom_connectors_enabled"`

        Whether members can add custom connectors in the standalone Claude Science desktop app.

      - `"claude_science_custom_skills_enabled"`

        Whether members can add custom skills in the standalone Claude Science desktop app.

      - `"claude_science_enabled"`

        Whether the standalone Claude Science desktop app is on. Even when this setting is false, members might be able to use Claude Science in Claude.

      - `"claude_science_local_work_import_enabled"`

        Whether members can import Claude Science work into their account in the organization. This setting applies to work saved on their computer under another sign-in.

      - `"claude_science_managed_network_allowlist_enabled"`

        Whether the organization manages the network allowlist for the standalone Claude Science desktop app. When this setting is false, each member manages their own allowlist.

      - `"claude_science_memory_enabled"`

        Whether memory is on in the standalone Claude Science desktop app.

      - `"claude_science_modal_enabled"`

        Whether members can connect Modal cloud compute in the standalone Claude Science desktop app.

      - `"claude_science_scientific_model_endpoints_enabled"`

        Whether members can use scientific model endpoints in the standalone Claude Science desktop app.

      - `"claude_science_ssh_hosts_enabled"`

        Whether members can use SSH hosts with Claude Science.

      - `"cmek_enabled"`

        Whether the organization uses a customer-managed encryption key (CMEK). Admin setting: "Encryption keys".

      - `"code_execution_enabled"`

        Whether Claude can run code in the cloud and create files in chats. Cowork and Claude Code have their own settings. Admin setting: "Cloud code execution and file creation".

      - `"code_execution_network_egress_enabled"`

        Whether code that Claude runs in chats has network access. The value is false when code execution is off for chats, even if Cowork has network access. Admin setting: "Network access".

      - `"compliance_api_logging_enabled"`

        Whether the organization's activities are recorded for the Compliance API. Admin setting: "Compliance API".

      - `"computer_access_enabled"`

        Whether members can let Claude access their computer's files, apps, and browser from scheduled tasks, Claude on the web, or the Claude mobile apps. For Claude Code Remote Control, see `claude_code_remote_control_enabled`. Admin setting: "Computer access".

      - `"connector_domain_guard_enabled"`

        Whether connecting a service by signing in to it with an email address on a verified domain is limited to the enterprise's Claude accounts. This restriction applies to supported connectors. Admin setting: "Restrict verified-domain connectors to your enterprise".

      - `"connector_file_downloads_enabled"`

        Whether members can get files from connectors.

      - `"connector_file_uploads_enabled"`

        Whether members can send files to connectors.

      - `"connector_requests_enabled"`

        Whether members can ask for connectors that the organization does not have. Admin setting: "Let members request connectors".

      - `"connector_tools_default_always_allow"`

        Whether members can choose "Always allow" for a connector tool. Even when this setting is false, connector tools can run without approval in some places, such as scheduled tasks. Some organizations do not have an admin switch for this setting. For Cowork and cloud sessions, see also `cowork_mcp_always_allow_enabled`.

      - `"content_redaction_enabled"`

        Whether content redaction applies to the organization. A value of true does not mean that Claude removes sensitive data from conversations. Admins cannot change this setting directly; its value depends on arrangements with Anthropic, such as the HIPAA configuration or organization-wide zero data retention.

      - `"cowork_act_without_asking_mode_enabled"`

        Whether members can let Claude act without asking for approval in Cowork. In unified Chat and Cowork, this setting applies to scheduled tasks and the built-in browser. Admin setting: "Allow 'Skip all approvals' mode".

      - `"cowork_auto_mode_enabled"`

        Whether members can let Claude approve its own actions after a safety check. This setting applies to Cowork and to unified Chat and Cowork. Admin setting: "Allow Auto mode".

      - `"cowork_enabled"`

        Whether members can use Cowork as a separate product. For unified Chat and Cowork, see `chat_cowork_unified_enabled`. Admin setting: "Enable for your organization", for Cowork.

      - `"cowork_live_artifacts_enabled"`

        Whether members can use and share Live Artifacts, which are pages that Cowork saves on a member's computer. Admin setting: "Live Artifacts in Cowork".

      - `"cowork_mcp_always_allow_enabled"`

        Whether members can choose "Always allow" for connector tools that can make changes. This setting applies to Cowork, cloud sessions, and unified Chat and Cowork. Even when this setting is false, scheduled tasks can run these tools without approval. Admin setting: "Allow 'Always allow' for connector tools".

      - `"cowork_otlp_export_configured"`

        Whether an OpenTelemetry endpoint is set for Cowork monitoring.

      - `"desktop_extension_allowlist_enabled"`

        Whether members can install only the desktop extensions on the organization's allowlist. Admin setting: "Desktop extension allowlist".

      - `"directory_sync_enabled"`

        Whether directory sync (SCIM) is on.

      - `"discoverability_enabled"`

        Whether people can find the organization by their email domain and either join or ask to join. `discoverable_domains` lists the eligible domains. Admin setting: "Discoverable", in the list of domains.

      - `"efficient_mode_enabled"`

        Whether efficient mode is on for unified Chat and Cowork.

      - `"email_updates_from_anthropic_enabled"`

        Whether the organization allows Anthropic to email its members about new features, tips, and offers. This setting does not apply to Owners and Primary Owners, or to other email, such as account notices and event invitations. The value does not reflect a member's own choice to unsubscribe. Admin setting: "Email updates from Anthropic".

      - `"frontier_data_use_enabled"`

        Whether the frontier services data use setting is on.

      - `"group_skill_sharing_enabled"`

        Whether members can share skills and plugins with groups.

      - `"hipaa_claude_code_cowork_restrictions_enabled"`

        Whether the HIPAA configuration also applies to Claude Code and Cowork in local mode.

      - `"hipaa_compliance_enabled"`

        Whether the organization has the HIPAA configuration. Admin setting: "HIPAA configuration".

      - `"hipaa_full_configuration_enabled"`

        Whether the HIPAA configuration also applies to unified Claude, Claude Code cloud sessions, and other cloud features. The value is false while zero data retention applies to Claude Code. Admin setting: "Unified HIPAA configuration".

      - `"inference_hooks_enabled"`

        Whether Inference hooks are allowed for the organization. To see whether prompts are inspected, check `inference_hooks_configuration`. Admin setting: "Allow for your organization", under "Inference hooks".

      - `"inline_visualizations_enabled"`

        Whether Claude can show interactive charts and diagrams in a conversation. Admin setting: "Inline visualizations".

      - `"invite_link_enabled"`

        Whether people can join with an invite link. Admin setting: "Invite link".

      - `"ip_allowlist_enabled"`

        Whether access is limited to the addresses in `ip_allowlist_ip_ranges`. Admin setting: "IP allowlist".

      - `"join_request_auto_approval_enabled"`

        Whether people can join without an admin's approval when a member invites them or when they find the organization. Admin setting: "New member approval".

      - `"location_metadata_enabled"`

        Whether Claude can use members' approximate location (city or region). Admin setting: "Location metadata".

      - `"managed_mobile_apps_enabled"`

        Whether the organization allows Claude for Intune. A value of true does not mean that the app is set up. Admin setting: "Mobile app restriction".

      - `"member_invites_enabled"`

        Whether members can invite people by email. Admin setting: "Member invites".

      - `"member_usage_dashboard_visible"`

        Whether members can see their own spend by product, model, and skill. Admin setting: "Member analytics".

      - `"member_usage_ring_enabled"`

        Whether members see a ring in the chat and Cowork message box when they are close to their own usage or spend limit. The ring shows how much of that limit they have used. This setting does not apply to the mobile apps. Admin setting: "Usage ring in the message box".

      - `"memory_enabled"`

        Whether Claude remembers context from each member's own past chats. This setting does not apply to searching past chats. Admin setting: "Enable memory for your team".

      - `"office_agents_otlp_export_configured"`

        Whether an OpenTelemetry endpoint is set for Office agents monitoring.

      - `"org_wide_skill_sharing_enabled"`

        Whether members can share skills with the whole organization. If the response includes `claude_ai_skill_publish_policy`, use that setting instead.

      - `"organization_creation_blocked"`

        Whether people with an email address on a verified domain are blocked from creating organizations, including personal accounts. Admin setting: "Restrict organization creation".

      - `"organization_instructions_configured"`

        Whether the organization has saved instructions for Claude that apply to every member. The response does not include the instructions. Admin setting: "Organization instructions".

      - `"product_feedback_enabled"`

        Whether the organization allows members to share product feedback with Anthropic and receive user research invitations. Even when this setting is true, feedback can be blocked for other reasons, such as a customer-managed encryption key. Admin setting: "Product feedback and research" in Claude Team and Enterprise, and "Product feedback" in the Claude Console. To see whether members can rate Claude's responses, check `claude_ai_feedback_collection_enabled`.

      - `"project_sharing_enabled"`

        Whether members can share projects. Admin setting: "Share projects".

      - `"public_mobile_apps_enabled"`

        Whether the organization allows Claude's mobile apps, such as Claude for iOS and Claude for Android. This value does not apply to Claude for Intune. Admin setting: "Mobile app restriction".

      - `"public_projects_enabled"`

        Whether members can share projects with everyone in the organization. Admin setting: "Public projects".

      - `"scim_welcome_email_enabled"`

        Whether members get a welcome email when directory sync adds them. Admin setting: "Send a welcome email to new members".

      - `"security_posture_page_enabled"`

        Whether the Security Center page in organization settings is on.

      - `"skill_sharing_enabled"`

        Whether members can share skills and plugins with specific people.

      - `"skills_enabled"`

        Whether members can use skills in Claude, and whether Claude Code can sync skills and plugins from Claude. When this setting is false, Claude Code can still use skills and plugins on a member's computer, and plugins can still work in some organizations.

      - `"skills_over_mcp_enabled"`

        Whether members can use the skills that connectors serve.

      - `"smart_reports_attribution_enabled"`

        Whether Smart Reports can show which member ran a session. Even when this setting is false, a name can appear in a report. The value can be true while Smart Reports are off, because it also applies to earlier reports. Admin setting: "Allow attribution to individual org members".

      - `"smart_reports_enabled"`

        Whether Smart Reports are on. These reports show how the organization uses Claude.

      - `"sso_claude_ai_enforced"`

        Whether single sign-on is required for Claude on every verified domain. Admin setting: "Require SSO for Claude".

      - `"sso_console_enforced"`

        Whether single sign-on is required for the Claude Console on every verified domain. Admin setting: "Require SSO for Console".

      - `"sso_enabled"`

        Whether single sign-on (SSO) is on. Admin setting: "Single sign-on (SSO)".

      - `"sso_seat_tier_assignment_enabled"`

        Whether members get their seat tier from their identity provider groups. Admin setting: "Assign seat tiers to IdP groups".

      - `"support_contact_always_include_admins_owners"`

        Whether admins and owners are automatically included among the members who can contact Anthropic's support team. Admin setting: "Always include admins and owners".

      - `"support_contacts_enabled"`

        Whether designated members can contact Anthropic's support team when the AI support agent cannot help. Admin setting: "Message the Anthropic team".

      - `"third_party_interactive_content_enabled"`

        Whether Claude can show maps, images, and other visual content from third-party services. Admin setting: "Interactive content".

      - `"us_only_inference_enabled"`

        Whether inference runs only in the United States. Admin setting: "US-only inference".

      - `"user_skill_creation_enabled"`

        Whether members can upload or create their own skills and plugins in Claude. This setting does not apply to Claude Code skills and plugins stored on a member's computer. Admin setting: "User-created skills".

      - `"voice_mode_enabled"`

        Whether the organization's setting for voice mode is on.

      - `"web_search_enabled"`

        Whether Claude can search the web in chat and Cowork. This setting does not apply to Claude Code. Admin setting: "Web search".

      - `"work_across_apps_enabled"`

        Whether Claude can share context between apps such as Excel and PowerPoint. Admin setting: "Let Claude work across apps".

    - `value: boolean`

  - `Integer object`

    A setting whose enforced value is a whole number; null means no limit
    or value is in force.

    - `type: optional "integer"`

      default: integer

    - `name: "account_session_duration_seconds" or "claude_code_managed_settings_version" or "claude_in_slack_session_retention_days" or "security_posture_comparison_window_days"`

      - `"account_session_duration_seconds"`

        The number of seconds after which members must sign in again. Admin setting: "Shortened session length".

      - `"claude_code_managed_settings_version"`

        The version number of the organization's Claude Code managed settings. The response does not include the managed settings themselves. Admin setting: "Managed settings".

      - `"claude_in_slack_session_retention_days"`

        The number of days without activity after which Claude Tag sessions can be deleted, even while Claude Tag is off. Some sessions are kept longer. The value is null while this setting is off. Admin setting: "Retention policy", for Claude Tag.

      - `"security_posture_comparison_window_days"`

        The number of days of changes that Security Center is set to show (7 or 30).

    - `value: number or null`

  - `String object`

    A setting whose enforced value is a single string; null means no value
    is configured.

    - `type: optional "string"`

      default: string

    - `name: "claude_code_default_worker_environment_id" or "claude_code_default_worker_pool_id" or "claude_code_review_level" or 4 more`

      - `"claude_code_default_worker_environment_id"`

        The ID of the default environment for Claude Code cloud sessions. Admin setting: "Default environment".

      - `"claude_code_default_worker_pool_id"`

        The ID of the default pool of self-hosted runners for Claude Code cloud sessions. Admin setting: "Default environment".

      - `"claude_code_review_level"`

        The default level for Claude's code reviews (`low`, `medium`, or `high`). It applies to repositories that do not have their own review level.

      - `"claude_data_certified_queries_plugin_id"`

        The ID of the plugin chosen to store the organization's Claude Data certified queries. The ID is returned even when certified queries are turned off or the plugin has been deleted. The value is null if no plugin is chosen or its ID was not recorded.

      - `"claude_in_chrome_default_site_policy"`

        Whether sites are allowed or blocked by default when Claude uses a browser. With `allow`, Claude can use all sites except those in `claude_in_chrome_blocked_sites`. With `block`, Claude can use only the sites in `claude_in_chrome_allowed_sites`. Admin setting: "Default for all sites".

      - `"claude_in_slack_access_mode"`

        Who can use Claude Tag: anyone in a connected workspace, such as a Slack workspace (`open`); members who linked their Claude account (`require_linked`); or members whose role allows it (`require_permission`).

      - `"code_execution_domain_allowlist_template"`

        Which domains code execution can reach in chats and Cowork. `custom` allows the domains in `code_execution_domain_allowlist`. `package_managers` allows those domains and package managers. `full_egress` allows all domains. The value is null while network access is off. Admin setting: "Domain allowlist".

    - `value: string or null`

  - `StringList object`

    A setting whose enforced value is a list of strings.

    - `type: optional "string_list"`

      default: string_list

    - `name: "allowed_invite_domains" or "claude_in_chrome_allowed_sites" or "claude_in_chrome_blocked_sites" or 5 more`

      - `"allowed_invite_domains"`

        The email domains allowed for invitations. Some Claude Console organizations can also invite people from other domains. Admin setting in Claude Team and Enterprise: "Allowed email domains".

      - `"claude_in_chrome_allowed_sites"`

        The sites that Claude's browsers can use while `claude_in_chrome_default_site_policy` is `block`. Admin setting: "Allowed sites".

      - `"claude_in_chrome_blocked_sites"`

        The sites that Claude's browsers cannot use. `claude_in_chrome_default_site_policy` can block other sites too. Admin setting: "Blocked sites".

      - `"code_execution_domain_allowlist"`

        The domains that admins added to the allowlist for code execution in chats and Cowork. This list is empty while network access is off. Admin setting: "Additional allowed domains".

      - `"disabled_admin_request_types"`

        The kinds of request that members cannot send to their admins, such as `enable_connector`.

      - `"discoverable_domains"`

        The email domains whose users can find the organization. These users can join or ask to join. Admin setting: "Discoverable", in the list of domains.

      - `"ip_allowlist_ip_ranges"`

        The IP addresses and ranges that can access the organization. This list is empty while the allowlist is off. Admin setting: "IP allowlist".

      - `"support_contact_designated_groups"`

        The IDs of the groups whose members can contact Anthropic's support team. Admin setting: "Message the Anthropic team".

    - `value: array of string`

  - `ProvisioningMode object`

    How organization members are provisioned, resolved to the enforced mode.

    A configured mode is reported only while the mechanism that enforces it is
    active: just-in-time modes require single sign-on to be enabled, and SCIM
    modes require directory sync to be enabled. Otherwise `login_only` is
    reported, regardless of any stored configuration.

    - `type: optional "provisioning_mode"`

      default: provisioning_mode

    - `value: "jit_advanced" or "jit_permissive" or "login_only" or 2 more`

      How organization members are provisioned under SSO.

      - `"jit_advanced"`

      - `"jit_permissive"`

      - `"login_only"`

      - `"scim_advanced"`

      - `"scim_permissive"`

    - `name: optional "sso_provisioning_mode"`

      default: sso_provisioning_mode

  - `SkillPublishPolicy object`

    What happens when a member publishes a skill or plugin to the organization:
    `open` publishes it without review, `review` holds it for an administrator's
    approval, and `off` refuses it. A member's role can limit this further. Admin
    setting: "Publishing".

    - `type: optional "skill_publish_policy"`

      default: skill_publish_policy

    - `value: "off" or "open" or "review"`

      - `"off"`

      - `"open"`

      - `"review"`

    - `name: optional "claude_ai_skill_publish_policy"`

      default: claude_ai_skill_publish_policy

  - `CoworkOtlpContentCapture object`

    The kinds of content that Cowork's OpenTelemetry export may include. An empty
    list means none. Null means the organization has not saved a list, so each device's
    own configuration applies; a device with no configuration uses Cowork's default.
    `assistantResponses` is always listed when `userPrompts` is.

    - `type: optional "cowork_otlp_content_capture"`

      default: cowork_otlp_content_capture

    - `value: array of "assistantResponses" or "rawApiBodies" or "toolContent" or 2 more or null`

      - `"assistantResponses"`

      - `"rawApiBodies"`

      - `"toolContent"`

      - `"toolDetails"`

      - `"userPrompts"`

    - `name: optional "cowork_otlp_content_capture"`

      default: cowork_otlp_content_capture

  - `DataRetention object`

    The data retention periods in force, keyed by the type of data they
    apply to.

    A key of `all` covers every data type and is exclusive: when present, it
    is the only key. A missing key means that no organization-level,
    administrator-configured retention period is in force for that data type;
    Anthropic's service defaults may still apply.

    - `type: optional "data_retention"`

      default: data_retention

    - `value: map[Fixed or Indefinite]`

      - `Fixed object`

        A fixed retention window measured from each item's last activity.

        - `type: optional "fixed"`

          default: fixed

        - `duration: number`

        - `timescale: "day" or "month"`

          - `"day"`

          - `"month"`

      - `Indefinite object`

        An indefinite retention period: data is kept with no time limit.

        - `type: optional "indefinite"`

          default: indefinite

    - `name: optional "data_retention_periods"`

      default: data_retention_periods

  - `InferenceHooksConfiguration object`

    The organization's Inference hooks configuration. Present only while
    `inference_hooks_enabled` is true and an endpoint has been saved. When it is
    absent, no prompt is inspected.

    - `type: optional "inference_hooks_configuration"`

      default: inference_hooks_configuration

    - `value: object`

      How Inference hooks inspect the organization's prompts. Roles excluded from
      inspection are not reflected here. The endpoint address, request headers,
      signing secret, and blocked prompt message are never included.

      - `circuit_breaker_tripped: boolean`

        Whether repeated endpoint failures have paused calls to the endpoint. While this value is true, each prompt that would be inspected is handled as if it received no verdict.

      - `deny_message_enabled: boolean`

        Whether the blocked prompt message is turned on. When on, the administrator's message, or a default when none is configured, is added to the error shown for a denied request.

      - `enabled: boolean`

        Whether the organization's endpoint is asked for verdicts. Prompts are inspected only while `validate_prompts` is also true. The value is false while the circuit breaker is tripped.

      - `fail_mode: "fail_closed" or "fail_open"`

        Whether a request that gets no verdict is allowed (`fail_open`) or blocked (`fail_closed`).

        - `"fail_closed"`

        - `"fail_open"`

      - `prompt_verdict_timeout_ms: number`

        The longest wait for a verdict on a prompt, in milliseconds.

      - `rbac_inclusion_enabled: boolean`

        Whether only members of selected custom roles are inspected. While this value is true, requests not tied to a member, such as those made with an API key, are not inspected.

      - `rollout_percentage: number`

        The percentage of requests that are inspected, from 0 to 100.

      - `shadow_mode: boolean`

        Whether verdicts are only recorded. While this value is true, requests are never blocked, regardless of `fail_mode`.

      - `validate_prompts: boolean`

        Whether prompts are inspected while `enabled` is true.

      - `validate_tool_calls: boolean`

        Whether the tool calls of an inspected request also wait for a verdict before they run. The value is false while `validate_prompts` is false.

    - `name: optional "inference_hooks_configuration"`

      default: inference_hooks_configuration

  - `PurviewBlockedSensitivityLabels object`

    The organization's own list of blocked Microsoft Purview sensitivity labels.
    Labels blocked for the same tenant in another way, such as by another organization,
    are not included. Where label blocking is not available, listed labels might not be
    blocked.

    - `type: optional "purview_blocked_sensitivity_labels"`

      default: purview_blocked_sensitivity_labels

    - `value: array of object`

      - `entra_tenant_id: string`

        The ID of the Microsoft Entra tenant that the label belongs to.

      - `label_id: string`

        The label's ID in Microsoft Purview.

    - `name: optional "purview_blocked_sensitivity_labels"`

      default: purview_blocked_sensitivity_labels

  - `VerifiedDomains object`

    The domains verified for the organization's parent organization. The list
    is the same for every organization under that parent, and is returned only
    to API keys that are not restricted to a single organization.

    - `type: optional "verified_domains"`

      default: verified_domains

    - `value: array of object`

      - `domain: string`

        The verified domain name.

      - `idp_connection_ids: array of string`

        IDs of the IdP connections this domain routes single sign-on to, in the order they were added to the domain. Each ID matches an `id` in the `identity_providers` setting, and a connection can be used only while its single sign-on is enabled. The list is empty if the domain routes to no connection.

      - `sso_claude_ai_enforced: boolean`

        Whether single sign-on is required to sign in to Claude.ai with an email address on this domain.

      - `sso_console_enforced: boolean`

        Whether single sign-on is required to sign in to the Claude Console with an email address on this domain.

    - `name: optional "verified_domains"`

      default: verified_domains

  - `IdentityProviders object`

    The IdP connections of the organization's parent organization, oldest
    first. The list is the same for every organization under that parent, and is
    returned only to API keys that are not restricted to a single organization.

    - `type: optional "identity_providers"`

      default: identity_providers

    - `value: array of object`

      - `id: string`

        Unique identifier for the IdP connection.

      - `directory_sync_enabled: boolean`

        Whether directory sync through this IdP connection is enabled.

      - `shown_at_sign_in: boolean`

        Whether the sign-in page lists this IdP connection while its single sign-on is enabled. When this value is false, people can still sign in by starting from the identity provider.

      - `sso_enabled: boolean`

        Whether single sign-on through this IdP connection is enabled.

      - `sso_restricted_to_scim_directory_members: boolean`

        Whether sign-in with this IdP connection is limited to the people its SCIM directory lists as active, apart from primary owners and parent organization owners.

    - `name: optional "identity_providers"`

      default: identity_providers

  - `DefaultModel object`

    The organization-wide default model. A custom role's own default replaces it for
    that role's members, and efficient mode or the model router replaces it in unified
    Chat and Cowork. Even when the default is enforced, the model and effort level that
    a member starts with can also depend on the product and on other settings. This
    setting is omitted when there is no single organization-wide default, or when the
    default is not a publicly available model.

    - `type: optional "default_model"`

      default: default_model

    - `value: object`

      The model and effort level that new conversations start with.

      - `api_name: string or null`

        The API name of the default model, or null when the organization uses the model Anthropic recommends.

      - `effort_level: "high" or "low" or "max" or 2 more or null`

        The effort level set for the default model, or null when the model's own default applies.

        - `"high"`

        - `"low"`

        - `"max"`

        - `"medium"`

        - `"xhigh"`

      - `effort_level_enforced: boolean`

        Whether `effort_level` applies to new conversations that use the default model, even if the member previously chose a different level.

      - `enforced: boolean`

        Whether the default model applies to new conversations even for members who chose another model before.

    - `name: optional "default_model"`

      default: default_model

  - `ModelAccess object`

    The organization-wide access setting for each model that is publicly available
    without separate approval. What a member can use also depends on their custom
    roles, on offers the organization redeemed, and on efficient mode and the model
    router in unified Chat and Cowork. Members who have the model router turned on can
    use some models in Chat and Cowork at any effort level, even if this setting turns
    those models off or limits their effort. Other products and features can have
    similar exceptions.

    - `type: optional "model_access"`

      default: model_access

    - `value: array of object`

      - `api_name: string`

        The API name of the model.

      - `enabled: boolean`

        Whether the model is turned on for the organization.

      - `max_effort_level: "high" or "low" or "max" or 2 more or null`

        The organization-wide limit on the effort level for the model, or null when none is set.

        - `"high"`

        - `"low"`

        - `"max"`

        - `"medium"`

        - `"xhigh"`

    - `name: optional "model_access"`

      default: model_access
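
A minimal sketch of checking a model and effort level against the `model_access` value. The helper `org_allows` and the model names are hypothetical. The order `low` < `medium` < `high` < `xhigh` < `max` is an assumption, since the values are listed above without a ranking.

```python
from __future__ import annotations

# Assumption: effort levels rank in this order, from lowest to highest.
EFFORT_ORDER = ["low", "medium", "high", "xhigh", "max"]


def org_allows(model_access: list[dict], api_name: str, effort: str) -> bool | None:
    """Hypothetical helper: apply only the organization-wide setting."""
    entry = next((m for m in model_access if m["api_name"] == api_name), None)
    if entry is None:
        return None  # Not listed, so this setting says nothing about the model.
    if not entry["enabled"]:
        return False
    cap = entry["max_effort_level"]
    if cap is None:
        return True  # No organization-wide limit is set.
    return EFFORT_ORDER.index(effort) <= EFFORT_ORDER.index(cap)


# Hypothetical model names, for illustration only.
access = [
    {"api_name": "model-a", "enabled": True, "max_effort_level": "high"},
    {"api_name": "model-b", "enabled": False, "max_effort_level": None},
]
print(org_allows(access, "model-a", "medium"))  # True
print(org_allows(access, "model-a", "max"))     # False
print(org_allows(access, "model-c", "low"))     # None
```

The result describes the organization-wide setting only, not what a given member can use.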

#### Example

```bash
curl "https://api.anthropic.com/v1/compliance/organizations/$ORGANIZATION_ID/settings" \
    -H 'anthropic-version: 2026-10-21' \
    -H "Authorization: Bearer $ANTHROPIC_COMPLIANCE_API_KEY"
```

##### Response (200)

```json
{
  "api_keys": [
    {
      "id": "id",
      "created_at": "2019-12-27T18:11:19.117Z",
      "created_by_id": "created_by_id",
      "is_active": true,
      "name": "name",
      "scopes": [
        "string"
      ],
      "expires_at": "2019-12-27T18:11:19.117Z",
      "type": "compliance_api_key"
    }
  ],
  "organization_id": "organization_id",
  "settings": [
    {
      "name": "access_transparency_enabled",
      "value": true,
      "type": "boolean"
    }
  ],
  "type": "effective_organization_settings"
}
```
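
Because `settings` is a list, one option is to index it by `name` and then handle entries that can be omitted, such as `default_model`. This is a sketch: the helper names and the sample values are hypothetical, and it assumes that each `name` appears at most once.

```python
def settings_by_name(response: dict) -> dict:
    """Hypothetical helper: map each setting name to its value."""
    # Assumption: names are unique; entries without a name are skipped.
    return {s["name"]: s.get("value") for s in response["settings"] if "name" in s}


def describe_default_model(settings: dict) -> str:
    """Hypothetical helper: summarize the default_model setting."""
    value = settings.get("default_model")
    if value is None:
        return "no default_model entry"
    # A null field means that a fallback applies, not that data is missing.
    model = value["api_name"] or "recommended model"
    effort = value["effort_level"] or "model default"
    return (
        f"{model} (enforced={value['enforced']}), "
        f"effort: {effort} (enforced={value['effort_level_enforced']})"
    )


# Hypothetical response, trimmed to the fields used here.
response = {
    "settings": [
        {"name": "access_transparency_enabled", "value": True, "type": "boolean"},
        {
            "name": "default_model",
            "type": "default_model",
            "value": {
                "api_name": None,
                "effort_level": "medium",
                "effort_level_enforced": False,
                "enforced": True,
            },
        },
    ]
}
print(describe_default_model(settings_by_name(response)))
# recommended model (enforced=True), effort: medium (enforced=False)
```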

## Organizations › Security Posture

### Get an organization's security posture

**GET** `/v1/compliance/organizations/{organization_id}/security_posture`

Get an organization's security controls and their current results.

Returns the organization's security controls, evaluated at the time of the
request, each with its attestation when this endpoint returns one. The controls come
in a single `controls` list, which is not paginated. A control can be absent from the
list, for example when it covers a feature that the organization cannot have, so do
not treat a missing control as a pass.
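
One way to respect this rule is to start from the control IDs you expect rather than from the returned list. In this sketch, the helper `unverified_controls`, the `"missing"` label, and the ID `example_control` are hypothetical; `sso_enabled` comes from the example response for this endpoint.

```python
def unverified_controls(posture: dict, expected_ids: list) -> dict:
    """Hypothetical helper: return expected controls that are not rated passed."""
    ratings = {c["id"]: c["rating"] for c in posture["controls"]}
    # "missing" is a local label (assumption), not a value that the API sends.
    return {
        control_id: ratings.get(control_id, "missing")
        for control_id in expected_ids
        if ratings.get(control_id) != "passed"
    }


posture = {"controls": [{"id": "sso_enabled", "rating": "passed"}]}
# "example_control" is a hypothetical ID that the response does not contain.
print(unverified_controls(posture, ["sso_enabled", "example_control"]))
# {'example_control': 'missing'}
```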

The `anthropic-version` header is required. The endpoint takes no query parameters,
so there is no filter. A request can fail with these client errors:

- 400: the `anthropic-version` header is missing or is not an available version, the
  request includes any query parameter, or the Compliance API is not enabled for the
  API key's parent organization.
- 404: `organization_id` names no organization, names one that the API key cannot
  read, or names one whose security controls are not available.
- 429: the request is over a rate limit.
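
A minimal sketch of a request that always sends the version header and never adds a query string. The URL, the headers, and the version value follow the curl example for this endpoint; the helper `build_posture_request` and the placeholder key are hypothetical.

```python
import urllib.request
from urllib.parse import quote

BASE_URL = "https://api.anthropic.com/v1/compliance/organizations"


def build_posture_request(
    organization_id: str, api_key: str, version: str = "2026-10-21"
) -> urllib.request.Request:
    """Hypothetical helper: build the GET request without sending it."""
    # Escape the ID so that it cannot add path segments or a query string.
    org = quote(organization_id, safe="")
    return urllib.request.Request(
        f"{BASE_URL}/{org}/security_posture",
        headers={
            "anthropic-version": version,
            "Authorization": f"Bearer {api_key}",
        },
        method="GET",
    )


# "placeholder-key" is not a real key; pass the request to urlopen to send it.
request = build_posture_request(
    "a1b2c3d4-e5f6-4789-a012-3456789abcde", "placeholder-key"
)
print(request.full_url)
```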

One error carries an `error_code` in `error.details`: a 503 with
`posture_evaluation_failed`, which means that the evaluation could not be completed.
Wait for the time given in the `Retry-After` header before retrying. A 504 means
that the evaluation did not finish in time, and you can retry the request.
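
The retry rules above can be sketched as a small loop. The helper names are hypothetical. The Compliance API errors page says to retry a 429 after `retry-after`, and to retry a 503 or 504 with exponential backoff, but not when `x-should-retry` is `false`. The 60-second cap on the backoff and the limit of four attempts are this example's own choices.

```python
import time
from datetime import datetime, timezone
from email.utils import parsedate_to_datetime

RETRYABLE = {429, 503, 504}


def retry_delay(status: int, headers: dict, attempt: int):
    """Hypothetical helper: seconds to wait, or None if a retry is not useful."""
    if status not in RETRYABLE or headers.get("x-should-retry") == "false":
        return None
    value = headers.get("Retry-After")
    if value is None:
        return min(2.0 ** attempt, 60.0)  # Exponential backoff: 1, 2, 4, ... up to 60 s.
    try:
        return max(0.0, float(value))  # Retry-After given in seconds.
    except ValueError:
        when = parsedate_to_datetime(value)  # Retry-After given as an HTTP date.
        return max(0.0, (when - datetime.now(timezone.utc)).total_seconds())


def fetch_with_retry(send, sleep=time.sleep, max_attempts: int = 4):
    """Hypothetical helper: send() returns (status, headers, body)."""
    for attempt in range(max_attempts):
        status, headers, body = send()
        delay = retry_delay(status, headers, attempt)
        if delay is None or attempt == max_attempts - 1:
            return status, body
        sleep(delay)


# Canned responses stand in for the network; waits are recorded, not slept.
replies = iter([(503, {"Retry-After": "5"}, ""), (504, {}, ""), (200, {}, "ok")])
waits = []
result = fetch_with_retry(lambda: next(replies), sleep=waits.append)
print(result, waits)  # (200, 'ok') [5.0, 2.0]
```

A 400 or 404 returns at once, since repeating the same request is unlikely to change the outcome.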

#### Path parameters

- `organization_id: string`

  The organization's UUID

#### Headers

- `"anthropic-version": string`

  The version of the Claude API to use. A request that omits this header, or sends a value that is not an available version, returns a 400 error.

  See [API versions](https://platform.claude.com/docs/en/api/versioning?sdk=http) for the available versions.

- `"x-api-key": optional string`

#### Returns

- `type: "security_posture"`

  Always `security_posture`.

- `comments_status: "available" or "not_enabled" or "not_permitted" or 2 more`

  Whether attestation comments were read. More values can be added; read an unknown one as `unavailable`.

  - `"available"`

    Comments were read, so a null `comment` means that there is none, or that the attestation was saved moments ago.

  - `"not_enabled"`

    This endpoint does not return comments for the organization, so every `comment` is null.

  - `"not_permitted"`

    The API key holds neither `read:compliance_user_data` nor `read:org_audit`, so every `comment` and every `attested_by` is null.

  - `"requires_organization_key"`

    The API key was not created in the organization, for example because it was created for the parent organization, so no comment is read and every `comment` is null. `attested_by` is returned just as it would be for a key created in the organization. This value does not indicate whether this endpoint returns comments for the organization. Retrying does not help: only a key created in the organization can read its comments.

  - `"unavailable"`

    Comments could not be read for this response. A later request may succeed, but some causes persist, for example when the organization's customer-managed encryption key cannot be used.

- `controls: array of object`

  The organization's controls. The list is never empty, but a control can be absent from it, for example when it covers a feature that the organization cannot have. A missing control is not a pass.

  - `id: string`

    The control's identifier, which is the same for every organization and never changes.

  - `attestation: object or null`

    The attestation for this control. It is still returned after it stops being in effect; see its `state`. Null when nobody has attested, when attestations of this kind are not enabled for the organization, or while the control's `status` is `descriptive`, `not_applicable`, or `not_evaluated`. It is also null when the stored attestation is of a kind that this endpoint does not return, so null does not prove that nobody has attested.

    - `attested_at: string`

      When the attestation was made.

      format: date-time

    - `attested_by: object or null`

      Who made the attestation. Null when the response's `comments_status` is `not_permitted`, when showing who attested is not enabled for the organization, when the person's account has been deleted, or while Anthropic withholds who attested across all organizations.

      - `type: "user_actor"`

        Always `user_actor`.

      - `user_id: string`

        User identifier (tagged ID, prefixed `user_`).

    - `comment: string or null`

      The comment saved with the attestation, up to 2,000 characters. It is the most recently saved text, which can include words that an earlier administrator wrote. Null if there is none, or if the response's `comments_status` is not `available`.

    - `state: "check_passing" or "in_force" or "review_due" or "setting_changed" or null`

      Whether the attestation is still in effect. Although the type allows null, the API does not send it. More values can be added; read an unknown one as not in effect.

      - `"check_passing"`

        Not in effect: the automatic check passes.

      - `"in_force"`

        The attestation is in effect.

      - `"review_due"`

        Not in effect: the attestation has reached its end date, also called its review date, so it is due for review.

      - `"setting_changed"`

        Not in effect: the automatic check fails, and either the value differs from the one whose risk was accepted or the accepted risk was recorded as ended.

  - `current_value: string or null`

    The value read for the control, as display text whose wording can change. It is in English, apart from values taken from the organization's settings, such as its allowed email domains. A list names only the entries that this endpoint recognizes, followed by the number of other entries, if any. Null for a manual control, while `status` is `not_evaluated`, or while `status` is `not_applicable` because the control applies only when another setting has a certain value.

  - `desired_state: string or null`

    The recommended value, as display text whose wording can change. It is in English, apart from values such as the organization's ID. Null when there is none for this organization.

  - `display_name: string`

    The control's display name, in English.

  - `rating: "descriptive" or "failed" or "not_attested" or "passed"`

    The control's overall result, which follows from `status`. More values can be added; read an unknown one as not passed.

    - `"descriptive"`

      Descriptive: not rated, which includes controls that do not apply or could not be read.

    - `"failed"`

      Failed. Because of an attestation that this endpoint does not return, a control can have this rating while the Security posture page shows it as Passed.

    - `"not_attested"`

      Not attested: a manual control with no attestation in effect.

    - `"passed"`

      Passed. This includes a control with an accepted risk in effect, whether automatic or manual.

  - `section: "capabilities" or "chats_desktop_mdm" or "claude_code_admin_console" or 7 more`

    The section that this control belongs to. More values can be added; treat an unknown one as a section of its own.

    - `"capabilities"`

      Capabilities

    - `"chats_desktop_mdm"`

      Chats: desktop device management

    - `"claude_code_admin_console"`

      Claude Code: admin console

    - `"claude_code_managed_settings"`

      Claude Code: managed settings

    - `"connectors_integrations"`

      Connectors and integrations

    - `"cowork_admin_console"`

      Cowork: admin console

    - `"cowork_desktop_mdm"`

      Cowork: desktop device management

    - `"data_privacy"`

      Data and privacy

    - `"healthy_adoption"`

      Healthy adoption

    - `"identity_access"`

      Identity and access

  - `setting_name: string or null`

    The `name` of the entry in the organization's effective settings that this control reads. Null when it reads no such entry.

  - `status: "attestation_not_enabled" or "attested_accepted_risk" or "attested_completed" or 10 more`

    Why the control has its rating. A manual control is one that only a person can check. An automatic control reads a value from the organization, usually one of its settings, and some are checked against a recommended value. The recommended values are those of the standard profile, which every organization is rated under. More values can be added; count a control with an unknown one by its `rating`.

    - `"attestation_not_enabled"`

      A manual control that nobody in the organization can attest to.

    - `"attested_accepted_risk"`

      A manual control attested as Accepted risk, with the attestation in effect.

    - `"attested_completed"`

      A manual control attested as Completed, with the attestation in effect.

    - `"descriptive"`

      The control is reported for information only.

    - `"exceeds_baseline"`

      The current value is stricter than the recommended value.

    - `"failed"`

      The current value does not meet the recommended value. An attestation that this endpoint does not return can also give a control this status.

    - `"failed_check_accepted_risk"`

      The automatic check fails, and an accepted risk is in effect.

    - `"matches_profile"`

      The current value equals the recommended value.

    - `"not_applicable"`

      The control does not apply to the organization.

    - `"not_attested"`

      A manual control that can be attested to, with no attestation in effect.

    - `"not_evaluated"`

      The setting behind the control, or another setting that decides whether the control applies, could not be read.

    - `"passed"`

      The current value meets the recommended value.

    - `"review"`

      The current value is looser than the recommended value.

- `evaluated_at: string`

  The time at which every control was evaluated.

  format: date-time

- `organization_id: string`

  The organization's UUID.
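
Several fields above can gain new values, and each one states how to read an unknown value. A minimal sketch of those fallbacks follows; the helper names and the value `"future_value"` are hypothetical.

```python
KNOWN_COMMENTS_STATUS = {
    "available",
    "not_enabled",
    "not_permitted",
    "requires_organization_key",
    "unavailable",
}


def comments_status(posture: dict) -> str:
    """Hypothetical helper: read an unknown status as unavailable."""
    status = posture["comments_status"]
    return status if status in KNOWN_COMMENTS_STATUS else "unavailable"


def attestation_in_effect(control: dict) -> bool:
    """Hypothetical helper: only in_force counts; unknown states do not."""
    attestation = control["attestation"]
    return attestation is not None and attestation["state"] == "in_force"


def is_passed(control: dict) -> bool:
    """Hypothetical helper: decide by rating, so an unknown status is harmless."""
    return control["rating"] == "passed"


# "future_value" stands in for a value that the API may add later.
control = {
    "rating": "passed",
    "status": "future_value",
    "attestation": {"state": "future_value"},
}
print(comments_status({"comments_status": "future_value"}))  # unavailable
print(attestation_in_effect(control), is_passed(control))    # False True
```

Comparing against the single positive value (`in_force`, `passed`) makes new values fall on the cautious side without code changes.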

#### Example

```bash
curl "https://api.anthropic.com/v1/compliance/organizations/$ORGANIZATION_ID/security_posture" \
    -H 'anthropic-version: 2026-10-21' \
    -H "Authorization: Bearer $ANTHROPIC_COMPLIANCE_API_KEY"
```

##### Response (200)

```json
{
  "comments_status": "not_enabled",
  "controls": [
    {
      "id": "sso_enabled",
      "attestation": {
        "attested_at": "2025-03-12T18:22:41.123456Z",
        "attested_by": {
          "type": "user_actor",
          "user_id": "user_01WxYzAbCdEfGhJkMnPqRsTu"
        },
        "comment": null,
        "state": "in_force"
      },
      "current_value": "On",
      "desired_state": "On",
      "display_name": "Single sign-on (SSO)",
      "rating": "passed",
      "section": "identity_access",
      "setting_name": "sso_enabled",
      "status": "passed"
    }
  ],
  "evaluated_at": "2025-03-12T18:22:41.123456Z",
  "organization_id": "a1b2c3d4-e5f6-4789-a012-3456789abcde",
  "type": "security_posture"
}
```
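
Because a `passed` rating includes controls with an accepted risk, a report may want to count those separately. This sketch tallies controls per section; the helper names, the bucket labels, and the sample controls are hypothetical.

```python
from collections import Counter, defaultdict

ACCEPTED_RISK = {"attested_accepted_risk", "failed_check_accepted_risk"}


def bucket(control: dict) -> str:
    """Hypothetical helper: the returned labels are local, not API values."""
    if control["rating"] == "passed":
        return "accepted_risk" if control["status"] in ACCEPTED_RISK else "passed"
    if control["rating"] == "descriptive":
        return "not_rated"
    return "not_passed"  # failed, not_attested, or an unknown rating.


def tally_by_section(posture: dict) -> dict:
    """Hypothetical helper: an unknown section becomes its own key."""
    totals = defaultdict(Counter)
    for control in posture["controls"]:
        totals[control["section"]][bucket(control)] += 1
    return {section: dict(counts) for section, counts in totals.items()}


# Hypothetical controls, trimmed to the fields used here.
posture = {
    "controls": [
        {"section": "identity_access", "rating": "passed", "status": "passed"},
        {"section": "identity_access", "rating": "passed",
         "status": "failed_check_accepted_risk"},
        {"section": "data_privacy", "rating": "failed", "status": "failed"},
    ]
}
print(tally_by_section(posture))
# {'identity_access': {'passed': 1, 'accepted_risk': 1}, 'data_privacy': {'not_passed': 1}}
```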