---
title: Permissions
url: https://platform.claude.com/docs/en/api/compliance/organizations/roles/permissions
---

# Permissions

## List Compliance Role Permissions

**GET** `/v1/compliance/organizations/{org_uuid}/roles/{role_id}/permissions`

Lists the permissions that a role grants within an organization.

### Path parameters

- `org_uuid: string`

  The organization UUID

- `role_id: string`

  The role ID (a tagged ID, e.g., `rbac_role_abc123`)
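
Both path parameters are substituted directly into the URL, so an empty value produces a malformed path. A minimal sketch that builds the URL and rejects empty values follows. The `permissions_url` helper is hypothetical, and it assumes both IDs contain only URL-safe characters.

```bash
# Hypothetical helper: print the endpoint URL for one organization and role.
# Assumption: both IDs are URL-safe, so no percent-encoding is applied.
permissions_url() {
  local org_uuid="${1:-}" role_id="${2:-}"
  if [ -z "$org_uuid" ] || [ -z "$role_id" ]; then
    echo "usage: permissions_url ORG_UUID ROLE_ID" >&2
    return 2
  fi
  printf 'https://api.anthropic.com/v1/compliance/organizations/%s/roles/%s/permissions\n' \
    "$org_uuid" "$role_id"
}
```

Call it as `permissions_url "$ORG_UUID" "$ROLE_ID"`.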

### Query parameters

- `limit: optional number`

  Maximum results (default: 500, max: 1000)

  default: 500, minimum: 1, maximum: 1000

- `page: optional string`

  Opaque pagination token from a previous response's `next_page` field. Pass it to retrieve the next page of results. Do not parse or interpret the token; its format may change without notice.
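
Because the token is opaque, it can contain characters such as `=` that are safest to percent-encode in a query string. The sketch below requests a single page, checks `limit` against the documented range, and lets `curl` encode both parameters. The `fetch_permissions_page` helper is hypothetical; the headers and environment variable names are taken from the example request on this page.

```bash
# Hypothetical helper: fetch one page of permissions.
# Assumes ORG_UUID, ROLE_ID, and ANTHROPIC_COMPLIANCE_API_KEY are set.
fetch_permissions_page() {
  local limit="${1:-500}" page="${2:-}"

  # Reject non-numeric limits, then enforce the documented range.
  case "$limit" in
    *[!0-9]*) echo "limit must be an integer" >&2; return 2 ;;
  esac
  if [ "$limit" -lt 1 ] || [ "$limit" -gt 1000 ]; then
    echo "limit must be between 1 and 1000" >&2
    return 2
  fi

  # Build the query arguments; send page only when a token was given.
  set -- --data-urlencode "limit=$limit"
  if [ -n "$page" ]; then
    set -- "$@" --data-urlencode "page=$page"
  fi

  # -G appends the encoded data to the URL and sends a GET request.
  curl -sS -G \
    "https://api.anthropic.com/v1/compliance/organizations/$ORG_UUID/roles/$ROLE_ID/permissions" \
    -H 'anthropic-version: 2026-10-21' \
    -H "Authorization: Bearer $ANTHROPIC_COMPLIANCE_API_KEY" \
    "$@"
}
```

Run `fetch_permissions_page 100` for the first page, then pass the returned `next_page` value as the second argument.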

### Headers

- `"anthropic-version": string`

  The version of the Claude API to use. Send an available version on every request. A request that sends any other value, including an empty one, returns a 400 error. This endpoint treats a request that omits this header as version `2023-06-01`; some other Compliance API endpoints return a 400 error instead.

  See [API versions](https://platform.claude.com/docs/en/api/versioning?sdk=http) for the available versions.

- `"x-api-key": optional string`
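
`curl` does not send a header whose value is empty, so an unset version variable would omit `anthropic-version` and this endpoint would fall back to `2023-06-01`. One way to avoid that is to check the value before sending and to report a 400 response explicitly. The `get_with_version` helper in this sketch is hypothetical, and it assumes the `Authorization` header from the example request on this page.

```bash
# Hypothetical helper: GET a URL with an explicit anthropic-version header.
# Assumes ANTHROPIC_COMPLIANCE_API_KEY is set.
get_with_version() {
  local version="${1:-}" url="${2:-}" response code
  if [ -z "$version" ]; then
    echo "refusing to send a request without anthropic-version" >&2
    return 2
  fi

  # -w appends the HTTP status code as the last line of output.
  response=$(curl -sS -w '\n%{http_code}' "$url" \
    -H "anthropic-version: $version" \
    -H "Authorization: Bearer $ANTHROPIC_COMPLIANCE_API_KEY") || return 1
  code=$(printf '%s\n' "$response" | tail -n 1)

  case "$code" in
    200) printf '%s\n' "$response" | sed '$d' ;;  # print the body only
    400) echo "HTTP 400: check that '$version' is an available version" >&2; return 1 ;;
    *)   echo "HTTP $code" >&2; return 1 ;;
  esac
}
```

An unavailable version is one documented cause of a 400 error, so treat the message as a hint rather than a diagnosis.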

### Returns

- `data: array of object`

  Permissions granted by the role

  - `action: string`

    Action permitted on the resource

  - `resource_id: string`

    Identifier of the resource the permission applies to

  - `resource_type: string`

    Type of resource the permission applies to

- `has_more: boolean`

  Whether more records exist beyond the current result set

- `next_page: string or null`

  Token to retrieve the next page. Pass it as the `page` parameter in your next request.
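
`has_more` and `next_page` together drive pagination. A minimal sketch that walks every page and prints one permission per line follows. It assumes `jq` is installed and stops when `has_more` is false or `next_page` is null; the `list_all_permissions` helper is hypothetical.

```bash
# Hypothetical helper: print every permission as one compact JSON object per line.
# Assumes jq is installed and that ORG_UUID, ROLE_ID, and
# ANTHROPIC_COMPLIANCE_API_KEY are set.
list_all_permissions() {
  local page="" response
  while :; do
    set -- --data-urlencode "limit=1000"
    if [ -n "$page" ]; then
      set -- "$@" --data-urlencode "page=$page"
    fi

    # -f makes curl exit nonzero on HTTP errors, which ends the loop.
    response=$(curl -fsS -G \
      "https://api.anthropic.com/v1/compliance/organizations/$ORG_UUID/roles/$ROLE_ID/permissions" \
      -H 'anthropic-version: 2026-10-21' \
      -H "Authorization: Bearer $ANTHROPIC_COMPLIANCE_API_KEY" \
      "$@") || return 1

    printf '%s\n' "$response" | jq -c '.data[]'

    # Empty when has_more is false or next_page is null.
    page=$(printf '%s\n' "$response" |
      jq -r 'if .has_more then (.next_page // "") else "" end')
    [ -n "$page" ] || break
  done
}
```

Requesting the maximum `limit` of 1000 keeps the number of round trips low.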

### Example

```bash
# Requires ORG_UUID, ROLE_ID, and ANTHROPIC_COMPLIANCE_API_KEY to be set.
curl "https://api.anthropic.com/v1/compliance/organizations/$ORG_UUID/roles/$ROLE_ID/permissions" \
    -H 'anthropic-version: 2026-10-21' \
    -H "Authorization: Bearer $ANTHROPIC_COMPLIANCE_API_KEY"
```

#### Response (200)

```json
{
  "data": [
    {
      "action": "claude_code",
      "resource_id": "a1b2c3d4-e5f6-4789-a012-3456789abcde",
      "resource_type": "organization"
    }
  ],
  "has_more": true,
  "next_page": "cGFnZV90b2tlbl9leGFtcGxlXzE3MzQ1Njc4OTA="
}
```
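
To check whether a response like this one contains a specific grant, you can match on all three permission fields. This sketch assumes `jq` is installed and compares values exactly; the `page_has_permission` helper is hypothetical.

```bash
# Hypothetical helper: read a response on stdin and succeed if any entry
# matches the given action, resource_type, and resource_id exactly.
# Assumes jq is installed.
page_has_permission() {
  # -e sets a nonzero exit status when the filter outputs false.
  jq -e --arg action "$1" --arg rtype "$2" --arg rid "$3" \
    'any(.data[]; .action == $action and .resource_type == $rtype and .resource_id == $rid)' \
    >/dev/null
}
```

For example, `page_has_permission claude_code organization a1b2c3d4-e5f6-4789-a012-3456789abcde < response.json` succeeds for the response above when it is saved as `response.json` (an assumed file name). The check covers a single page, so a failure is only conclusive once every page has been checked.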

## Domain types

### Permission List Response

- `PermissionListResponse object`

  Permission granted by a role.

  - `action: string`

    Action permitted on the resource

  - `resource_id: string`

    Identifier of the resource the permission applies to

  - `resource_type: string`

    Type of resource the permission applies to
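
If you store or forward these objects, a shape check can catch truncated or malformed records early. A minimal sketch, assuming `jq` is installed; the `is_permission` helper is hypothetical and ignores any extra fields.

```bash
# Hypothetical helper: succeed if stdin holds a JSON object whose action,
# resource_id, and resource_type fields are all strings.
# Assumes jq is installed.
is_permission() {
  jq -e 'type == "object"
    and ([.action, .resource_id, .resource_type] | all(type == "string"))' \
    >/dev/null
}
```

A missing field reads as `null` in `jq`, so it fails the string check.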