---
title: Projects
url: https://platform.claude.com/docs/en/api/compliance/apps/projects
---

# Projects

## List projects

**GET** `/v1/compliance/apps/projects`

List project metadata, optionally filtered by time, organization, or user. Results
are sorted chronologically (ascending) by `created_at`.

### Query parameters

- `created_at: optional object`

  - `gt: optional string`

    Filter projects created after this time (RFC 3339 format). See `created_at.gte` for polling advice.

    format: date-time

  - `gte: optional string`

    Filter projects created at or after this time (RFC 3339 format). A newly created project can appear behind projects already returned, so when polling, start each window well before the previous poll began and deduplicate by `id`. A project can also join the list with earlier timestamps; omit the time filters to list those too.

    format: date-time

  - `lt: optional string`

    Filter projects created before this time (RFC 3339 format)

    format: date-time

  - `lte: optional string`

    Filter projects created at or before this time (RFC 3339 format)

    format: date-time

- `limit: optional number`

  Maximum results (default: 20, max: 100)

  default: 20, minimum: 1, maximum: 100

- `"organization_ids[]": optional array of string`

  Filter by organization IDs (accepts `org_...` or organization UUID). Enumerate IDs via `GET /v1/compliance/organizations`.

- `page: optional string`

  Opaque pagination token from a previous response's `next_page` field. Pass it to retrieve the next page of results. Do not parse or interpret its contents, as the format may change without notice.

- `updated_at: optional object`

  - `gt: optional string`

    Filter projects updated after this time (RFC 3339 format)

    format: date-time

  - `gte: optional string`

    Filter projects updated at or after this time (RFC 3339 format)

    format: date-time

  - `lt: optional string`

    Filter projects updated before this time (RFC 3339 format)

    format: date-time

  - `lte: optional string`

    Filter projects updated at or before this time (RFC 3339 format)

    format: date-time

- `"user_ids[]": optional array of string`

  Filter by user IDs. Enumerate IDs via `GET /v1/compliance/organizations/{org_uuid}/users`.
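
The polling advice under `created_at.gte` can be sketched as follows. This is a minimal sketch, assuming nested filters are sent as dotted query names (`created_at.gte`), and that `jq` and GNU `date` are installed. The one-hour overlap, `SEEN_FILE`, `ORGANIZATION_ID`, and both function names are hypothetical.

```bash
# Hypothetical settings: tune the overlap to your own polling interval.
OVERLAP_SECONDS=3600
SEEN_FILE=seen_project_ids.txt

# Print the RFC 3339 window start, given the previous poll's start in epoch seconds.
window_start() {
  date -u -d "@$(($1 - OVERLAP_SECONDS))" +%Y-%m-%dT%H:%M:%SZ
}

# Print project IDs not seen before and record them. Reads the first page only.
poll_new_projects() {
  touch "$SEEN_FILE"
  # Assumption: the nested filter is encoded as created_at.gte.
  curl -fsS -G https://api.anthropic.com/v1/compliance/apps/projects \
      --data-urlencode "created_at.gte=$(window_start "$1")" \
      --data-urlencode "organization_ids[]=$ORGANIZATION_ID" \
      -d limit=100 \
      -H 'anthropic-version: 2026-10-21' \
      -H "Authorization: Bearer $ANTHROPIC_COMPLIANCE_API_KEY" |
    jq -r '.data[].id' |
    while read -r id; do
      # Compare identifiers as whole strings; skip ones already recorded.
      if ! grep -qxF -- "$id" "$SEEN_FILE"; then
        echo "$id" >> "$SEEN_FILE"
        echo "$id"
      fi
    done
}
```

The overlap makes consecutive windows return some of the same projects, and the seen-ID file removes those repeats. A full poller would also follow `next_page`.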

### Headers

- `"anthropic-version": string`

  The version of the Claude API to use. Send an available version on every request. A request that sends any other value, including an empty one, returns a 400 error. This endpoint treats a request that omits this header as version `2023-06-01`; some other Compliance API endpoints return a 400 error instead.

  See [API versions](https://platform.claude.com/docs/en/api/versioning?sdk=http) for the available versions.

- `"x-api-key": optional string`
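
When the version comes from a shell variable, an empty value is easy to miss: curl does not send a `-H` header whose value is blank, so the request would fall back to `2023-06-01`. A minimal sketch of a guard, where `compliance_get` and `ANTHROPIC_API_VERSION` are hypothetical names:

```bash
# Hypothetical helper: GET a Compliance API path with an explicit version header.
compliance_get() {
  # Refuse to send the request rather than silently omit the header.
  if [ -z "${ANTHROPIC_API_VERSION:-}" ]; then
    echo "ANTHROPIC_API_VERSION is empty" >&2
    return 1
  fi
  curl -fsS "https://api.anthropic.com$1" \
      -H "anthropic-version: $ANTHROPIC_API_VERSION" \
      -H "Authorization: Bearer $ANTHROPIC_COMPLIANCE_API_KEY"
}
```

For example, set `ANTHROPIC_API_VERSION=2026-10-21` and run `compliance_get /v1/compliance/apps/projects`.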

### Returns

- `data: array of object`

  List of projects sorted by creation date ascending. A page can hold fewer than `limit` projects, even none, while `has_more` is true.

  - `id: string`

    Project identifier. Opaque: more than one prefix is in use (`claude_proj_`, `chan_`), so compare identifiers as whole strings and read a project's kind from `is_coordinated`.

  - `created_at: string`

    Project creation timestamp

    format: date-time

  - `deleted_at: string or null`

    Timestamp when the project was deleted by an end user, or null otherwise. Always null when `is_coordinated` is true.

    format: date-time

  - `href: string or null`

    URL to view this project in claude.ai

  - `is_coordinated: boolean`

    If true, the project's conversations are remote sessions; if false, they are chats

  - `is_private: boolean`

    If false, the project is visible to all organization members; if true, the project is accessible only to the creator and specified collaborators. Always true when `is_coordinated` is true.

  - `name: string`

    Project name

  - `organization_uuid: string`

    Organization UUID this project belongs to

  - `updated_at: string`

    Project last update timestamp. When `is_coordinated` is true, it moves only when the project's own record changes: a message in one of its sessions does not move it.

    format: date-time

  - `user: object or null`

    Project creator information, or null if the creator's account has been deleted or the creator is no longer a member of an organization the key may read

    - `id: string`

      User identifier (tagged ID)

    - `email_address: string`

      User's email address

  - `organization_id: string`

    **Deprecated**

    Organization identifier (tagged ID)

- `has_more: boolean`

  Whether more records exist beyond the current result set

- `next_page: string or null`

  Token to retrieve the next page. Use this as the `page` parameter in your next request
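
Because a page can be short or empty while `has_more` is true, a client should decide when to stop from `has_more` rather than from the size of `data`. A minimal sketch, assuming `jq` is installed; `list_all_projects` is a hypothetical name.

```bash
# Hypothetical helper: print every project as one JSON object per line.
list_all_projects() {
  page=""
  while :; do
    # Send the page token only after the first request, without inspecting it.
    if [ -n "$page" ]; then set -- --data-urlencode "page=$page"; else set --; fi
    body=$(curl -fsS -G https://api.anthropic.com/v1/compliance/apps/projects \
        -d limit=100 "$@" \
        -H 'anthropic-version: 2026-10-21' \
        -H "Authorization: Bearer $ANTHROPIC_COMPLIANCE_API_KEY") || return 1
    printf '%s\n' "$body" | jq -c '.data[]'
    # Continue while has_more is true, even if this page held no projects.
    page=$(printf '%s\n' "$body" |
      jq -r 'if .has_more then (.next_page // empty) else empty end')
    [ -n "$page" ] || break
  done
}
```

`--data-urlencode` matters here because the token can contain characters such as `=`.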

### Example

```bash
curl https://api.anthropic.com/v1/compliance/apps/projects \
    -H 'anthropic-version: 2026-10-21' \
    -H "Authorization: Bearer $ANTHROPIC_COMPLIANCE_API_KEY"
```

#### Response (200)

```json
{
  "data": [
    {
      "id": "claude_proj_abc123",
      "name": "Q4 Product Planning",
      "created_at": "2025-06-01T10:00:00Z",
      "updated_at": "2025-06-15T14:30:00Z",
      "deleted_at": null,
      "is_coordinated": false,
      "is_private": true,
      "organization_id": "org_abc123",
      "organization_uuid": "abc12345-6789-0abc-def0-123456789abc",
      "user": {
        "id": "user_xyz456",
        "email_address": "user@example.com"
      },
      "href": "https://claude.ai/project/abcdef01-2345-6789-abcd-ef0123456789"
    }
  ],
  "has_more": true,
  "next_page": "page_eyJjcmVhdGVkX2F0IjoiMjAyNS0wNi0wMVQxMDowMDowMFoiLCJ1dWlkIjoiYWJjMTIzIn0="
}
```

## Get project details

**GET** `/v1/compliance/apps/projects/{project_id}`

Get detailed information for a specific project.

### Path parameters

- `project_id: string`

  The project ID, as the list endpoint returns it (e.g., claude_proj_abc123)

### Headers

- `"anthropic-version": string`

  The version of the Claude API to use. Send an available version on every request. A request that sends any other value, including an empty one, returns a 400 error. This endpoint treats a request that omits this header as version `2023-06-01`; some other Compliance API endpoints return a 400 error instead.

  See [API versions](https://platform.claude.com/docs/en/api/versioning?sdk=http) for the available versions.

- `"x-api-key": optional string`

### Returns

- `id: string`

  Project identifier. Opaque: more than one prefix is in use (`claude_proj_`, `chan_`), so compare identifiers as whole strings and read a project's kind from `is_coordinated`.

- `attachments_count: number`

  Number of attachments contained within this project

- `chats_count: number`

  Number of conversations contained within this project: its chats or, when `is_coordinated` is true, its remote sessions, counted up to 5,000

- `created_at: string`

  Project creation timestamp

  format: date-time

- `deleted_at: string or null`

  Timestamp when the project was deleted by an end user, or null otherwise. Always null when `is_coordinated` is true.

  format: date-time

- `description: string`

  Project description

- `href: string or null`

  URL to view this project in claude.ai

- `instructions: string`

  The project's custom instructions (prompt)

- `is_coordinated: boolean`

  If true, the project's conversations are remote sessions; if false, they are chats

- `is_private: boolean`

  If false, the project is visible to all organization members; if true, the project is accessible only to the creator and specified collaborators. Always true when `is_coordinated` is true.

- `name: string`

  Project name

- `organization_uuid: string`

  Organization UUID this project belongs to

- `tags: map[string]`

  The project's tags, as a map from each tag key's text to its value's text. Empty when tags aren't served for the project, so an empty map doesn't always mean the project has no tags.

- `updated_at: string`

  Project last update timestamp. When `is_coordinated` is true, it moves only when the project's own record changes: a message in one of its sessions does not move it.

  format: date-time

- `user: object or null`

  Project creator information, or null if the creator's account has been deleted or the creator is no longer a member of an organization the key may read

  - `id: string`

    User identifier (tagged ID)

  - `email_address: string`

    User's email address

- `organization_id: string`

  **Deprecated**

  Organization identifier (tagged ID)

### Example

```bash
curl "https://api.anthropic.com/v1/compliance/apps/projects/$PROJECT_ID" \
    -H 'anthropic-version: 2026-10-21' \
    -H "Authorization: Bearer $ANTHROPIC_COMPLIANCE_API_KEY"
```

#### Response (200)

```json
{
  "id": "claude_proj_01Nm7PqRsTuVwXyZaBcDeFgH",
  "attachments_count": 3,
  "chats_count": 14,
  "created_at": "2025-03-12T18:22:41.123456Z",
  "deleted_at": "2019-12-27T18:11:19.117Z",
  "description": "Planning and research for the Q3 launch",
  "href": "https://claude.ai/project/3c9d2e1f-7a6b-4c58-9d3e-2f1a7b6c5d48",
  "instructions": "Focus on concise, actionable answers.",
  "is_coordinated": true,
  "is_private": true,
  "name": "Q3 Product Launch",
  "organization_id": "org_015eofRkKpogX7uDKUyvBTph",
  "organization_uuid": "a1b2c3d4-e5f6-4789-a012-3456789abcde",
  "tags": {
    "cost_code": "CC-100"
  },
  "updated_at": "2025-03-14T09:05:17.456789Z",
  "user": {
    "id": "user_01WxYzAbCdEfGhJkMnPqRsTu",
    "email_address": "jane.doe@example.com"
  }
}
```
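
Several of these fields need care when read together: the kind of conversation comes from `is_coordinated` (not the ID prefix), `chats_count` is counted only up to 5,000, and `user` can be null. A minimal sketch, assuming `jq` is installed and treating a count of 5,000 as a lower bound for either kind of project; `summarize_project` and its output format are hypothetical.

```bash
# Hypothetical helper: read a project details response on stdin, print one line.
summarize_project() {
  # Assumption: a count of 5000 means "5000 or more" for chats and sessions alike.
  jq -r '
    (if .is_coordinated then "remote sessions" else "chats" end) as $kind
    | (if .chats_count >= 5000 then "5000 or more" else (.chats_count | tostring) end) as $count
    | "\(.name): \($count) \($kind), creator \(.user.email_address // "unknown")"'
}
```

Piping the response above into `summarize_project` prints `Q3 Product Launch: 14 remote sessions, creator jane.doe@example.com`.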

## Delete project

**DELETE** `/v1/compliance/apps/projects/{project_id}`

Delete a project for compliance purposes.

Hard-deletes the project and all its associated data, including:

- All project documents and files
- All role assignments
- Knowledge base (if RAG is enabled)
- Sync sources

The project must have no attached chats; the request returns a 409 error if any exist.
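
A cleanup script usually needs to tell this 409 case apart from other failures. A minimal sketch that branches on the HTTP status code; `delete_project`, its messages, and its exit codes are hypothetical.

```bash
# Hypothetical helper: returns 0 if deleted, 2 if chats are attached, 1 otherwise.
delete_project() {
  # Discard the body and capture only the HTTP status code.
  code=$(curl -sS -o /dev/null -w '%{http_code}' -X DELETE \
      "https://api.anthropic.com/v1/compliance/apps/projects/$1" \
      -H 'anthropic-version: 2026-10-21' \
      -H "Authorization: Bearer $ANTHROPIC_COMPLIANCE_API_KEY") || return 1
  case "$code" in
    200) echo "deleted $1" ;;
    409) echo "skipped $1: chats are still attached" >&2; return 2 ;;
    *)   echo "unexpected HTTP $code for $1" >&2; return 1 ;;
  esac
}
```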

### Path parameters

- `project_id: string`

  The project ID, as the list endpoint returns it (e.g., claude_proj_abc123)

### Headers

- `"anthropic-version": string`

  The version of the Claude API to use. Send an available version on every request. A request that sends any other value, including an empty one, returns a 400 error. This endpoint treats a request that omits this header as version `2023-06-01`; some other Compliance API endpoints return a 400 error instead.

  See [API versions](https://platform.claude.com/docs/en/api/versioning?sdk=http) for the available versions.

- `"x-api-key": optional string`

### Returns

- `type: optional "claude_project_deleted"`

  Constant string confirming deletion.

  default: claude_project_deleted

- `claude_project_id: string`

  The ID of the Claude project that was deleted

- `id: string`

  **Deprecated**: Use `claude_project_id` instead; `id` always has the same value.

### Example

```bash
curl "https://api.anthropic.com/v1/compliance/apps/projects/$PROJECT_ID" \
    -X DELETE \
    -H 'anthropic-version: 2026-10-21' \
    -H "Authorization: Bearer $ANTHROPIC_COMPLIANCE_API_KEY"
```

#### Response (200)

```json
{
  "id": "id",
  "claude_project_id": "claude_project_id",
  "type": "claude_project_deleted"
}
```

## Domain types

### Project Retrieve Response

- `ProjectRetrieveResponse object`

  Detailed project information for compliance responses.

  - `id: string`

    Project identifier. Opaque: more than one prefix is in use (`claude_proj_`, `chan_`), so compare identifiers as whole strings and read a project's kind from `is_coordinated`.

  - `attachments_count: number`

    Number of attachments contained within this project

  - `chats_count: number`

    Number of conversations contained within this project: its chats or, when `is_coordinated` is true, its remote sessions, counted up to 5,000

  - `created_at: string`

    Project creation timestamp

    format: date-time

  - `deleted_at: string or null`

    Timestamp when the project was deleted by an end user, or null otherwise. Always null when `is_coordinated` is true.

    format: date-time

  - `description: string`

    Project description

  - `href: string or null`

    URL to view this project in claude.ai

  - `instructions: string`

    The project's custom instructions (prompt)

  - `is_coordinated: boolean`

    If true, the project's conversations are remote sessions; if false, they are chats

  - `is_private: boolean`

    If false, the project is visible to all organization members; if true, the project is accessible only to the creator and specified collaborators. Always true when `is_coordinated` is true.

  - `name: string`

    Project name

  - `organization_uuid: string`

    Organization UUID this project belongs to

  - `tags: map[string]`

    The project's tags, as a map from each tag key's text to its value's text. Empty when tags aren't served for the project, so an empty map doesn't always mean the project has no tags.

  - `updated_at: string`

    Project last update timestamp. When `is_coordinated` is true, it moves only when the project's own record changes: a message in one of its sessions does not move it.

    format: date-time

  - `user: object or null`

    Project creator information, or null if the creator's account has been deleted or the creator is no longer a member of an organization the key may read

    - `id: string`

      User identifier (tagged ID)

    - `email_address: string`

      User's email address

  - `organization_id: string`

    **Deprecated**

    Organization identifier (tagged ID)

### Project List Response

- `ProjectListResponse object`

  Project information for compliance responses.

  - `id: string`

    Project identifier. Opaque: more than one prefix is in use (`claude_proj_`, `chan_`), so compare identifiers as whole strings and read a project's kind from `is_coordinated`.

  - `created_at: string`

    Project creation timestamp

    format: date-time

  - `deleted_at: string or null`

    Timestamp when the project was deleted by an end user, or null otherwise. Always null when `is_coordinated` is true.

    format: date-time

  - `href: string or null`

    URL to view this project in claude.ai

  - `is_coordinated: boolean`

    If true, the project's conversations are remote sessions; if false, they are chats

  - `is_private: boolean`

    If false, the project is visible to all organization members; if true, the project is accessible only to the creator and specified collaborators. Always true when `is_coordinated` is true.

  - `name: string`

    Project name

  - `organization_uuid: string`

    Organization UUID this project belongs to

  - `updated_at: string`

    Project last update timestamp. When `is_coordinated` is true, it moves only when the project's own record changes: a message in one of its sessions does not move it.

    format: date-time

  - `user: object or null`

    Project creator information, or null if the creator's account has been deleted or the creator is no longer a member of an organization the key may read

    - `id: string`

      User identifier (tagged ID)

    - `email_address: string`

      User's email address

  - `organization_id: string`

    **Deprecated**

    Organization identifier (tagged ID)

### Project Delete Response

- `ProjectDeleteResponse object`

  Response for deleting a Claude project.

  - `type: optional "claude_project_deleted"`

    Constant string confirming deletion.

    default: claude_project_deleted

  - `claude_project_id: string`

    The ID of the Claude project that was deleted

  - `id: string`

    **Deprecated**: Use `claude_project_id` instead; `id` always has the same value.

## Projects › Attachments

### List project attachments

**GET** `/v1/compliance/apps/projects/{project_id}/attachments`

List files and documents attached to a project.

List files and project documents attached to the project referenced by project_id.
This includes the IDs of attached files, and attached project documents.

The raw binary content of attached files can be downloaded using the
GET /v1/compliance/apps/chats/files/{claude_file_id}/content endpoint.

The text content of attached project documents can be fetched using the
GET /v1/compliance/apps/projects/documents/{claude_proj_doc_id} endpoint.
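
Each attachment's `type` tells you which of the two endpoints to call. A minimal sketch that maps one page of attachments to content URLs, assuming `jq` is installed and that each attachment's `id` is the path parameter the endpoint expects; `attachment_urls` is a hypothetical name.

```bash
# Hypothetical helper: read an attachments page on stdin, print one URL per attachment.
attachment_urls() {
  # Assumption: the attachment id is used directly as the path parameter.
  jq -r --arg base https://api.anthropic.com/v1/compliance/apps '
    .data[]
    | if .type == "project_file" then "\($base)/chats/files/\(.id)/content"
      elif .type == "project_doc" then "\($base)/projects/documents/\(.id)"
      else error("unknown attachment type: \(.type)")
      end'
}
```

Failing on an unknown `type` keeps an export from silently skipping attachments.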

#### Path parameters

- `project_id: string`

  The project ID, as the list endpoint returns it (e.g., claude_proj_abc123)

#### Query parameters

- `limit: optional number`

  Maximum results (default: 20, max: 100)

  default: 20, minimum: 1, maximum: 100

- `page: optional string`

  Opaque pagination token from a previous response's `next_page` field. Pass it to retrieve the next page of results. Do not parse or interpret its contents, as the format may change without notice.

#### Headers

- `"anthropic-version": string`

  The version of the Claude API to use. Send an available version on every request. A request that sends any other value, including an empty one, returns a 400 error. This endpoint treats a request that omits this header as version `2023-06-01`; some other Compliance API endpoints return a 400 error instead.

  See [API versions](https://platform.claude.com/docs/en/api/versioning?sdk=http) for the available versions.

- `"x-api-key": optional string`

#### Returns

- `data: array of ProjectFile or ProjectDoc`

  List of attachments sorted chronologically by `created_at`, with ties broken by `id`

  - `ProjectFile object`

    File attachment reference for compliance responses.

    - `type: "project_file"`

      Discriminator marking this as a binary file

      default: project_file

    - `id: string`

      File identifier (e.g., 'claude_file_abcd'). Opaque: in a project whose `is_coordinated` is true it starts with `claude_proj_file_`, and each save of the file gives it a new `id` and `created_at`, after which the old `id` is not found.

    - `created_at: string`

      Creation timestamp (RFC 3339 format)

      format: date-time

    - `filename: string`

      Display name of the file (e.g., 'document.pdf'). In a project whose `is_coordinated` is true, its path from the project's root.

    - `md5: string or null`

      Lowercase hex MD5 of the file's preferred downloadable variant, when recorded. Null otherwise. Use the per-file `/metadata` endpoint for the authoritative value.

    - `mime_type: string`

      MIME type of the file's preferred downloadable variant when one is recorded, else 'application/octet-stream'. Use the per-file `/metadata` endpoint for the authoritative value.

    - `size_bytes: number or null`

      Size in bytes of the file's preferred downloadable variant, when recorded. Null otherwise. Use the per-file `/metadata` endpoint for the authoritative value.

  - `ProjectDoc object`

    Project document attachment reference for compliance responses.

    - `type: "project_doc"`

      Discriminator marking this as a plain text document

      default: project_doc

    - `id: string`

      Project document identifier (e.g., 'claude_proj_doc_abcd')

    - `created_at: string`

      Creation timestamp (RFC 3339 format)

      format: date-time

    - `filename: string`

      Display name of the document (e.g., 'document.txt')

    - `mime_type: "text/plain"`

      MIME type of the project document, always set to plain text

      default: text/plain

    - `updated_at: string or null`

      Last-modified timestamp of the document. Reserved for future use; currently always null.

      format: date-time

- `has_more: boolean`

  Whether more records exist beyond the current result set

- `next_page: string or null`

  To get the next page, use the 'next_page' from the current response as the 'page' in your next request
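
In a project whose `is_coordinated` is true, a file's `id` changes on every save, so `filename` (its path from the project's root) is the steadier key across listings. A minimal sketch that reports files saved again between two listings, assuming `jq` is installed; `resaved_files` is a hypothetical name.

```bash
# Hypothetical helper: $1 and $2 are files holding the earlier and later
# attachment responses (one or more pages each). Prints paths whose id changed.
resaved_files() {
  jq -rn --slurpfile old "$1" --slurpfile new "$2" '
    [$old[].data[] | select(.type == "project_file")] as $before
    | $new[].data[]
    | select(.type == "project_file")
    | . as $f
    | select(any($before[]; .filename == $f.filename)
             and all($before[]; .id != $f.id))
    | .filename'
}
```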

#### Example

```bash
curl "https://api.anthropic.com/v1/compliance/apps/projects/$PROJECT_ID/attachments" \
    -H 'anthropic-version: 2026-10-21' \
    -H "Authorization: Bearer $ANTHROPIC_COMPLIANCE_API_KEY"
```

##### Response (200)

```json
{
  "data": [
    {
      "id": "id",
      "created_at": "2019-12-27T18:11:19.117Z",
      "filename": "filename",
      "md5": "md5",
      "mime_type": "mime_type",
      "size_bytes": 0,
      "type": "project_file"
    }
  ],
  "has_more": true,
  "next_page": "next_page"
}
```

## Projects › Collaborators

### List project collaborators

**GET** `/v1/compliance/apps/projects/{project_id}/collaborators`

List the users, groups, and organization-wide grants on a project.

Each entry represents one active role assignment on the project. Principals
are returned as a discriminated union on `type`: an individual user, an
RBAC group, the whole organization, or all holders of an organization-level
role.
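
Each variant names its principal in a different field, so a consumer branches on `type`. A minimal sketch that flattens one page into tab-separated rows, assuming `jq` is installed; `describe_collaborators` and its placeholder labels are hypothetical.

```bash
# Hypothetical helper: read a collaborators page on stdin, print type, principal, role.
describe_collaborators() {
  # user_id is null when the account has since been deleted.
  jq -r '
    .data[]
    | (if .type == "user" then (.user_id // "deleted account")
       elif .type == "group" then .group_id
       elif .type == "organization" then .organization_uuid
       elif .type == "organization_role" then .organization_role
       else "unknown principal"
       end) as $principal
    | [.type, $principal, .role]
    | @tsv'
}
```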

#### Path parameters

- `project_id: string`

  The project ID, as the list endpoint returns it (e.g., claude_proj_abc123)

#### Query parameters

- `limit: optional number`

  Maximum results (default: 20, max: 100)

  default: 20, minimum: 1, maximum: 100

- `page: optional string`

  Opaque pagination token from a previous response's `next_page` field. Pass it to retrieve the next page of results. Do not parse or interpret its contents, as the format may change without notice.

#### Headers

- `"anthropic-version": string`

  The version of the Claude API to use. Send an available version on every request. A request that sends any other value, including an empty one, returns a 400 error. This endpoint treats a request that omits this header as version `2023-06-01`; some other Compliance API endpoints return a 400 error instead.

  See [API versions](https://platform.claude.com/docs/en/api/versioning?sdk=http) for the available versions.

- `"x-api-key": optional string`

#### Returns

- `data: array of User or Group or Organization or OrganizationRole`

  List of collaborators sorted chronologically by `granted_at`, with ties broken by the underlying role-assignment UUID

  - `User object`

    An individual user granted a role on a project.

    - `type: "user"`

      Discriminator marking this as an individual user collaborator

      default: user

    - `granted_at: string`

      When this collaborator was granted access (RFC 3339 format)

      format: date-time

    - `role: "admin" or "editor" or "owner" or "viewer"`

      Role granted on the project

      - `"admin"`

      - `"editor"`

      - `"owner"`

      - `"viewer"`

    - `user_id: string or null`

      Identifier of the user granted access (tagged ID), or null if their account has since been deleted

  - `Group object`

    An RBAC group granted a role on a project.

    - `type: "group"`

      Discriminator marking this as a group collaborator

      default: group

    - `granted_at: string`

      When this collaborator was granted access (RFC 3339 format)

      format: date-time

    - `group_id: string`

      Identifier of the group granted access (tagged ID)

    - `role: "admin" or "editor" or "owner" or "viewer"`

      Role granted on the project

      - `"admin"`

      - `"editor"`

      - `"owner"`

      - `"viewer"`

  - `Organization object`

    An entire organization granted a role on a project.

    - `type: "organization"`

      Discriminator marking this as an organization-wide grant

      default: organization

    - `granted_at: string`

      When this collaborator was granted access (RFC 3339 format)

      format: date-time

    - `organization_uuid: string`

      UUID of the organization granted access

    - `role: "admin" or "editor" or "owner" or "viewer"`

      Role granted on the project

      - `"admin"`

      - `"editor"`

      - `"owner"`

      - `"viewer"`

  - `OrganizationRole object`

    All holders of an organization-level role granted a role on a project.

    - `type: "organization_role"`

      Discriminator marking this as a grant to all organization members holding a specific org-level role

      default: organization_role

    - `granted_at: string`

      When this collaborator was granted access (RFC 3339 format)

      format: date-time

    - `organization_role: string`

      The organization-level role whose holders are granted access

    - `role: "admin" or "editor" or "owner" or "viewer"`

      Role granted on the project

      - `"admin"`

      - `"editor"`

      - `"owner"`

      - `"viewer"`

- `has_more: boolean`

  Whether more records exist beyond the current result set

- `next_page: string or null`

  To get the next page, use the 'next_page' from the current response as the 'page' in your next request

#### Example

```bash
curl "https://api.anthropic.com/v1/compliance/apps/projects/$PROJECT_ID/collaborators" \
    -H 'anthropic-version: 2026-10-21' \
    -H "Authorization: Bearer $ANTHROPIC_COMPLIANCE_API_KEY"
```

##### Response (200)

```json
{
  "data": [
    {
      "granted_at": "2019-12-27T18:11:19.117Z",
      "role": "admin",
      "type": "user",
      "user_id": "user_id"
    }
  ],
  "has_more": true,
  "next_page": "next_page"
}
```

## Projects › Documents

### Get project document content

**GET** `/v1/compliance/apps/projects/documents/{document_id}`

Get the text content of a specific project document, along with its filename, creation time, and creator.

#### Path parameters

- `document_id: string`

  The document ID (tagged ID, e.g., claude_proj_doc_abc123)

#### Headers

- `"anthropic-version": string`

  The version of the Claude API to use. Send an available version on every request. A request that sends any other value, including an empty one, returns a 400 error. This endpoint treats a request that omits this header as version `2023-06-01`; some other Compliance API endpoints return a 400 error instead.

  See [API versions](https://platform.claude.com/docs/en/api/versioning?sdk=http) for the available versions.

- `"x-api-key": optional string`

#### Returns

- `id: string`

  Project document identifier (tagged ID)

- `content: string`

  Document text content

- `created_at: string`

  Document creation timestamp

  format: date-time

- `filename: string`

  Document filename

- `user: object or null`

  Document creator information, or null if the creator's account has been deleted or the creator is no longer a member of an organization the key may read

  - `id: string`

    User identifier (tagged ID)

  - `email_address: string`

    User's email address

#### Example

```bash
curl "https://api.anthropic.com/v1/compliance/apps/projects/documents/$DOCUMENT_ID" \
    -H 'anthropic-version: 2026-10-21' \
    -H "Authorization: Bearer $ANTHROPIC_COMPLIANCE_API_KEY"
```

##### Response (200)

```json
{
  "id": "claude_proj_doc_01Qr8StUvWxYzAbCdEfGhJjK",
  "content": "# Design notes\n\n- Item one\n- Item two\n",
  "created_at": "2025-03-12T18:22:41.123456Z",
  "filename": "design-notes.txt",
  "user": {
    "id": "user_01WxYzAbCdEfGhJkMnPqRsTu",
    "email_address": "jane.doe@example.com"
  }
}
```
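
The document text arrives as a JSON string, so it has to be decoded before it is written to disk. A minimal sketch, assuming `jq` is installed; `save_document` and the `<document_id>.txt` naming scheme are hypothetical.

```bash
# Hypothetical helper: write a document's text to <document_id>.txt.
save_document() {
  body=$(curl -fsS \
      "https://api.anthropic.com/v1/compliance/apps/projects/documents/$1" \
      -H 'anthropic-version: 2026-10-21' \
      -H "Authorization: Bearer $ANTHROPIC_COMPLIANCE_API_KEY") || return 1
  # -j prints the raw string without appending a trailing newline.
  printf '%s' "$body" | jq -j '.content' > "$1.txt"
}
```

Naming the output after the document ID rather than `filename` avoids writing to a path chosen by the document's author.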

### Get project document metadata

**GET** `/v1/compliance/apps/projects/documents/{document_id}/metadata`

Returns metadata for a project document, without the content body.

Use the sibling `GET /v1/compliance/apps/projects/documents/{document_id}`
endpoint to fetch the document text. The `md5` and `size_bytes`
fields here are computed over the UTF-8 encoding of that text, so a data loss
prevention (DLP) consumer can deduplicate or match hashes without downloading
every document.
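
Hash matching against a local watchlist might look like the sketch below. It assumes `jq` and `md5sum` are installed and that the watched files are UTF-8 text; the watchlist format and both function names are hypothetical.

```bash
# Hypothetical helper: print one lowercase MD5 per watched file.
build_watchlist() {
  md5sum "$@" | cut -d' ' -f1
}

# Hypothetical helper: succeed if document $1's MD5 appears in watchlist file $2.
matches_watchlist() {
  meta=$(curl -fsS \
      "https://api.anthropic.com/v1/compliance/apps/projects/documents/$1/metadata" \
      -H 'anthropic-version: 2026-10-21' \
      -H "Authorization: Bearer $ANTHROPIC_COMPLIANCE_API_KEY") || return 2
  hash=$(printf '%s' "$meta" | jq -r '.md5')
  # Match the whole line so partial hashes never count.
  grep -qxF -- "$hash" "$2"
}
```

A match means byte-identical text; any edit, including a change to whitespace, produces a different hash.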

#### Path parameters

- `document_id: string`

  The document ID (tagged ID, e.g., claude_proj_doc_abc123)

#### Headers

- `"anthropic-version": string`

  The version of the Claude API to use. Send an available version on every request. A request that sends any other value, including an empty one, returns a 400 error. This endpoint treats a request that omits this header as version `2023-06-01`; some other Compliance API endpoints return a 400 error instead.

  See [API versions](https://platform.claude.com/docs/en/api/versioning?sdk=http) for the available versions.

- `"x-api-key": optional string`

#### Returns

- `id: string`

  Project document identifier (tagged ID)

- `claude_project_id: string`

  The project this document belongs to

- `created_at: string`

  Document creation timestamp

  format: date-time

- `filename: string`

  Document filename

- `md5: string`

  Lowercase hex MD5 of the document content (UTF-8 encoded), computed over the `content` field returned by the sibling content endpoint.

- `mime_type: "text/plain"`

  MIME type of the document content, always plain text

  default: text/plain

- `size_bytes: number`

  Size in bytes of the document content (UTF-8 encoded)

- `user: object or null`

  Document creator information, or null if the creator's account has been deleted or the creator is no longer a member of an organization the key may read

  - `id: string`

    User identifier (tagged ID)

  - `email_address: string`

    User's email address

#### Example

```bash
curl "https://api.anthropic.com/v1/compliance/apps/projects/documents/$DOCUMENT_ID/metadata" \
    -H 'anthropic-version: 2026-10-21' \
    -H "Authorization: Bearer $ANTHROPIC_COMPLIANCE_API_KEY"
```

##### Response (200)

```json
{
  "id": "id",
  "claude_project_id": "claude_project_id",
  "created_at": "2019-12-27T18:11:19.117Z",
  "filename": "filename",
  "md5": "md5",
  "mime_type": "text/plain",
  "size_bytes": 0,
  "user": {
    "id": "user_01WxYzAbCdEfGhJkMnPqRsTu",
    "email_address": "jane.doe@example.com"
  }
}
```
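
The same two fields can confirm that an exported copy of a document is intact. A minimal sketch, assuming `jq` and `md5sum` are installed and the copy was saved as UTF-8 with no added newline; `verify_document` is a hypothetical name.

```bash
# Hypothetical helper: read a metadata response on stdin and succeed only if
# the local file $1 has the same MD5 and byte size.
verify_document() {
  meta=$(cat)
  want_md5=$(printf '%s' "$meta" | jq -r '.md5')
  want_size=$(printf '%s' "$meta" | jq -r '.size_bytes')
  got_md5=$(md5sum < "$1" | cut -d' ' -f1)
  # wc -c counts bytes, which is what size_bytes reports.
  got_size=$(wc -c < "$1")
  [ "$got_md5" = "$want_md5" ] && [ "$got_size" -eq "$want_size" ]
}
```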

### Delete project document

**DELETE** `/v1/compliance/apps/projects/documents/{document_id}`

Delete a project document for compliance purposes.

Hard-deletes the project document; the deletion is permanent.

#### Path parameters

- `document_id: string`

  The document ID (tagged ID, e.g., claude_proj_doc_abc123)

#### Headers

- `"anthropic-version": string`

  The version of the Claude API to use. Send an available version on every request. A request that sends any other value, including an empty one, returns a 400 error. This endpoint treats a request that omits this header as version `2023-06-01`; some other Compliance API endpoints return a 400 error instead.

  See [API versions](https://platform.claude.com/docs/en/api/versioning?sdk=http) for the available versions.

- `"x-api-key": optional string`

#### Returns

- `type: "claude_project_document_deleted"`

  Constant string confirming deletion.

  default: claude_project_document_deleted

- `claude_project_document_id: string`

  The ID of the project document that was deleted

- `id: string`

  **Deprecated**: Use `claude_project_document_id` instead; `id` always has the same value.

#### Example

```bash
curl "https://api.anthropic.com/v1/compliance/apps/projects/documents/$DOCUMENT_ID" \
    -X DELETE \
    -H 'anthropic-version: 2026-10-21' \
    -H "Authorization: Bearer $ANTHROPIC_COMPLIANCE_API_KEY"
```

##### Response (200)

```json
{
  "id": "id",
  "claude_project_document_id": "claude_project_document_id",
  "type": "claude_project_document_deleted"
}
```
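
To confirm a deletion without relying on the deprecated `id` field, check `type` and `claude_project_document_id` in the response. A minimal sketch, assuming `jq` is installed and that the response echoes the ID you sent; `delete_document` is a hypothetical name.

```bash
# Hypothetical helper: delete document $1 and succeed only if the response confirms it.
delete_document() {
  body=$(curl -fsS -X DELETE \
      "https://api.anthropic.com/v1/compliance/apps/projects/documents/$1" \
      -H 'anthropic-version: 2026-10-21' \
      -H "Authorization: Bearer $ANTHROPIC_COMPLIANCE_API_KEY") || return 1
  # Assumption: the returned ID equals the requested one.
  # -e sets a non-zero exit status when the expression is false.
  printf '%s' "$body" | jq -e --arg id "$1" '
    .type == "claude_project_document_deleted"
    and .claude_project_document_id == $id' > /dev/null
}
```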