---
title: Query compliance activities
url: https://platform.claude.com/docs/en/api/compliance/activities/list
---

# Query compliance activities

**GET** `/v1/compliance/activities`

List compliance activities for the authenticated tenant.

The tenant is the caller's parent organization or, for an organization
with no parent, the organization itself. Returns a paginated list of
compliance activities, which you can filter with the query parameters.
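
A minimal sketch of building a filtered request, including the rule that
`activity_types[]` and `exclude_activity_types[]` cannot be combined. The
`build_list_request` helper and the key value are hypothetical.

```python
from urllib.parse import urlencode
from urllib.request import Request

BASE_URL = "https://api.anthropic.com"


def build_list_request(api_key, activity_types=(), exclude_activity_types=(), limit=None):
    """Hypothetical helper: build (but do not send) the GET request."""
    # The include and exclude filters cannot be combined.
    if activity_types and exclude_activity_types:
        raise ValueError("use activity_types[] or exclude_activity_types[], not both")

    # One name[]=value pair for each array element.
    params = [("activity_types[]", t) for t in activity_types]
    params += [("exclude_activity_types[]", t) for t in exclude_activity_types]
    if limit is not None:
        params.append(("limit", limit))

    url = f"{BASE_URL}/v1/compliance/activities"
    if params:
        # urlencode percent-encodes the brackets as %5B%5D.
        url += "?" + urlencode(params)

    headers = {"x-api-key": api_key, "anthropic-version": "2026-10-21"}
    return Request(url, headers=headers, method="GET")


request = build_list_request(
    "example-key",  # Hypothetical placeholder, not a real key.
    activity_types=["admin_api_key_created", "admin_api_key_deleted"],
    limit=100,
)
print(request.full_url)
```

Passing a list of pairs to `urlencode`, rather than a dictionary, keeps every
repeated key in the query string.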

Some sign-in, failed sign-in, and sign-out activities, and some changes to
the parent organization's security settings, apply to several
organizations. The feed records a copy of such an activity for each
organization it applies to. A key restricted to one organization returns
that organization's copies. A copy has its own `id`, and its
`organization_id` and `organization_uuid` identify the organization it was
copied to. A key for the parent organization never returns copies, even
when the request filters by `organization_ids[]`.
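
A toy model of these visibility rules, to show which records each kind of key
would see. The `is_copy` flag, the IDs, and both functions are hypothetical and
are not part of the API. The model covers one activity that is copied to each
organization it applies to, and one record that is not a copy.

```python
from dataclasses import dataclass


@dataclass(frozen=True)
class Activity:
    id: str
    organization_id: str
    is_copy: bool = False  # Hypothetical flag, used only by this model.


def visible_to_org_key(feed, organization_id):
    # A restricted key returns its organization's copies.
    return [a for a in feed if a.organization_id == organization_id]


def visible_to_parent_key(feed, organization_ids=None):
    # Copies are dropped whether or not an organization filter is given.
    return [
        a
        for a in feed
        if not a.is_copy
        and (organization_ids is None or a.organization_id in organization_ids)
    ]


# Hypothetical feed: one record that is not a copy, and two copies of a
# multi-organization activity, each with its own id.
FEED = [
    Activity("act_1", "org_parent"),  # Not a copy.
    Activity("act_2", "org_a", is_copy=True),
    Activity("act_3", "org_b", is_copy=True),
]

print([a.id for a in visible_to_org_key(FEED, "org_a")])  # ['act_2']
print([a.id for a in visible_to_parent_key(FEED)])  # ['act_1']
print([a.id for a in visible_to_parent_key(FEED, ["org_a"])])  # []
```

Because each copy has its own `id`, merging results from several restricted
keys and de-duplicating by `id` would not collapse copies of the same activity.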

A page can hold fewer than `limit` activities while `has_more` is `true`,
so keep paging until `has_more` is `false`.
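
A minimal paging loop that stops only on `has_more`, never on page size.
`iter_activities`, `fetch_page`, and the sample pages are hypothetical.

```python
def iter_activities(fetch_page):
    """Hypothetical helper: yield every activity across all pages.

    fetch_page(previous) returns one decoded response body, the page that
    follows previous; previous is None for the first page.
    """
    page = None
    while True:
        page = fetch_page(page)
        yield from page["data"]
        # A short page does not mark the end; only has_more does.
        if not page["has_more"]:
            return


# Hypothetical responses for limit=2. The middle page is short but has more.
PAGES = iter([
    {"data": [{"id": "a"}, {"id": "b"}], "has_more": True},
    {"data": [{"id": "c"}], "has_more": True},
    {"data": [{"id": "d"}], "has_more": False},
])

ids = [activity["id"] for activity in iter_activities(lambda previous: next(PAGES))]
print(ids)  # ['a', 'b', 'c', 'd']
```

A loop that stopped when `len(page["data"]) < limit` would end on the second
sample page and miss the last activity.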

## Query parameters

- `"activity_types[]": optional array of "abuse_decision_received" or "account_deleted" or "account_migration_completed" or 711 more`

  Filter activities by type. See the response `data` schema for the additional fields each type returns. Cannot be combined with `exclude_activity_types[]`.

  - `"abuse_decision_received"`

    An external anti-abuse service reported a consequential decision about a sign-in or sign-up attempt.

  - `"account_deleted"`

    A user deleted their own account through self-service.

  - `"account_migration_completed"`

    A personal Claude account's migration into the organization finished: the migrated data is now part of the organization.

  - `"account_migration_failed"`

    A personal Claude account's migration into the organization did not complete.

  - `"account_migration_started"`

    A personal Claude account began migrating into the organization: its data, including conversations, projects and files, is being moved from the member's personal account into this organization.

  - `"admin_api_key_created"`

    An admin API key was created.

  - `"admin_api_key_deleted"`

    An admin API key was deleted.

  - `"admin_api_key_updated"`

    An admin API key was updated (renamed, activated, or deactivated).

  - `"admin_connector_request_resolved"`

    An admin approved or dismissed pending member requests to enable an MCP connector.

  - `"admin_request_created"`

    An organization member created an admin request (seat upgrade, role upgrade, limit increase, joining the organization, or end-user invite).

  - `"admin_request_resolved"`

    A member's request for admin action, such as a request for the Developer role, was approved or dismissed. Recorded even when the decision changed nothing else about the member.

  - `"admin_setup_checklist_step_delegated"`

    A step of the Claude Enterprise admin setup checklist was delegated to a teammate (an organization member, or an email address that has not joined the organization yet), replacing any earlier delegation of that step.

  - `"admin_setup_checklist_step_delegation_cancelled"`

    The delegation of a Claude Enterprise admin setup checklist step was cancelled.

  - `"age_verified"`

    A user's age was verified.

    This activity type is retired: this feed no longer records age
    verifications. Activities of this type recorded earlier are still returned.

  - `"anonymous_mobile_login_attempted"`

    An anonymous mobile login was attempted.

  - `"anthropic_access"`

    An Anthropic employee accessed customer data under a permitted access reason.

  - `"api_key_created"`

    A new API key was created.

  - `"apple_watch_login_succeeded"`

    A user's Apple Watch was signed in to Claude through the Claude app on their iPhone.

  - `"audit_log_export_accessed"`

    An audit log export file was accessed or downloaded via a signed URL.

  - `"audit_log_export_started"`

    An audit log export was initiated.

  - `"billing_detail_updated"`

    One of the organization's billing details was changed (a value was set or removed, or a change Anthropic proposed was accepted or declined); the value itself is not included.

  - `"billing_emails_updated"`

    The organization's billing email recipients were updated.

  - `"ccr_agent_created"`

    A Claude Code agent was created.

  - `"ccr_agent_deleted"`

    A Claude Code agent was deleted.

  - `"ccr_agent_proxy_anthropic_oidc_token_exchanged"`

    The Claude Code agent proxy exchanged a minted identity token for short-lived credentials in the organization's own cloud. Recorded for exchange targets only (such as `aws` and `gcp`; the `direct` target has no exchange step). One event is recorded per exchange call; a request served from the proxy's exchanged-credential cache does not exchange again and is not recorded here. Per-request detail for traffic the credentials were injected into is available in the agent proxy network events.

  - `"ccr_agent_proxy_anthropic_oidc_token_minted"`

    The Claude Code agent proxy minted a short-lived identity token for an `anthropic_oidc` credential. One event is recorded per fresh token issuance; a request served from the proxy's short-lived token cache does not mint a new token and is not recorded here. Per-request detail for traffic the credential was injected into is available in the agent proxy network events.

  - `"ccr_agent_proxy_credential_created"`

    A Claude Code agent proxy credential was created. Credentials hold the secrets the agent proxy injects into requests Claude Code sessions send to approved external services; each credential belongs to an agent proxy profile. Audit events carry only credential names and settings, never the secret material itself.

  - `"ccr_agent_proxy_credential_deleted"`

    A Claude Code agent proxy credential was deleted. Its secret material was removed and can no longer be sent to any host.

  - `"ccr_agent_proxy_credential_rotated"`

    A Claude Code agent proxy credential's secret material was replaced. The replacement keeps the same name, profile, and allowed hosts under a new credential identifier, and everything that referenced the old credential now uses the replacement.

  - `"ccr_agent_proxy_credential_updated"`

    A Claude Code agent proxy credential's settings were updated. Only the display name and the allowed host patterns can be updated; the secret material can only be replaced through a rotation.

  - `"ccr_agent_proxy_destination_created"`

    An agent proxy destination was created: a server to which a rule can send a session's allowed outbound requests in place of the host each request names.

  - `"ccr_agent_proxy_destination_deleted"`

    An agent proxy destination was deleted.

  - `"ccr_agent_proxy_network_events_listed"`

    A Claude Code network activity export was accessed for the given hour.

  - `"ccr_agent_proxy_profile_bound"`

    A Claude Code agent proxy profile was bound to a scope, applying its policy to Claude Code sessions in that scope.

  - `"ccr_agent_proxy_profile_created"`

    A Claude Code agent proxy profile was created. Agent proxy profiles are named, reusable bundles of access policy that administrators bind to parts of the organization.

  - `"ccr_agent_proxy_profile_deleted"`

    A Claude Code agent proxy profile was deleted, removing its policy from everything it was bound to.

  - `"ccr_agent_proxy_profile_unbound"`

    A Claude Code agent proxy profile was unbound from a scope, removing its policy from Claude Code sessions in that scope.

  - `"ccr_agent_proxy_profile_updated"`

    A Claude Code agent proxy profile's configuration was updated.

  - `"ccr_agent_proxy_provisioning_credential_rejected"`

    An organization owner rejected a credential that a teammate submitted via an agent proxy provisioning link: the credential and its disabled rule were deleted and the link was revoked. The actor is the owner; the submitter is recorded for attribution.

  - `"ccr_agent_proxy_provisioning_link_enabled"`

    An organization owner enabled a credential that a teammate submitted via an agent proxy provisioning link: the disabled rule created at submission was switched to enforce, so the credential now takes traffic. The actor is the owner; the submitter is the actor on the prior `ccr_agent_proxy_provisioning_link_submitted` event.

  - `"ccr_agent_proxy_provisioning_link_generated"`

    An organization owner generated a one-time agent proxy credential provisioning link so a teammate can submit a credential into the target agent proxy profile without holding the owner role.

  - `"ccr_agent_proxy_provisioning_link_revoked"`

    An organization owner revoked an unfilled agent proxy provisioning link.

  - `"ccr_agent_proxy_provisioning_link_submitted"`

    A teammate submitted a credential via an agent proxy provisioning link. The credential and a disabled rule are created; the credential takes traffic only after an organization owner enables it. This event records the link-mediated lifecycle; the credential itself also emits `ccr_agent_proxy_credential_created`.

  - `"ccr_agent_proxy_rule_created"`

    An agent proxy rule was created. A rule decides what happens to a session's outbound requests that match it.

  - `"ccr_agent_proxy_rule_deleted"`

    An agent proxy rule was deleted.

  - `"ccr_agent_proxy_rule_updated"`

    An agent proxy rule was updated. An update replaces everything the rule matches and does, so the host name patterns in this event are the rule's complete set after the update.

  - `"ccr_agent_slack_access_scope_created"`

    A Claude Code agent was granted access to read or write in an additional Slack channel beyond the one it is assigned to.

  - `"ccr_agent_slack_access_scope_deleted"`

    A Claude Code agent's access to an additional Slack channel was revoked.

  - `"ccr_agent_slack_binding_created"`

    A Claude Code agent was assigned to a Slack channel or workspace as its dedicated agent.

  - `"ccr_agent_slack_binding_deleted"`

    A Claude Code agent's assignment to a Slack channel or workspace was removed.

  - `"ccr_agent_updated"`

    A Claude Code agent's configuration was updated. Also emitted with `updated_fields` `["is_virtual"]` alone when an auto-provisioned agent is promoted to a configured one, whether by an update request targeting it or by binding an agent proxy profile to it.

  - `"ccr_channel_manager_added"`

    An organization owner or admin assigned an organization member to manage the Claude-in-Slack configuration of one Slack channel.

  - `"ccr_channel_manager_removed"`

    An organization owner or admin removed an organization member's assignment to manage the Claude-in-Slack configuration of one Slack channel.

  - `"ccr_cross_session_message_accepted"`

    A message from one of a user's Claude Code cloud sessions was accepted into another of the same user's sessions that requires a trusted device. A cloud session has no device, so the server checked that the sending session requires a trusted device too. The message text is not recorded.

  - `"ccr_role_channel_assignment_deleted"`

    `CcrRoleChannelAssignmentDeleted` is emitted when an organization owner or admin removes an RBAC role's channel assignment row (the role reverts to granting no channels).

  - `"ccr_role_channel_assignment_updated"`

    `CcrRoleChannelAssignmentUpdated` is emitted when an organization owner or admin sets or replaces the list of Slack channels that an RBAC role's holders may configure via the delegated Claude-in-Slack channel-management surface.

  - `"ccr_routine_tags_updated"`

    The tags on a Claude Code routine (also called a scheduled task in the apps) were changed: a value was set or changed for some tag keys, or removed for others.

  - `"ccr_session_created"`

    A Claude Code session was created. A session is one coding interaction with Claude.

  - `"ccr_session_deleted"`

    A Claude Code session was deleted.

  - `"ccr_session_feedback_submitted"`

    A user sent feedback on a Claude Code session to Anthropic with part of the session's transcript, or with the ID of a model response in it; not every such report produces this activity.

  - `"ccr_session_file_added"`

    A user added a file to a Claude Code session; not every file added to a session produces this activity.

  - `"ccr_session_tags_updated"`

    The tags on a Claude Code session were changed: a value was set or changed for some tag keys, or removed for others.

  - `"ccr_session_updated"`

    A Claude Code session's settings were updated.

  - `"ccr_slack_channel_joined"`

    Claude's Slack app joined a public Slack channel at an organization administrator's request.

  - `"claude_artifact_access_failed"`

    An attempt to access an artifact failed.

  - `"claude_artifact_commented"`

    Comment activity on a published artifact: a comment was added, a thread's resolved state was changed, or a thread was deleted. The actor is the user who performed the action; the comment text itself is stored with the artifact and is not part of this record.

  - `"claude_artifact_comments_viewed"`

    An artifact's comments were viewed.

  - `"claude_artifact_connector_share_created"`

    A member turned on Live sharing for one of their connectors on an artifact. The calls the member approved run with that member's access when other people view the artifact, as the organization's sharing settings allow. Results can be saved in the artifact.

  - `"claude_artifact_connector_share_revoked"`

    A member's share of a connector (MCP server) on an artifact was revoked, so the artifact no longer runs that connector's calls with the member's access. The actor is whoever revoked it, or the system when the sharing member was found to have view access only. A share can also stop working, temporarily or permanently, with no such record: for example, when the artifact is deleted (see `claude_published_artifact_deleted`), when the member removes the connector or their account is removed, when the sharing member has not opened the artifact for a long time, when the sharing member no longer has direct access to the artifact, or when an administrator turns Live sharing off.

  - `"claude_artifact_created"`

    An artifact was created.

  - `"claude_artifact_duplicated"`

    A user duplicated an artifact they could view into a new artifact that they own. The actor is the user who created the copy; the source artifact is not modified.

  - `"claude_artifact_exported"`

    A person exported a Claude Docs document from its page on claude.ai, saved a file from an artifact's page, or sent a Claude Docs, Sheets or Slides file to Google Drive; or Claude or an artifact's code exported a document through the Claude Docs connector. One export can record more than one activity, and some exports by an artifact's code are not recorded.

  - `"claude_artifact_external_sharing_permission_updated"`

    An organization admin allowed one artifact to be shared outside the organization by link while the organization-wide external sharing setting was off, or revoked that permission.

  - `"claude_artifact_folder_created"`

    A folder for artifacts was created, either inside another folder or outside any folder.

  - `"claude_artifact_folder_moved"`

    A folder for artifacts was moved into, out of or between other folders, by its owner or by someone else, whether or not a folder is shared. The artifacts and folders inside it moved with it and were not recorded as separate moves.

  - `"claude_artifact_invite_accepted"`

    Someone outside the organization signed in with a verified account and accepted an invitation to an artifact, and can now open it; recorded in the artifact owner's organization. The person who accepted is identified by `invitee_user_id`.

  - `"claude_artifact_invite_created"`

    A member invited (or re-invited) an email address outside the organization to an artifact; recorded in the artifact owner's organization with the inviting member as the actor.

  - `"claude_artifact_invite_revoked"`

    A member withdrew an invitation to an artifact for someone outside the organization, removing any access that invitation had granted; recorded in the artifact owner's organization with that member as the actor.

  - `"claude_artifact_invite_role_updated"`

    A member changed the access level of an email invitation to an artifact for someone outside the organization, whether the invitation was still pending or had been accepted; recorded in the artifact owner's organization with that member as the actor.

  - `"claude_artifact_listing_lock_updated"`

    An organization admin locked an artifact as unlisted, so that its owner cannot list it again, or removed the lock. A lock does not change who can open the artifact.

  - `"claude_artifact_moved"`

    An artifact was moved into, out of or between folders, by its owner or by someone else, whether or not a folder is shared. An artifact that leaves its folder as part of another event, such as its own deletion or the erasure of an account, might not be recorded as a move.

  - `"claude_artifact_organization_pin_updated"`

    An artifact was pinned so that members see it first among the organization's shared artifacts, or the pin was removed. Pinning does not change who can open the artifact.

  - `"claude_artifact_partner_send_requested"`

    A member used "Send to" on an artifact to ask Claude to make a copy in a partner application, whether or not Claude made it; the member's Claude app reports these requests, and some may not be recorded.

  - `"claude_artifact_published"`

    A new version of an artifact was published. For an artifact created in a chat, this is the action that made it publicly viewable. For an artifact created outside a chat, it is recorded when the artifact is saved, including saves of private artifacts and, for some artifacts, edits to stored content that make no new version. Such edits, and automatic saves made while a person keeps editing, may be recorded periodically for that person rather than once per save. Changes to who can access the artifact are recorded separately as `claude_artifact_sharing_updated`.

  - `"claude_artifact_sent_to_partner"`

    A member sent an export of an artifact to a partner application ("Send to …" on the artifact; a partner is a third-party application listed in Claude's connector directory): a file exported from the artifact was made available over a temporary link for the chosen partner to fetch. One activity is recorded per send, in the artifact owner's organization with the sending member as actor, whether or not the partner then retrieved the file; the partner's own import of the file is not part of this record. The file's name and contents are not recorded.

  - `"claude_artifact_sharing_updated"`

    An artifact's sharing settings were updated.

  - `"claude_artifact_type_default_updated"`

    An organization's default artifact for an artifact type (for example, its default design system) was set or cleared. Neither artifact named is itself modified.

  - `"claude_artifact_type_pin_updated"`

    An artifact was pinned or unpinned for an artifact type (for example, a design system was pinned so every member sees it in their picker). Neither artifact named is itself modified, and pinning does not change who can open it.

  - `"claude_artifact_viewed"`

    An artifact was viewed.

  - `"claude_chat_access_failed"`

    A user was denied access to a Claude.ai chat conversation.

  - `"claude_chat_created"`

    A user created a chat.

  - `"claude_chat_deleted"`

    A Claude.ai chat conversation was deleted.

  - `"claude_chat_deletion_failed"`

    A request to delete a Claude.ai chat conversation failed.

  - `"claude_chat_settings_updated"`

    A user updated the settings for a conversation.

  - `"claude_chat_snapshot_created"`

    A user created (shared) a chat snapshot.

  - `"claude_chat_snapshot_deleted"`

    A user deleted (unshared) a chat snapshot.

  - `"claude_chat_snapshot_viewed"`

    A user viewed a chat snapshot, either authenticated or publicly (unauthenticated).

  - `"claude_chat_sync_source_created"`

    A sync source was connected for syncing external content into Claude chats.

  - `"claude_chat_sync_source_deleted"`

    A sync source was disconnected from Claude chats.

  - `"claude_chat_sync_source_updated"`

    A Claude chat sync source's configuration was updated.

  - `"claude_chat_tags_updated"`

    The tags on a chat were changed: a value was set or changed for some tag keys, or removed for others.

  - `"claude_chat_updated"`

    A chat's metadata, such as its name or model, was updated.

  - `"claude_chat_viewed"`

    A user viewed a Claude.ai chat conversation.

  - `"claude_code_approvals_org_policy_updated"`

    An admin changed the organization policy setting of Claude Approvals for one GitHub organization: whether its policy applies, or which repository holds it.

  - `"claude_code_approvals_org_settings_updated"`

    Claude Approvals was turned on or off for the whole Claude organization. When the actor is a person, that person set it in the organization's settings. With a `system_actor`, a policy file in one of the organization's repositories turned it on. With an `anthropic_actor`, Anthropic staff turned it off. The last two cases happen only when the organization had no saved value.

  - `"claude_code_credential_revoked"`

    A Claude Code credential (runner pool key, agent proxy key, runner token, or session token) was revoked. The credential itself is never recorded.

  - `"claude_code_review_config_updated"`

    Claude Code Review configuration was enabled or disabled for an organization.

  - `"claude_code_review_promo_enrolled"`

    An organization admin enrolled the organization in a Claude Code Review promotion, for example by claiming promotional credits.

  - `"claude_code_review_repository_added"`

    A repository was added to the organization-level Claude Code Review configuration.

  - `"claude_code_review_repository_removed"`

    A repository was removed from the organization-level Claude Code Review configuration.

  - `"claude_code_review_repository_updated"`

    A Claude Code Review repository configuration was updated.

  - `"claude_code_runner_deleted"`

    A self-hosted runner was forcibly removed from its pool. Sessions assigned to the runner were returned to the pool queue, unless a session had already been requeued repeatedly, in which case it was marked stuck instead of being requeued again.

  - `"claude_code_runner_pool_created"`

    A self-hosted runner pool for Claude Code was created.

  - `"claude_code_runner_pool_deleted"`

    A self-hosted runner pool was deleted.

  - `"claude_code_runner_pool_proxy_key_minted"`

    An administrator minted an agent proxy key for a self-hosted runner pool: a key a customer-run agent proxy trades for short-lived proxy tokens. It cannot register runners. The key itself is never recorded.

  - `"claude_code_runner_pool_secret_minted"`

    A registration key for a self-hosted runner pool was minted. Runners present this key to join the pool. The key itself is never recorded.

  - `"claude_code_runner_pool_session_queue_updated"`

    An admin changed a session's position in its self-hosted runner pool's queue: requeued it onto a different runner, dismissed it from the queue, or re-admitted it for another runner provisioning attempt.

  - `"claude_code_runner_pool_updated"`

    A self-hosted runner pool's settings were updated.

  - `"claude_code_security_center_config_updated"`

    Claude Code Security Center scanning was enabled or disabled for an organization.

  - `"claude_code_security_scan_cancelled"`

    In-flight Claude Code Security scans were cancelled for a project.

  - `"claude_code_security_scan_created"`

    A Claude Code Security scan was started.

  - `"claude_code_security_scan_project_member_updated"`

    A person's access to a Claude Code Security scan project was granted, changed, or revoked.

  - `"claude_code_security_scan_project_updated"`

    A Claude Code Security scan project was archived, unarchived, created, or migrated to a new product experience; or a user paused or unpaused the project's scheduled scanning, lifted a billing pause on it, or changed the project's settings.

  - `"claude_code_security_scan_project_visibility_updated"`

    A Claude Code Security scan project was shared with the organization or made private.

  - `"claude_code_security_scan_run_updated"`

    A single Claude Code Security scan run was archived, unarchived, or resumed after a billing pause.

  - `"claude_code_security_scan_schedule_deleted"`

    A recurring scan schedule was deleted for a Claude Code Security project.

  - `"claude_code_security_scan_schedule_updated"`

    A recurring scan schedule was set or replaced for a Claude Code Security project.

  - `"claude_code_security_vulnerability_deleted"`

    A Claude Code Security vulnerability finding was permanently deleted.

  - `"claude_code_security_vulnerability_fix_session_created"`

    A Claude Code remediation session was created for a Claude Code Security vulnerability finding.

  - `"claude_code_security_vulnerability_updated"`

    A Claude Code Security vulnerability finding was dismissed, restored, marked fixed, or reopened.

  - `"claude_code_security_webhook_created"`

    A Claude Code Security outbound webhook was created.

  - `"claude_code_security_webhook_deleted"`

    A Claude Code Security outbound webhook was deleted.

  - `"claude_code_security_webhook_secret_updated"`

    The HMAC signing secret for a Claude Code Security webhook was rotated.

  - `"claude_code_security_webhook_updated"`

    A Claude Code Security outbound webhook was updated.

  - `"claude_code_team_memory_acl_updated"`

    An RBAC group was added to or removed from the Claude Code team-memory ACL.

  - `"claude_code_team_memory_updated"`

    Claude Code team memory shared with the organization was updated.

  - `"claude_code_team_onboarding_guide_updated"`

    A Claude Code team onboarding guide was created, updated, or deleted.

  - `"claude_code_usage_data_deleted"`

    All of the organization's Claude Code usage data was deleted from its usage analytics.

  - `"claude_code_user_marketplaces_updated"`

    A user's Claude Code plugin marketplace selections were updated on Anthropic servers.

  - `"claude_code_user_memory_updated"`

    A user's synced private Claude Code memory was updated or deleted on Anthropic servers.

  - `"claude_code_user_plugins_updated"`

    A user's Claude Code plugin selections (which plugins are installed and enabled) were updated on Anthropic servers.

  - `"claude_code_user_settings_updated"`

    A user's synced Claude Code settings were updated or deleted on Anthropic servers.

  - `"claude_command_created"`

    A command was created.

  - `"claude_command_deleted"`

    A command was deleted.

  - `"claude_command_replaced"`

    A command was replaced.

  - `"claude_desktop_deployment_configuration_updated"`

    An administrator created or replaced the organization's Claude Desktop deployment configuration, which tells members' desktop apps which inference provider to use and which desktop policies apply. The event records the resulting provider, status and version; which endpoint settings changed and the host names they pointed at before and after; which settings that run or read something on members' machines changed; and which non-URL provider, project, account or client settings changed. It does not record the configuration content.

  - `"claude_directory_case_created"`

    A member of the organization opened a case in the Claude directory, such as a request for Verified status or an appeal of a directory decision.

  - `"claude_directory_case_replied"`

    A member of the organization replied to one of the organization's open cases in the Claude directory.

  - `"claude_directory_domain_added"`

    An organization added a domain name it intends to prove it controls; this is separate from the organization's email domains.

  - `"claude_directory_domain_checked"`

    An organization's control of a domain name it added was checked; this is separate from the organization's email domains.

  - `"claude_directory_domain_removed"`

    An organization removed a domain name it had added; this is separate from the organization's email domains. Also recorded when an organization re-adds a domain name whose control it did not prove in the time allowed: the name is removed and added anew, so a `claude_directory_domain_added` record for the same name is created just after this one.

  - `"claude_enterprise_upgrade_credit_updated"`

    An organization admin cancelled, or turned back on, the monthly usage credit the organization receives for upgrading from the Team plan to the Enterprise plan, together with the recurring monthly charge that accompanies it.

  - `"claude_file_access_failed"`

    A user was denied access to a file in Claude.ai.

  - `"claude_file_deleted"`

    A file was deleted.

  - `"claude_file_exported"`

    A file was exported from Claude to an external storage destination, or a person used a Claude app to download a file from the sandbox of a chat, their own or one shared with them. Downloading several files at once is one activity. A file downloaded by its file ID is recorded as `claude_file_viewed` instead.

  - `"claude_file_imported"`

    Claude downloaded a file, or part of one, from a connector.

  - `"claude_file_text_extracted"`

    Text was extracted from a file that a user added, and the file had a Microsoft Purview sensitivity label.

  - `"claude_file_uploaded"`

    A file was uploaded.

  - `"claude_file_viewed"`

    A user viewed a file in Claude.ai.

  - `"claude_gdrive_integration_created"`

    A Google Drive integration was enabled for the organization.

  - `"claude_gdrive_integration_deleted"`

    A Google Drive integration was disabled for the organization.

  - `"claude_gdrive_integration_updated"`

    A Google Drive integration's configuration was updated.

  - `"claude_github_integration_created"`

    A GitHub integration was enabled for the organization.

  - `"claude_github_integration_deleted"`

    A GitHub integration was disabled for the organization.

  - `"claude_github_integration_updated"`

    A GitHub integration's configuration was updated.

  - `"claude_insights_attribution_setting_updated"`

    An organization admin set the organization's setting that allows Smart Reports to be opened in the rendering that attributes findings to individual, identified members. When the setting is off, no member can open that rendering. Every write is recorded, so the previous and new values are equal when the setting was written with the value it already had.

  - `"claude_insights_report_archived"`

    A Smart Report was archived, hiding it from the organization's default report list, by an organization admin or by the delegate who ran it (a member the organization allowed to run reports on a limited scope).

  - `"claude_insights_report_attribution_viewed"`

    A Smart Report was viewed or downloaded with its usage findings attributed to individual, identified members of the organization (rather than in the default rendering, which identifies no member); one session it lists was inspected from that attributed rendering; or an organization admin was shown which members one of its recommendations suggests.

  - `"claude_insights_report_deleted"`

    An archived Smart Report was permanently deleted, by an organization admin or by the delegate who ran it (a member the organization allowed to run reports on a limited scope). Its document was removed; `purge_confirmed` indicates whether it was also removed from the organization's report list.

  - `"claude_insights_report_feedback_submitted"`

    Feedback was submitted on a Smart Report by an organization admin, by the delegate who ran it (a member the organization allowed to run reports on a limited scope), or by a member it was shared with. The event records which report was rated, not the ratings themselves or the member's written comment.

  - `"claude_insights_report_renamed"`

    A Smart Report was renamed by an organization admin or by the delegate who ran it (a member the organization allowed to run reports on a limited scope).

  - `"claude_insights_report_sharing_updated"`

    An organization admin, or the delegate who ran the report (a member the organization allowed to run reports on a limited scope), changed who a Smart Report is shared with: the organization members who may open the report by link, and whether they may open the rendering that attributes findings to individual members.

  - `"claude_insights_report_template_created"`

    An organization admin saved a new Smart Reports template that reports can be started from.

  - `"claude_insights_report_template_deleted"`

    An organization admin permanently deleted one of the organization's Smart Reports templates; reports already started from it are kept.

  - `"claude_insights_report_template_updated"`

    An organization admin saved changes to one of the organization's Smart Reports templates.

  - `"claude_insights_report_triggered"`

    A Smart Report was triggered by an organization admin, or by a delegate: a member the organization allowed to run reports on a limited scope. A Smart Report is an aggregate analysis of the organization's usage over a date range, optionally scoped to one or more directory groups, to a directory attribute's values, or to product surfaces.

  - `"claude_insights_report_unarchived"`

    An archived Smart Report was restored to the organization's default report list, by an organization admin or by the delegate who ran it (a member the organization allowed to run reports on a limited scope).

  - `"claude_insights_report_viewed"`

    A Smart Report was viewed or downloaded in its default rendering, which identifies no member of the organization (viewing or downloading the rendering that attributes findings to individual members is recorded as a separate activity).

  - `"claude_insights_resource_access_updated"`

    A member's delegated scope changed. The delegated scope is the set of directory groups, or of values of one directory attribute, that the member may run Smart Reports on. An organization admin set or revoked it, or Smart Reports itself (a system actor) revoked it when the member left the organization.

  - `"claude_organization_settings_updated"`

    Organization settings were updated.

  - `"claude_plugin_archive_accessed"`

    A version archive of a member-owned plugin, containing that member's own files, was downloaded.

  - `"claude_plugin_created"`

    A plugin was created.

  - `"claude_plugin_deleted"`

    A plugin was deleted.

  - `"claude_plugin_disabled"`

    A user disabled a plugin for their account.

  - `"claude_plugin_downloaded"`

    The archive of the plugin version served to a member was downloaded to install or update the plugin in one of the member's Claude apps (Claude in the browser, the Claude desktop app, Claude Code, or a cloud session).

    Recorded when the member explicitly installs, updates, or downloads the plugin (`user_action`), and when a fetch creates the member's install record for the plugin (`first_delivery`). That first delivery is either a background sync of a plugin distributed to the member or the member's own first install, which then carries both records.

    A plugin the member enabled in Claude appears on the feed as `claude_plugin_enabled`, and its later delivery by a client's background sync is not recorded again. Re-syncs, and fetches that only display the plugin's files in the browser, are not recorded either.

  - `"claude_plugin_enabled"`

    A user enabled a plugin for their account.

  - `"claude_plugin_listed_web_request_sites_accepted"`

    An admin accepted the new sites in a plugin version for the organization, so Claude can reach them.

  - `"claude_plugin_replaced"`

    A plugin was replaced.

  - `"claude_plugin_security_scan_completed"`

    A security scan of a plugin completed and produced a verdict.

  - `"claude_plugin_security_scan_override_updated"`

    An administrator allowed a plugin version despite its security scan's verdict, or that allowance was revoked.

  - `"claude_plugin_served_version_updated"`

    A plugin's served version was updated: an administrator or the owner chose a version, a saved or synchronized version became the served version, or an accepted library submission was published into the plugin.

  - `"claude_plugin_updated"`

    A plugin was updated.

  - `"claude_plugin_version_created"`

    A new version of a plugin was created.

  - `"claude_project_archived"`

    A Claude project was archived.

  - `"claude_project_created"`

    A Claude project was created.

  - `"claude_project_deleted"`

    A Claude project was deleted.

  - `"claude_project_document_access_failed"`

    An attempt to access a document in a Claude project failed.

  - `"claude_project_document_bulk_deletion_audit_truncated"`

    A bulk request to delete documents from a Claude project failed, and it requested more documents than were individually recorded in the audit log.

  - `"claude_project_document_deleted"`

    A document was deleted from a Claude project.

  - `"claude_project_document_deletion_failed"`

    A request to delete a document from a Claude project failed.

  - `"claude_project_document_updated"`

    The content of a document in a Claude project was replaced in place.

  - `"claude_project_document_uploaded"`

    A document was uploaded to a Claude project.

  - `"claude_project_document_viewed"`

    A document in a Claude project was viewed.

  - `"claude_project_file_access_failed"`

    An attempt to access a file in a Claude project failed.

  - `"claude_project_file_bulk_deletion_audit_truncated"`

    A bulk request to delete files from a Claude project failed, and it requested more files than were individually recorded in the audit log.

  - `"claude_project_file_deleted"`

    A file was deleted from a Claude project.

  - `"claude_project_file_deletion_failed"`

    A request to delete a file from a Claude project failed.

  - `"claude_project_file_uploaded"`

    A file was uploaded to a Claude project.

  - `"claude_project_reported"`

    A Claude project was reported.

  - `"claude_project_sharing_updated"`

    A Claude project's sharing settings were updated.

  - `"claude_project_sync_source_created"`

    A sync source was connected to a Claude project's knowledge base.

  - `"claude_project_sync_source_deleted"`

    A sync source was disconnected from a Claude project's knowledge base.

  - `"claude_project_sync_source_updated"`

    A Claude project sync source's configuration was updated.

  - `"claude_project_tag_key_created"`

    A tag key for Claude projects, such as a cost code, was created.

  - `"claude_project_tag_key_updated"`

    A tag key for Claude projects was updated: it was archived or made active again; its setting for asking for a value on new projects, or for allowing or requiring the key on chats and sessions, was changed; or it was switched between accepting any value and accepting only values from its list.

  - `"claude_project_tag_key_values_updated"`

    Values were added to, restored to, or archived from the list of values that a tag key for Claude projects accepts.

  - `"claude_project_tags_updated"`

    The tags on a Claude project were changed: a value was set or changed for some tag keys, or removed for others.

  - `"claude_project_viewed"`

    A Claude project was viewed.

  - `"claude_published_artifact_deleted"`

    A published artifact was deleted or unpublished by its creator, by an organization admin, through the Compliance API, or by Anthropic (for example, when it was removed for a policy violation). One artifact can have more than one of these activities, such as when its deletion is retried.

  - `"claude_published_artifact_restored"`

    A published artifact that Anthropic had unpublished was made available again by Anthropic, reversing any `claude_published_artifact_deleted` activity recorded for it.

  - `"claude_pubsec_identity_configured"`

    The SAML IdP configuration was updated for a public sector organization.

  - `"claude_security_access_token_created"`

    A user created a personal access token for the Claude Security API.

  - `"claude_security_access_token_revoked"`

    A user revoked one of their personal access tokens for the Claude Security API. Some revocations are not recorded, such as those made outside Claude Security.

  - `"claude_security_finding_deleted"`

    A Claude Security finding was permanently deleted by a user.

  - `"claude_security_finding_updated"`

    A Claude Security finding was resolved or reopened by a user, or by an automated Claude Security process (a system actor whose `service` field names the process).

  - `"claude_security_knowledge_document_created"`

    A knowledge document was created in a Claude Security scan project.

  - `"claude_security_knowledge_document_deleted"`

    A knowledge document was deleted from a Claude Security scan project.

  - `"claude_security_knowledge_document_updated"`

    A Claude Security scan project's knowledge document, such as its threat model, was changed.

  - `"claude_security_knowledge_document_version_restored"`

    An earlier version of a Claude Security scan project's knowledge document, such as its threat model, was written back as the document's newest version.

  - `"claude_security_scan_project_asset_added"`

    A repository was added to a Claude Security scan project.

  - `"claude_security_scan_project_asset_removed"`

    A repository was removed from a Claude Security scan project.

  - `"claude_security_scan_project_asset_updated"`

    A repository's scan settings, such as its branch or directories, were changed in a Claude Security scan project.

  - `"claude_security_scan_project_ownership_transferred"`

    Ownership of a Claude Security scan project was transferred to a member of the organization.

  - `"claude_skill_auto_disabled"`

    A skill that had been turned on automatically for a member was turned off automatically, not by the member; `reason` gives the cause.

  - `"claude_skill_auto_enabled"`

    A skill was turned on for a member automatically, not by the member; `trigger` gives the cause, such as another member sharing an eligible skill with them.

  - `"claude_skill_created"`

    A skill was created.

    For a skill that works as a plugin, `claude_plugin_created` is recorded
    instead.

  - `"claude_skill_deleted"`

    A skill was deleted.

    For a skill that works as a plugin, `claude_plugin_deleted` is recorded
    instead.

  - `"claude_skill_disabled"`

    A user disabled a skill for their account.

    For a skill that works as a plugin, `claude_plugin_disabled` is recorded
    instead.

  - `"claude_skill_downloaded"`

    A member explicitly downloaded a skill's files to their device: through the Download action in Claude, by saving a single file from the skill viewer, or by requesting an install in one of their Claude apps. Background syncs to the Claude apps, viewing a skill in the app, and services reading a skill on the member's behalf are not recorded.

  - `"claude_skill_enabled"`

    A user enabled a skill for their account.

    For a skill that works as a plugin, `claude_plugin_enabled` is recorded
    instead.

  - `"claude_skill_replaced"`

    A skill was replaced.

    For a skill that works as a plugin, `claude_plugin_version_created` is
    recorded instead.

  - `"claude_skill_security_scan_completed"`

    A security scan of a skill completed and produced a verdict.

    For a skill that works as a plugin, `claude_plugin_security_scan_completed`
    is recorded instead.

  - `"claude_skill_security_scan_override_updated"`

    An administrator allowed a skill version despite its security scan's verdict, or that allowance was revoked.

    For a skill that works as a plugin,
    `claude_plugin_security_scan_override_updated` is recorded instead.

  - `"claude_skill_served_version_updated"`

    A skill's served version, the version that members get, was updated: an administrator or the owner chose a version, a saved version became the served version, or an accepted library submission was published into the skill. A new version that is served as soon as it is saved may appear only as `claude_skill_version_created`.

    For a skill that works as a plugin, `claude_plugin_served_version_updated` is
    recorded instead.

  - `"claude_skill_version_created"`

    A new version of a skill was created.

    For a skill that works as a plugin, `claude_plugin_version_created` is
    recorded instead.

  - `"claude_survey_closed"`

    An organization admin closed an in-app survey before its end date, ending the collection of responses; a survey that reaches its end date records no event.

  - `"claude_survey_created"`

    An organization admin launched an in-app survey to its chosen audience, opening it immediately or at a scheduled start time.

  - `"claude_survey_deleted"`

    An organization admin permanently deleted a closed in-app survey together with every response collected for it.

  - `"claude_survey_response_submitted"`

    A member submitted their response to an in-app survey run by their organization; the record omits the response content, and a retried submission can produce more than one record for the same response.

  - `"claude_survey_responses_exported"`

    An organization admin downloaded a survey's responses as a CSV file. The file has one row per response, containing the member's email address (blank if it is no longer available, for example because they left the organization); the groups, department, and cost center they were invited through; the product they answered in; the submission time; and their answers.

  - `"claude_user_role_updated"`

    A user's role within the organization was changed, or the user was added to or removed from the organization.

  - `"claude_user_seat_tier_updated"`

    An organization member's seat tier was changed. A null `previous_seat_tier` means the member previously had no seat assigned; a null `current_seat_tier` means the seat was removed.

  - `"claude_user_settings_updated"`

    A user updated their personal settings. Only changes to `account_advisor_memory_enabled`, `analysis_tool_enabled`, `artifacts_enabled`, `claude_code_pr_steward_enabled`, `claude_code_pr_steward_instructions`, `claude_code_workflows_enabled`, `cli_op_permissions_enabled`, `conversation_preferences`, `cowork_global_instructions`, `enabled_saffron` (memory, when saved for one organization), `google_calendar_integration_enabled`, `mcp_tools_enabled`, `past_chat_search_enabled` (when saved for one organization), and `web_search_enabled` are recorded; older events may also list other settings. The `previous_value` and `current_value` of `mcp_tools_enabled` can be null or absent, and are always null when `organization_id` is null.

  - `"cli_plugin_exec_policy_updated"`

    An admin set or cleared the per-operation permission ceiling for a plugin CLI.

  - `"compliance_api_accessed"`

    A logging event generated automatically for each Compliance API request.

  - `"compliance_review_case_responded"`

    A customer's response closed a review case through the Compliance API.

  - `"cowork_session_updated"`

    A Cowork session was updated.

  - `"design_project_artifact_published"`

    A Claude Design project's content was published as a claude.ai artifact, making a snapshot of one of its files viewable outside the project's sharing settings.

  - `"design_project_created"`

    A Claude Design project was created.

  - `"design_project_deleted"`

    A Claude Design project was deleted.

  - `"design_project_member_added"`

    A member was granted access to a Claude Design project.

  - `"design_project_member_removed"`

    A member's access to a Claude Design project was revoked.

  - `"design_project_member_role_updated"`

    A Claude Design project member's role was changed.

  - `"design_project_published"`

    A Claude Design template or design system was published, making it discoverable by everyone in its organization.

  - `"design_project_sharing_updated"`

    A Claude Design project's link-sharing settings were changed: who the project's link works for, and what people opening the project through the link may do. Access granted to individual members is reported separately (see `design_project_member_added`).

  - `"design_project_statement_accepted"`

    A member at a HIPAA organization chose to move Claude Design projects to claude.ai artifacts after being shown a statement about the move.

  - `"design_project_unpublished"`

    A Claude Design template or design system was unpublished, removing it from its organization's shared gallery.

  - `"design_project_updated"`

    A Claude Design project's metadata was updated.

  - `"design_project_version_restored"`

    A Claude Design project's working tree was rolled back to a previously saved version, replacing its current files with that version's files.

  - `"design_project_viewed"`

    A Claude Design project's content was read. The `surface` field records the kind of read: a project open, a full-content read, a single-file read, a saved-version read, or an export request. The actor is the reader.

    This activity type is retired: project content reads are no longer
    recorded. Events of this type may still appear in feeds for reads that
    occurred while it was active.

  - `"design_systems_migration_started"`

    A member started a migration run that publishes Claude Design projects, of the types listed in `project_types`, as claude.ai artifacts.

  - `"design_systems_migration_stop_requested"`

    A member asked to stop a migration of Claude Design projects to claude.ai artifacts before it ended. From then on, the migration does not start publishing any further projects, but it does not interrupt any it is already publishing. Only an accepted request is recorded, and at most one per migration.

  - `"desktop_extension_allowlisted"`

    A desktop extension was added to an organization's allowlist.

  - `"desktop_extension_blocklisted"`

    A desktop extension was added to the global blocklist.

  - `"desktop_extension_deleted"`

    A desktop extension was deleted, either globally by an admin or for a single organization by an organization owner.

  - `"desktop_extension_removed_from_allowlist"`

    A desktop extension was removed from an organization's allowlist.

  - `"desktop_extension_unblocked"`

    A desktop extension was removed from the global blocklist.

  - `"desktop_extension_uploaded"`

    A desktop extension was uploaded, either globally by an admin or for a single organization by an organization owner.

  - `"desktop_extension_version_uploaded"`

    A new version of an existing organization-owned desktop extension was uploaded.

  - `"domain_claim_cancelled"`

    A pending domain claim was cancelled before it took effect, so the personal accounts on the claimed domains will no longer be migrated or deactivated at its deadline.

  - `"domain_claim_deadline_updated"`

    The migration deadline of a pending domain claim was moved to a later or an earlier date by Anthropic staff or an automated process.

  - `"domain_claim_initiated"`

    A domain capture claim was initiated over personal accounts on verified domains.

  - `"end_user_invite_requested"`

    A non-admin member submitted a request to invite a new organization member.

  - `"environment_archived"`

    An environment was archived.

  - `"environment_created"`

    An environment was created.

  - `"environment_deleted"`

    An environment was deleted.

  - `"environment_token_minted"`

    An environment access token, which the Claude Console calls an environment key, was generated.

  - `"environment_token_revoked"`

    An environment access token, which the Claude Console calls an environment key, was revoked.

  - `"environment_updated"`

    An environment was updated.

  - `"extra_usage_billing_enabled"`

    Usage credit billing was enabled for an organization.

  - `"extra_usage_credit_granted"`

    A promotional usage credit grant was claimed.

  - `"extra_usage_spend_limit_created"`

    A usage credit spend limit was created.

  - `"extra_usage_spend_limit_deleted"`

    A usage credit spend limit was deleted.

  - `"extra_usage_spend_limit_increase_request_approved"`

    A usage credit spend limit increase request was approved.

  - `"extra_usage_spend_limit_increase_request_denied"`

    A usage credit spend limit increase request was denied.

  - `"extra_usage_spend_limit_updated"`

    A usage credit spend limit was updated.

  - `"ghe_configuration_created"`

    An admin created a GitHub Enterprise (GHE) configuration.

  - `"ghe_configuration_deleted"`

    An admin deleted a GHE configuration.

  - `"ghe_configuration_updated"`

    An admin updated a GHE configuration. Previous/new field pairs are recorded only for settings that changed in the update; secret credentials are never recorded, only whether they were replaced.

  - `"ghe_user_connected"`

    A user connected to a GHE instance.

  - `"ghe_user_disconnected"`

    A user disconnected from a GHE instance.

  - `"ghe_webhook_signature_invalid"`

    Signature validation failed for a GHE webhook.

  - `"github_app_installation_linked"`

    An installation of the Claude GitHub App or the Claude Approvals GitHub App (a GitHub organization or user account where the App is installed) was linked to the organization, letting the organization's Claude Code features act on that GitHub account's repositories through it.

  - `"github_app_installation_unlinked"`

    An installation of the Claude GitHub App or the Claude Approvals GitHub App was unlinked from the organization, so the organization's Claude Code features can no longer act on that GitHub account's repositories through it.

  - `"github_app_link_allowlist_updated"`

    The organization's allowlist of GitHub accounts for the Claude GitHub App was turned on or off, or the accounts on it were changed.

  - `"github_token_import"`

    A user attempted to import a personal GitHub access token for use with Claude Code. The `result` field indicates the outcome of the import (imported, rejected, or failed).

  - `"gitlab_configuration_created"`

    An organization admin created a self-managed GitLab configuration for syncing plugin marketplaces.

  - `"gitlab_configuration_deleted"`

    An organization admin deleted a self-managed GitLab configuration.

  - `"gitlab_configuration_updated"`

    An organization admin updated a self-managed GitLab configuration. Previous/new field pairs are recorded only for settings that changed in the update; secret credentials are never recorded, only whether they were replaced.

  - `"group_created"`

    A group was created (RBAC admin or SCIM provisioning).

  - `"group_deleted"`

    A group was deleted (RBAC admin or SCIM provisioning).

  - `"group_list_viewed"`

    An admin viewed the list of RBAC groups.

  - `"group_member_added"`

    One or more members were added to a group.

  - `"group_member_addition_failed"`

    A request to add members to a group failed. Some of the requested members may have been added before the failure.

  - `"group_member_list_viewed"`

    An admin viewed the members of an RBAC group.

  - `"group_member_removal_failed"`

    A request to remove members from a group failed. Some of the requested members may have been removed before the failure.

  - `"group_member_removed"`

    One or more members were removed from a group.

  - `"group_project_shares_revoked"`

    An RBAC group's project shares in one organization were revoked in bulk.

  - `"group_skill_shares_revoked"`

    An RBAC group's skill shares in one organization were revoked in bulk.

  - `"group_updated"`

    A group was updated (RBAC admin or SCIM provisioning).

  - `"group_viewed"`

    A group was viewed.

  - `"group_visibility_updated"`

    An RBAC group's visibility policy was updated.

  - `"inference_hooks_circuit_breaker_tripped"`

    The organization's Inference hooks circuit breaker tripped automatically: calls to the organization's Inference hooks endpoint crossed a failure threshold, and inspection was suspended to protect live traffic. While tripped, requests are handled according to the organization's failure handling setting, either allowed through uninspected (fail open) or rejected (fail closed), and no per-request Inference hooks activities are recorded.

    Inspection turns back on by itself once the organization's Inference hooks endpoint returns a valid allow or deny answer to Anthropic's test request again, at least 3 minutes after the trip. An administrator can also end the tripped state by re-enabling Inference hooks inspection. If an administrator saves the Inference hooks settings after the trip (even without changing anything) or generates a new signing secret, inspection no longer turns back on by itself and stays off until an administrator re-enables it.

  - `"inference_hooks_config_deleted"`

    The organization's Inference hooks configuration was removed.

  - `"inference_hooks_config_updated"`

    The organization's Inference hooks configuration was created or updated.

  - `"inference_hooks_request_denied"`

    Inference hooks inspection denied a request. The request was blocked.

  - `"inference_hooks_request_failed_open"`

    A request proceeded without Inference hooks inspection because a verdict could not be obtained and the organization's Inference hooks configuration is set to fail open.

  - `"inference_hooks_signing_secret_generated"`

    A request signing secret was generated for the organization's Inference hooks configuration.

  - `"integration_user_connected"`

    A user connected to an integration.

  - `"integration_user_disconnected"`

    A user disconnected from an integration.

  - `"invoice_collection_method_updated"`

    The invoice collection method was changed.

  - `"lti_launch_initiated"`

    A Learning Tools Interoperability (LTI) launch was initiated.

  - `"lti_launch_success"`

    An LTI launch completed successfully.

  - `"lti_platform_created"`

    Anthropic staff created an LTI platform integration on behalf of an organization.

  - `"lti_platform_updated"`

    Anthropic staff updated an LTI platform integration on behalf of an organization.

  - `"magic_link_login_failed"`

    A magic link sign-in attempt failed.

  - `"magic_link_login_initiated"`

    A user requested a magic link sign-in email.

  - `"magic_link_login_succeeded"`

    A user successfully signed in with a magic link email.

  - `"managed_organization_setup_completed"`

    Managed (AWS Marketplace) organization setup was completed.

  - `"marketplace_created"`

    An admin created an organization marketplace.

  - `"marketplace_deleted"`

    An admin deleted an organization marketplace.

  - `"marketplace_manager_role_assigned"`

    An admin allowed an RBAC custom role to manage an organization plugin marketplace.

  - `"marketplace_manager_role_unassigned"`

    An admin stopped an RBAC custom role from managing an organization plugin marketplace.

  - `"marketplace_updated"`

    An admin updated an organization marketplace.

  - `"marketplace_webhook_deleted"`

    An admin removed the GitHub push webhook for a marketplace.

  - `"marketplace_webhook_provisioned"`

    An admin provisioned a GitHub push webhook for a marketplace.

  - `"mcp_directory_server_created"`

    The organization created a draft MCP directory listing.

  - `"mcp_directory_server_deleted"`

    The organization deleted its MCP directory listing.

  - `"mcp_directory_server_published"`

    The organization published its approved MCP directory listing.

  - `"mcp_directory_server_updated"`

    The organization changed its MCP directory listing.

  - `"mcp_server_created"`

    An MCP server was added to the organization.

  - `"mcp_server_deleted"`

    An MCP server was removed from the organization.

  - `"mcp_server_managed_auth_issuer_registered"`

    An administrator asked an MCP server's authorization server to trust an identity issuer for the organization's enterprise managed authorization (auto-connect). The event is recorded whether the server accepted the request, refused it, or gave no clear answer. Most attempts that ended before Claude tried to send the request (for example, because the administrator declined at the authorization server's sign-in page) are not recorded; in rare cases, an attempt that got further may also go unrecorded.

  - `"mcp_server_managed_auth_token_exchanged"`

    A user attempted to obtain an access token for an MCP server via enterprise managed authorization (auto-connect). This event reports the outcomes of attempted token exchanges. Repeated failures with the same cause may be reported only once until the cause changes. Requests refused before a token exchange is attempted are not reported, except for the `connector_scope_not_granted` and `identity_assertion_refused` failures described under `error_type`.

  - `"mcp_server_managed_auth_updated"`

    An MCP server's enterprise managed authorization (auto-connect) settings were set, changed, or cleared, including when they were supplied while the server was being added or edited. Fields without a `previous_` prefix describe the settings after the change and are null when the server has no managed authorization settings afterwards; `previous_` fields describe the settings before the change and are null when the server had none before (always the case for a newly added server).

  - `"mcp_server_updated"`

    An MCP server's configuration was updated.

  - `"mcp_tool_policy_updated"`

    The permission restriction for an MCP tool was set or cleared.

  - `"meeting_assistant_access_failed"`

    A request to start or stop the Claude Meetings assistant was refused.

  - `"meeting_assistant_started"`

    The Claude Meetings assistant was started for a meeting on a member's behalf, to join as a separate participant and write its notes to a Claude project.

  - `"meeting_assistant_stopped"`

    The Claude Meetings assistant was stopped by a member or by the service.

  - `"meeting_assistant_updated"`

    The Claude Meetings assistant joined, did not join, or left a meeting; was asked to pause or resume; or was told whether to treat an external guest as a colleague in the meeting.

  - `"meeting_notes_distributed"`

    The Claude Meetings assistant's notes from a meeting were distributed after the meeting, or could not be distributed.

  - `"meeting_trusted_guest_added"`

    A member added an external guest to their list of trusted guests for meetings.

  - `"meeting_trusted_guest_removed"`

    A member removed an external guest from their list of trusted guests for meetings.

  - `"org_analytics_api_capability_updated"`

    The organization's `analytics_api` capability was enabled or disabled.

  - `"org_ban_appeal_submitted"`

    A member asked Anthropic to review a ban on the organization.

  - `"org_bulk_delete_initiated"`

    Organization bulk deletion was initiated.

  - `"org_capability_grant_added"`

    A capability grant was added to a workspace, a role, or a cloud account linked in the Verification Portal.

  - `"org_capability_grant_removed"`

    A capability grant was removed from a workspace, a role, or a cloud account linked in the Verification Portal.

  - `"org_chat_cowork_unified_disabled"`

    The organization's setting for the unified Chat and Cowork experience was turned off.

  - `"org_chat_cowork_unified_enabled"`

    The organization's setting for the unified Chat and Cowork experience was turned on.

  - `"org_claude_code_data_sharing_disabled"`

    Claude Code data sharing was disabled for the organization.

  - `"org_claude_code_data_sharing_enabled"`

    Claude Code data sharing was enabled for the organization.

  - `"org_claude_code_desktop_disabled"`

    Claude Code Desktop was disabled for the organization.

  - `"org_claude_code_desktop_enabled"`

    Claude Code Desktop was enabled for the organization.

  - `"org_claude_code_managed_settings_assignment_deactivated"`

    A group with an assigned Claude Code managed-settings profile was deleted, so the profile no longer applies through that group.

  - `"org_claude_code_managed_settings_assignments_updated"`

    The organization's Claude Code group-based managed-settings assignment list was replaced: the ranked mapping of user groups to settings profiles, and the optional catch-all profile for users in no listed group.

  - `"org_claude_code_managed_settings_mode_updated"`

    The organization's Claude Code managed-settings serving mode was switched between the single organization-wide settings document and group-based profiles.

  - `"org_claude_code_managed_settings_profile_created"`

    A Claude Code managed-settings profile was created for the organization. Profile contents are referenced by identifier and version; the settings document itself is not part of the activity record.

  - `"org_claude_code_managed_settings_profile_deleted"`

    A Claude Code managed-settings profile was deleted.

  - `"org_claude_code_managed_settings_profile_updated"`

    A Claude Code managed-settings profile was updated (renamed, or its settings document replaced). Profile contents are referenced by identifier and version; the settings document itself is not part of the activity record.

  - `"org_claude_code_zero_data_retention_disabled"`

    A primary owner disabled zero data retention for Claude Code, so Claude Code content is retained according to the organization's data retention settings.

  - `"org_compliance_api_settings_updated"`

    The organization's compliance API settings were updated.

  - `"org_connector_domain_guard_updated"`

    An enterprise admin changed whether connectors are restricted to verified domains.

  - `"org_cowork_act_without_asking_mode_disabled"`

    The "Act without asking" mode in Cowork was disabled for the organization, so members can no longer let Claude act without asking for approval.

  - `"org_cowork_act_without_asking_mode_enabled"`

    The "Act without asking" mode in Cowork was enabled for the organization, allowing members to let Claude act without asking for approval.

  - `"org_cowork_agent_disabled"`

    Cowork Agent was disabled for the organization.

  - `"org_cowork_agent_enabled"`

    Cowork Agent was enabled for the organization.

  - `"org_cowork_auto_mode_disabled"`

    The "Auto" permission mode in Cowork was disabled for the organization, so members can no longer let Claude approve its own actions after a safety check.

  - `"org_cowork_auto_mode_enabled"`

    The "Auto" permission mode in Cowork was enabled for the organization, allowing members to let Claude approve its own actions after a safety check.

  - `"org_cowork_browser_pane_disabled"`

    The in-app browser in Cowork was disabled for the organization, so Claude can no longer open or use websites in a browser pane during members' Cowork sessions.

  - `"org_cowork_browser_pane_enabled"`

    The in-app browser in Cowork was enabled for the organization, letting Claude open and use websites in a browser pane during members' Cowork sessions.

  - `"org_cowork_disabled"`

    Cowork was disabled for the organization.

  - `"org_cowork_enabled"`

    Cowork was enabled for the organization.

  - `"org_cowork_mcp_always_allow_disabled"`

    The "Always allow" option for connector tools in Cowork was disabled for the organization, so each use of a connector tool that can make changes requires approval. Read-only connector tools are not affected by this setting.

  - `"org_cowork_mcp_always_allow_enabled"`

    The "Always allow" option for connector tools in Cowork was enabled for the organization, letting members approve a connector tool that can make changes once and allow its later uses automatically. Read-only connector tools are not affected by this setting.

  - `"org_cowork_otlp_settings_updated"`

    The organization's Cowork OpenTelemetry monitoring export settings were updated.

  - `"org_cowork_remote_disabled"`

    Running Cowork in the cloud was disabled for the organization, so members can no longer run Cowork sessions in Anthropic-hosted remote environments.

  - `"org_cowork_remote_enabled"`

    Running Cowork in the cloud was enabled for the organization, allowing members to run Cowork sessions in Anthropic-hosted remote environments.

  - `"org_creation_blocked"`

    Organization creation was blocked.

  - `"org_data_export_accessed"`

    An organization data export file was accessed or downloaded through a signed URL.

  - `"org_data_export_completed"`

    An organization data export was completed.

  - `"org_data_export_started"`

    An organization data export was started.

  - `"org_data_residency_updated"`

    The organization's inference data residency settings were updated.

  - `"org_deleted_via_bulk"`

    The organization was deleted as part of a bulk operation.

  - `"org_deletion_requested"`

    Deletion of the organization was requested.

  - `"org_directory_resync_completed"`

    A resync of the organization's directory completed successfully.

  - `"org_directory_resync_failed"`

    A resync of the organization's directory failed.

  - `"org_directory_resync_started"`

    An asynchronous resync of the organization's directory was started.

  - `"org_directory_sync_activated"`

    Directory sync was activated for the organization.

  - `"org_directory_sync_add_initiated"`

    Directory sync setup was initiated for the organization.

  - `"org_directory_sync_deleted"`

    The organization's directory sync was deleted.

  - `"org_discoverability_disabled"`

    An admin disabled organization discoverability.

  - `"org_discoverability_enabled"`

    An admin enabled organization discoverability.

  - `"org_discoverability_settings_updated"`

    An admin updated the organization's discoverability settings.

  - `"org_domain_add_initiated"`

    Verification of an organization domain was initiated.

  - `"org_domain_removed"`

    An organization domain was removed.

  - `"org_domain_sso_enforcement_updated"`

    A verified domain's per-surface single sign-on requirement changed.

  - `"org_domain_sso_routing_updated"`

    A verified domain's single sign-on routing was saved or changed. The activity lists the identity provider connections that the domain's users sign in through before and after the save; the two lists are the same when the save changed nothing.

  - `"org_domain_verified"`

    An organization domain was verified.

  - `"org_entra_tenant_linked"`

    A Microsoft Entra tenant was linked to the organization.

  - `"org_entra_tenant_unlinked"`

    A Microsoft Entra tenant was unlinked from the organization.

  - `"org_external_key_created"`

    A customer-managed encryption key (CMEK) external key configuration was created.

  - `"org_external_key_deleted"`

    A CMEK external key configuration was deleted.

  - `"org_external_key_updated"`

    A CMEK external key configuration was updated.

  - `"org_external_key_validated"`

    A CMEK external key configuration was validated against the customer's key management service (KMS).

  - `"org_external_storage_activated"`

    An organization activated its External Storage after the storage passed verification.

  - `"org_external_storage_created"`

    An organization registered a storage bucket it owns as External Storage.

  - `"org_external_storage_deleted"`

    An organization deleted its External Storage.

  - `"org_external_storage_draining"`

    External Storage began draining: the workspace update or archive that detached it left no workspace using it. Once that detach takes effect, no new data goes to the storage's bucket; the data already in the bucket is kept until it expires.

  - `"org_external_storage_updated"`

    An organization updated its External Storage.

  - `"org_hipaa_artifacts_terms_accepted"`

    An owner of the organization accepted the terms for using artifacts with the HIPAA configuration enabled.

  - `"org_hipaa_claude_code_cowork_restrictions_deferred"`

    The HIPAA configuration for Claude Code (local mode) and Cowork (local mode) was left off for the organization when the configuration launched, and stays off until it is applied.

  - `"org_hipaa_claude_code_cowork_restrictions_enabled"`

    The HIPAA configuration was applied to Claude Code (local mode) and Cowork (local mode) for the organization.

  - `"org_hipaa_full_configuration_enabled"`

    The unified HIPAA configuration, which extends the HIPAA configuration to unified Claude, Claude Code cloud sessions and other cloud features, was enabled for the organization.

  - `"org_hipaa_self_serve_enabled"`

    A primary owner accepted the Business Associate Agreement and enabled the HIPAA configuration for the organization through the self-serve flow.

  - `"org_idp_connection_created"`

    An identity provider connection was added to the parent organization.

  - `"org_idp_connection_deleted"`

    An identity provider connection was removed from the parent organization, along with the settings that referenced it.

  - `"org_idp_connection_updated"`

    An identity provider connection's settings were changed.

  - `"org_invite_link_disabled"`

    The organization's invite link was disabled.

  - `"org_invite_link_generated"`

    An invite link was generated for the organization.

  - `"org_invite_link_regenerated"`

    The organization's invite link was regenerated, invalidating the previous link.

  - `"org_invite_viewed"`

    An organization invite was viewed.

  - `"org_invites_listed"`

    Organization invites were listed.

  - `"org_ip_restriction_created"`

    An organization IP restriction was created.

  - `"org_ip_restriction_deleted"`

    An organization IP restriction was deleted.

  - `"org_ip_restriction_updated"`

    An organization IP restriction was updated.

  - `"org_join_proposal_decided"`

    A parent organization join proposal was approved or rejected.

  - `"org_join_request_approved"`

    An admin approved a join request.

  - `"org_join_request_created"`

    A user requested to join an organization.

  - `"org_join_request_dismissed"`

    An admin dismissed a join request.

  - `"org_join_request_instant_approved"`

    A join request was approved instantly.

  - `"org_join_requests_bulk_dismissed"`

    An admin dismissed join requests in bulk.

  - `"org_library_submission_created"`

    A member submitted one of their own skills or plugins for publication into the organization library.

  - `"org_library_submission_resolved"`

    A member's submission of a skill or plugin to the organization library was accepted or denied, or an accepted one finished publishing.

  - `"org_library_submission_withdrawn"`

    A pending submission to the organization library was withdrawn before any reviewer decided on it.

  - `"org_magic_link_second_factor_toggled"`

    The organization's magic link second factor was turned on or off.

  - `"org_member_avatar_removed"`

    An administrator removed another member's profile picture.

  - `"org_member_invites_disabled"`

    An admin disabled member invites for the organization.

  - `"org_member_invites_enabled"`

    An admin enabled member invites for the organization.

  - `"org_members_exported"`

    The organization's member list was exported as CSV.

  - `"org_model_default_updated"`

    An organization or role default model setting was changed by an administrator.

  - `"org_model_low_agentic_mode_updated"`

    An administrator turned efficient mode for unified Chat and Cowork on or off for an organization or a role.

  - `"org_model_router_updated"`

    An administrator turned the model router for unified Chat and Cowork on or off for an organization or a role.

  - `"org_office_agents_otlp_settings_updated"`

    The organization's Office agents OpenTelemetry monitoring export settings were updated.

  - `"org_parent_join_proposal_created"`

    A parent organization join proposal was created.

  - `"org_parent_search_performed"`

    A parent organization search was performed.

  - `"org_product_data_deletion_requested"`

    Deletion of a product's data for all members of the organization was requested.

  - `"org_purview_sensitivity_label_updated"`

    A Microsoft Purview sensitivity label was added to or removed from the organization's list of blocked labels.

  - `"org_security_control_attestation_updated"`

    An administrator recorded, changed, renewed, or cleared the organization's attestation for a security control, or the attestation was ended automatically.

  - `"org_sso_add_initiated"`

    SSO setup was initiated for the organization.

  - `"org_sso_connection_activated"`

    An organization SSO connection was activated.

  - `"org_sso_connection_deactivated"`

    An organization SSO connection was deactivated.

  - `"org_sso_connection_deleted"`

    An organization SSO connection was deleted.

  - `"org_sso_group_role_mappings_updated"`

    The organization's SSO group role mappings were updated.

  - `"org_sso_provisioning_mode_changed"`

    The organization's SSO provisioning mode was changed.

  - `"org_sso_scim_welcome_email_toggled"`

    The organization's welcome email for SCIM-provisioned users was turned on or off.

  - `"org_sso_seat_tier_assignment_toggled"`

    The organization's SSO seat tier assignment was turned on or off.

  - `"org_sso_seat_tier_mappings_updated"`

    The organization's SSO seat tier mappings were updated.

  - `"org_sso_toggled"`

    SSO was turned on or off for the organization.

  - `"org_sync_deleting_synchronized_files_started"`

    The organization started deleting its synchronized files.

  - `"org_sync_synchronized_files_deleted"`

    The organization's synchronized files were deleted.

  - `"org_taint_added"`

    A compliance marker (taint) was added to an organization, for example the marker that records its HIPAA configuration.

  - `"org_taint_removed"`

    A compliance marker (taint) was removed from an organization.

  - `"org_user_deleted"`

    A user was removed from the organization.

  - `"org_user_invite_accepted"`

    An organization user invite was accepted.

  - `"org_user_invite_deleted"`

    An organization user invite was deleted.

  - `"org_user_invite_re_sent"`

    An organization user invite was re-sent.

  - `"org_user_invite_rejected"`

    An organization user invite was rejected.

  - `"org_user_invite_sent"`

    An organization user invite was sent.

  - `"org_user_left"`

    A user removed themselves from the organization.

  - `"org_user_shares_retained"`

    A member left or was removed from the organization while projects, skills, plugins, or chats they had shared were still shared, and those shares were kept.

  - `"org_user_trusted_devices_revoked"`

    An organization admin revoked a member's trusted devices and signed the member out of all active sessions.

  - `"org_user_viewed"`

    An organization user was viewed.

  - `"org_users_listed"`

    Organization users were listed.

  - `"org_warning_appeal_submitted"`

    A member sent Anthropic a request to review a usage policy warning.

  - `"org_work_across_apps_disabled"`

    The organization's "Let Claude work across apps" setting was turned off.

  - `"org_work_across_apps_enabled"`

    The organization's "Let Claude work across apps" setting was turned on.

  - `"org_workspace_policy_updated"`

    An organization updated its Workspace Policy. Each member is included only when the organization is enabled for it.

  - `"organization_address_updated"`

    The organization's billing or shipping address was updated.

  - `"organization_icon_deleted"`

    The organization's custom icon was deleted.

  - `"organization_icon_updated"`

    The organization's custom icon was uploaded or replaced.

  - `"owned_projects_access_restored"`

    Access to owned projects was restored.

  - `"parent_organization_centralized_management_enrolled"`

    A parent organization was enrolled in Centralized Management.

  - `"parent_organization_centralized_management_organization_updated"`

    An organization's approval of its parent organization's Centralized Management setup changed, or its administrators were reminded to approve.

  - `"parent_organization_centralized_management_setup_updated"`

    The Centralized Management setup of a parent organization changed: it was started or abandoned, its proposed administrators changed, its remaining organizations were force-approved, or it completed.

  - `"parent_organization_centralized_management_unenrolled"`

    A parent organization was unenrolled from Centralized Management.

  - `"parent_organization_child_attached"`

    An organization was attached to a parent organization.

  - `"parent_organization_child_detached"`

    An organization was detached from its parent organization.

  - `"parent_organization_member_removed"`

    A parent-organization admin role was removed from a user.

  - `"parent_organization_member_updated"`

    A parent-organization admin role was granted or changed for a user.

  - `"parent_organization_settings_updated"`

    Parent organization settings were updated.

  - `"payment_method_removed"`

    A saved payment method was removed from the organization.

  - `"payment_method_updated"`

    The organization's default payment method was updated.

  - `"pending_share_created"`

    A pending share of a project or skill was created for an email address that is not yet an organization member.

  - `"pending_share_revoked"`

    A pending share of a project or skill was revoked before the invitee joined the organization.

  - `"phone_code_sent"`

    A user requested a phone verification code.

  - `"phone_code_verified"`

    A user successfully verified their phone code.

  - `"platform_agent_archived"`

    An agent was archived on the API platform.

  - `"platform_agent_created"`

    An agent was created on the API platform.

  - `"platform_agent_deleted"`

    An agent was deleted from the API platform.

  - `"platform_agent_deployment_archived"`

    An agent deployment was archived on the API platform.

  - `"platform_agent_deployment_created"`

    An agent deployment was created on the API platform.

  - `"platform_agent_deployment_deleted"`

    An agent deployment was deleted from the API platform.

  - `"platform_agent_deployment_paused"`

    An agent deployment was paused on the API platform.

  - `"platform_agent_deployment_run_triggered"`

    An agent deployment was run on demand on the API platform.

  - `"platform_agent_deployment_unpaused"`

    An agent deployment was resumed on the API platform.

  - `"platform_agent_deployment_updated"`

    An agent deployment was updated on the API platform.

  - `"platform_agent_session_archived"`

    An agent session was archived on the API platform.

  - `"platform_agent_session_created"`

    An agent session was created on the API platform.

  - `"platform_agent_session_deleted"`

    An agent session was deleted from the API platform.

  - `"platform_agent_session_resource_added"`

    A resource was attached to an agent session.

  - `"platform_agent_session_resource_deleted"`

    A resource attached to an agent session was removed.

  - `"platform_agent_session_resource_updated"`

    A resource attached to an agent session was updated.

  - `"platform_agent_session_thread_archived"`

    A thread within an agent session was archived.

  - `"platform_agent_session_updated"`

    An agent session was updated on the API platform.

  - `"platform_agent_updated"`

    An agent was updated on the API platform.

  - `"platform_api_key_created"`

    An API key was created.

  - `"platform_api_key_updated"`

    An API key was updated.

  - `"platform_app_attest_authentication"`

    An attested mobile device attempted to exchange an Apple App Attest assertion for Anthropic API credentials.

  - `"platform_billing_upgraded_to_prepaid"`

    The organization's API billing was upgraded to the prepaid plan.

  - `"platform_clearance_workspace_grant_request_cleared"`

    A workspace's clearance grant request was removed.

  - `"platform_clearance_workspace_grant_request_set"`

    A workspace's clearance grant request was created or updated.

  - `"platform_clearance_workspace_program_request_cleared"`

    A workspace's clearance program assignment was removed.

  - `"platform_clearance_workspace_program_request_set"`

    A workspace's clearance program assignment was created or updated.

  - `"platform_cost_report_viewed"`

    The cost report was viewed.

  - `"platform_dream_archived"`

    A Dream (asynchronous memory-consolidation job) was archived.

  - `"platform_dream_cancelled"`

    A Dream (asynchronous memory-consolidation job) was cancelled before it completed.

  - `"platform_dream_created"`

    A Dream (asynchronous memory-consolidation job) was created.

  - `"platform_federated_authentication"`

    A federated workload identity attempted to exchange an OIDC token for Anthropic API credentials, or an OAuth app attempted to authenticate with a token from its identity provider.

  - `"platform_federation_issuer_archived"`

    An OIDC federation issuer was archived.

  - `"platform_federation_issuer_created"`

    An OIDC federation issuer was created, registering an external identity provider that federation rules can trust for workload authentication.

  - `"platform_federation_issuer_updated"`

    An OIDC federation issuer was updated.

  - `"platform_federation_rule_archived"`

    An OIDC federation rule was archived.

  - `"platform_federation_rule_created"`

    An OIDC federation rule was created, allowing tokens from a federation issuer to authenticate as a service account, a user, or an OAuth app. Rules may also match on token claims or a condition expression; neither is included in this event.

  - `"platform_federation_rule_updated"`

    An OIDC federation rule was updated.

  - `"platform_federation_rule_workspace_added"`

    A federation rule was enabled for a workspace.

  - `"platform_federation_rule_workspace_removed"`

    A federation rule was disabled for a workspace.

  - `"platform_file_content_downloaded"`

    File content was downloaded via `GET /v1/files/{file_id}/content`.

  - `"platform_file_deleted"`

    A file was deleted via `DELETE /v1/files/{file_id}`.

  - `"platform_file_uploaded"`

    A file was uploaded via `POST /v1/files`.

  - `"platform_google_managed_project_data_controls_updated"`

    The Google-managed data controls of a Google Cloud project were updated.

  - `"platform_memory_created"`

    An agent memory document was created.

  - `"platform_memory_deleted"`

    An agent memory document was deleted.

  - `"platform_memory_store_archived"`

    An agent memory store was archived. Archived stores reject new memory writes and cannot be attached to new sessions; deletion and redaction remain permitted for privacy scrubbing.

  - `"platform_memory_store_created"`

    An agent memory store was created.

  - `"platform_memory_store_deleted"`

    An agent memory store was deleted. Memory content removal may complete asynchronously for very large stores.

  - `"platform_memory_store_updated"`

    An agent memory store's name, description, or metadata was updated.

  - `"platform_memory_updated"`

    An agent memory document's content or path was updated.

  - `"platform_memory_version_redacted"`

    A historical version of an agent memory document was redacted. Redaction scrubs the stored content of a specific version while preserving the version's existence in the history.

  - `"platform_message_batch_deleted"`

    A Message Batch, with its results, was deleted via `DELETE /v1/messages/batches/{message_batch_id}`.

  - `"platform_oauth_app_client_secret_created"`

    A client secret was created for an OAuth app, so the app can authenticate with it.

  - `"platform_oauth_app_client_secret_revoked"`

    A client secret of an OAuth app was revoked, so the app can no longer authenticate with it.

  - `"platform_oauth_app_created"`

    An OAuth app was created.

  - `"platform_oauth_app_revoked"`

    An OAuth app was revoked.

  - `"platform_oauth_app_updated"`

    An OAuth app was updated.

  - `"platform_oauth_connection_granted"`

    A member of the organization approved an OAuth app's request to connect, creating a new OAuth connection.

  - `"platform_oauth_connection_revoked"`

    An OAuth connection (the consent given to an OAuth app) was revoked, so the app can no longer get new tokens through it. Not every revocation is recorded. A revocation by the app, or by the organization that registered the app, is recorded only in that organization, if at all.

  - `"platform_organization_created"`

    An owner of the organization created a Claude Console organization under the same parent organization.

  - `"platform_plugin_directory_submission_created"`

    A plugin directory submission was created on the API platform. A plugin directory submission is a request to list a plugin in the public plugin directory.

  - `"platform_plugin_directory_submission_deleted"`

    A plugin directory submission was deleted on the API platform.

  - `"platform_plugin_directory_submission_updated"`

    A plugin directory submission was updated on the API platform.

  - `"platform_prepaid_credits_purchased"`

    Prepaid credits were purchased for the organization.

  - `"platform_service_account_archived"`

    A service account was archived.

  - `"platform_service_account_created"`

    A service account was created.

  - `"platform_service_account_updated"`

    A service account was updated.

  - `"platform_service_account_workspace_member_added"`

    A service account was added as a member of a workspace.

  - `"platform_service_account_workspace_member_removed"`

    A service account was removed from a workspace.

  - `"platform_service_account_workspace_member_updated"`

    A service account's workspace membership role was updated.

  - `"platform_signing_key_created"`

    A new request-signing key was registered for the organization.

  - `"platform_signing_key_deleted"`

    A signing key was permanently deleted.

  - `"platform_signing_key_rotated"`

    An in-memory signing key was rotated.

  - `"platform_skill_version_content_downloaded"`

    The content of a skill version was downloaded through the Skills API.

  - `"platform_skill_version_created"`

    A skill version was created via `POST /v1/skills/{skill_id}/versions`.

  - `"platform_skill_version_deleted"`

    A skill version was deleted via `DELETE /v1/skills/{skill_id}/versions/{version}`.

  - `"platform_spend_limit_alert_emails_updated"`

    Spend limit alert email addresses and role targets were updated for an organization.

  - `"platform_spend_limit_created"`

    An organization-level fixed-dollar spend limit was created.

  - `"platform_spend_limit_deleted"`

    An organization-level spend limit was removed.

  - `"platform_spend_limit_updated"`

    The amount of an organization-level spend limit was changed, the limit was snoozed, or its snooze was removed.

  - `"platform_telemetry_destination_auto_disabled"`

    A telemetry destination was disabled automatically after deliveries to it failed, so no telemetry is sent to it until an administrator enables it again.

  - `"platform_telemetry_destination_created"`

    A telemetry destination was registered for the organization.

  - `"platform_telemetry_destination_deleted"`

    A telemetry destination was deleted.

  - `"platform_telemetry_destination_updated"`

    A telemetry destination's configuration was updated. This includes state changes and changes to its workspace scope (the type, or the list through an update's `workspace_ids`). The workspaces an update removed from or added to the list are also recorded as `platform_telemetry_destination_workspace_removed` and `platform_telemetry_destination_workspace_added` activities. Previous and current values are recorded only for the endpoint URL, the traces URL, the content mode, and the workspaces type.

  - `"platform_telemetry_destination_workspace_added"`

    A workspace was added to the workspace list of a telemetry destination. When the list type is `"include"`, the destination starts receiving that workspace's spans; when it is `"exclude"`, the destination stops receiving them.

  - `"platform_telemetry_destination_workspace_removed"`

    A workspace was removed from the workspace list of a telemetry destination, either by a change to the list or because the destination was deleted. When the list type is `"include"`, the destination stops receiving that workspace's spans; when it is `"exclude"`, the destination receives them again unless the destination was deleted.

  - `"platform_usage_report_claude_code_viewed"`

    The Claude Code usage report was viewed.

  - `"platform_usage_report_messages_viewed"`

    The messages usage report was viewed.

  - `"platform_user_profile_deleted"`

    A user profile was deleted.

  - `"platform_user_profile_google_managed_data_controls_updated"`

    The Google-managed data controls of a user profile were updated.

  - `"platform_vault_archived"`

    A vault was archived on the API platform. Credentials stored in the vault were archived with it.

  - `"platform_vault_created"`

    A vault was created on the API platform. Vaults are workspace-scoped containers for the credentials that agents use to access external tools.

  - `"platform_vault_credential_archived"`

    A vault credential was archived on the API platform.

  - `"platform_vault_credential_created"`

    A credential was added to a vault on the API platform.

  - `"platform_vault_credential_deleted"`

    A vault credential was permanently deleted on the API platform.

  - `"platform_vault_credential_updated"`

    A vault credential's settings were updated on the API platform.

  - `"platform_vault_deleted"`

    A vault was permanently deleted on the API platform. Credentials stored in the vault were deleted with it.

  - `"platform_vault_updated"`

    A vault's settings were updated on the API platform.

  - `"platform_webhook_endpoint_created"`

    A webhook endpoint was created.

  - `"platform_webhook_endpoint_deleted"`

    A webhook endpoint was deleted.

  - `"platform_webhook_endpoint_secret_updated"`

    A webhook endpoint's signing secret was rotated. The previous secret was invalidated immediately.

  - `"platform_webhook_endpoint_updated"`

    A webhook endpoint's configuration was updated.

  - `"platform_workspace_anthropic_human_review_updated"`

    The Anthropic human review setting of a workspace was enabled or disabled.

  - `"platform_workspace_archived"`

    A workspace was archived.

  - `"platform_workspace_created"`

    A workspace was created.

  - `"platform_workspace_external_storage_attached"`

    External Storage was attached to a workspace. Once the attach takes effect, the prompts and completions Anthropic retains from the workspace go to the storage's bucket.

  - `"platform_workspace_external_storage_detached"`

    External Storage was detached from a workspace, by an update that cleared or changed the workspace's storage, or by archiving the workspace.

  - `"platform_workspace_inference_data_retention_disabled"`

    The zero data retention override was disabled for a workspace.

  - `"platform_workspace_inference_data_retention_enabled"`

    The zero data retention override was enabled for a workspace.

  - `"platform_workspace_member_added"`

    A member was added to a workspace.

  - `"platform_workspace_member_removed"`

    A member was removed from a workspace.

  - `"platform_workspace_member_updated"`

    A workspace member was updated.

  - `"platform_workspace_member_viewed"`

    A workspace member was viewed.

  - `"platform_workspace_members_listed"`

    Workspace members were listed.

  - `"platform_workspace_rate_limit_deleted"`

    A workspace rate limit was deleted.

  - `"platform_workspace_rate_limit_updated"`

    A workspace rate limit was created or updated.

  - `"platform_workspace_updated"`

    A workspace was updated.

  - `"platform_workspace_user_profile_attached"`

    A user profile was attached to a workspace, so that inference requests served by the workspace must name that profile.

  - `"plugin_installation_preference_updated"`

    An organization admin changed the installation preference for a plugin.

  - `"prepaid_auto_recharge_disabled"`

    Auto-recharge was disabled for an organization on prepaid API billing.

  - `"prepaid_auto_recharge_updated"`

    Auto-recharge settings were updated for an organization on prepaid API billing.

  - `"prepaid_extra_usage_auto_reload_disabled"`

    Prepaid usage credit auto-reload was disabled.

  - `"prepaid_extra_usage_auto_reload_enabled"`

    Prepaid usage credit auto-reload was enabled.

  - `"prepaid_extra_usage_auto_reload_settings_updated"`

    Prepaid usage credit auto-reload settings were updated.

  - `"primary_owner_transferred"`

    The primary owner role was transferred to another organization member.

  - `"rbac_role_assigned"`

    An admin assigned an RBAC custom role to a principal.

  - `"rbac_role_created"`

    An admin created an RBAC custom role.

  - `"rbac_role_deleted"`

    An admin deleted an RBAC custom role.

  - `"rbac_role_grant_updated"`

    An admin requested or removed a capability grant for an RBAC custom role.

    Records the admin's change to the role. Whether the grant is currently in
    effect on the role is reported separately.

  - `"rbac_role_permission_added"`

    A permission was added to an RBAC custom role.

    A request records one activity per permission it asks to add, including any
    the role already had, so a retry still leaves a complete audit record.

  - `"rbac_role_permission_removed"`

    A permission was removed from an RBAC custom role.

    A request records one activity per permission it asks to remove, including
    any the role already lacked, so a retry still leaves a complete audit
    record.

  - `"rbac_role_unassigned"`

    An admin unassigned an RBAC custom role from a principal.

  - `"rbac_role_updated"`

    An admin updated an RBAC custom role.

  - `"role_assignment_granted"`

    A role assignment was granted.

  - `"role_assignment_revoked"`

    A role assignment was revoked.

  - `"scim_user_created"`

    A SCIM user was provisioned.

  - `"scim_user_deleted"`

    A SCIM user was deleted.

  - `"scim_user_updated"`

    A SCIM user was updated.

  - `"scoped_api_key_deleted"`

    A scoped API key was deleted.

  - `"scoped_api_key_updated"`

    A scoped API key was renamed or its activation state changed.

  - `"seat_tier_changes_cancelled"`

    Scheduled seat tier downgrades were cancelled.

  - `"seat_tiers_purchased"`

    Seat tiers were purchased or upgraded on a subscription.

  - `"service_created"`

    An organization service was explicitly created.

  - `"service_deleted"`

    An organization service was deleted.

  - `"service_key_created"`

    A new organization service key was created.

  - `"service_key_revoked"`

    An organization service key was revoked.

  - `"session_revoked"`

    A user revoked a specific session.

  - `"session_share_accessed"`

    A session share was accessed.

  - `"session_share_created"`

    A session share was created.

  - `"session_share_revoked"`

    A session share was revoked.

  - `"slack_workspace_claim_revoked"`

    A Slack workspace or Enterprise Grid organization was disconnected from the organization for Claude in Slack.

  - `"slack_workspace_claimed"`

    A Slack workspace or Enterprise Grid organization was connected to the organization for Claude in Slack.

  - `"social_login_succeeded"`

    A user successfully signed in with a social identity provider (Google, Apple, or Microsoft).

  - `"sso_login_failed"`

    An SSO sign-in attempt failed.

  - `"sso_login_initiated"`

    A user started an SSO sign-in flow.

  - `"sso_login_succeeded"`

    A user successfully signed in with SSO.

  - `"sso_second_factor_magic_link"`

    An SSO second-factor magic link was used.

  - `"step_up_authentication_failed"`

    An additional identity check failed.

  - `"step_up_authentication_succeeded"`

    The user completed an additional identity check to confirm a sensitive action.

  - `"step_up_credential_enrolled"`

    A user enrolled a passkey for confirming sensitive actions on their account.

  - `"step_up_credential_revoked"`

    A passkey for confirming sensitive actions was removed from a user's account.

  - `"subscription_cancellation_scheduled"`

    A subscription cancellation was scheduled for the end of the billing period.

  - `"subscription_quantity_updated"`

    The contracted seat quantity of a subscription was updated.

  - `"subscription_renewed"`

    A subscription was renewed.

  - `"subscription_resumed"`

    A scheduled subscription cancellation was reversed.

  - `"subscription_started"`

    A new subscription was created (Team or Enterprise).

  - `"subscription_upgraded"`

    A subscription plan was upgraded (e.g. Team to Enterprise).

  - `"trusted_device_credential_rotated"`

    The identity-verification credential of a trusted device was rotated to a new key.

  - `"trusted_device_enrolled"`

    A device was enrolled as a trusted device for the user's account. Trusted devices can be used to confirm the user's identity for sensitive actions.

  - `"trusted_device_revoked"`

    A trusted device was removed from the user's account.

  - `"tunnel_archived"`

    An MCP tunnel was archived.

  - `"tunnel_certificate_added"`

    An inner-TLS CA certificate was added to a tunnel.

  - `"tunnel_certificate_revoked"`

    An inner-TLS CA certificate of a tunnel was revoked.

  - `"tunnel_created"`

    An MCP tunnel was created.

  - `"tunnel_token_minted"`

    An access token for MCP tunnels was created.

  - `"tunnel_token_revealed"`

    The Cloudflare connector secret for a tunnel was revealed to the caller.

  - `"tunnel_token_revoked"`

    An access token for MCP tunnels was revoked.

  - `"tunnel_token_rotated"`

    The Cloudflare connector secret for a tunnel was rotated.

    `tunnel_token_id` is the ID of the *newly issued* token. The rotation
    invalidates the previous token, and its ID is not recorded here.

  - `"two_step_verification_method_added"`

    A two-step verification method was added to a user's account.

  - `"two_step_verification_method_removed"`

    A two-step verification method was removed from a user's account.

  - `"user_consent_recorded"`

    A user granted consent for a specific entity (e.g. consumer health consent for an MCP server).

  - `"user_consent_revoked"`

    A user revoked previously granted consent for a specific entity.

  - `"user_logged_out"`

    A user signed out of one or all sessions.

  - `"verification_evidence_submitted"`

    Verification evidence was submitted for an organization's verification.

  - `"verification_portal_account_linked"`

    An account was linked to the organization in the Verification Portal.

  - `"verification_portal_account_unlinked"`

    An account that had been linked in the Verification Portal was unlinked from the organization.

  - `"verification_program_application_created"`

    An organization applied to a verification program.

  - `"verification_program_role_invite_sent"`

    A person was invited by email to hold a role in the organization's verification program.

  - `"workspace_member_spend_limit_created"`

    A per-member or workspace-default Claude Code spend limit was created.

  - `"workspace_member_spend_limit_deleted"`

    A per-member or workspace-default Claude Code spend limit was deleted.

  - `"workspace_member_spend_limit_updated"`

    A per-member Claude Code spend limit amount was updated.

  - `"workspace_spend_limit_alert_emails_updated"`

    Spend limit alert email recipients were updated for a workspace.

  - `"workspace_spend_limit_created"`

    A workspace-level API spend limit was created.

  - `"workspace_spend_limit_deleted"`

    A workspace-level API spend limit was deleted.

  - `"workspace_spend_limit_updated"`

    The amount of a workspace-level API spend limit was changed.
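
A minimal sketch of building a type filter for this endpoint. It assumes that array parameters such as `activity_types[]` are sent by repeating the key once per value; `build_type_filter` is a hypothetical helper, not part of any SDK. It also rejects the one combination the reference rules out: `activity_types[]` together with `exclude_activity_types[]`.

```python
from urllib.parse import urlencode

PATH = "/v1/compliance/activities"


def build_type_filter(include=(), exclude=()):
    """Hypothetical helper: return the request path with a type filter applied."""
    if include and exclude:
        # The two parameters cannot be combined in one request.
        raise ValueError("use activity_types[] or exclude_activity_types[], not both")

    # Assumption: arrays are encoded by repeating the key once per value.
    pairs = [("activity_types[]", t) for t in include]
    pairs += [("exclude_activity_types[]", t) for t in exclude]
    # urlencode percent-encodes the brackets as %5B and %5D.
    return f"{PATH}?{urlencode(pairs)}" if pairs else PATH


# Example: only failed SSO sign-ins and failed step-up checks.
print(build_type_filter(include=["sso_login_failed", "step_up_authentication_failed"]))
```

Checking the conflict on the client surfaces the mistake before any request is sent.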

- `"actor_ids[]": optional array of string`

  Filter activities by actor IDs (currently only `user_...` IDs are supported). Enumerate IDs via `GET /v1/compliance/organizations/{org_uuid}/users`.

- `after_id: optional string`

  Pagination cursor for retrieving the next page of results. To paginate, pass the `last_id` value from the most recent response. Clients should treat this value as an opaque string and not attempt to parse or interpret its contents, as the format may change without notice.

- `before_id: optional string`

  Pagination cursor for retrieving the previous page of results. To paginate, pass the `first_id` value from the most recent response. Clients should treat this value as an opaque string and not attempt to parse or interpret its contents, as the format may change without notice.
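
Forward pagination with `after_id` might look like the sketch below. The `data`, `has_more`, and `last_id` fields come from this reference; `iter_activities`, `fetch_page`, and the in-memory pages (including their IDs and cursors) are hypothetical stand-ins for a real HTTP call and its decoded JSON response.

```python
def iter_activities(fetch_page, params):
    """Hypothetical helper: yield every activity, following after_id cursors."""
    query = dict(params)
    while True:
        page = fetch_page(query)
        yield from page["data"]
        # Stop on has_more, not on page size: a short page can still have more after it.
        if not page["has_more"]:
            return
        # Pass the cursor back unchanged; its format is opaque.
        query = {**params, "after_id": page["last_id"]}


# Hypothetical responses keyed by the cursor that requests them.
FAKE_PAGES = {
    None: {"data": [{"id": "a"}], "has_more": True, "last_id": "cursor-1"},
    "cursor-1": {"data": [{"id": "b"}, {"id": "c"}], "has_more": False, "last_id": "cursor-2"},
}


def fake_fetch_page(query):
    # Stands in for GET /v1/compliance/activities.
    return FAKE_PAGES[query.get("after_id")]


ids = [activity["id"] for activity in iter_activities(fake_fetch_page, {"limit": 2})]
print(ids)  # ['a', 'b', 'c']
```

The first fake page holds fewer items than `limit`, so a loop that stopped on a short page would miss the last two activities. Paging backward follows the same pattern with `before_id` and `first_id`.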

- `created_at: optional object`

  - `gt: optional string`

    Return only activities created after this time (RFC 3339 format).

    format: date-time

  - `gte: optional string`

    Return only activities created at or after this time (RFC 3339 format).

    format: date-time

  - `lt: optional string`

    Return only activities created before this time (RFC 3339 format).

    format: date-time

  - `lte: optional string`

    Return only activities created at or before this time (RFC 3339 format).

    format: date-time
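
One way to use these bounds is a half-open window (`gte` for the start, `lt` for the end), so that back-to-back windows neither overlap nor leave a gap. This is a sketch under stated assumptions: the dotted key form `created_at.gte` is a guess at how the nested object is serialized in the query string, and `to_rfc3339` and `window_params` are hypothetical helpers.

```python
from datetime import datetime, timedelta, timezone
from urllib.parse import urlencode


def to_rfc3339(moment):
    """Hypothetical helper: format an aware datetime as an RFC 3339 UTC timestamp."""
    if moment.tzinfo is None:
        # RFC 3339 timestamps carry an offset, so naive datetimes are rejected.
        raise ValueError("datetime must be timezone-aware")
    return moment.astimezone(timezone.utc).isoformat().replace("+00:00", "Z")


def window_params(start, end):
    """Hypothetical helper: bounds for the half-open window [start, end)."""
    # Assumption: nested created_at fields are sent as dotted keys.
    return {"created_at.gte": to_rfc3339(start), "created_at.lt": to_rfc3339(end)}


start = datetime(2025, 1, 1, tzinfo=timezone.utc)
print(urlencode(window_params(start, start + timedelta(days=1))))
# created_at.gte=2025-01-01T00%3A00%3A00Z&created_at.lt=2025-01-02T00%3A00%3A00Z
```

With this choice, an activity created exactly at midnight falls into the later window only.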

- `"exclude_activity_types[]": optional array of "abuse_decision_received" or "account_deleted" or "account_migration_completed" or 711 more`

  Exclude activities of these types. Cannot be combined with `activity_types[]`.

  - `"abuse_decision_received"`

    An external anti-abuse service reported a consequential decision about a sign-in or sign-up attempt.

  - `"account_deleted"`

    User-initiated self-service account deletion.

  - `"account_migration_completed"`

    A personal Claude account's migration into the organization finished: the migrated data is now part of the organization.

  - `"account_migration_failed"`

    A personal Claude account's migration into the organization did not complete.

  - `"account_migration_started"`

    A personal Claude account began migrating into the organization: its data, including conversations, projects and files, is being moved from the member's personal account into this organization.

  - `"admin_api_key_created"`

    An admin API key was created.

  - `"admin_api_key_deleted"`

    An admin API key was deleted.

  - `"admin_api_key_updated"`

    An admin API key was updated (renamed or activated/deactivated).

  - `"admin_connector_request_resolved"`

    An admin approved or dismissed pending member requests to enable an MCP connector.

  - `"admin_request_created"`

    An organization member created a request for admin action (seat upgrade, role upgrade, limit increase, joining the organization, or end-user invite).

  - `"admin_request_resolved"`

    A member's request for admin action, such as a request for the Developer role, was approved or dismissed. Recorded even when the decision changed nothing else about the member.

  - `"admin_setup_checklist_step_delegated"`

    A step of the Claude Enterprise admin setup checklist was delegated to a teammate, replacing any earlier delegation of that step. The teammate is either an organization member or an email address that has not yet joined the organization.

  - `"admin_setup_checklist_step_delegation_cancelled"`

    The delegation of a Claude Enterprise admin setup checklist step was cancelled.

  - `"age_verified"`

    A user's age was verified.

    This activity type is retired: this feed no longer records age
    verifications. Activities of this type recorded earlier are still returned.

  - `"anonymous_mobile_login_attempted"`

    An anonymous mobile login was attempted.

  - `"anthropic_access"`

    An Anthropic employee accessed customer data under a permitted access reason.

  - `"api_key_created"`

    A new API key was created.

  - `"apple_watch_login_succeeded"`

    A user's Apple Watch was signed in to Claude through the Claude app on their iPhone.

  - `"audit_log_export_accessed"`

    An audit log export file was accessed or downloaded via a signed URL.

  - `"audit_log_export_started"`

    An audit log export was initiated.

  - `"billing_detail_updated"`

    One of the organization's billing details was changed (a value was set or removed, or a change Anthropic proposed was accepted or declined); the value itself is not included.

  - `"billing_emails_updated"`

    The organization's billing email recipients were updated.

  - `"ccr_agent_created"`

    A Claude Code agent was created.

  - `"ccr_agent_deleted"`

    A Claude Code agent was deleted.

  - `"ccr_agent_proxy_anthropic_oidc_token_exchanged"`

    The Claude Code agent proxy exchanged a minted identity token for short-lived credentials in the organization's own cloud. Recorded for exchange targets only (such as "aws" and "gcp"; the "direct" target has no exchange step). One event is recorded per exchange call; a request served from the proxy's exchanged-credential cache does not exchange again and is not recorded here. Per-request detail for traffic the credentials were injected into is available in the agent proxy network events.

  - `"ccr_agent_proxy_anthropic_oidc_token_minted"`

    The Claude Code agent proxy minted a short-lived identity token for an `anthropic_oidc` credential. One event is recorded per fresh token issuance; a request served from the proxy's short-lived token cache does not mint a new token and is not recorded here. Per-request detail for traffic the credential was injected into is available in the agent proxy network events.

  - `"ccr_agent_proxy_credential_created"`

    A Claude Code agent proxy credential was created. Credentials hold the secrets the agent proxy injects into requests Claude Code sessions send to approved external services; each credential belongs to an agent proxy profile. Audit events carry only credential names and settings, never the secret material itself.

  - `"ccr_agent_proxy_credential_deleted"`

    A Claude Code agent proxy credential was deleted. Its secret material was removed and can no longer be sent to any host.

  - `"ccr_agent_proxy_credential_rotated"`

    A Claude Code agent proxy credential's secret material was replaced. The replacement keeps the same name, profile, and allowed hosts under a new credential identifier, and everything that referenced the old credential now uses the replacement.

  - `"ccr_agent_proxy_credential_updated"`

    A Claude Code agent proxy credential's settings were updated. Only the display name and the allowed host patterns can be updated; the secret material can only be replaced through a rotation.

  - `"ccr_agent_proxy_destination_created"`

    An agent proxy destination was created: a server to which a rule can send a session's allowed outbound requests in place of the host each request names.

  - `"ccr_agent_proxy_destination_deleted"`

    An agent proxy destination was deleted.

  - `"ccr_agent_proxy_network_events_listed"`

    A Claude Code network activity export was accessed for the given hour.

  - `"ccr_agent_proxy_profile_bound"`

    A Claude Code agent proxy profile was bound to a scope, applying its policy to Claude Code sessions in that scope.

  - `"ccr_agent_proxy_profile_created"`

    A Claude Code agent proxy profile was created. Agent proxy profiles are named, reusable bundles of access policy that administrators bind to parts of the organization.

  - `"ccr_agent_proxy_profile_deleted"`

    A Claude Code agent proxy profile was deleted, removing its policy from everything it was bound to.

  - `"ccr_agent_proxy_profile_unbound"`

    A Claude Code agent proxy profile was unbound from a scope, removing its policy from Claude Code sessions in that scope.

  - `"ccr_agent_proxy_profile_updated"`

    A Claude Code agent proxy profile's configuration was updated.

  - `"ccr_agent_proxy_provisioning_credential_rejected"`

    An organization owner rejected a credential that a teammate submitted via an agent proxy provisioning link: the credential and its disabled rule were deleted and the link was revoked. The actor is the owner; the submitter is recorded for attribution.

  - `"ccr_agent_proxy_provisioning_link_enabled"`

    An organization owner enabled a credential that a teammate submitted via an agent proxy provisioning link: the disabled rule created at submission was switched to enforce, so the credential now takes traffic. The actor is the owner; the submitter is the actor on the prior `ccr_agent_proxy_provisioning_link_submitted` event.

  - `"ccr_agent_proxy_provisioning_link_generated"`

    An organization owner generated a one-time agent proxy credential provisioning link so a teammate can submit a credential into the target agent proxy profile without holding the owner role.

  - `"ccr_agent_proxy_provisioning_link_revoked"`

    An organization owner revoked an unfilled agent proxy provisioning link.

  - `"ccr_agent_proxy_provisioning_link_submitted"`

    A teammate submitted a credential via an agent proxy provisioning link. The credential and a disabled rule are created; the credential takes traffic only after an organization owner enables it. This event records the link-mediated lifecycle; the credential itself also emits `ccr_agent_proxy_credential_created`.

  - `"ccr_agent_proxy_rule_created"`

    An agent proxy rule was created. A rule decides what happens to a session's outbound requests that match it.

  - `"ccr_agent_proxy_rule_deleted"`

    An agent proxy rule was deleted.

  - `"ccr_agent_proxy_rule_updated"`

    An agent proxy rule was updated. An update replaces everything the rule matches and does, so the host name patterns here are the rule's complete set after the update.

  - `"ccr_agent_slack_access_scope_created"`

    A Claude Code agent was granted access to read or write in an additional Slack channel beyond the one it is assigned to.

  - `"ccr_agent_slack_access_scope_deleted"`

    A Claude Code agent's access to an additional Slack channel was revoked.

  - `"ccr_agent_slack_binding_created"`

    A Claude Code agent was assigned to a Slack channel or workspace as its dedicated agent.

  - `"ccr_agent_slack_binding_deleted"`

    A Claude Code agent's assignment to a Slack channel or workspace was removed.

  - `"ccr_agent_updated"`

    A Claude Code agent's configuration was updated. Also emitted, with `updated_fields` set to `["is_virtual"]` alone, when an auto-provisioned agent is promoted to a configured one, whether by an update request targeting it or by binding an agent proxy profile to it.

  - `"ccr_channel_manager_added"`

    An organization owner or admin assigned an organization member to manage the Claude-in-Slack configuration of one Slack channel.

  - `"ccr_channel_manager_removed"`

    An organization owner or admin removed an organization member's assignment to manage the Claude-in-Slack configuration of one Slack channel.

  - `"ccr_cross_session_message_accepted"`

    A message from one of a user's Claude Code cloud sessions was accepted into another of the same user's sessions that requires a trusted device. A cloud session has no device, so the server checked that the sending session requires a trusted device too. The message text is not recorded.

  - `"ccr_role_channel_assignment_deleted"`

    CcrRoleChannelAssignmentDeleted is emitted when an org owner/admin removes an RBAC role's channel assignment row (the role reverts to granting zero channels).

  - `"ccr_role_channel_assignment_updated"`

    CcrRoleChannelAssignmentUpdated is emitted when an org owner/admin sets or replaces the list of Slack channels an RBAC role's holders may configure via the delegated Claude-in-Slack channel-manage surface.

  - `"ccr_routine_tags_updated"`

    The tags on a Claude Code routine (also called a scheduled task in the apps) were changed: a value was set or changed for some tag keys, or removed for others.

  - `"ccr_session_created"`

    A Claude Code session was created. A session is one coding interaction with Claude.

  - `"ccr_session_deleted"`

    A Claude Code session was deleted.

  - `"ccr_session_feedback_submitted"`

    A user sent feedback on a Claude Code session to Anthropic with part of the session's transcript, or with the ID of a model response in it; not every such report produces this activity.

  - `"ccr_session_file_added"`

    A user added a file to a Claude Code session; not every file added to a session produces this activity.

  - `"ccr_session_tags_updated"`

    The tags on a Claude Code session were changed: a value was set or changed for some tag keys, or removed for others.

  - `"ccr_session_updated"`

    A Claude Code session's settings were updated.

  - `"ccr_slack_channel_joined"`

    Claude's Slack app joined a public Slack channel at an organization administrator's request.

  - `"claude_artifact_access_failed"`

    An attempt to access an artifact failed.

  - `"claude_artifact_commented"`

    Comment activity on a published artifact: a comment was added, a thread's resolved state was changed, or a thread was deleted. The actor is the user who performed the action; the comment text itself is stored with the artifact and is not part of this record.

  - `"claude_artifact_comments_viewed"`

    An artifact's comments were viewed.

  - `"claude_artifact_connector_share_created"`

    A member turned on Live sharing for one of their connectors on an artifact. The calls they approved run with their access when other people view the artifact, as the organization's sharing settings allow. Results can be saved in the artifact.

  - `"claude_artifact_connector_share_revoked"`

    A member's share of a connector (MCP server) on an artifact was revoked, so the artifact no longer runs that connector's calls with the member's access. The actor is whoever revoked it, or the system when the sharing member was found to have view access only.

    A share can also stop working, temporarily or permanently, with no such record: for example when the artifact is deleted (see `claude_published_artifact_deleted`), when the member removes the connector or their account is removed, when the sharing member has not opened the artifact for a long time, when the sharing member no longer has direct access to the artifact, or when an administrator turns Live sharing off.

  - `"claude_artifact_created"`

    An artifact was created.

  - `"claude_artifact_duplicated"`

    A user duplicated an artifact they could view into a new artifact that they own. The actor is the user who created the copy; the source artifact is not modified.

  - `"claude_artifact_exported"`

    A document or file was exported. Recorded when a person exports a Claude Docs document from its page on claude.ai, saves a file from an artifact's page, or sends a Claude Docs, Sheets or Slides file to Google Drive, and when Claude or an artifact's code exports a document through the Claude Docs connector. One export can record more than one activity, and some exports by an artifact's code are not recorded.

  - `"claude_artifact_external_sharing_permission_updated"`

    An organization admin allowed one artifact to be shared outside the organization by link while the organization-wide external sharing setting was off, or revoked that permission.

  - `"claude_artifact_folder_created"`

    A folder for artifacts was created, either inside another folder or outside any folder.

  - `"claude_artifact_folder_moved"`

    A folder for artifacts was moved into, out of or between other folders, by its owner or by someone else, whether or not a folder is shared. The artifacts and folders inside it moved with it and were not recorded as moves of their own.

  - `"claude_artifact_invite_accepted"`

    Someone outside the organization signed in with a verified account and accepted an invitation to an artifact, and can now open it; recorded in the artifact owner's organization. The person who accepted is identified by `invitee_user_id`.

  - `"claude_artifact_invite_created"`

    A member invited (or re-invited) an email address outside the organization to an artifact; recorded in the artifact owner's organization with the inviting member as the actor.

  - `"claude_artifact_invite_revoked"`

    A member withdrew an invitation to an artifact for someone outside the organization, removing any access that invitation had granted; recorded in the artifact owner's organization with that member as the actor.

  - `"claude_artifact_invite_role_updated"`

    A member changed the access level of an email invitation to an artifact for someone outside the organization, whether the invitation was still pending or had been accepted; recorded in the artifact owner's organization with that member as the actor.

  - `"claude_artifact_listing_lock_updated"`

    An organization admin locked an artifact as unlisted, so that its owner cannot list it again, or removed the lock. A lock does not change who can open the artifact.

  - `"claude_artifact_moved"`

    An artifact was moved into, out of or between folders, by its owner or by someone else, whether or not a folder is shared. An artifact that leaves its folder as part of another event, such as its own deletion or the erasure of an account, might not be recorded as a move.

  - `"claude_artifact_organization_pin_updated"`

    An artifact was pinned so that members see it first among the organization's shared artifacts, or the pin was removed. Pinning does not change who can open the artifact.

  - `"claude_artifact_partner_send_requested"`

    A member used "Send to" on an artifact to ask Claude to make a copy in a partner application, whether or not Claude made it; the member's Claude app reports these requests, and some may not be recorded.

  - `"claude_artifact_published"`

    A new version of an artifact was published. For an artifact created in a chat, this is the action that made it publicly viewable. For an artifact created outside a chat, it is recorded when the artifact is saved, including saves of private artifacts and, for some artifacts, edits to stored content that create no new version. Such edits, and automatic saves made while a person keeps editing, may be recorded periodically for that person rather than once per save. Changes to who can access the artifact are recorded separately as `claude_artifact_sharing_updated`.

  - `"claude_artifact_sent_to_partner"`

    A member sent an export of an artifact to a partner application ("Send to …" on the artifact; a partner is a third-party application listed in Claude's connector directory): a file exported from the artifact was made available over a temporary link for the chosen partner to fetch. One activity is recorded per send, in the artifact owner's organization with the sending member as actor, whether or not the partner then retrieved the file; the partner's own import of the file is not part of this record. The file's name and contents are not recorded.

  - `"claude_artifact_sharing_updated"`

    An artifact's sharing settings were updated.

  - `"claude_artifact_type_default_updated"`

    An organization's default artifact for an artifact type (for example, its default design system) was set or cleared. Neither artifact named is itself modified.

  - `"claude_artifact_type_pin_updated"`

    An artifact was pinned or unpinned for an artifact type (for example, a design system was pinned so every member sees it in their picker). Neither artifact named is itself modified, and pinning does not change who can open it.

  - `"claude_artifact_viewed"`

    An artifact was viewed.

  - `"claude_chat_access_failed"`

    A user was denied access to a Claude.ai chat conversation.

  - `"claude_chat_created"`

    A user created a chat.

  - `"claude_chat_deleted"`

    A Claude.ai chat conversation was deleted.

  - `"claude_chat_deletion_failed"`

    A request to delete a Claude.ai chat conversation failed.

  - `"claude_chat_settings_updated"`

    A user updated the settings for a conversation.

  - `"claude_chat_snapshot_created"`

    A user created (shared) a chat snapshot.

  - `"claude_chat_snapshot_deleted"`

    A user deleted (unshared) a chat snapshot.

  - `"claude_chat_snapshot_viewed"`

    A user viewed a chat snapshot, either while authenticated or publicly without authentication.

  - `"claude_chat_sync_source_created"`

    A sync source was connected for syncing external content into Claude chats.

  - `"claude_chat_sync_source_deleted"`

    A sync source was disconnected from Claude chats.

  - `"claude_chat_sync_source_updated"`

    A Claude chat sync source's configuration was updated.

  - `"claude_chat_tags_updated"`

    The tags on a chat were changed: a value was set or changed for some tag keys, or removed for others.

  - `"claude_chat_updated"`

    A chat's metadata, such as its name or model, was updated.

  - `"claude_chat_viewed"`

    A user viewed a Claude.ai chat conversation.

  - `"claude_code_approvals_org_policy_updated"`

    An admin changed the organization policy setting of Claude Approvals for one GitHub organization: whether its policy applies, or which repository holds it.

  - `"claude_code_approvals_org_settings_updated"`

    Claude Approvals was set to on or off for the whole Claude organization. When the actor is a person, that person set it in the organization's settings. With a `system_actor`, a policy file in one of the organization's repositories turned it on. With an `anthropic_actor`, Anthropic staff turned it off. These last two happen only where the organization had no saved value.

  - `"claude_code_credential_revoked"`

    A Claude Code credential (runner pool key, agent proxy key, runner token, or session token) was revoked. The credential itself is never recorded.

  - `"claude_code_review_config_updated"`

    The Claude Code Review configuration was enabled or disabled for an organization.

  - `"claude_code_review_promo_enrolled"`

    An organization admin enrolled the organization in a Claude Code Review promotion, for example by claiming promotional credits.

  - `"claude_code_review_repository_added"`

    A repository was added to the organization-level Claude Code Review configuration.

  - `"claude_code_review_repository_removed"`

    A repository was removed from the organization-level Claude Code Review configuration.

  - `"claude_code_review_repository_updated"`

    A Claude Code Review repository configuration was updated.

  - `"claude_code_runner_deleted"`

    A self-hosted runner was forcibly removed from its pool. Sessions assigned to the runner were returned to the pool queue, unless a session had already been requeued repeatedly, in which case it was marked stuck instead of being requeued again.

  - `"claude_code_runner_pool_created"`

    A self-hosted runner pool for Claude Code was created.

  - `"claude_code_runner_pool_deleted"`

    A self-hosted runner pool was deleted.

  - `"claude_code_runner_pool_proxy_key_minted"`

    An administrator minted an agent proxy key for a self-hosted runner pool: a key a customer-run agent proxy trades for short-lived proxy tokens. It cannot register runners. The key itself is never recorded.

  - `"claude_code_runner_pool_secret_minted"`

    A registration key for a self-hosted runner pool was minted. Runners present this key to join the pool. The key itself is never recorded.

  - `"claude_code_runner_pool_session_queue_updated"`

    An admin changed a session's position in its self-hosted runner pool's queue: requeued it onto a different runner, dismissed it from the queue, or re-admitted it for another runner provisioning attempt.

  - `"claude_code_runner_pool_updated"`

    A self-hosted runner pool's settings were updated.

  - `"claude_code_security_center_config_updated"`

    Claude Code Security Center scanning was enabled or disabled for an organization.

  - `"claude_code_security_scan_cancelled"`

    In-flight Claude Code Security scans were cancelled for a project.

  - `"claude_code_security_scan_created"`

    A Claude Code Security scan was started.

  - `"claude_code_security_scan_project_member_updated"`

    A person's access to a Claude Code Security scan project was granted, changed, or revoked.

  - `"claude_code_security_scan_project_updated"`

    A Claude Code Security scan project was archived, unarchived, created, or migrated to a new product experience. Also recorded when a user paused or unpaused the project's scheduled scanning, lifted a billing pause on it, or changed the project's settings.

  - `"claude_code_security_scan_project_visibility_updated"`

    A Claude Code Security scan project was shared with the organization or made private.

  - `"claude_code_security_scan_run_updated"`

    A single Claude Code Security scan run was archived, unarchived, or resumed after a billing pause.

  - `"claude_code_security_scan_schedule_deleted"`

    A recurring scan schedule was deleted for a Claude Code Security project.

  - `"claude_code_security_scan_schedule_updated"`

    A recurring scan schedule was set or replaced for a Claude Code Security project.

  - `"claude_code_security_vulnerability_deleted"`

    A Claude Code Security vulnerability finding was permanently deleted.

  - `"claude_code_security_vulnerability_fix_session_created"`

    A Claude Code remediation session was created for a Claude Code Security vulnerability finding.

  - `"claude_code_security_vulnerability_updated"`

    A Claude Code Security vulnerability finding was dismissed, restored, marked fixed, or reopened.

  - `"claude_code_security_webhook_created"`

    A Claude Code Security outbound webhook was created.

  - `"claude_code_security_webhook_deleted"`

    A Claude Code Security outbound webhook was deleted.

  - `"claude_code_security_webhook_secret_updated"`

    The HMAC signing secret for a Claude Code Security webhook was rotated.

  - `"claude_code_security_webhook_updated"`

    A Claude Code Security outbound webhook was updated.

  - `"claude_code_team_memory_acl_updated"`

    An RBAC group was added to or removed from the Claude Code team-memory ACL.

  - `"claude_code_team_memory_updated"`

    Claude Code team memory shared with the organization was updated.

  - `"claude_code_team_onboarding_guide_updated"`

    A Claude Code team onboarding guide was created, updated, or deleted.

  - `"claude_code_usage_data_deleted"`

    All of the organization's Claude Code usage data was deleted from its usage analytics.

  - `"claude_code_user_marketplaces_updated"`

    A user's Claude Code plugin marketplace selections were updated on Anthropic servers.

  - `"claude_code_user_memory_updated"`

    A user's synced private Claude Code memory was updated or deleted on Anthropic servers.

  - `"claude_code_user_plugins_updated"`

    A user's Claude Code plugin selections (which plugins are installed and enabled) were updated on Anthropic servers.

  - `"claude_code_user_settings_updated"`

    A user's synced Claude Code settings were updated or deleted on Anthropic servers.

  - `"claude_command_created"`

    A command was created.

  - `"claude_command_deleted"`

    A command was deleted.

  - `"claude_command_replaced"`

    A command was replaced.

  - `"claude_desktop_deployment_configuration_updated"`

    An administrator created or replaced the organization's Claude Desktop deployment configuration, which tells members' desktop apps which inference provider to use and which desktop policies apply. The event records the resulting provider, status, and version; which endpoint settings changed and the host names they pointed at before and after; which settings that run or read something on members' machines changed; and which non-URL provider, project, account, or client settings changed. It does not record the configuration content.

  - `"claude_directory_case_created"`

    A member of the organization opened a case in the Claude directory, such as a request for Verified status or an appeal of a directory decision.

  - `"claude_directory_case_replied"`

    A member of the organization replied to one of the organization's open cases in the Claude directory.

  - `"claude_directory_domain_added"`

    An organization added a domain name it intends to prove it controls. These domain names are separate from the organization's email domains.

  - `"claude_directory_domain_checked"`

    A check was run to determine whether an organization controls a domain name it added. These domain names are separate from the organization's email domains.

  - `"claude_directory_domain_removed"`

    An organization removed a domain name it had added. These domain names are separate from the organization's email domains. Also recorded when an organization re-adds a domain name whose control it did not prove in the time allowed: the name is removed and added anew, so a `claude_directory_domain_added` record for the same name is created just after this one.

  - `"claude_enterprise_upgrade_credit_updated"`

    An organization admin cancelled, or turned back on, the monthly usage credit the organization receives for upgrading from the Team plan to the Enterprise plan, together with the recurring monthly charge that accompanies it.

  - `"claude_file_access_failed"`

    A user was denied access to a file in Claude.ai.

  - `"claude_file_deleted"`

    A file was deleted.

  - `"claude_file_exported"`

    A file was exported from Claude to an external storage destination, or a person used a Claude app to download a file from the sandbox of a chat (their own chat or one shared with them). Downloading several files at once is recorded as one activity. A file downloaded by its file ID is recorded as `claude_file_viewed` instead.

  - `"claude_file_imported"`

    Claude downloaded a file, or part of one, from a connector.

  - `"claude_file_text_extracted"`

    Text was extracted from a file that a user added, and the file had a Microsoft Purview sensitivity label.

  - `"claude_file_uploaded"`

    A file was uploaded.

  - `"claude_file_viewed"`

    A user viewed a file in Claude.ai.

  - `"claude_gdrive_integration_created"`

    A Google Drive integration was enabled for the organization.

  - `"claude_gdrive_integration_deleted"`

    A Google Drive integration was disabled for the organization.

  - `"claude_gdrive_integration_updated"`

    A Google Drive integration's configuration was updated.

  - `"claude_github_integration_created"`

    A GitHub integration was enabled for the organization.

  - `"claude_github_integration_deleted"`

    A GitHub integration was disabled for the organization.

  - `"claude_github_integration_updated"`

    A GitHub integration's configuration was updated.

  - `"claude_insights_attribution_setting_updated"`

    An organization admin wrote the organization setting that allows Smart Reports to be opened in the rendering that attributes findings to individual, identified members. When the setting is off, no member can open that rendering. Every write is recorded, so the previous and new values are equal when the setting was written with the value it already had.

  - `"claude_insights_report_archived"`

    A Smart Report was archived by an organization admin or by the delegate who ran it (a member the organization allowed to run reports on a limited scope), hiding it from the organization's default report list.

  - `"claude_insights_report_attribution_viewed"`

    A Smart Report was viewed or downloaded with its usage findings attributed to individual, identified members of the organization (rather than in the default rendering, which identifies no member). Also recorded when a session the report lists is inspected from that attributed rendering, or when an organization admin is shown which members one of the report's recommendations suggests.

  - `"claude_insights_report_deleted"`

    An archived Smart Report was permanently deleted by an organization admin or by the delegate who ran it (a member the organization allowed to run reports on a limited scope). Its document was removed; `purge_confirmed` indicates whether it was also removed from the organization's report list.

  - `"claude_insights_report_feedback_submitted"`

    Feedback was submitted on a Smart Report by an organization admin, by the delegate who ran it (a member the organization allowed to run reports on a limited scope), or by a member it was shared with. The event records which report was rated, not the ratings themselves or the member's written comment.

  - `"claude_insights_report_renamed"`

    A Smart Report was renamed by an organization admin or by the delegate who ran it (a member the organization allowed to run reports on a limited scope).

  - `"claude_insights_report_sharing_updated"`

    An organization admin, or the delegate who ran the report (a member the organization allowed to run reports on a limited scope), changed who a Smart Report is shared with: the organization members who may open the report by link, and whether they may open the rendering that attributes findings to individual members.

  - `"claude_insights_report_template_created"`

    An organization admin saved a new Smart Reports template that reports can be started from.

  - `"claude_insights_report_template_deleted"`

    An organization admin permanently deleted one of the organization's Smart Reports templates; reports already started from it are kept.

  - `"claude_insights_report_template_updated"`

    An organization admin saved changes to one of the organization's Smart Reports templates.

  - `"claude_insights_report_triggered"`

    A Smart Report was triggered by an organization admin, or by a delegate: a member the organization allowed to run reports on a limited scope. A Smart Report is an aggregate analysis of the organization's usage over a date range, optionally scoped to one or more directory groups, to a directory attribute's values, or to product surfaces.

  - `"claude_insights_report_unarchived"`

    An archived Smart Report was restored to the organization's default report list by an organization admin or by the delegate who ran it (a member the organization allowed to run reports on a limited scope).

  - `"claude_insights_report_viewed"`

    A Smart Report was viewed or downloaded in its default rendering, which identifies no member of the organization (viewing or downloading the rendering that attributes findings to individual members is recorded as a separate activity).

  - `"claude_insights_resource_access_updated"`

    A member's delegated scope changed. The scope is the set of directory groups, or of values of one directory attribute, that the member may run Smart Reports on. An organization admin set or revoked it, or Smart Reports itself (a system actor) revoked it when the member left the organization.

  - `"claude_organization_settings_updated"`

    Organization settings were updated.

  - `"claude_plugin_archive_accessed"`

    A version archive of a member-owned plugin, containing that member's own files, was downloaded.

  - `"claude_plugin_created"`

    A plugin was created.

  - `"claude_plugin_deleted"`

    A plugin was deleted.

  - `"claude_plugin_disabled"`

    A user disabled a plugin for their account.

  - `"claude_plugin_downloaded"`

    The archive of the plugin version served to a member was downloaded to install or update the plugin in one of the member's Claude apps (Claude in the browser, the Claude desktop app, Claude Code, or a cloud session). Recorded when the member explicitly installs, updates, or downloads the plugin (`user_action`), and when a fetch creates the member's install record for the plugin (`first_delivery`). That first delivery is either a background sync of a plugin distributed to the member or the member's own first install, which then carries both records. A plugin the member enabled in Claude appears in the feed as `claude_plugin_enabled`, and its later delivery by a client's background sync is not recorded again. Re-syncs, and fetches that only display the plugin's files in the browser, are not recorded either.

  - `"claude_plugin_enabled"`

    A user enabled a plugin for their account.

  - `"claude_plugin_listed_web_request_sites_accepted"`

    An admin accepted the new sites in a plugin version for the organization, so Claude can reach them.

  - `"claude_plugin_replaced"`

    A plugin was replaced.

  - `"claude_plugin_security_scan_completed"`

    A security scan of a plugin completed and produced a verdict.

  - `"claude_plugin_security_scan_override_updated"`

    An administrator allowed a plugin version despite its security scan's verdict, or that allowance was revoked.

  - `"claude_plugin_served_version_updated"`

    A plugin's served version was updated: an administrator or the owner chose a version, a saved or synchronized version became the served version, or an accepted library submission was published into the plugin.

  - `"claude_plugin_updated"`

    A plugin was updated.

  - `"claude_plugin_version_created"`

    A new version of a plugin was created.

  - `"claude_project_archived"`

    A Claude project was archived.

  - `"claude_project_created"`

    A Claude project was created.

  - `"claude_project_deleted"`

    A Claude project was deleted.

  - `"claude_project_document_access_failed"`

    An attempt to access a document in a Claude project failed.

  - `"claude_project_document_bulk_deletion_audit_truncated"`

    A bulk request to delete documents from a Claude project failed, and it requested more documents than were individually recorded in the audit log.

  - `"claude_project_document_deleted"`

    A document was deleted from a Claude project.

  - `"claude_project_document_deletion_failed"`

    A request to delete a document from a Claude project failed.

  - `"claude_project_document_updated"`

    The content of a document in a Claude project was replaced in place.

  - `"claude_project_document_uploaded"`

    A document was uploaded to a Claude project.

  - `"claude_project_document_viewed"`

    A document in a Claude project was viewed.

  - `"claude_project_file_access_failed"`

    An attempt to access a file in a Claude project failed.

  - `"claude_project_file_bulk_deletion_audit_truncated"`

    A bulk request to delete files from a Claude project failed, and it requested more files than were individually recorded in the audit log.

  - `"claude_project_file_deleted"`

    A file was deleted from a Claude project.

  - `"claude_project_file_deletion_failed"`

    A request to delete a file from a Claude project failed.

  - `"claude_project_file_uploaded"`

    A file was uploaded to a Claude project.

  - `"claude_project_reported"`

    A Claude project was reported.

  - `"claude_project_sharing_updated"`

    A Claude project's sharing settings were updated.

  - `"claude_project_sync_source_created"`

    A sync source was connected to a Claude project's knowledge base.

  - `"claude_project_sync_source_deleted"`

    A sync source was disconnected from a Claude project's knowledge base.

  - `"claude_project_sync_source_updated"`

    A Claude project sync source's configuration was updated.

  - `"claude_project_tag_key_created"`

    A tag key for Claude projects, such as a cost code, was created.

  - `"claude_project_tag_key_updated"`

    A tag key for Claude projects was changed: it was archived or reactivated; its setting for asking for a value on new projects, or for allowing or requiring the key on chats and sessions, was changed; or it was switched between accepting any value and accepting only values from its list.

  - `"claude_project_tag_key_values_updated"`

    Values were added to, restored to, or archived from the list of values that a tag key for Claude projects accepts.

  - `"claude_project_tags_updated"`

    The tags on a Claude project were changed: a value was set or changed for some tag keys, or removed for others.

  - `"claude_project_viewed"`

    A Claude project was viewed.

  - `"claude_published_artifact_deleted"`

    A published artifact was deleted or unpublished by its creator, by an organization admin, through the Compliance API, or by Anthropic (for example, when it was removed for a policy violation). One artifact can have more than one of these activities, such as when its deletion is retried.

  - `"claude_published_artifact_restored"`

    Anthropic made a published artifact that it had unpublished available again, reversing any `claude_published_artifact_deleted` activity recorded for it.

  - `"claude_pubsec_identity_configured"`

    The SAML identity provider (IdP) configuration was updated for a public sector organization.

  - `"claude_security_access_token_created"`

    A user created a personal access token for the Claude Security API.

  - `"claude_security_access_token_revoked"`

    A user revoked one of their personal access tokens for the Claude Security API. Some revocations are not recorded, such as those made outside Claude Security.

  - `"claude_security_finding_deleted"`

    A Claude Security finding was permanently deleted by a user.

  - `"claude_security_finding_updated"`

    A Claude Security finding was resolved or reopened by a user, or by an automated Claude Security process (a system actor whose `service` field names the process).

  - `"claude_security_knowledge_document_created"`

    A knowledge document was created in a Claude Security scan project.

  - `"claude_security_knowledge_document_deleted"`

    A knowledge document was deleted from a Claude Security scan project.

  - `"claude_security_knowledge_document_updated"`

    A Claude Security scan project's knowledge document, such as its threat model, was changed.

  - `"claude_security_knowledge_document_version_restored"`

    An earlier version of a Claude Security scan project's knowledge document, such as its threat model, was written back as the document's newest version.

  - `"claude_security_scan_project_asset_added"`

    A repository was added to a Claude Security scan project.

  - `"claude_security_scan_project_asset_removed"`

    A repository was removed from a Claude Security scan project.

  - `"claude_security_scan_project_asset_updated"`

    A repository's scan settings, such as its branch or directories, were changed in a Claude Security scan project.

  - `"claude_security_scan_project_ownership_transferred"`

    Ownership of a Claude Security scan project was transferred to a member of the organization.

  - `"claude_skill_auto_disabled"`

    A skill that had been turned on for a member automatically was turned off automatically, not by the member; `reason` gives the cause.

  - `"claude_skill_auto_enabled"`

    A skill was turned on for a member automatically, not by the member; `trigger` gives the cause, such as another member sharing an eligible skill with them.

  - `"claude_skill_created"`

    A skill was created.

    For a skill that works as a plugin, `claude_plugin_created` is recorded
    instead.

  - `"claude_skill_deleted"`

    A skill was deleted.

    For a skill that works as a plugin, `claude_plugin_deleted` is recorded
    instead.

  - `"claude_skill_disabled"`

    A user disabled a skill for their account.

    For a skill that works as a plugin, `claude_plugin_disabled` is recorded
    instead.

  - `"claude_skill_downloaded"`

    A member explicitly downloaded a skill's files to their device by using the Download action in Claude, saving a single file from the skill viewer, or asking one of their Claude apps to install the skill. Background syncs to the Claude apps, viewing a skill in the app, and services reading a skill on the member's behalf are not recorded.

  - `"claude_skill_enabled"`

    A user enabled a skill for their account.

    For a skill that works as a plugin, `claude_plugin_enabled` is recorded
    instead.

  - `"claude_skill_replaced"`

    A skill was replaced.

    For a skill that works as a plugin, `claude_plugin_version_created` is
    recorded instead.

  - `"claude_skill_security_scan_completed"`

    A security scan of a skill completed and produced a verdict.

    For a skill that works as a plugin, `claude_plugin_security_scan_completed`
    is recorded instead.

  - `"claude_skill_security_scan_override_updated"`

    An administrator allowed a skill version despite its security scan's verdict, or that allowance was revoked.

    For a skill that works as a plugin,
    `claude_plugin_security_scan_override_updated` is recorded instead.

  - `"claude_skill_served_version_updated"`

    A skill's served version (the version that members get) was updated: an administrator or the owner chose a version, a saved version became the served version, or an accepted library submission was published into the skill. A new version that is served as soon as it is saved may appear only as `claude_skill_version_created`.

    For a skill that works as a plugin, `claude_plugin_served_version_updated` is
    recorded instead.

  - `"claude_skill_version_created"`

    A new version of a skill was created.

    For a skill that works as a plugin, `claude_plugin_version_created` is
    recorded instead.

  - `"claude_survey_closed"`

    An organization admin closed an in-app survey before its end date, ending the collection of responses; a survey that reaches its end date records no event.

  - `"claude_survey_created"`

    An organization admin launched an in-app survey to its chosen audience, opening it immediately or at a scheduled start time.

  - `"claude_survey_deleted"`

    An organization admin permanently deleted a closed in-app survey together with every response collected for it.

  - `"claude_survey_response_submitted"`

    A member submitted their response to an in-app survey run by their organization; the record omits the response content, and a retried submission can produce more than one record for the same response.

  - `"claude_survey_responses_exported"`

    An organization admin downloaded a survey's responses as a CSV file with one row per response. Each row holds the member's email address (blank if it is no longer available, for example because they left the organization); the groups, department, and cost center they were invited through; the product they answered in; the submission time; and their answers.

  - `"claude_user_role_updated"`

    A user's role within the organization was changed, or the user was added to or removed from the organization.

  - `"claude_user_seat_tier_updated"`

    An organization member's seat tier was changed. A null `previous_seat_tier` means the member previously had no seat assigned; a null `current_seat_tier` means the seat was removed.

  - `"claude_user_settings_updated"`

    A user updated their personal settings. Only changes to `account_advisor_memory_enabled`, `analysis_tool_enabled`, `artifacts_enabled`, `claude_code_pr_steward_enabled`, `claude_code_pr_steward_instructions`, `claude_code_workflows_enabled`, `cli_op_permissions_enabled`, `conversation_preferences`, `cowork_global_instructions`, `enabled_saffron` (memory, when saved for one organization), `google_calendar_integration_enabled`, `mcp_tools_enabled`, `past_chat_search_enabled` (when saved for one organization), and `web_search_enabled` are recorded; older events may also list other settings. The `previous_value` and `current_value` of `mcp_tools_enabled` can be null or absent, and are always null when `organization_id` is null.

  - `"cli_plugin_exec_policy_updated"`

    An admin set or cleared the per-operation permission ceiling for a plugin CLI.

  - `"compliance_api_accessed"`

    A logging event generated automatically for each Compliance API request.

  - `"compliance_review_case_responded"`

    A customer's response closed a review case through the Compliance API.

  - `"cowork_session_updated"`

    A Cowork session was updated.

  - `"design_project_artifact_published"`

    A Claude Design project's content was published as a claude.ai artifact, making a snapshot of one of its files viewable outside the project's sharing settings.

  - `"design_project_created"`

    A Claude Design project was created.

  - `"design_project_deleted"`

    A Claude Design project was deleted.

  - `"design_project_member_added"`

    A member was granted access to a Claude Design project.

  - `"design_project_member_removed"`

    A member's access to a Claude Design project was revoked.

  - `"design_project_member_role_updated"`

    A Claude Design project member's role was changed.

  - `"design_project_published"`

    A Claude Design template or design system was published, making it discoverable by everyone in its organization.

  - `"design_project_sharing_updated"`

    A Claude Design project's link-sharing settings were changed: who the project's link works for, and what people opening it through the link may do. Access granted to individual members is reported separately (see `design_project_member_added`).

  - `"design_project_statement_accepted"`

    A member at a HIPAA organization chose to move Claude Design projects to claude.ai artifacts after being shown a statement about the move.

  - `"design_project_unpublished"`

    A Claude Design template or design system was unpublished, removing it from its organization's shared gallery.

  - `"design_project_updated"`

    A Claude Design project's metadata was updated.

  - `"design_project_version_restored"`

    A Claude Design project's working tree was rolled back to a previously saved version, replacing its current files with that version's files.

  - `"design_project_viewed"`

    A Claude Design project's content was read. The `surface` field records the kind of read: a project open, a full-content read, a single-file read, a saved-version read, or an export request. The actor is the reader.

    This activity type is retired: project content reads are no longer
    recorded. Events of this type may still appear in feeds for reads that
    occurred while it was active.

  - `"design_systems_migration_started"`

    A member started a migration run that publishes Claude Design projects, of the types listed in `project_types`, as claude.ai artifacts.

  - `"design_systems_migration_stop_requested"`

    A member asked to stop a migration of Claude Design projects to claude.ai artifacts before it ended. From then on, the migration does not start publishing any further projects and does not interrupt any it is already publishing. Only an accepted request is recorded, and at most one is recorded for each migration.

  - `"desktop_extension_allowlisted"`

    A desktop extension was added to an organization's allowlist.

  - `"desktop_extension_blocklisted"`

    A desktop extension was added to the global blocklist.

  - `"desktop_extension_deleted"`

    A desktop extension was deleted, either globally by an admin or within one organization by an organization owner.

  - `"desktop_extension_removed_from_allowlist"`

    A desktop extension was removed from an organization's allowlist.

  - `"desktop_extension_unblocked"`

    A desktop extension was removed from the global blocklist.

  - `"desktop_extension_uploaded"`

    A desktop extension was uploaded, either globally by an admin or within one organization by an organization owner.

  - `"desktop_extension_version_uploaded"`

    A new version of an existing organization-owned desktop extension was uploaded.

  - `"domain_claim_cancelled"`

    A pending domain claim was cancelled before it took effect, so the personal accounts on the claimed domains will no longer be migrated or deactivated at its deadline.

  - `"domain_claim_deadline_updated"`

    The migration deadline of a pending domain claim was moved to a later or an earlier date by Anthropic staff or an automated process.

  - `"domain_claim_initiated"`

    A domain capture claim was initiated over personal accounts on verified domains.

  - `"end_user_invite_requested"`

    A non-admin member submitted an invite request for a new organization member.

  - `"environment_archived"`

    An environment was archived.

  - `"environment_created"`

    An environment was created.

  - `"environment_deleted"`

    An environment was deleted.

  - `"environment_token_minted"`

    An environment access token, which the Claude Console calls an environment key, was generated.

  - `"environment_token_revoked"`

    An environment access token, which the Claude Console calls an environment key, was revoked.

  - `"environment_updated"`

    An environment was updated.

  - `"extra_usage_billing_enabled"`

    Usage credit billing was enabled for an organization.

  - `"extra_usage_credit_granted"`

    A promotional usage credit grant was claimed.

  - `"extra_usage_spend_limit_created"`

    A usage credit spend limit was created.

  - `"extra_usage_spend_limit_deleted"`

    A usage credit spend limit was deleted.

  - `"extra_usage_spend_limit_increase_request_approved"`

    A usage credit spend limit increase request was approved.

  - `"extra_usage_spend_limit_increase_request_denied"`

    A usage credit spend limit increase request was denied.

  - `"extra_usage_spend_limit_updated"`

    A usage credit spend limit was updated.

  - `"ghe_configuration_created"`

    An admin created a GitHub Enterprise (GHE) configuration.

  - `"ghe_configuration_deleted"`

    An admin deleted a GHE configuration.

  - `"ghe_configuration_updated"`

    An admin updated a GHE configuration. Previous/new field pairs are recorded only for settings that changed in the update; secret credentials are never recorded, only whether they were replaced.

  - `"ghe_user_connected"`

    A user connected to a GHE instance.

  - `"ghe_user_disconnected"`

    A user disconnected from a GHE instance.

  - `"ghe_webhook_signature_invalid"`

    Signature validation failed for a GHE webhook.

  - `"github_app_installation_linked"`

    An installation of the Claude GitHub App or the Claude Approvals GitHub App (a GitHub organization or user account where the App is installed) was linked to the organization, letting the organization's Claude Code features act on that GitHub account's repositories through it.

  - `"github_app_installation_unlinked"`

    An installation of the Claude GitHub App or the Claude Approvals GitHub App was unlinked from the organization, so the organization's Claude Code features can no longer act on that GitHub account's repositories through it.

  - `"github_app_link_allowlist_updated"`

    The organization's allowlist of GitHub accounts for the Claude GitHub App was turned on or off, or the accounts on it were changed.

  - `"github_token_import"`

    A user attempted to import a personal GitHub access token for use with Claude Code. The `result` field indicates the outcome of the import (imported, rejected, or failed).

  - `"gitlab_configuration_created"`

    An organization admin created a self-managed GitLab configuration for syncing plugin marketplaces.

  - `"gitlab_configuration_deleted"`

    An organization admin deleted a self-managed GitLab configuration.

  - `"gitlab_configuration_updated"`

    An organization admin updated a self-managed GitLab configuration. Previous/new field pairs are recorded only for settings that changed in the update; secret credentials are never recorded, only whether they were replaced.

  - `"group_created"`

    A group was created (RBAC admin or SCIM provisioning).

  - `"group_deleted"`

    A group was deleted (RBAC admin or SCIM provisioning).

  - `"group_list_viewed"`

    An admin viewed the list of RBAC groups.

  - `"group_member_added"`

    One or more members were added to a group.

  - `"group_member_addition_failed"`

    A request to add members to a group failed. Some of the requested members may have been added before the failure.

  - `"group_member_list_viewed"`

    An admin viewed the members of an RBAC group.

  - `"group_member_removal_failed"`

    A request to remove members from a group failed. Some of the requested members may have been removed before the failure.

  - `"group_member_removed"`

    One or more members were removed from a group.

  - `"group_project_shares_revoked"`

    An RBAC group's project shares in one organization were revoked in bulk.

  - `"group_skill_shares_revoked"`

    An RBAC group's skill shares in one organization were revoked in bulk.

  - `"group_updated"`

    A group was updated (RBAC admin or SCIM provisioning).

  - `"group_viewed"`

    A group was viewed.

  - `"group_visibility_updated"`

    An RBAC group's visibility policy was updated.

  - `"inference_hooks_circuit_breaker_tripped"`

    The organization's Inference hooks circuit breaker tripped automatically: calls to the organization's Inference hooks endpoint crossed a failure threshold, and inspection was suspended to protect live traffic. While the breaker is tripped, requests are handled according to the organization's failure handling setting, either allowed through uninspected (fail open) or rejected (fail closed), and no per-request Inference hooks activities are recorded.

    Inspection turns back on by itself once the organization's Inference hooks endpoint returns a valid allow or deny answer to Anthropic's test request again, at least 3 minutes after the trip. An administrator can also end the tripped state by re-enabling Inference hooks inspection. If an administrator saves the Inference hooks settings after the trip (even without changing anything) or generates a new signing secret, inspection no longer turns back on by itself and stays off until an administrator re-enables it.

  - `"inference_hooks_config_deleted"`

    Inference hooks configuration was removed for the organization.

  - `"inference_hooks_config_updated"`

    Inference hooks configuration was created or updated for the organization.

  - `"inference_hooks_request_denied"`

    Inference hooks inspection denied a request. The request was blocked.

  - `"inference_hooks_request_failed_open"`

    A request proceeded without Inference hooks inspection because a verdict could not be obtained and the organization's Inference hooks configuration is set to fail open.

  - `"inference_hooks_signing_secret_generated"`

    A request signing secret was generated for the organization's Inference hooks configuration.

  - `"integration_user_connected"`

    A user connected to an integration.

  - `"integration_user_disconnected"`

    A user disconnected from an integration.

  - `"invoice_collection_method_updated"`

    The invoice collection method was changed.

  - `"lti_launch_initiated"`

    An LTI launch was initiated.

  - `"lti_launch_success"`

    An LTI launch completed successfully.

  - `"lti_platform_created"`

    Anthropic staff created an LTI platform integration on behalf of an organization.

  - `"lti_platform_updated"`

    Anthropic staff updated an LTI platform integration on behalf of an organization.

  - `"magic_link_login_failed"`

    A magic link sign-in attempt failed.

  - `"magic_link_login_initiated"`

    A user requested a magic link sign-in email.

  - `"magic_link_login_succeeded"`

    A user successfully signed in with a magic link email.

  - `"managed_organization_setup_completed"`

    Managed (AWS Marketplace) organization setup was completed.

  - `"marketplace_created"`

    An admin created an organization marketplace.

  - `"marketplace_deleted"`

    An admin deleted an organization marketplace.

  - `"marketplace_manager_role_assigned"`

    An admin allowed an RBAC custom role to manage an organization plugin marketplace.

  - `"marketplace_manager_role_unassigned"`

    An admin stopped an RBAC custom role from managing an organization plugin marketplace.

  - `"marketplace_updated"`

    An admin updated an organization marketplace.

  - `"marketplace_webhook_deleted"`

    An admin removed the GitHub push webhook for a marketplace.

  - `"marketplace_webhook_provisioned"`

    An admin provisioned a GitHub push webhook for a marketplace.

  - `"mcp_directory_server_created"`

    The organization created a draft MCP directory listing.

  - `"mcp_directory_server_deleted"`

    The organization deleted its MCP directory listing.

  - `"mcp_directory_server_published"`

    The organization published its approved MCP directory listing.

  - `"mcp_directory_server_updated"`

    The organization changed its MCP directory listing.

  - `"mcp_server_created"`

    An MCP server was added to the organization.

  - `"mcp_server_deleted"`

    An MCP server was removed from the organization.

  - `"mcp_server_managed_auth_issuer_registered"`

    An administrator asked an MCP server's authorization server to trust an identity issuer for the organization's enterprise managed authorization (auto-connect). The event is recorded whether the server accepted the request, refused it, or gave no clear answer. Most attempts that ended before Claude tried to send the request (for example, because the administrator declined at the authorization server's sign-in page) are not recorded. In rare cases, an attempt that got further may also go unrecorded.

  - `"mcp_server_managed_auth_token_exchanged"`

    A user attempted to obtain an access token for an MCP server via enterprise managed authorization (auto-connect). This event reports the outcomes of attempted token exchanges. Repeated failures with the same cause may be reported once until the cause changes. Requests refused before a token exchange is attempted are not reported, except for the `connector_scope_not_granted` and `identity_assertion_refused` failures described under `error_type`.

  - `"mcp_server_managed_auth_updated"`

    An MCP server's enterprise managed authorization (auto-connect) settings were set, changed, or cleared, including when they were supplied while the server was being added or edited. Fields without a `previous_` prefix describe the settings after the change and are `null` when the server has no managed authorization settings afterwards. Fields with the `previous_` prefix describe the settings before the change and are `null` when the server had none before (always the case for a newly added server).

  - `"mcp_server_updated"`

    An MCP server's configuration was updated.

  - `"mcp_tool_policy_updated"`

    The permission restriction for an MCP tool was set or cleared.

  - `"meeting_assistant_access_failed"`

    A request to start or stop the Claude Meetings assistant was refused.

  - `"meeting_assistant_started"`

    The Claude Meetings assistant was started for a meeting on a member's behalf, to join as a separate participant and write its notes to a Claude project.

  - `"meeting_assistant_stopped"`

    The Claude Meetings assistant was stopped by a member or by the service.

  - `"meeting_assistant_updated"`

    The Claude Meetings assistant joined, did not join, or left a meeting; was asked to pause or resume; or was told whether to treat an external guest as a colleague in the meeting.

  - `"meeting_notes_distributed"`

    The Claude Meetings assistant's notes for a meeting were distributed after the meeting, or could not be distributed.

  - `"meeting_trusted_guest_added"`

    A member added an external guest to their list of trusted guests for meetings.

  - `"meeting_trusted_guest_removed"`

    A member removed an external guest from their list of trusted guests for meetings.

  - `"org_analytics_api_capability_updated"`

    The organization's `analytics_api` capability was enabled or disabled.

  - `"org_ban_appeal_submitted"`

    A member asked Anthropic to review a ban on the organization.

  - `"org_bulk_delete_initiated"`

    Organization bulk deletion was initiated.

  - `"org_capability_grant_added"`

    A capability grant was added to a workspace, a role, or a cloud account linked in the Verification Portal.

  - `"org_capability_grant_removed"`

    A capability grant was removed from a workspace, a role, or a cloud account linked in the Verification Portal.

  - `"org_chat_cowork_unified_disabled"`

    The organization's setting for the unified Chat and Cowork experience was turned off.

  - `"org_chat_cowork_unified_enabled"`

    The organization's setting for the unified Chat and Cowork experience was turned on.

  - `"org_claude_code_data_sharing_disabled"`

    Claude Code data sharing was disabled for the organization.

  - `"org_claude_code_data_sharing_enabled"`

    Claude Code data sharing was enabled for the organization.

  - `"org_claude_code_desktop_disabled"`

    Claude Code Desktop was disabled for the organization.

  - `"org_claude_code_desktop_enabled"`

    Claude Code Desktop was enabled for the organization.

  - `"org_claude_code_managed_settings_assignment_deactivated"`

    A group with an assigned Claude Code managed-settings profile was deleted, so the profile no longer applies through that group.

  - `"org_claude_code_managed_settings_assignments_updated"`

    The organization's Claude Code group-based managed-settings assignment list was replaced: the ranked mapping of user groups to settings profiles, and the optional catch-all profile for users in no listed group.

  - `"org_claude_code_managed_settings_mode_updated"`

    The organization's Claude Code managed-settings serving mode was switched between the single organization-wide settings document and group-based profiles.

  - `"org_claude_code_managed_settings_profile_created"`

    A Claude Code managed-settings profile was created for the organization. Profile contents are referenced by identifier and version; the settings document itself is not part of the activity record.

  - `"org_claude_code_managed_settings_profile_deleted"`

    A Claude Code managed-settings profile was deleted.

  - `"org_claude_code_managed_settings_profile_updated"`

    A Claude Code managed-settings profile was updated (renamed, or its settings document replaced). Profile contents are referenced by identifier and version; the settings document itself is not part of the activity record.

  - `"org_claude_code_zero_data_retention_disabled"`

    A primary owner disabled zero data retention for Claude Code, so Claude Code content is retained according to the organization's data retention settings.

  - `"org_compliance_api_settings_updated"`

    The organization's compliance API settings were updated.

  - `"org_connector_domain_guard_updated"`

    An enterprise admin changed whether connectors are restricted to verified domains.

  - `"org_cowork_act_without_asking_mode_disabled"`

    The "Act without asking" mode in Cowork was disabled for the organization, so members can no longer let Claude act without asking for approval.

  - `"org_cowork_act_without_asking_mode_enabled"`

    The "Act without asking" mode in Cowork was enabled for the organization, allowing members to let Claude act without asking for approval.

  - `"org_cowork_agent_disabled"`

    Cowork Agent was disabled for the organization.

  - `"org_cowork_agent_enabled"`

    Cowork Agent was enabled for the organization.

  - `"org_cowork_auto_mode_disabled"`

    The "Auto" permission mode in Cowork was disabled for the organization, so members can no longer let Claude approve its own actions after a safety check.

  - `"org_cowork_auto_mode_enabled"`

    The "Auto" permission mode in Cowork was enabled for the organization, allowing members to let Claude approve its own actions after a safety check.

  - `"org_cowork_browser_pane_disabled"`

    The in-app browser in Cowork was disabled for the organization, so Claude can no longer open or use websites in a browser pane during members' Cowork sessions.

  - `"org_cowork_browser_pane_enabled"`

    The in-app browser in Cowork was enabled for the organization, letting Claude open and use websites in a browser pane during members' Cowork sessions.

  - `"org_cowork_disabled"`

    Cowork was disabled for the organization.

  - `"org_cowork_enabled"`

    Cowork was enabled for the organization.

  - `"org_cowork_mcp_always_allow_disabled"`

    The "Always allow" option for connector tools in Cowork was disabled for the organization, so each use of a connector tool that can make changes requires approval. Read-only connector tools are not affected by this setting.

  - `"org_cowork_mcp_always_allow_enabled"`

    The "Always allow" option for connector tools in Cowork was enabled for the organization, letting members approve a connector tool that can make changes once and allow its later uses automatically. Read-only connector tools are not affected by this setting.

  - `"org_cowork_otlp_settings_updated"`

    The organization's Cowork OpenTelemetry monitoring export settings were updated.

  - `"org_cowork_remote_disabled"`

    Running Cowork in the cloud was disabled for the organization, so members can no longer run Cowork sessions in Anthropic-hosted remote environments.

  - `"org_cowork_remote_enabled"`

    Running Cowork in the cloud was enabled for the organization, allowing members to run Cowork sessions in Anthropic-hosted remote environments.

  - `"org_creation_blocked"`

    Organization creation was blocked.

  - `"org_data_export_accessed"`

    An organization data export file was accessed or downloaded via a signed URL.

  - `"org_data_export_completed"`

    An organization data export was completed.

  - `"org_data_export_started"`

    An organization data export was started.

  - `"org_data_residency_updated"`

    The organization's inference data residency settings were updated.

  - `"org_deleted_via_bulk"`

    The organization was deleted via a bulk operation.

  - `"org_deletion_requested"`

    Deletion of the organization was requested.

  - `"org_directory_resync_completed"`

    An organization directory resync completed successfully.

  - `"org_directory_resync_failed"`

    An organization directory resync failed.

  - `"org_directory_resync_started"`

    An organization directory resync was started asynchronously.

  - `"org_directory_sync_activated"`

    The organization's directory sync was activated.

  - `"org_directory_sync_add_initiated"`

    Directory sync setup was initiated for the organization.

  - `"org_directory_sync_deleted"`

    The organization's directory sync was deleted.

  - `"org_discoverability_disabled"`

    An admin disabled organization discoverability.

  - `"org_discoverability_enabled"`

    An admin enabled organization discoverability.

  - `"org_discoverability_settings_updated"`

    An admin updated the organization's discoverability settings.

  - `"org_domain_add_initiated"`

    Verification of an organization domain was initiated.

  - `"org_domain_removed"`

    An organization domain was removed.

  - `"org_domain_sso_enforcement_updated"`

    A verified domain's per-surface single sign-on requirement changed.

  - `"org_domain_sso_routing_updated"`

    A verified domain's single sign-on routing was saved or changed. The activity lists the identity provider connections the domain's users sign in through, before and after the save; the two lists are the same when the save changed nothing.

  - `"org_domain_verified"`

    An organization domain was verified.

  - `"org_entra_tenant_linked"`

    A Microsoft Entra tenant was linked to the organization.

  - `"org_entra_tenant_unlinked"`

    A Microsoft Entra tenant was unlinked from the organization.

  - `"org_external_key_created"`

    A CMEK external key configuration was created.

  - `"org_external_key_deleted"`

    A CMEK external key configuration was deleted.

  - `"org_external_key_updated"`

    A CMEK external key configuration was updated.

  - `"org_external_key_validated"`

    A CMEK external key configuration was validated against the customer's KMS.

  - `"org_external_storage_activated"`

    An organization activated its External Storage after the storage passed verification.

  - `"org_external_storage_created"`

    An organization registered a storage bucket it owns as External Storage.

  - `"org_external_storage_deleted"`

    An organization deleted its External Storage.

  - `"org_external_storage_draining"`

    External Storage began draining: the workspace update or archive that detached it left no workspace using it. Once that detach takes effect, no new data goes to the storage's bucket; the data already in the bucket is kept until it expires.

  - `"org_external_storage_updated"`

    An organization updated its External Storage.

  - `"org_hipaa_artifacts_terms_accepted"`

    An owner of the organization accepted the terms for using artifacts with the HIPAA configuration enabled.

  - `"org_hipaa_claude_code_cowork_restrictions_deferred"`

    The HIPAA configuration for Claude Code (local mode) and Cowork (local mode) was left off for the organization when the configuration launched, and stays off until it is applied.

  - `"org_hipaa_claude_code_cowork_restrictions_enabled"`

    The HIPAA configuration was applied to Claude Code (local mode) and Cowork (local mode) for the organization.

  - `"org_hipaa_full_configuration_enabled"`

    The unified HIPAA configuration, which extends the HIPAA configuration to unified Claude, Claude Code cloud sessions and other cloud features, was enabled for the organization.

  - `"org_hipaa_self_serve_enabled"`

    A primary owner accepted the Business Associate Agreement and enabled the HIPAA configuration for the organization through the self-serve flow.

  - `"org_idp_connection_created"`

    An identity provider connection was added to the parent organization.

  - `"org_idp_connection_deleted"`

    An identity provider connection was removed from the parent organization, along with the settings that referenced it.

  - `"org_idp_connection_updated"`

    An identity provider connection's settings were changed.

  - `"org_invite_link_disabled"`

    The organization's invite link was disabled.

  - `"org_invite_link_generated"`

    An invite link was generated for the organization.

  - `"org_invite_link_regenerated"`

    The organization's invite link was regenerated, invalidating the previous link.

  - `"org_invite_viewed"`

    An organization invite was viewed.

  - `"org_invites_listed"`

    Organization invites were listed.

  - `"org_ip_restriction_created"`

    An organization IP restriction was created.

  - `"org_ip_restriction_deleted"`

    An organization IP restriction was deleted.

  - `"org_ip_restriction_updated"`

    An organization IP restriction was updated.

  - `"org_join_proposal_decided"`

    A proposal to join a parent organization was approved or rejected.

  - `"org_join_request_approved"`

    An admin approved a join request.

  - `"org_join_request_created"`

    A user requested to join an organization.

  - `"org_join_request_dismissed"`

    An admin dismissed a join request.

  - `"org_join_request_instant_approved"`

    A join request was approved instantly.

  - `"org_join_requests_bulk_dismissed"`

    An admin dismissed join requests in bulk.

  - `"org_library_submission_created"`

    A member submitted one of their own skills or plugins for publication into the organization library.

  - `"org_library_submission_resolved"`

    A member's submission of a skill or plugin to the organization library was accepted or denied, or an accepted one finished publishing.

  - `"org_library_submission_withdrawn"`

    A pending submission to the organization library was withdrawn before any reviewer decided on it.

  - `"org_magic_link_second_factor_toggled"`

    The organization's magic link second factor was turned on or off.

  - `"org_member_avatar_removed"`

    An administrator removed another member's profile picture.

  - `"org_member_invites_disabled"`

    An admin disabled member invites for the organization.

  - `"org_member_invites_enabled"`

    An admin enabled member invites for the organization.

  - `"org_members_exported"`

    The organization's member list was exported as CSV.

  - `"org_model_default_updated"`

    An organization or role default model setting was changed by an administrator.

  - `"org_model_low_agentic_mode_updated"`

    An administrator turned efficient mode for unified Chat and Cowork on or off for an organization or a role.

  - `"org_model_router_updated"`

    An administrator turned the model router for unified Chat and Cowork on or off for an organization or a role.

  - `"org_office_agents_otlp_settings_updated"`

    The organization's Office agents OpenTelemetry monitoring export settings were updated.

  - `"org_parent_join_proposal_created"`

    A proposal to join a parent organization was created.

  - `"org_parent_search_performed"`

    A parent organization search was performed.

  - `"org_product_data_deletion_requested"`

    Deletion of a product's data for all members of the organization was requested.

  - `"org_purview_sensitivity_label_updated"`

    A Microsoft Purview sensitivity label was added to or removed from the organization's list of blocked labels.

  - `"org_security_control_attestation_updated"`

    The organization's attestation for a security control was recorded, changed, renewed or cleared by an administrator, or was ended automatically.

  - `"org_sso_add_initiated"`

    SSO setup was initiated for the organization.

  - `"org_sso_connection_activated"`

    The organization's SSO connection was activated.

  - `"org_sso_connection_deactivated"`

    The organization's SSO connection was deactivated.

  - `"org_sso_connection_deleted"`

    The organization's SSO connection was deleted.

  - `"org_sso_group_role_mappings_updated"`

    The organization's SSO group role mappings were updated.

  - `"org_sso_provisioning_mode_changed"`

    The organization's SSO provisioning mode was changed.

  - `"org_sso_scim_welcome_email_toggled"`

    The organization's welcome email for SCIM-provisioned users was turned on or off.

  - `"org_sso_seat_tier_assignment_toggled"`

    The organization's SSO seat tier assignment was turned on or off.

  - `"org_sso_seat_tier_mappings_updated"`

    The organization's SSO seat tier mappings were updated.

  - `"org_sso_toggled"`

    SSO was turned on or off for the organization.

  - `"org_sync_deleting_synchronized_files_started"`

    The organization started deleting synchronized files.

  - `"org_sync_synchronized_files_deleted"`

    The organization's synchronized files were deleted.

  - `"org_taint_added"`

    A compliance marker (taint) was added to an organization, for example the marker that records its HIPAA configuration.

  - `"org_taint_removed"`

    A compliance marker (taint) was removed from an organization.

  - `"org_user_deleted"`

    A user was removed from the organization.

  - `"org_user_invite_accepted"`

    An organization user invite was accepted.

  - `"org_user_invite_deleted"`

    An organization user invite was deleted.

  - `"org_user_invite_re_sent"`

    An organization user invite was re-sent.

  - `"org_user_invite_rejected"`

    An organization user invite was rejected.

  - `"org_user_invite_sent"`

    An organization user invite was sent.

  - `"org_user_left"`

    A user removed themselves from the organization.

  - `"org_user_shares_retained"`

    A member left or was removed from the organization while projects, skills, plugins, or chats they had shared were still shared, and those shares were kept.

  - `"org_user_trusted_devices_revoked"`

    An organization admin revoked a member's trusted devices and signed the member out of all active sessions.

  - `"org_user_viewed"`

    An organization user was viewed.

  - `"org_users_listed"`

    Organization users were listed.

  - `"org_warning_appeal_submitted"`

    A member sent Anthropic a request to review a usage policy warning.

  - `"org_work_across_apps_disabled"`

    The organization's "Let Claude work across apps" setting was turned off.

  - `"org_work_across_apps_enabled"`

    The organization's "Let Claude work across apps" setting was turned on.

  - `"org_workspace_policy_updated"`

    An organization updated its Workspace Policy. Each member is included only when the organization is enabled for it.

  - `"organization_address_updated"`

    The organization's billing or shipping address was updated.

  - `"organization_icon_deleted"`

    The organization's custom icon was deleted.

  - `"organization_icon_updated"`

    The organization's custom icon was uploaded or replaced.

  - `"owned_projects_access_restored"`

    Access to owned projects was restored.

  - `"parent_organization_centralized_management_enrolled"`

    A parent organization was enrolled in Centralized Management.

  - `"parent_organization_centralized_management_organization_updated"`

    An organization's approval of its parent organization's Centralized Management setup changed, or its administrators were reminded to approve.

  - `"parent_organization_centralized_management_setup_updated"`

    The Centralized Management setup of a parent organization changed: it was started or abandoned, its proposed administrators changed, its remaining organizations were force-approved, or it completed.

  - `"parent_organization_centralized_management_unenrolled"`

    A parent organization was unenrolled from Centralized Management.

  - `"parent_organization_child_attached"`

    An organization was attached to a parent organization.

  - `"parent_organization_child_detached"`

    An organization was detached from its parent organization.

  - `"parent_organization_member_removed"`

    A parent-organization admin role was removed from a user.

  - `"parent_organization_member_updated"`

    A parent-organization admin role was granted or changed for a user.

  - `"parent_organization_settings_updated"`

    Parent organization settings were updated.

  - `"payment_method_removed"`

    A saved payment method was removed from the organization.

  - `"payment_method_updated"`

    The organization's default payment method was updated.

  - `"pending_share_created"`

    A pending share of a project or skill was created for an email address that is not yet an organization member.

  - `"pending_share_revoked"`

    A pending share of a project or skill was revoked before the invitee joined the organization.

  - `"phone_code_sent"`

    A user requested a phone verification code.

  - `"phone_code_verified"`

    A user successfully verified their phone verification code.

  - `"platform_agent_archived"`

    An agent was archived on the API platform.

  - `"platform_agent_created"`

    An agent was created on the API platform.

  - `"platform_agent_deleted"`

    An agent was deleted from the API platform.

  - `"platform_agent_deployment_archived"`

    An agent deployment was archived on the API platform.

  - `"platform_agent_deployment_created"`

    An agent deployment was created on the API platform.

  - `"platform_agent_deployment_deleted"`

    An agent deployment was deleted from the API platform.

  - `"platform_agent_deployment_paused"`

    An agent deployment was paused on the API platform.

  - `"platform_agent_deployment_run_triggered"`

    An agent deployment was run on demand on the API platform.

  - `"platform_agent_deployment_unpaused"`

    An agent deployment was resumed on the API platform.

  - `"platform_agent_deployment_updated"`

    An agent deployment was updated on the API platform.

  - `"platform_agent_session_archived"`

    An agent session was archived on the API platform.

  - `"platform_agent_session_created"`

    An agent session was created on the API platform.

  - `"platform_agent_session_deleted"`

    An agent session was deleted from the API platform.

  - `"platform_agent_session_resource_added"`

    A resource was attached to an agent session.

  - `"platform_agent_session_resource_deleted"`

    A resource attached to an agent session was removed.

  - `"platform_agent_session_resource_updated"`

    A resource attached to an agent session was updated.

  - `"platform_agent_session_thread_archived"`

    A thread within an agent session was archived.

  - `"platform_agent_session_updated"`

    An agent session was updated on the API platform.

  - `"platform_agent_updated"`

    An agent was updated on the API platform.

  - `"platform_api_key_created"`

    An API key was created.

  - `"platform_api_key_updated"`

    An API key was updated.

  - `"platform_app_attest_authentication"`

    An attested mobile device attempted to exchange an Apple App Attest assertion for Anthropic API credentials.

  - `"platform_billing_upgraded_to_prepaid"`

    The organization's API billing was upgraded to the prepaid plan.

  - `"platform_clearance_workspace_grant_request_cleared"`

    A workspace's clearance grant request was removed.

  - `"platform_clearance_workspace_grant_request_set"`

    A workspace's clearance grant request was created or updated.

  - `"platform_clearance_workspace_program_request_cleared"`

    A workspace's clearance program assignment was removed.

  - `"platform_clearance_workspace_program_request_set"`

    A workspace's clearance program assignment was created or updated.

  - `"platform_cost_report_viewed"`

    The cost report was viewed.

  - `"platform_dream_archived"`

    A Dream (asynchronous memory-consolidation job) was archived.

  - `"platform_dream_cancelled"`

    A Dream (asynchronous memory-consolidation job) was cancelled before it completed.

  - `"platform_dream_created"`

    A Dream (asynchronous memory-consolidation job) was created.

  - `"platform_federated_authentication"`

    A federated workload identity attempted to exchange an OIDC token for Anthropic API credentials, or an OAuth app attempted to authenticate with a token from its identity provider.

  - `"platform_federation_issuer_archived"`

    An OIDC federation issuer was archived.

  - `"platform_federation_issuer_created"`

    An OIDC federation issuer was created, registering an external identity provider that federation rules can trust for workload authentication.

  - `"platform_federation_issuer_updated"`

    An OIDC federation issuer was updated.

  - `"platform_federation_rule_archived"`

    An OIDC federation rule was archived.

  - `"platform_federation_rule_created"`

    An OIDC federation rule was created, allowing tokens from a federation issuer to authenticate as a service account, a user or an OAuth app. Rules may additionally match on token claims or a condition expression, which are not included in this event.

  - `"platform_federation_rule_updated"`

    An OIDC federation rule was updated.

  - `"platform_federation_rule_workspace_added"`

    A federation rule was enabled for a workspace.

  - `"platform_federation_rule_workspace_removed"`

    A federation rule was disabled for a workspace.

  - `"platform_file_content_downloaded"`

    File content was downloaded via `GET /v1/files/{file_id}/content`.

  - `"platform_file_deleted"`

    A file was deleted via `DELETE /v1/files/{file_id}`.

  - `"platform_file_uploaded"`

    A file was uploaded via `POST /v1/files`.

  - `"platform_google_managed_project_data_controls_updated"`

    The Google-managed data controls of a Google Cloud project were updated.

  - `"platform_memory_created"`

    An agent memory document was created.

  - `"platform_memory_deleted"`

    An agent memory document was deleted.

  - `"platform_memory_store_archived"`

    An agent memory store was archived. Archived stores reject new memory writes and cannot be attached to new sessions; deletion and redaction remain permitted for privacy scrubbing.

  - `"platform_memory_store_created"`

    An agent memory store was created.

  - `"platform_memory_store_deleted"`

    An agent memory store was deleted. Memory content removal may complete asynchronously for very large stores.

  - `"platform_memory_store_updated"`

    An agent memory store's name, description, or metadata was updated.

  - `"platform_memory_updated"`

    An agent memory document's content or path was updated.

  - `"platform_memory_version_redacted"`

    A historical version of an agent memory document was redacted. Redaction scrubs the stored content of a specific version while preserving the version's existence in the history.

  - `"platform_message_batch_deleted"`

    A Message Batch, with its results, was deleted via `DELETE /v1/messages/batches/{message_batch_id}`.

  - `"platform_oauth_app_client_secret_created"`

    A client secret was created for an OAuth app, so the app can authenticate with it.

  - `"platform_oauth_app_client_secret_revoked"`

    A client secret of an OAuth app was revoked, so the app can no longer authenticate with it.

  - `"platform_oauth_app_created"`

    An OAuth app was created.

  - `"platform_oauth_app_revoked"`

    An OAuth app was revoked.

  - `"platform_oauth_app_updated"`

    An OAuth app was updated.

  - `"platform_oauth_connection_granted"`

    A member of the organization approved an OAuth app's request to connect, creating a new OAuth connection.

  - `"platform_oauth_connection_revoked"`

    An OAuth connection (the consent given to an OAuth app) was revoked, so the app can no longer get new tokens through it. Not every revocation is recorded. A revocation made by the app, or by the organization that registered the app, is recorded only in that organization, if it is recorded at all.

  - `"platform_organization_created"`

    An owner of the organization created a Claude Console organization under the same parent organization.

  - `"platform_plugin_directory_submission_created"`

    A plugin directory submission was created on the API platform. A plugin directory submission is a request to list a plugin in the public plugin directory.

  - `"platform_plugin_directory_submission_deleted"`

    A plugin directory submission was deleted on the API platform.

  - `"platform_plugin_directory_submission_updated"`

    A plugin directory submission was updated on the API platform.

  - `"platform_prepaid_credits_purchased"`

    Prepaid credits were purchased for the organization.

  - `"platform_service_account_archived"`

    A service account was archived.

  - `"platform_service_account_created"`

    A service account was created.

  - `"platform_service_account_updated"`

    A service account was updated.

  - `"platform_service_account_workspace_member_added"`

    A service account was added as a member of a workspace.

  - `"platform_service_account_workspace_member_removed"`

    A service account was removed from a workspace.

  - `"platform_service_account_workspace_member_updated"`

    A service account's workspace membership role was updated.

  - `"platform_signing_key_created"`

    A new request-signing key was registered for the organization.

  - `"platform_signing_key_deleted"`

    A signing key was permanently deleted.

  - `"platform_signing_key_rotated"`

    An in-memory signing key was rotated.

  - `"platform_skill_version_content_downloaded"`

    The content of a skill version was downloaded through the Skills API.

  - `"platform_skill_version_created"`

    A skill version was created via `POST /v1/skills/{skill_id}/versions`.

  - `"platform_skill_version_deleted"`

    A skill version was deleted via `DELETE /v1/skills/{skill_id}/versions/{version}`.

  - `"platform_spend_limit_alert_emails_updated"`

    Spend limit alert email addresses and role targets were updated for an organization.

  - `"platform_spend_limit_created"`

    An org-level fixed-dollar spend limit was created.

  - `"platform_spend_limit_deleted"`

    An org-level spend limit was removed.

  - `"platform_spend_limit_updated"`

    The amount of an org-level spend limit was changed, or the limit was snoozed or its snooze was removed.

  - `"platform_telemetry_destination_auto_disabled"`

    A telemetry destination was disabled automatically after deliveries to it failed, so no telemetry is sent to it until an administrator enables it again.

  - `"platform_telemetry_destination_created"`

    A telemetry destination was registered for the organization.

  - `"platform_telemetry_destination_deleted"`

    A telemetry destination was deleted.

  - `"platform_telemetry_destination_updated"`

    A telemetry destination's configuration was updated. This includes state changes and changes to its workspace scope (the list type, or the list itself through an update's `workspace_ids`). Workspaces that an update removed from or added to the list are also recorded as `platform_telemetry_destination_workspace_removed` and `platform_telemetry_destination_workspace_added` activities. Previous and current values are recorded only for the endpoint URL, the traces URL, the content mode, and the workspaces type.

  - `"platform_telemetry_destination_workspace_added"`

    A workspace was added to the workspace list of a telemetry destination. When the list type is "include", the destination starts to receive the spans of that workspace; when it is "exclude", the destination stops receiving them.

  - `"platform_telemetry_destination_workspace_removed"`

    A workspace was removed from the workspace list of a telemetry destination, by a change to the list or because the destination was deleted. When the list type is "include", the destination stops receiving the spans of that workspace; when it is "exclude", the destination receives them again unless the destination was deleted.

  - `"platform_usage_report_claude_code_viewed"`

    The Claude Code usage report was viewed.

  - `"platform_usage_report_messages_viewed"`

    The messages usage report was viewed.

  - `"platform_user_profile_deleted"`

    A user profile was deleted.

  - `"platform_user_profile_google_managed_data_controls_updated"`

    The Google-managed data controls of a user profile were updated.

  - `"platform_vault_archived"`

    A vault was archived on the API platform. Credentials stored in the vault were archived with it.

  - `"platform_vault_created"`

    A vault was created on the API platform. Vaults are workspace-scoped containers that store credentials that agents use to access external tools.

  - `"platform_vault_credential_archived"`

    A vault credential was archived on the API platform.

  - `"platform_vault_credential_created"`

    A credential was added to a vault on the API platform.

  - `"platform_vault_credential_deleted"`

    A vault credential was permanently deleted on the API platform.

  - `"platform_vault_credential_updated"`

    A vault credential's settings were updated on the API platform.

  - `"platform_vault_deleted"`

    A vault was permanently deleted on the API platform. Credentials stored in the vault were deleted with it.

  - `"platform_vault_updated"`

    A vault's settings were updated on the API platform.

  - `"platform_webhook_endpoint_created"`

    A webhook endpoint was created.

  - `"platform_webhook_endpoint_deleted"`

    A webhook endpoint was deleted.

  - `"platform_webhook_endpoint_secret_updated"`

    A webhook endpoint's signing secret was rotated. The previous secret was invalidated immediately.

  - `"platform_webhook_endpoint_updated"`

    A webhook endpoint's configuration was updated.

  - `"platform_workspace_anthropic_human_review_updated"`

    The Anthropic human review setting of a workspace was enabled or disabled.

  - `"platform_workspace_archived"`

    A workspace was archived.

  - `"platform_workspace_created"`

    A workspace was created.

  - `"platform_workspace_external_storage_attached"`

    External Storage was attached to a workspace. Once the attachment takes effect, the prompts and completions Anthropic retains from the workspace go to the storage's bucket.

  - `"platform_workspace_external_storage_detached"`

    External Storage was detached from a workspace, by an update that cleared or changed the workspace's storage, or by archiving the workspace.

  - `"platform_workspace_inference_data_retention_disabled"`

    The zero data retention override was disabled for a workspace.

  - `"platform_workspace_inference_data_retention_enabled"`

    The zero data retention override was enabled for a workspace.

  - `"platform_workspace_member_added"`

    A member was added to a workspace.

  - `"platform_workspace_member_removed"`

    A member was removed from a workspace.

  - `"platform_workspace_member_updated"`

    A workspace member was updated.

  - `"platform_workspace_member_viewed"`

    A workspace member was viewed.

  - `"platform_workspace_members_listed"`

    Workspace members were listed.

  - `"platform_workspace_rate_limit_deleted"`

    A workspace rate limit was deleted.

  - `"platform_workspace_rate_limit_updated"`

    A workspace rate limit was created or updated.

  - `"platform_workspace_updated"`

    A workspace was updated.

  - `"platform_workspace_user_profile_attached"`

    A user profile was attached to a workspace, so that inference requests served by the workspace must name that profile.

  - `"plugin_installation_preference_updated"`

    An org admin changed the installation preference for a plugin.

  - `"prepaid_auto_recharge_disabled"`

    Auto-recharge was disabled for a prepaid API organization.

  - `"prepaid_auto_recharge_updated"`

    Auto-recharge settings were updated for a prepaid API organization.

  - `"prepaid_extra_usage_auto_reload_disabled"`

    Prepaid usage credit auto-reload was disabled.

  - `"prepaid_extra_usage_auto_reload_enabled"`

    Prepaid usage credit auto-reload was enabled.

  - `"prepaid_extra_usage_auto_reload_settings_updated"`

    Prepaid usage credit auto-reload settings were updated.

  - `"primary_owner_transferred"`

    The primary owner role was transferred to another member of the organization.

  - `"rbac_role_assigned"`

    An admin assigned an RBAC custom role to a principal.

  - `"rbac_role_created"`

    An admin created an RBAC custom role.

  - `"rbac_role_deleted"`

    An admin deleted an RBAC custom role.

  - `"rbac_role_grant_updated"`

    An admin requested or removed a capability grant for an RBAC custom role.

    This activity records the admin's change to the role. Whether the grant is
    currently in effect on the role is reported separately.

  - `"rbac_role_permission_added"`

    A permission was added to an RBAC custom role.

    A request records one activity per permission it asks to add, including any
    the role already had, so a retry still leaves a complete audit record.

  - `"rbac_role_permission_removed"`

    A permission was removed from an RBAC custom role.

    A request records one activity per permission it asks to remove, including
    any the role already lacked, so a retry still leaves a complete audit
    record.

  - `"rbac_role_unassigned"`

    An admin unassigned an RBAC custom role from a principal.

  - `"rbac_role_updated"`

    An admin updated an RBAC custom role.

  - `"role_assignment_granted"`

    A role assignment was granted.

  - `"role_assignment_revoked"`

    A role assignment was revoked.

  - `"scim_user_created"`

    A SCIM user was provisioned.

  - `"scim_user_deleted"`

    A SCIM user was deleted.

  - `"scim_user_updated"`

    A SCIM user was updated.

  - `"scoped_api_key_deleted"`

    A scoped API key was deleted.

  - `"scoped_api_key_updated"`

    A scoped API key was renamed or its activation state changed.

  - `"seat_tier_changes_cancelled"`

    Scheduled seat tier downgrades were cancelled.

  - `"seat_tiers_purchased"`

    Seat tiers were purchased or upgraded on a subscription.

  - `"service_created"`

    An organization service was explicitly created.

  - `"service_deleted"`

    An organization service was deleted.

  - `"service_key_created"`

    A new organization service key was created.

  - `"service_key_revoked"`

    An organization service key was revoked.

  - `"session_revoked"`

    A user revoked a specific session.

  - `"session_share_accessed"`

    A session share was accessed.

  - `"session_share_created"`

    A session share was created.

  - `"session_share_revoked"`

    A session share was revoked.

  - `"slack_workspace_claim_revoked"`

    A Slack workspace or Enterprise Grid organization was disconnected from the organization for Claude in Slack.

  - `"slack_workspace_claimed"`

    A Slack workspace or Enterprise Grid organization was connected to the organization for Claude in Slack.

  - `"social_login_succeeded"`

    A user successfully signed in with a social identity provider (Google, Apple, or Microsoft).

  - `"sso_login_failed"`

    An SSO sign-in attempt failed.

  - `"sso_login_initiated"`

    A user started an SSO sign-in flow.

  - `"sso_login_succeeded"`

    A user successfully signed in with SSO.

  - `"sso_second_factor_magic_link"`

    An SSO second-factor magic link was used.

  - `"step_up_authentication_failed"`

    An additional identity check failed.

  - `"step_up_authentication_succeeded"`

    The user completed an additional identity check to confirm a sensitive action.

  - `"step_up_credential_enrolled"`

    A user enrolled a passkey for confirming sensitive actions on their account.

  - `"step_up_credential_revoked"`

    A passkey for confirming sensitive actions was removed from a user's account.

  - `"subscription_cancellation_scheduled"`

    A subscription cancellation was scheduled for the end of the billing period.

  - `"subscription_quantity_updated"`

    The contracted seat quantity of a subscription was updated.

  - `"subscription_renewed"`

    A subscription was renewed.

  - `"subscription_resumed"`

    A scheduled subscription cancellation was reversed.

  - `"subscription_started"`

    A new subscription was created (Team or Enterprise).

  - `"subscription_upgraded"`

    A subscription plan was upgraded (e.g. Team to Enterprise).

  - `"trusted_device_credential_rotated"`

    The identity-verification credential of a trusted device was rotated to a new key.

  - `"trusted_device_enrolled"`

    A device was enrolled as a trusted device for the user's account. Trusted devices can be used to confirm the user's identity for sensitive actions.

  - `"trusted_device_revoked"`

    A trusted device was removed from the user's account.

  - `"tunnel_archived"`

    An MCP tunnel was archived.

  - `"tunnel_certificate_added"`

    An inner-TLS CA certificate was added to a tunnel.

  - `"tunnel_certificate_revoked"`

    An inner-TLS CA certificate was revoked from a tunnel.

  - `"tunnel_created"`

    An MCP tunnel was created.

  - `"tunnel_token_minted"`

    An access token for MCP tunnels was created.

  - `"tunnel_token_revealed"`

    The Cloudflare connector secret for a tunnel was revealed to the caller.

  - `"tunnel_token_revoked"`

    An access token for MCP tunnels was revoked.

  - `"tunnel_token_rotated"`

    The Cloudflare connector secret for a tunnel was rotated.

    `tunnel_token_id` is the ID of the *newly issued* token. The rotation
    invalidates the previous token, and its ID is not recorded here.

  - `"two_step_verification_method_added"`

    A two-step verification method was added to a user's account.

  - `"two_step_verification_method_removed"`

    A two-step verification method was removed from a user's account.

  - `"user_consent_recorded"`

    A user granted consent for a specific entity (e.g. consumer health consent for an MCP server).

  - `"user_consent_revoked"`

    A user revoked previously granted consent for a specific entity.

  - `"user_logged_out"`

    A user signed out of one or all sessions.

  - `"verification_evidence_submitted"`

    Verification evidence was submitted for an organization's verification.

  - `"verification_portal_account_linked"`

    An account was linked to the organization in the Verification Portal.

  - `"verification_portal_account_unlinked"`

    An account that had been linked in the Verification Portal was unlinked from the organization.

  - `"verification_program_application_created"`

    An organization applied to a verification program.

  - `"verification_program_role_invite_sent"`

    A person was invited by email to hold a role in the organization's verification program.

  - `"workspace_member_spend_limit_created"`

    A per-member or workspace-default Claude Code spend limit was created.

  - `"workspace_member_spend_limit_deleted"`

    A per-member or workspace-default Claude Code spend limit was deleted.

  - `"workspace_member_spend_limit_updated"`

    A per-member Claude Code spend limit amount was updated.

  - `"workspace_spend_limit_alert_emails_updated"`

    Spend limit alert email recipients were updated for a workspace.

  - `"workspace_spend_limit_created"`

    A workspace-level API spend limit was created.

  - `"workspace_spend_limit_deleted"`

    A workspace-level API spend limit was deleted.

  - `"workspace_spend_limit_updated"`

    The amount of a workspace-level API spend limit was changed.

- `limit: optional number`

  Maximum number of activities to return per page (default: 100, max: 5000).

  default: 100, minimum: 1, maximum: 5000

- `order: optional "asc" or "desc"`

  Sort direction by `created_at`. `desc` (default) returns the newest activities first; `asc` returns the oldest first, for incremental sync. `after_id` and `before_id` are relative to this order.

  Activities become queryable after a short asynchronous ingestion delay. When you use `asc` with `after_id` for incremental sync, late-arriving activities with timestamps behind the cursor are skipped. Consumers that need at-least-once delivery should periodically re-poll an overlap window via `created_at.gte` and deduplicate by `id`.

  default: desc

  - `"asc"`

  - `"desc"`

- `"organization_ids[]": optional array of string`

  Filter activities by organization IDs (accepts `org_...` or organization UUID, up to 20). Enumerate IDs via `GET /v1/compliance/organizations`.

- `"user_ids[]": optional array of string`

  Alias for `actor_ids[]`, for consistency with other compliance routes. If both are provided, the lists are merged.
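
The overlap re-poll described under `order` can be sketched as follows. This is a minimal sketch, not an official client. It pages until `has_more` is `false`, starts each poll a little before the previous one began, and deduplicates by `id`. The `fetch_page` callable, the function names, and the 10-minute overlap are hypothetical. The response's `last_id` is passed as `after_id` on the next request.

```python
from datetime import datetime, timedelta
from typing import Callable, Iterator

# Hypothetical: takes query parameters and returns one decoded JSON page.
FetchPage = Callable[[dict], dict]


def iter_activities(fetch_page: FetchPage, params: dict) -> Iterator[dict]:
    """Yield activities from every page until `has_more` is false."""
    params = dict(params)
    while True:
        page = fetch_page(dict(params))
        yield from page.get("data") or []
        # A short page does not mean the end, so rely only on `has_more`.
        if not page.get("has_more"):
            return
        # Pass the response's `last_id` as `after_id` on the next request.
        params["after_id"] = page["last_id"]


def poll_with_overlap(
    fetch_page: FetchPage,
    previous_poll_started: datetime,
    seen_ids: set,
    overlap: timedelta = timedelta(minutes=10),  # hypothetical window size
) -> list:
    """Return unseen activities, re-reading a window to catch late arrivals."""
    params = {
        "order": "asc",
        "created_at.gte": (previous_poll_started - overlap).isoformat(),
    }
    fresh = []
    for activity in iter_activities(fetch_page, params):
        # Deduplicate by `id`.
        if activity["id"] not in seen_ids:
            seen_ids.add(activity["id"])
            fresh.append(activity)
    return fresh
```

Pass a timezone-aware `datetime` so the timestamp includes an offset, and persist `seen_ids` between runs. The overlap only helps if it is longer than the ingestion delay you observe.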

## Headers

- `"anthropic-version": string`

  The version of the Claude API to use. Send an available version on every request. A request that sends any other value, including an empty one, returns a 400 error. This endpoint treats a request that omits this header as version `2023-06-01`; some other Compliance API endpoints return a 400 error instead.

  See [API versions](https://platform.claude.com/docs/en/api/versioning?sdk=http) for the available versions.

- `"x-api-key": optional string`
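
To show how the headers and query parameters fit together, here is a minimal sketch that builds (but does not send) a request. The `build_request` helper is hypothetical, and each array value is encoded as a repeated `name[]` key; the bounds on `limit` and `organization_ids[]` come from the parameter descriptions on this page.

```python
from urllib.parse import urlencode
from urllib.request import Request

BASE_URL = "https://api.anthropic.com"


def build_request(api_key, activity_types=(), organization_ids=(),
                  limit=100, order="desc"):
    """Hypothetical helper: build a GET request for the activities feed."""
    if not 1 <= limit <= 5000:
        raise ValueError("limit must be between 1 and 5000")
    if len(organization_ids) > 20:
        raise ValueError("at most 20 organization IDs are accepted")

    # Each array value is sent as a repeated `name[]` key.
    pairs = [("limit", limit), ("order", order)]
    pairs += [("activity_types[]", value) for value in activity_types]
    pairs += [("organization_ids[]", value) for value in organization_ids]

    return Request(
        f"{BASE_URL}/v1/compliance/activities?{urlencode(pairs)}",
        # Send the version explicitly instead of relying on the fallback.
        headers={"anthropic-version": "2026-10-21", "x-api-key": api_key},
        method="GET",
    )
```

Pass the result to `urllib.request.urlopen` to send it. Setting `anthropic-version` explicitly keeps the same code usable on Compliance API endpoints that reject a missing header.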

## Returns
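
Activities and their `actor` objects both use a `type` field to identify their variant. As a minimal sketch, the code below branches on the actor's `type` to produce a short label. The `type` values and field names come from the schemas in this section; the `describe_actor` helper, the label format, and the choice of which field best identifies each actor are assumptions.

```python
# Assumption: the field chosen here is a reasonable identifier for each actor.
ACTOR_ID_FIELD = {
    "api_actor": "api_key_id",
    "user_actor": "user_id",
    "unauthenticated_user_actor": "unauthenticated_email_address",
    "anthropic_actor": "email_address",
    "system_actor": "service",
    "agent_actor": "agent_id",
    "admin_api_key_actor": "admin_api_key_id",
    "service_account_actor": "service_account_id",
    "scim_directory_sync_actor": "directory_id",
    "federated_identity_actor": "subject",
    "federated_actor": "subject",
    "attested_device_actor": "external_client_id",
}


def describe_actor(activity: dict) -> str:
    """Hypothetical helper: return a `type:identifier` label for the actor."""
    actor = activity.get("actor") or {}
    actor_type = actor.get("type", "unknown")
    field = ACTOR_ID_FIELD.get(actor_type)
    # Some identifier fields are optional or null; fall back to the type alone.
    value = actor.get(field) if field else None
    return f"{actor_type}:{value}" if value else actor_type
```

An unrecognized actor `type` falls back to the type name instead of raising an error, so one unexpected record does not stop a sync.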

- `data: optional array of AbuseDecisionReceived or AccountDeleted or AccountMigrationCompleted or 711 more`

  List of activity records. Each element's `type` field identifies which activity it is and which additional fields are present.

  - `AbuseDecisionReceived object`

    An external anti-abuse service reported a consequential decision about a sign-in or sign-up attempt.

    - `type: optional "abuse_decision_received"`

      default: abuse_decision_received

    - `actor: APIActor or UserActor or UnauthenticatedUserActor or 9 more`

      - `APIActor object`

        - `type: optional "api_actor"`

          default: api_actor

        - `api_key_id: string`

        - `ip_address: string`

        - `user_agent: string`

      - `UserActor object`

        - `type: optional "user_actor"`

          default: user_actor

        - `email_address: string`

          format: email

        - `ip_address: string`

        - `user_agent: string`

        - `user_id: string`

      - `UnauthenticatedUserActor object`

        - `type: optional "unauthenticated_user_actor"`

          default: unauthenticated_user_actor

        - `ip_address: string`

        - `user_agent: string`

        - `unauthenticated_email_address: optional string or null`

          format: email

      - `AnthropicActor object`

        - `type: optional "anthropic_actor"`

          default: anthropic_actor

        - `email_address: optional string or null`

          format: email

      - `SystemActor object`

        Automated background processing performed by Anthropic systems, acting
        without a user or customer credential.

        - `type: optional "system_actor"`

          default: system_actor

        - `service: optional string or null`

          Name of the automated process that performed the action, when known.

      - `AgentActor object`

        An agent acting under its own identity rather than a user's.

        - `type: optional "agent_actor"`

          default: agent_actor

        - `agent_id: string`

          The agent's ID, such as "cagt_01HX...".

      - `AdminAPIKeyActor object`

        - `type: optional "admin_api_key_actor"`

          default: admin_api_key_actor

        - `admin_api_key_id: string`

        - `ip_address: string`

        - `user_agent: string`

      - `ServiceAccountActor object`

        - `type: optional "service_account_actor"`

          default: service_account_actor

        - `ip_address: string`

        - `service_account_id: string`

        - `user_agent: string`

      - `ScimDirectorySyncActor object`

        - `type: optional "scim_directory_sync_actor"`

          default: scim_directory_sync_actor

        - `directory_id: string`

        - `workos_event_id: string`

        - `idp_connection_type: optional string or null`

      - `FederatedIdentityActor object`

        A federated external workload authenticated via a verified OIDC token.

        Carries the verified issuer, subject, and audience claims from the
        presented JWT.

        - `type: optional "federated_identity_actor"`

          default: federated_identity_actor

        - `issuer: string`

        - `subject: string`

        - `audience: optional array of string`

        - `ip_address: optional string or null`

        - `user_agent: optional string or null`

      - `FederatedActor object`

        An external identity asserted by a trusted provider (a cloud-provider
        gateway or a customer-registered federation issuer), acting without an
        Anthropic-provisioned account or service account.

        - `type: optional "federated_actor"`

          default: federated_actor

        - `provider: Aws or Azure or Gcp or Oidc`

          - `Aws object`

            Asserting party: the AWS account the organization is bound to.

            - `type: optional "aws"`

              default: aws

            - `account_id: string`

            - `signed_principal: string`

              The AWS-signed ARN of the IAM principal that requested the token.

          - `Azure object`

            Asserting party: the Azure subscription the organization is bound to.

            - `type: optional "azure"`

              default: azure

            - `subscription_id: string`

          - `Gcp object`

            Asserting party: the GCP project the organization is bound to.

            - `type: optional "gcp"`

              default: gcp

            - `project_number: string`

          - `Oidc object`

            Asserting party: a customer-registered OIDC federation issuer.

            - `type: optional "oidc"`

              default: oidc

            - `issuer: optional string or null`

              The federation issuer's URL. Null when the presented credential failed verification.

        - `ip_address: optional string or null`

        - `subject: optional string or null`

          The provider's verified identifier for the caller; its form depends on the provider.

        - `user_agent: optional string or null`

      - `AttestedDeviceActor object`

        An attested mobile device authenticated via Apple App Attest.

        - `type: optional "attested_device_actor"`

          default: attested_device_actor

        - `external_client_id: string`

        - `kid_hash: string`

        - `ip_address: optional string or null`

        - `user_agent: optional string or null`

    - `decision: "blocked" or "unspecified"`

      The decision applied to the session.

      - `"blocked"`

      - `"unspecified"`

    - `id: optional string`

      Unique identifier for the activity, e.g. `activity_abcd1234`.

    - `abuse_session_id: optional string or null`

      The anti-abuse service's opaque session identifier for correlation.

    - `created_at: optional string`

      When this activity occurred.

      format: date-time

    - `organization_id: optional string or null`

      ID of the organization this activity is associated with.

    - `organization_uuid: optional string or null`

      UUID of the organization where the activity occurred. Null when the activity is not tied to an organization (for example, login and logout events or calls to the Compliance API).

  - `AccountDeleted object`

    User-initiated self-service account deletion.

    - `type: optional "account_deleted"`

      default: account_deleted

    - `actor: APIActor or UserActor or UnauthenticatedUserActor or 9 more`

      - `APIActor object`

        - `type: optional "api_actor"`

          default: api_actor

        - `api_key_id: string`

        - `ip_address: string`

        - `user_agent: string`

      - `UserActor object`

        - `type: optional "user_actor"`

          default: user_actor

        - `email_address: string`

          format: email

        - `ip_address: string`

        - `user_agent: string`

        - `user_id: string`

      - `UnauthenticatedUserActor object`

        - `type: optional "unauthenticated_user_actor"`

          default: unauthenticated_user_actor

        - `ip_address: string`

        - `user_agent: string`

        - `unauthenticated_email_address: optional string or null`

          format: email

      - `AnthropicActor object`

        - `type: optional "anthropic_actor"`

          default: anthropic_actor

        - `email_address: optional string or null`

          format: email

      - `SystemActor object`

        Automated background processing performed by Anthropic systems, acting
        without a user or customer credential.

        - `type: optional "system_actor"`

          default: system_actor

        - `service: optional string or null`

          Name of the automated process that performed the action, when known.

      - `AgentActor object`

        An agent acting under its own identity rather than a user's.

        - `type: optional "agent_actor"`

          default: agent_actor

        - `agent_id: string`

          The agent's ID, such as "cagt_01HX...".

      - `AdminAPIKeyActor object`

        - `type: optional "admin_api_key_actor"`

          default: admin_api_key_actor

        - `admin_api_key_id: string`

        - `ip_address: string`

        - `user_agent: string`

      - `ServiceAccountActor object`

        - `type: optional "service_account_actor"`

          default: service_account_actor

        - `ip_address: string`

        - `service_account_id: string`

        - `user_agent: string`

      - `ScimDirectorySyncActor object`

        - `type: optional "scim_directory_sync_actor"`

          default: scim_directory_sync_actor

        - `directory_id: string`

        - `workos_event_id: string`

        - `idp_connection_type: optional string or null`

      - `FederatedIdentityActor object`

        A federated external workload authenticated via a verified OIDC token.

        Carries the verified issuer, subject, and audience claims from the
        presented JWT.

        - `type: optional "federated_identity_actor"`

          default: federated_identity_actor

        - `issuer: string`

        - `subject: string`

        - `audience: optional array of string`

        - `ip_address: optional string or null`

        - `user_agent: optional string or null`

      - `FederatedActor object`

        An external identity asserted by a trusted provider (a cloud-provider
        gateway or a customer-registered federation issuer), acting without an
        Anthropic-provisioned account or service account.

        - `type: optional "federated_actor"`

          default: federated_actor

        - `provider: Aws or Azure or Gcp or Oidc`

          - `Aws object`

            Asserting party: the AWS account the organization is bound to.

            - `type: optional "aws"`

              default: aws

            - `account_id: string`

            - `signed_principal: string`

              The AWS-signed ARN of the IAM principal that requested the token.

          - `Azure object`

            Asserting party: the Azure subscription the organization is bound to.

            - `type: optional "azure"`

              default: azure

            - `subscription_id: string`

          - `Gcp object`

            Asserting party: the GCP project the organization is bound to.

            - `type: optional "gcp"`

              default: gcp

            - `project_number: string`

          - `Oidc object`

            Asserting party: a customer-registered OIDC federation issuer.

            - `type: optional "oidc"`

              default: oidc

            - `issuer: optional string or null`

              The federation issuer's URL. Null when the presented credential failed verification.

        - `ip_address: optional string or null`

        - `subject: optional string or null`

          The provider's verified identifier for the caller; its form depends on the provider.

        - `user_agent: optional string or null`

      - `AttestedDeviceActor object`

        An attested mobile device authenticated via Apple App Attest.

        - `type: optional "attested_device_actor"`

          default: attested_device_actor

        - `external_client_id: string`

        - `kid_hash: string`

        - `ip_address: optional string or null`

        - `user_agent: optional string or null`

    - `id: optional string`

      Unique identifier for the activity, e.g. `activity_abcd1234`.

    - `created_at: optional string`

      When this activity occurred.

      format: date-time

    - `organization_id: optional string or null`

      ID of the organization this activity is associated with.

    - `organization_uuid: optional string or null`

      UUID of the organization where the activity occurred. Null when the activity is not tied to an organization (for example, login and logout events or calls to the Compliance API).

  - `AccountMigrationCompleted object`

    A personal Claude account's migration into the organization finished: the migrated data is now part of the organization.

    - `type: optional "account_migration_completed"`

      default: account_migration_completed

    - `account_migration_id: string`

      Tagged ID of the migration, e.g. "amig_...", matching the `account_migration_started` activity that opened it.

    - `actor: APIActor or UserActor or UnauthenticatedUserActor or 9 more`

      - `APIActor object`

        - `type: optional "api_actor"`

          default: api_actor

        - `api_key_id: string`

        - `ip_address: string`

        - `user_agent: string`

      - `UserActor object`

        - `type: optional "user_actor"`

          default: user_actor

        - `email_address: string`

          format: email

        - `ip_address: string`

        - `user_agent: string`

        - `user_id: string`

      - `UnauthenticatedUserActor object`

        - `type: optional "unauthenticated_user_actor"`

          default: unauthenticated_user_actor

        - `ip_address: string`

        - `user_agent: string`

        - `unauthenticated_email_address: optional string or null`

          format: email

      - `AnthropicActor object`

        - `type: optional "anthropic_actor"`

          default: anthropic_actor

        - `email_address: optional string or null`

          format: email

      - `SystemActor object`

        Automated background processing performed by Anthropic systems, acting
        without a user or customer credential.

        - `type: optional "system_actor"`

          default: system_actor

        - `service: optional string or null`

          Name of the automated process that performed the action, when known.

      - `AgentActor object`

        An agent acting under its own identity rather than a user's.

        - `type: optional "agent_actor"`

          default: agent_actor

        - `agent_id: string`

          The agent's ID, such as "cagt_01HX...".

      - `AdminAPIKeyActor object`

        - `type: optional "admin_api_key_actor"`

          default: admin_api_key_actor

        - `admin_api_key_id: string`

        - `ip_address: string`

        - `user_agent: string`

      - `ServiceAccountActor object`

        - `type: optional "service_account_actor"`

          default: service_account_actor

        - `ip_address: string`

        - `service_account_id: string`

        - `user_agent: string`

      - `ScimDirectorySyncActor object`

        - `type: optional "scim_directory_sync_actor"`

          default: scim_directory_sync_actor

        - `directory_id: string`

        - `workos_event_id: string`

        - `idp_connection_type: optional string or null`

      - `FederatedIdentityActor object`

        A federated external workload authenticated via a verified OIDC token.

        Carries the verified issuer, subject, and audience claims from the
        presented JWT.

        - `type: optional "federated_identity_actor"`

          default: federated_identity_actor

        - `issuer: string`

        - `subject: string`

        - `audience: optional array of string`

        - `ip_address: optional string or null`

        - `user_agent: optional string or null`

      - `FederatedActor object`

        An external identity asserted by a trusted provider (a cloud-provider
        gateway or a customer-registered federation issuer), acting without an
        Anthropic-provisioned account or service account.

        - `type: optional "federated_actor"`

          default: federated_actor

        - `provider: Aws or Azure or Gcp or Oidc`

          - `Aws object`

            Asserting party: the AWS account the organization is bound to.

            - `type: optional "aws"`

              default: aws

            - `account_id: string`

            - `signed_principal: string`

              The AWS-signed ARN of the IAM principal that requested the token.

          - `Azure object`

            Asserting party: the Azure subscription the organization is bound to.

            - `type: optional "azure"`

              default: azure

            - `subscription_id: string`

          - `Gcp object`

            Asserting party: the GCP project the organization is bound to.

            - `type: optional "gcp"`

              default: gcp

            - `project_number: string`

          - `Oidc object`

            Asserting party: a customer-registered OIDC federation issuer.

            - `type: optional "oidc"`

              default: oidc

            - `issuer: optional string or null`

              The federation issuer's URL. Null when the presented credential failed verification.

        - `ip_address: optional string or null`

        - `subject: optional string or null`

          The provider's verified identifier for the caller; its form depends on the provider.

        - `user_agent: optional string or null`

      - `AttestedDeviceActor object`

        An attested mobile device authenticated via Apple App Attest.

        - `type: optional "attested_device_actor"`

          default: attested_device_actor

        - `external_client_id: string`

        - `kid_hash: string`

        - `ip_address: optional string or null`

        - `user_agent: optional string or null`

    - `id: optional string`

      Unique identifier for the activity, e.g. "activity_abcd1234".

    - `created_at: optional string`

      When this activity occurred.

      format: date-time

    - `migrated_user_email: optional string or null`

      Email address of the user whose personal account was migrated, when known.

    - `migrated_user_id: optional string or null`

      Tagged ID of the user whose personal account was migrated, e.g. "user_...", when known.

    - `organization_id: optional string or null`

      ID of the organization this activity is associated with.

    - `organization_uuid: optional string or null`

      UUID of the organization where the activity occurred. Null when the activity is not tied to an organization (for example, login and logout events or calls to the Compliance API).
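
    The `actor` field is a union distinguished by `type`, and `federated_actor` nests a second union in `provider`. A minimal sketch of reducing an actor to one display label (the schema marks `type` optional with a default). The types keep only identifying fields; `actorLabel`, `providerLabel`, the label formats, and the sample values are hypothetical.

    ```typescript
    // `type` is optional in the schema. Types are trimmed to identifying fields.
    type Provider =
      | { type?: "aws"; account_id: string; signed_principal: string }
      | { type?: "azure"; subscription_id: string }
      | { type?: "gcp"; project_number: string }
      | { type?: "oidc"; issuer?: string | null };

    type Actor =
      | { type?: "api_actor"; api_key_id: string }
      | { type?: "user_actor"; email_address: string }
      | { type?: "unauthenticated_user_actor"; unauthenticated_email_address?: string | null }
      | { type?: "anthropic_actor"; email_address?: string | null }
      | { type?: "system_actor"; service?: string | null }
      | { type?: "agent_actor"; agent_id: string }
      | { type?: "admin_api_key_actor"; admin_api_key_id: string }
      | { type?: "service_account_actor"; service_account_id: string }
      | { type?: "scim_directory_sync_actor"; directory_id: string }
      | { type?: "federated_identity_actor"; issuer: string; subject: string }
      | { type?: "federated_actor"; provider: Provider; subject?: string | null }
      | { type?: "attested_device_actor"; external_client_id: string };

    // Hypothetical helper: names the party that asserted a federated identity.
    function providerLabel(p: Provider): string {
      switch (p.type) {
        case "aws": return `aws:${p.account_id}`;
        case "azure": return `azure:${p.subscription_id}`;
        case "gcp": return `gcp:${p.project_number}`;
        // The issuer is null when the credential failed verification.
        case "oidc": return `oidc:${p.issuer ?? "no-verified-issuer"}`;
        default: return "unknown-provider";
      }
    }

    // Hypothetical helper: picks the most identifying field for each actor type.
    function actorLabel(a: Actor): string {
      switch (a.type) {
        case "api_actor": return a.api_key_id;
        case "user_actor": return a.email_address;
        case "unauthenticated_user_actor":
          return a.unauthenticated_email_address ?? "unauthenticated";
        case "anthropic_actor": return a.email_address ?? "anthropic";
        case "system_actor": return a.service ?? "system";
        case "agent_actor": return a.agent_id;
        case "admin_api_key_actor": return a.admin_api_key_id;
        case "service_account_actor": return a.service_account_id;
        case "scim_directory_sync_actor": return a.directory_id;
        case "federated_identity_actor": return `${a.issuer}#${a.subject}`;
        case "federated_actor":
          return `${providerLabel(a.provider)}#${a.subject ?? "no-subject"}`;
        case "attested_device_actor": return a.external_client_id;
        // Fallback for any type this sketch does not recognize.
        default: return "unknown-actor";
      }
    }

    // Hypothetical sample value.
    console.log(actorLabel({ type: "system_actor", service: null })); // prints "system"
    ```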

  - `AccountMigrationFailed object`

    A personal Claude account's migration into the organization did not complete.

    - `type: optional "account_migration_failed"`

      default: account_migration_failed

    - `account_migration_id: string`

      Tagged ID of the migration, e.g. "amig_...". It matches the `account_migration_started` activity that opened the migration, if one was recorded. A later retry is a new migration with its own ID.

    - `actor: APIActor or UserActor or UnauthenticatedUserActor or 9 more`

      - `APIActor object`

        - `type: optional "api_actor"`

          default: api_actor

        - `api_key_id: string`

        - `ip_address: string`

        - `user_agent: string`

      - `UserActor object`

        - `type: optional "user_actor"`

          default: user_actor

        - `email_address: string`

          format: email

        - `ip_address: string`

        - `user_agent: string`

        - `user_id: string`

      - `UnauthenticatedUserActor object`

        - `type: optional "unauthenticated_user_actor"`

          default: unauthenticated_user_actor

        - `ip_address: string`

        - `user_agent: string`

        - `unauthenticated_email_address: optional string or null`

          format: email

      - `AnthropicActor object`

        - `type: optional "anthropic_actor"`

          default: anthropic_actor

        - `email_address: optional string or null`

          format: email

      - `SystemActor object`

        Automated background processing performed by Anthropic systems, acting
        without a user or customer credential.

        - `type: optional "system_actor"`

          default: system_actor

        - `service: optional string or null`

          Name of the automated process that performed the action, when known.

      - `AgentActor object`

        An agent acting under its own identity rather than a user's.

        - `type: optional "agent_actor"`

          default: agent_actor

        - `agent_id: string`

          The agent's ID, such as "cagt_01HX...".

      - `AdminAPIKeyActor object`

        - `type: optional "admin_api_key_actor"`

          default: admin_api_key_actor

        - `admin_api_key_id: string`

        - `ip_address: string`

        - `user_agent: string`

      - `ServiceAccountActor object`

        - `type: optional "service_account_actor"`

          default: service_account_actor

        - `ip_address: string`

        - `service_account_id: string`

        - `user_agent: string`

      - `ScimDirectorySyncActor object`

        - `type: optional "scim_directory_sync_actor"`

          default: scim_directory_sync_actor

        - `directory_id: string`

        - `workos_event_id: string`

        - `idp_connection_type: optional string or null`

      - `FederatedIdentityActor object`

        A federated external workload authenticated via a verified OIDC token.

        Carries the verified issuer, subject, and audience claims from the
        presented JWT.

        - `type: optional "federated_identity_actor"`

          default: federated_identity_actor

        - `issuer: string`

        - `subject: string`

        - `audience: optional array of string`

        - `ip_address: optional string or null`

        - `user_agent: optional string or null`

      - `FederatedActor object`

        An external identity asserted by a trusted provider (a cloud-provider
        gateway or a customer-registered federation issuer), acting without an
        Anthropic-provisioned account or service account.

        - `type: optional "federated_actor"`

          default: federated_actor

        - `provider: Aws or Azure or Gcp or Oidc`

          - `Aws object`

            Asserting party: the AWS account the organization is bound to.

            - `type: optional "aws"`

              default: aws

            - `account_id: string`

            - `signed_principal: string`

              The AWS-signed ARN of the IAM principal that requested the token.

          - `Azure object`

            Asserting party: the Azure subscription the organization is bound to.

            - `type: optional "azure"`

              default: azure

            - `subscription_id: string`

          - `Gcp object`

            Asserting party: the GCP project the organization is bound to.

            - `type: optional "gcp"`

              default: gcp

            - `project_number: string`

          - `Oidc object`

            Asserting party: a customer-registered OIDC federation issuer.

            - `type: optional "oidc"`

              default: oidc

            - `issuer: optional string or null`

              The federation issuer's URL. Null when the presented credential failed verification.

        - `ip_address: optional string or null`

        - `subject: optional string or null`

          The provider's verified identifier for the caller; its form depends on the provider.

        - `user_agent: optional string or null`

      - `AttestedDeviceActor object`

        An attested mobile device authenticated via Apple App Attest.

        - `type: optional "attested_device_actor"`

          default: attested_device_actor

        - `external_client_id: string`

        - `kid_hash: string`

        - `ip_address: optional string or null`

        - `user_agent: optional string or null`

    - `id: optional string`

      Unique identifier for the activity, e.g. "activity_abcd1234".

    - `created_at: optional string`

      When this activity occurred.

      format: date-time

    - `failure_reasons: optional array of "already_member_of_target" or "already_migrating" or "anthropic_staff_action" or 12 more`

      Why the migration did not complete, each reason listed once. In these values, "source" is the member's personal account and "target" is this organization. Values may be added over time; treat an unrecognized value as a generic failure.

      - `"already_member_of_target"`

        The migration already happened.

      - `"already_migrating"`

        Another migration of the same account is in progress.

      - `"anthropic_staff_action"`

        Anthropic staff stopped the migration.

      - `"migration_blocked_redacted"`

        Stands in for every reason that is not shared with the organization.

      - `"migration_failed"`

        An error stopped the migration.

      - `"source_equals_target"`

        The account is not a single-member personal account that can be migrated.

      - `"source_not_personal_org"`

        The account is not a single-member personal account that can be migrated.

      - `"source_too_large"`

        The personal account holds more data than a migration can move.

      - `"target_became_inactive"`

        This organization became inactive before the migration finished.

      - `"target_membership_not_provisioned"`

        The member has no usable seat in this organization.

      - `"target_membership_unassigned_no_seats"`

        The member has no usable seat in this organization.

      - `"target_not_enterprise_org"`

        This organization's plan does not accept the migration.

      - `"unspecified"`

        Never emitted.

      - `"user_not_member_of_source"`

        The account is not a single-member personal account that can be migrated.

      - `"user_not_sole_member_of_source"`

        The account is not a single-member personal account that can be migrated.

    - `migrated_user_email: optional string or null`

      Email address of the user whose personal account was being migrated, when known.

    - `migrated_user_id: optional string or null`

      Tagged ID of the user whose personal account was being migrated, e.g. "user_...", when known.

    - `organization_id: optional string or null`

      ID of the organization this activity is associated with.

    - `organization_uuid: optional string or null`

      UUID of the organization where the activity occurred. Null when the activity is not tied to an organization (for example, login and logout events or calls to the Compliance API).
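
    Several `failure_reasons` values share one meaning, and new values may appear over time. A minimal sketch of collapsing them into the documented groups, with unrecognized values treated as a generic failure. The category names and both functions are hypothetical; only the reason strings come from the schema.

    ```typescript
    // Hypothetical category names; only the reason strings are from the schema.
    type FailureCategory =
      | "ineligible_account" | "plan_not_accepted" | "already_migrated"
      | "no_seat" | "in_progress" | "too_large" | "org_inactive"
      | "staff_action" | "redacted" | "generic_failure";

    function categorizeReason(reason: string): FailureCategory {
      switch (reason) {
        case "source_equals_target":
        case "source_not_personal_org":
        case "user_not_member_of_source":
        case "user_not_sole_member_of_source":
          return "ineligible_account";
        case "target_membership_not_provisioned":
        case "target_membership_unassigned_no_seats":
          return "no_seat";
        case "target_not_enterprise_org": return "plan_not_accepted";
        case "already_member_of_target": return "already_migrated";
        case "already_migrating": return "in_progress";
        case "source_too_large": return "too_large";
        case "target_became_inactive": return "org_inactive";
        case "anthropic_staff_action": return "staff_action";
        case "migration_blocked_redacted": return "redacted";
        // Covers "migration_failed" and any value added later.
        default: return "generic_failure";
      }
    }

    // Returns each category once, in first-seen order; the field is optional.
    function categorizeFailure(reasons?: string[]): FailureCategory[] {
      const categories: FailureCategory[] = [];
      for (const reason of reasons ?? []) {
        const category = categorizeReason(reason);
        if (categories.indexOf(category) === -1) categories.push(category);
      }
      return categories;
    }

    // "some_future_reason" is a hypothetical unrecognized value.
    const sampleReasons = ["source_not_personal_org", "some_future_reason"];
    console.log(categorizeFailure(sampleReasons).join(","));
    // prints "ineligible_account,generic_failure"
    ```

    Accepting `string` rather than a closed union of the current values keeps the client from rejecting a reason it has not seen before.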

  - `AccountMigrationStarted object`

    A personal Claude account began migrating into the organization: its data, including conversations, projects and files, is being moved from the member's personal account into this organization.

    - `type: optional "account_migration_started"`

      default: account_migration_started

    - `account_migration_id: string`

      Tagged ID of the migration, e.g. "amig_...". The same ID appears on the completed or failed activity that closes the migration, when one is recorded.

    - `actor: APIActor or UserActor or UnauthenticatedUserActor or 9 more`

      - `APIActor object`

        - `type: optional "api_actor"`

          default: api_actor

        - `api_key_id: string`

        - `ip_address: string`

        - `user_agent: string`

      - `UserActor object`

        - `type: optional "user_actor"`

          default: user_actor

        - `email_address: string`

          format: email

        - `ip_address: string`

        - `user_agent: string`

        - `user_id: string`

      - `UnauthenticatedUserActor object`

        - `type: optional "unauthenticated_user_actor"`

          default: unauthenticated_user_actor

        - `ip_address: string`

        - `user_agent: string`

        - `unauthenticated_email_address: optional string or null`

          format: email

      - `AnthropicActor object`

        - `type: optional "anthropic_actor"`

          default: anthropic_actor

        - `email_address: optional string or null`

          format: email

      - `SystemActor object`

        Automated background processing performed by Anthropic systems, acting
        without a user or customer credential.

        - `type: optional "system_actor"`

          default: system_actor

        - `service: optional string or null`

          Name of the automated process that performed the action, when known.

      - `AgentActor object`

        An agent acting under its own identity rather than a user's.

        - `type: optional "agent_actor"`

          default: agent_actor

        - `agent_id: string`

          The agent's ID, such as "cagt_01HX...".

      - `AdminAPIKeyActor object`

        - `type: optional "admin_api_key_actor"`

          default: admin_api_key_actor

        - `admin_api_key_id: string`

        - `ip_address: string`

        - `user_agent: string`

      - `ServiceAccountActor object`

        - `type: optional "service_account_actor"`

          default: service_account_actor

        - `ip_address: string`

        - `service_account_id: string`

        - `user_agent: string`

      - `ScimDirectorySyncActor object`

        - `type: optional "scim_directory_sync_actor"`

          default: scim_directory_sync_actor

        - `directory_id: string`

        - `workos_event_id: string`

        - `idp_connection_type: optional string or null`

      - `FederatedIdentityActor object`

        A federated external workload authenticated via a verified OIDC token.

        Carries the verified issuer, subject, and audience claims from the
        presented JWT.

        - `type: optional "federated_identity_actor"`

          default: federated_identity_actor

        - `issuer: string`

        - `subject: string`

        - `audience: optional array of string`

        - `ip_address: optional string or null`

        - `user_agent: optional string or null`

      - `FederatedActor object`

        An external identity asserted by a trusted provider (a cloud-provider
        gateway or a customer-registered federation issuer), acting without an
        Anthropic-provisioned account or service account.

        - `type: optional "federated_actor"`

          default: federated_actor

        - `provider: Aws or Azure or Gcp or Oidc`

          - `Aws object`

            Asserting party: the AWS account the organization is bound to.

            - `type: optional "aws"`

              default: aws

            - `account_id: string`

            - `signed_principal: string`

              The AWS-signed ARN of the IAM principal that requested the token.

          - `Azure object`

            Asserting party: the Azure subscription the organization is bound to.

            - `type: optional "azure"`

              default: azure

            - `subscription_id: string`

          - `Gcp object`

            Asserting party: the GCP project the organization is bound to.

            - `type: optional "gcp"`

              default: gcp

            - `project_number: string`

          - `Oidc object`

            Asserting party: a customer-registered OIDC federation issuer.

            - `type: optional "oidc"`

              default: oidc

            - `issuer: optional string or null`

              The federation issuer's URL. Null when the presented credential failed verification.

        - `ip_address: optional string or null`

        - `subject: optional string or null`

          The provider's verified identifier for the caller; its form depends on the provider.

        - `user_agent: optional string or null`

      - `AttestedDeviceActor object`

        An attested mobile device authenticated via Apple App Attest.

        - `type: optional "attested_device_actor"`

          default: attested_device_actor

        - `external_client_id: string`

        - `kid_hash: string`

        - `ip_address: optional string or null`

        - `user_agent: optional string or null`

    - `migrated_user_email: string`

      Email address of the user whose personal account is being migrated.

    - `migrated_user_id: string`

      Tagged ID of the user whose personal account is being migrated, e.g. "user_...".

    - `id: optional string`

      Unique identifier for the activity, e.g. "activity_abcd1234".

    - `created_at: optional string`

      When this activity occurred.

      format: date-time

    - `organization_id: optional string or null`

      ID of the organization this activity is associated with.

    - `organization_uuid: optional string or null`

      UUID of the organization where the activity occurred. Null when the activity is not tied to an organization (for example, login and logout events or calls to the Compliance API).
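
    Because `account_migration_id` is shared by the started activity and the completed or failed activity that closes it, a client can join on that ID to derive each migration's outcome. A minimal sketch, assuming the activities have already been fetched; `migrationOutcomes`, the outcome names, and the sample IDs are hypothetical.

    ```typescript
    // `type` is optional in the schema. Trimmed to the two fields the join needs.
    interface MigrationActivity {
      type?: string;
      account_migration_id: string;
    }

    // Hypothetical outcome names.
    type Outcome = "no_closing_activity" | "completed" | "failed";

    function migrationOutcomes(activities: MigrationActivity[]): Record<string, Outcome> {
      const outcomes: Record<string, Outcome> = {};
      for (const activity of activities) {
        const id = activity.account_migration_id;
        if (activity.type === "account_migration_completed") {
          outcomes[id] = "completed";
        } else if (activity.type === "account_migration_failed") {
          outcomes[id] = "failed";
        } else if (activity.type === "account_migration_started" && outcomes[id] === undefined) {
          // Never overwrite a closing activity, so input order does not matter.
          outcomes[id] = "no_closing_activity";
        }
      }
      return outcomes;
    }

    // Hypothetical IDs: a failed attempt, then a retry with its own ID.
    const sampleOutcomes = migrationOutcomes([
      { type: "account_migration_failed", account_migration_id: "amig_example1" },
      { type: "account_migration_started", account_migration_id: "amig_example1" },
      { type: "account_migration_started", account_migration_id: "amig_example2" },
    ]);
    console.log(sampleOutcomes["amig_example1"]); // prints "failed"
    ```

    A result of `no_closing_activity` does not prove the migration is still running: a closing activity is not always recorded, and it may fall outside the fetched pages.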

  - `AdminAPIKeyCreated object`

    An admin API key was created.

    - `type: optional "admin_api_key_created"`

      default: admin_api_key_created

    - `actor: APIActor or UserActor or UnauthenticatedUserActor or 9 more`

      - `APIActor object`

        - `type: optional "api_actor"`

          default: api_actor

        - `api_key_id: string`

        - `ip_address: string`

        - `user_agent: string`

      - `UserActor object`

        - `type: optional "user_actor"`

          default: user_actor

        - `email_address: string`

          format: email

        - `ip_address: string`

        - `user_agent: string`

        - `user_id: string`

      - `UnauthenticatedUserActor object`

        - `type: optional "unauthenticated_user_actor"`

          default: unauthenticated_user_actor

        - `ip_address: string`

        - `user_agent: string`

        - `unauthenticated_email_address: optional string or null`

          format: email

      - `AnthropicActor object`

        - `type: optional "anthropic_actor"`

          default: anthropic_actor

        - `email_address: optional string or null`

          format: email

      - `SystemActor object`

        Automated background processing performed by Anthropic systems, acting
        without a user or customer credential.

        - `type: optional "system_actor"`

          default: system_actor

        - `service: optional string or null`

          Name of the automated process that performed the action, when known.

      - `AgentActor object`

        An agent acting under its own identity rather than a user's.

        - `type: optional "agent_actor"`

          default: agent_actor

        - `agent_id: string`

          The agent's ID, such as "cagt_01HX...".

      - `AdminAPIKeyActor object`

        - `type: optional "admin_api_key_actor"`

          default: admin_api_key_actor

        - `admin_api_key_id: string`

        - `ip_address: string`

        - `user_agent: string`

      - `ServiceAccountActor object`

        - `type: optional "service_account_actor"`

          default: service_account_actor

        - `ip_address: string`

        - `service_account_id: string`

        - `user_agent: string`

      - `ScimDirectorySyncActor object`

        - `type: optional "scim_directory_sync_actor"`

          default: scim_directory_sync_actor

        - `directory_id: string`

        - `workos_event_id: string`

        - `idp_connection_type: optional string or null`

      - `FederatedIdentityActor object`

        A federated external workload authenticated via a verified OIDC token.

        Carries the verified issuer, subject, and audience claims from the
        presented JWT.

        - `type: optional "federated_identity_actor"`

          default: federated_identity_actor

        - `issuer: string`

        - `subject: string`

        - `audience: optional array of string`

        - `ip_address: optional string or null`

        - `user_agent: optional string or null`

      - `FederatedActor object`

        An external identity asserted by a trusted provider (a cloud-provider
        gateway or a customer-registered federation issuer), acting without an
        Anthropic-provisioned account or service account.

        - `type: optional "federated_actor"`

          default: federated_actor

        - `provider: Aws or Azure or Gcp or Oidc`

          - `Aws object`

            Asserting party: the AWS account the organization is bound to.

            - `type: optional "aws"`

              default: aws

            - `account_id: string`

            - `signed_principal: string`

              The AWS-signed ARN of the IAM principal that requested the token.

          - `Azure object`

            Asserting party: the Azure subscription the organization is bound to.

            - `type: optional "azure"`

              default: azure

            - `subscription_id: string`

          - `Gcp object`

            Asserting party: the GCP project the organization is bound to.

            - `type: optional "gcp"`

              default: gcp

            - `project_number: string`

          - `Oidc object`

            Asserting party: a customer-registered OIDC federation issuer.

            - `type: optional "oidc"`

              default: oidc

            - `issuer: optional string or null`

              The federation issuer's URL. Null when the presented credential failed verification.

        - `ip_address: optional string or null`

        - `subject: optional string or null`

          The provider's verified identifier for the caller; its form depends on the provider.

        - `user_agent: optional string or null`

      - `AttestedDeviceActor object`

        An attested mobile device authenticated via Apple App Attest.

        - `type: optional "attested_device_actor"`

          default: attested_device_actor

        - `external_client_id: string`

        - `kid_hash: string`

        - `ip_address: optional string or null`

        - `user_agent: optional string or null`

    - `admin_api_key_id: string`

      Tagged ID of the created admin API key.

    - `id: optional string`

      Unique identifier for the activity, e.g. "activity_abcd1234".

    - `created_at: optional string`

      When this activity occurred.

      format: date-time

    - `organization_id: optional string or null`

      ID of the organization this activity is associated with.

    - `organization_uuid: optional string or null`

      UUID of the organization where the activity occurred. Null when the activity is not tied to an organization (for example, login and logout events or calls to the Compliance API).

    - `scopes: optional array of string`

      Scopes granted to the key. Empty for legacy, non-scoped admin keys.
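
    An empty `scopes` array marks a legacy, non-scoped key rather than a missing value. A minimal sketch of telling the cases apart; treating an absent `scopes` field as unknown is an assumption, and `scopeKind`, its return values, and the sample values are hypothetical.

    ```typescript
    // Trimmed to the fields this check needs.
    interface AdminAPIKeyCreated {
      admin_api_key_id: string;
      scopes?: string[];
    }

    // Hypothetical result names.
    type ScopeKind = "scoped" | "legacy_unscoped" | "unknown";

    function scopeKind(activity: AdminAPIKeyCreated): ScopeKind {
      // Assumption: an absent field says nothing about the key's scopes.
      if (activity.scopes === undefined) return "unknown";
      // An empty array indicates a legacy, non-scoped admin key.
      return activity.scopes.length === 0 ? "legacy_unscoped" : "scoped";
    }

    // Hypothetical key ID.
    console.log(scopeKind({ admin_api_key_id: "example_key", scopes: [] }));
    // prints "legacy_unscoped"
    ```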

  - `AdminAPIKeyDeleted object`

    An admin API key was deleted.

    - `type: optional "admin_api_key_deleted"`

      default: admin_api_key_deleted

    - `actor: APIActor or UserActor or UnauthenticatedUserActor or 9 more`

      - `APIActor object`

        - `type: optional "api_actor"`

          default: api_actor

        - `api_key_id: string`

        - `ip_address: string`

        - `user_agent: string`

      - `UserActor object`

        - `type: optional "user_actor"`

          default: user_actor

        - `email_address: string`

          format: email

        - `ip_address: string`

        - `user_agent: string`

        - `user_id: string`

      - `UnauthenticatedUserActor object`

        - `type: optional "unauthenticated_user_actor"`

          default: unauthenticated_user_actor

        - `ip_address: string`

        - `user_agent: string`

        - `unauthenticated_email_address: optional string or null`

          format: email

      - `AnthropicActor object`

        - `type: optional "anthropic_actor"`

          default: anthropic_actor

        - `email_address: optional string or null`

          format: email

      - `SystemActor object`

        Automated background processing performed by Anthropic systems, acting
        without a user or customer credential.

        - `type: optional "system_actor"`

          default: system_actor

        - `service: optional string or null`

          Name of the automated process that performed the action, when known.

      - `AgentActor object`

        An agent acting under its own identity rather than a user's.

        - `type: optional "agent_actor"`

          default: agent_actor

        - `agent_id: string`

          The agent's ID, such as "cagt_01HX...".

      - `AdminAPIKeyActor object`

        - `type: optional "admin_api_key_actor"`

          default: admin_api_key_actor

        - `admin_api_key_id: string`

        - `ip_address: string`

        - `user_agent: string`

      - `ServiceAccountActor object`

        - `type: optional "service_account_actor"`

          default: service_account_actor

        - `ip_address: string`

        - `service_account_id: string`

        - `user_agent: string`

      - `ScimDirectorySyncActor object`

        - `type: optional "scim_directory_sync_actor"`

          default: scim_directory_sync_actor

        - `directory_id: string`

        - `workos_event_id: string`

        - `idp_connection_type: optional string or null`

      - `FederatedIdentityActor object`

        A federated external workload authenticated via a verified OIDC token.

        Carries the verified issuer, subject, and audience claims from the
        presented JWT.

        - `type: optional "federated_identity_actor"`

          default: federated_identity_actor

        - `issuer: string`

        - `subject: string`

        - `audience: optional array of string`

        - `ip_address: optional string or null`

        - `user_agent: optional string or null`

      - `FederatedActor object`

        An external identity asserted by a trusted provider (a cloud-provider
        gateway or a customer-registered federation issuer), acting without an
        Anthropic-provisioned account or service account.

        - `type: optional "federated_actor"`

          default: federated_actor

        - `provider: Aws or Azure or Gcp or Oidc`

          - `Aws object`

            Asserting party: the AWS account the organization is bound to.

            - `type: optional "aws"`

              default: aws

            - `account_id: string`

            - `signed_principal: string`

              The AWS-signed ARN of the IAM principal that requested the token.

          - `Azure object`

            Asserting party: the Azure subscription the organization is bound to.

            - `type: optional "azure"`

              default: azure

            - `subscription_id: string`

          - `Gcp object`

            Asserting party: the GCP project the organization is bound to.

            - `type: optional "gcp"`

              default: gcp

            - `project_number: string`

          - `Oidc object`

            Asserting party: a customer-registered OIDC federation issuer.

            - `type: optional "oidc"`

              default: oidc

            - `issuer: optional string or null`

              The federation issuer's URL. Null when the presented credential failed verification.

        - `ip_address: optional string or null`

        - `subject: optional string or null`

          The provider's verified identifier for the caller; its form depends on the provider.

        - `user_agent: optional string or null`

      - `AttestedDeviceActor object`

        An attested mobile device authenticated via Apple App Attest.

        - `type: optional "attested_device_actor"`

          default: attested_device_actor

        - `external_client_id: string`

        - `kid_hash: string`

        - `ip_address: optional string or null`

        - `user_agent: optional string or null`

    - `admin_api_key_id: string`

      Tagged ID of the deleted admin API key.

    - `id: optional string`

      Unique identifier for the activity, e.g. "activity_abcd1234".

    - `created_at: optional string`

      When this activity occurred.

      format: date-time

    - `organization_id: optional string or null`

      ID of the organization this activity is associated with.

    - `organization_uuid: optional string or null`

      UUID of the organization where the activity occurred. Null when the activity is not tied to an organization (for example, login and logout events or calls to the Compliance API).
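
    The top-level `admin_api_key_id` on the created and deleted activities names the affected key, so the two types can be matched on it. A minimal sketch listing keys that were created but have no matching deletion in the fetched activities, assuming `type` is populated; `keysWithoutDeletion` and the sample IDs are hypothetical.

    ```typescript
    // Assumption: `type` is present. Uses the top-level ID, not the actor's ID.
    interface AdminKeyActivity {
      type: string;
      admin_api_key_id: string;
    }

    function keysWithoutDeletion(activities: AdminKeyActivity[]): string[] {
      // First pass collects deletions, so input order does not matter.
      const deleted: Record<string, boolean> = {};
      for (const activity of activities) {
        if (activity.type === "admin_api_key_deleted") {
          deleted[activity.admin_api_key_id] = true;
        }
      }
      // Second pass keeps created keys that were never seen deleted.
      return activities
        .filter((a) => a.type === "admin_api_key_created" && !deleted[a.admin_api_key_id])
        .map((a) => a.admin_api_key_id);
    }

    // Hypothetical key IDs.
    const remainingKeys = keysWithoutDeletion([
      { type: "admin_api_key_created", admin_api_key_id: "example_key_1" },
      { type: "admin_api_key_created", admin_api_key_id: "example_key_2" },
      { type: "admin_api_key_deleted", admin_api_key_id: "example_key_1" },
    ]);
    console.log(remainingKeys.join(",")); // prints "example_key_2"
    ```

    A key in the result is not necessarily active, since deactivation is reported separately as `admin_api_key_updated`.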

  - `AdminAPIKeyUpdated object`

    An admin API key was updated (renamed, activated, or deactivated).

    - `type: optional "admin_api_key_updated"`

      default: admin_api_key_updated

    - `actor: APIActor or UserActor or UnauthenticatedUserActor or 9 more`

      - `APIActor object`

        - `type: optional "api_actor"`

          default: api_actor

        - `api_key_id: string`

        - `ip_address: string`

        - `user_agent: string`

      - `UserActor object`

        - `type: optional "user_actor"`

          default: user_actor

        - `email_address: string`

          format: email

        - `ip_address: string`

        - `user_agent: string`

        - `user_id: string`

      - `UnauthenticatedUserActor object`

        - `type: optional "unauthenticated_user_actor"`

          default: unauthenticated_user_actor

        - `ip_address: string`

        - `user_agent: string`

        - `unauthenticated_email_address: optional string or null`

          format: email

      - `AnthropicActor object`

        - `type: optional "anthropic_actor"`

          default: anthropic_actor

        - `email_address: optional string or null`

          format: email

      - `SystemActor object`

        Automated background processing performed by Anthropic systems, acting
        without a user or customer credential.

        - `type: optional "system_actor"`

          default: system_actor

        - `service: optional string or null`

          Name of the automated process that performed the action, when known.

      - `AgentActor object`

        An agent acting under its own identity rather than a user's.

        - `type: optional "agent_actor"`

          default: agent_actor

        - `agent_id: string`

          The agent's ID, such as "cagt_01HX...".

      - `AdminAPIKeyActor object`

        - `type: optional "admin_api_key_actor"`

          default: admin_api_key_actor

        - `admin_api_key_id: string`

        - `ip_address: string`

        - `user_agent: string`

      - `ServiceAccountActor object`

        - `type: optional "service_account_actor"`

          default: service_account_actor

        - `ip_address: string`

        - `service_account_id: string`

        - `user_agent: string`

      - `ScimDirectorySyncActor object`

        - `type: optional "scim_directory_sync_actor"`

          default: scim_directory_sync_actor

        - `directory_id: string`

        - `workos_event_id: string`

        - `idp_connection_type: optional string or null`

      - `FederatedIdentityActor object`

        A federated external workload authenticated via a verified OIDC token.

        Carries the verified issuer, subject, and audience claims from the
        presented JWT.

        - `type: optional "federated_identity_actor"`

          default: federated_identity_actor

        - `issuer: string`

        - `subject: string`

        - `audience: optional array of string`

        - `ip_address: optional string or null`

        - `user_agent: optional string or null`

      - `FederatedActor object`

        An external identity asserted by a trusted provider (a cloud-provider
        gateway or a customer-registered federation issuer), acting without an
        Anthropic-provisioned account or service account.

        - `type: optional "federated_actor"`

          default: federated_actor

        - `provider: Aws or Azure or Gcp or Oidc`

          - `Aws object`

            Asserting party: the AWS account the organization is bound to.

            - `type: optional "aws"`

              default: aws

            - `account_id: string`

            - `signed_principal: string`

              The AWS-signed ARN of the IAM principal that requested the token.

          - `Azure object`

            Asserting party: the Azure subscription the organization is bound to.

            - `type: optional "azure"`

              default: azure

            - `subscription_id: string`

          - `Gcp object`

            Asserting party: the GCP project the organization is bound to.

            - `type: optional "gcp"`

              default: gcp

            - `project_number: string`

          - `Oidc object`

            Asserting party: a customer-registered OIDC federation issuer.

            - `type: optional "oidc"`

              default: oidc

            - `issuer: optional string or null`

              The federation issuer's URL. Null when the presented credential failed verification.

        - `ip_address: optional string or null`

        - `subject: optional string or null`

          The provider's verified identifier for the caller; its form depends on the provider.

        - `user_agent: optional string or null`

      - `AttestedDeviceActor object`

        An attested mobile device authenticated via Apple App Attest.

        - `type: optional "attested_device_actor"`

          default: attested_device_actor

        - `external_client_id: string`

        - `kid_hash: string`

        - `ip_address: optional string or null`

        - `user_agent: optional string or null`

    - `admin_api_key_id: string`

      Tagged ID of the updated admin API key.

    - `id: optional string`

      Unique identifier for the activity, for example `activity_abcd1234`.

    - `created_at: optional string`

      When this activity occurred.

      format: date-time

    - `organization_id: optional string or null`

      ID of the organization this activity is associated with.

    - `organization_uuid: optional string or null`

      UUID of the organization where the activity occurred. Null when the activity is not tied to an organization (for example, login and logout events or calls to the Compliance API).

    - `updates: optional array of object`

      The field-level changes applied in this update.

      - `type: "name" or "status" or "unspecified"`

        The admin API key field that changed.

        - `"name"`

        - `"status"`

        - `"unspecified"`

      - `current_value: string`

        The field's value immediately after this change.

      - `previous_value: string`

        The field's value immediately before this change.
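
The `updates` array above can be rendered as a readable change log. A minimal sketch, assuming the activity has already been decoded from JSON into a dictionary; the helper name `summarize_updates` and the sample values are hypothetical.

```python
from typing import Any


def summarize_updates(activity: dict[str, Any]) -> list[str]:
    """Hypothetical helper: one 'field: old -> new' line per update entry."""
    # `updates` is optional, so a missing key is treated as an empty list.
    return [
        f"{u['type']}: {u['previous_value']!r} -> {u['current_value']!r}"
        for u in activity.get("updates", [])
    ]


# Hypothetical activity fragment; the ID and values are placeholders.
sample = {
    "admin_api_key_id": "example_key_id",
    "updates": [
        {"type": "name", "previous_value": "old-name", "current_value": "new-name"},
    ],
}

for line in summarize_updates(sample):
    print(line)  # name: 'old-name' -> 'new-name'
```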

  - `AdminConnectorRequestResolved object`

    An admin approved or dismissed pending member requests to enable an MCP connector.

    - `type: optional "admin_connector_request_resolved"`

      default: admin_connector_request_resolved

    - `actor: APIActor or UserActor or UnauthenticatedUserActor or 9 more`

      - `APIActor object`

        - `type: optional "api_actor"`

          default: api_actor

        - `api_key_id: string`

        - `ip_address: string`

        - `user_agent: string`

      - `UserActor object`

        - `type: optional "user_actor"`

          default: user_actor

        - `email_address: string`

          format: email

        - `ip_address: string`

        - `user_agent: string`

        - `user_id: string`

      - `UnauthenticatedUserActor object`

        - `type: optional "unauthenticated_user_actor"`

          default: unauthenticated_user_actor

        - `ip_address: string`

        - `user_agent: string`

        - `unauthenticated_email_address: optional string or null`

          format: email

      - `AnthropicActor object`

        - `type: optional "anthropic_actor"`

          default: anthropic_actor

        - `email_address: optional string or null`

          format: email

      - `SystemActor object`

        Automated background processing performed by Anthropic systems, acting
        without a user or customer credential.

        - `type: optional "system_actor"`

          default: system_actor

        - `service: optional string or null`

          Name of the automated process that performed the action, when known.

      - `AgentActor object`

        An agent acting under its own identity rather than a user's.

        - `type: optional "agent_actor"`

          default: agent_actor

        - `agent_id: string`

          The agent's ID, such as "cagt_01HX...".

      - `AdminAPIKeyActor object`

        - `type: optional "admin_api_key_actor"`

          default: admin_api_key_actor

        - `admin_api_key_id: string`

        - `ip_address: string`

        - `user_agent: string`

      - `ServiceAccountActor object`

        - `type: optional "service_account_actor"`

          default: service_account_actor

        - `ip_address: string`

        - `service_account_id: string`

        - `user_agent: string`

      - `ScimDirectorySyncActor object`

        - `type: optional "scim_directory_sync_actor"`

          default: scim_directory_sync_actor

        - `directory_id: string`

        - `workos_event_id: string`

        - `idp_connection_type: optional string or null`

      - `FederatedIdentityActor object`

        A federated external workload authenticated via a verified OIDC token.

        Carries the verified issuer, subject, and audience claims from the
        presented JWT.

        - `type: optional "federated_identity_actor"`

          default: federated_identity_actor

        - `issuer: string`

        - `subject: string`

        - `audience: optional array of string`

        - `ip_address: optional string or null`

        - `user_agent: optional string or null`

      - `FederatedActor object`

        An external identity asserted by a trusted provider — a cloud-provider
        gateway or a customer-registered federation issuer — acting without an
        Anthropic-provisioned account or service account.

        - `type: optional "federated_actor"`

          default: federated_actor

        - `provider: Aws or Azure or Gcp or Oidc`

          - `Aws object`

            Asserting party: the AWS account the organization is bound to.

            - `type: optional "aws"`

              default: aws

            - `account_id: string`

            - `signed_principal: string`

              The AWS-signed ARN of the IAM principal that requested the token.

          - `Azure object`

            Asserting party: the Azure subscription the organization is bound to.

            - `type: optional "azure"`

              default: azure

            - `subscription_id: string`

          - `Gcp object`

            Asserting party: the GCP project the organization is bound to.

            - `type: optional "gcp"`

              default: gcp

            - `project_number: string`

          - `Oidc object`

            Asserting party: a customer-registered OIDC federation issuer.

            - `type: optional "oidc"`

              default: oidc

            - `issuer: optional string or null`

              The federation issuer's URL. Null when the presented credential failed verification.

        - `ip_address: optional string or null`

        - `subject: optional string or null`

          The provider's verified identifier for the caller; its form depends on the provider.

        - `user_agent: optional string or null`

      - `AttestedDeviceActor object`

        An attested mobile device authenticated via Apple App Attest.

        - `type: optional "attested_device_actor"`

          default: attested_device_actor

        - `external_client_id: string`

        - `kid_hash: string`

        - `ip_address: optional string or null`

        - `user_agent: optional string or null`

    - `decision: "approved" or "dismissed" or "unspecified"`

      - `"approved"`

      - `"dismissed"`

      - `"unspecified"`

    - `mcp_server_id: string`

    - `resolved_count: number`

    - `id: optional string`

      Unique identifier for the activity, for example `activity_abcd1234`.

    - `created_at: optional string`

      When this activity occurred.

      format: date-time

    - `organization_id: optional string or null`

      ID of the organization this activity is associated with.

    - `organization_uuid: optional string or null`

      UUID of the organization where the activity occurred. Null when the activity is not tied to an organization (for example, login and logout events or calls to the Compliance API).
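
One `AdminConnectorRequestResolved` activity can cover several pending requests, so a report might sum `resolved_count` rather than count activities. A minimal sketch, assuming `resolved_count` is the number of requests the decision resolved and that `type` is present on each record; the helper name `tally_connector_decisions` and the sample data are hypothetical.

```python
from collections import defaultdict
from typing import Any


def tally_connector_decisions(
    activities: list[dict[str, Any]],
) -> dict[tuple[str, str], int]:
    """Hypothetical helper: total resolved requests per (server, decision)."""
    totals: defaultdict[tuple[str, str], int] = defaultdict(int)
    for activity in activities:
        # Skip other activity types (and records without a `type`).
        if activity.get("type") != "admin_connector_request_resolved":
            continue
        key = (activity["mcp_server_id"], activity["decision"])
        # Assumption: `resolved_count` counts the requests this decision covered.
        totals[key] += activity["resolved_count"]
    return dict(totals)


# Hypothetical activity fragments; the server ID is a placeholder.
kind = "admin_connector_request_resolved"
sample = [
    {"type": kind, "mcp_server_id": "server_a", "decision": "approved", "resolved_count": 2},
    {"type": kind, "mcp_server_id": "server_a", "decision": "approved", "resolved_count": 3},
    {"type": kind, "mcp_server_id": "server_a", "decision": "dismissed", "resolved_count": 1},
]

print(tally_connector_decisions(sample))
```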

  - `AdminRequestCreated object`

    An organization member created a request for admin action (seat upgrade, role upgrade, limit increase, joining the organization, or end-user invite).

    - `type: optional "admin_request_created"`

      default: admin_request_created

    - `actor: APIActor or UserActor or UnauthenticatedUserActor or 9 more`

      - `APIActor object`

        - `type: optional "api_actor"`

          default: api_actor

        - `api_key_id: string`

        - `ip_address: string`

        - `user_agent: string`

      - `UserActor object`

        - `type: optional "user_actor"`

          default: user_actor

        - `email_address: string`

          format: email

        - `ip_address: string`

        - `user_agent: string`

        - `user_id: string`

      - `UnauthenticatedUserActor object`

        - `type: optional "unauthenticated_user_actor"`

          default: unauthenticated_user_actor

        - `ip_address: string`

        - `user_agent: string`

        - `unauthenticated_email_address: optional string or null`

          format: email

      - `AnthropicActor object`

        - `type: optional "anthropic_actor"`

          default: anthropic_actor

        - `email_address: optional string or null`

          format: email

      - `SystemActor object`

        Automated background processing performed by Anthropic systems, acting
        without a user or customer credential.

        - `type: optional "system_actor"`

          default: system_actor

        - `service: optional string or null`

          Name of the automated process that performed the action, when known.

      - `AgentActor object`

        An agent acting under its own identity rather than a user's.

        - `type: optional "agent_actor"`

          default: agent_actor

        - `agent_id: string`

          The agent's ID, such as "cagt_01HX...".

      - `AdminAPIKeyActor object`

        - `type: optional "admin_api_key_actor"`

          default: admin_api_key_actor

        - `admin_api_key_id: string`

        - `ip_address: string`

        - `user_agent: string`

      - `ServiceAccountActor object`

        - `type: optional "service_account_actor"`

          default: service_account_actor

        - `ip_address: string`

        - `service_account_id: string`

        - `user_agent: string`

      - `ScimDirectorySyncActor object`

        - `type: optional "scim_directory_sync_actor"`

          default: scim_directory_sync_actor

        - `directory_id: string`

        - `workos_event_id: string`

        - `idp_connection_type: optional string or null`

      - `FederatedIdentityActor object`

        A federated external workload authenticated via a verified OIDC token.

        Carries the verified issuer, subject, and audience claims from the
        presented JWT.

        - `type: optional "federated_identity_actor"`

          default: federated_identity_actor

        - `issuer: string`

        - `subject: string`

        - `audience: optional array of string`

        - `ip_address: optional string or null`

        - `user_agent: optional string or null`

      - `FederatedActor object`

        An external identity asserted by a trusted provider — a cloud-provider
        gateway or a customer-registered federation issuer — acting without an
        Anthropic-provisioned account or service account.

        - `type: optional "federated_actor"`

          default: federated_actor

        - `provider: Aws or Azure or Gcp or Oidc`

          - `Aws object`

            Asserting party: the AWS account the organization is bound to.

            - `type: optional "aws"`

              default: aws

            - `account_id: string`

            - `signed_principal: string`

              The AWS-signed ARN of the IAM principal that requested the token.

          - `Azure object`

            Asserting party: the Azure subscription the organization is bound to.

            - `type: optional "azure"`

              default: azure

            - `subscription_id: string`

          - `Gcp object`

            Asserting party: the GCP project the organization is bound to.

            - `type: optional "gcp"`

              default: gcp

            - `project_number: string`

          - `Oidc object`

            Asserting party: a customer-registered OIDC federation issuer.

            - `type: optional "oidc"`

              default: oidc

            - `issuer: optional string or null`

              The federation issuer's URL. Null when the presented credential failed verification.

        - `ip_address: optional string or null`

        - `subject: optional string or null`

          The provider's verified identifier for the caller; its form depends on the provider.

        - `user_agent: optional string or null`

      - `AttestedDeviceActor object`

        An attested mobile device authenticated via Apple App Attest.

        - `type: optional "attested_device_actor"`

          default: attested_device_actor

        - `external_client_id: string`

        - `kid_hash: string`

        - `ip_address: optional string or null`

        - `user_agent: optional string or null`

    - `request_type: string`

    - `id: optional string`

      Unique identifier for the activity, for example `activity_abcd1234`.

    - `created_at: optional string`

      When this activity occurred.

      format: date-time

    - `organization_id: optional string or null`

      ID of the organization this activity is associated with.

    - `organization_uuid: optional string or null`

      UUID of the organization where the activity occurred. Null when the activity is not tied to an organization (for example, login and logout events or calls to the Compliance API).
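
The `actor` field is a union whose variants differ by `type`, and `FederatedActor` nests a second union under `provider`. A minimal sketch of reducing any actor to a short label, assuming `type` is present on each object; which field best identifies each variant is an assumption, and the names `describe_actor`, `ACTOR_ID_FIELD`, and `PROVIDER_ID_FIELD` are hypothetical.

```python
from typing import Any

# Assumption: the field chosen to identify each actor variant.
ACTOR_ID_FIELD = {
    "api_actor": "api_key_id",
    "user_actor": "user_id",
    "unauthenticated_user_actor": "unauthenticated_email_address",
    "anthropic_actor": "email_address",
    "system_actor": "service",
    "agent_actor": "agent_id",
    "admin_api_key_actor": "admin_api_key_id",
    "service_account_actor": "service_account_id",
    "scim_directory_sync_actor": "directory_id",
    "federated_identity_actor": "subject",
    "attested_device_actor": "external_client_id",
}

# Assumption: the field chosen to identify each asserting party.
PROVIDER_ID_FIELD = {
    "aws": "account_id",
    "azure": "subscription_id",
    "gcp": "project_number",
    "oidc": "issuer",
}


def describe_actor(actor: dict[str, Any]) -> str:
    """Hypothetical helper: a 'type:identifier' label for an actor."""
    kind = actor.get("type", "unknown")
    if kind == "federated_actor":
        # Label federated actors by the provider that asserted the identity.
        provider = actor["provider"]
        provider_kind = provider.get("type", "unknown")
        value = provider.get(PROVIDER_ID_FIELD.get(provider_kind, ""))
        return f"{kind}/{provider_kind}:{value or '-'}"
    # Missing, null, or unmapped identifiers are shown as '-'.
    value = actor.get(ACTOR_ID_FIELD.get(kind, ""))
    return f"{kind}:{value or '-'}"


# Hypothetical actor fragments; the values are placeholders.
print(describe_actor({"type": "user_actor", "user_id": "example_user"}))
print(describe_actor({"type": "federated_actor", "provider": {"type": "oidc", "issuer": None}}))
```

Falling back to `-` keeps the label usable when an optional identifier is null, such as the OIDC `issuer` after a failed verification.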

  - `AdminRequestResolved object`

    A member's request for admin action, such as a request for the Developer role, was approved or dismissed. Recorded even when the decision changed nothing else about the member.

    - `type: optional "admin_request_resolved"`

      default: admin_request_resolved

    - `actor: APIActor or UserActor or UnauthenticatedUserActor or 9 more`

      - `APIActor object`

        - `type: optional "api_actor"`

          default: api_actor

        - `api_key_id: string`

        - `ip_address: string`

        - `user_agent: string`

      - `UserActor object`

        - `type: optional "user_actor"`

          default: user_actor

        - `email_address: string`

          format: email

        - `ip_address: string`

        - `user_agent: string`

        - `user_id: string`

      - `UnauthenticatedUserActor object`

        - `type: optional "unauthenticated_user_actor"`

          default: unauthenticated_user_actor

        - `ip_address: string`

        - `user_agent: string`

        - `unauthenticated_email_address: optional string or null`

          format: email

      - `AnthropicActor object`

        - `type: optional "anthropic_actor"`

          default: anthropic_actor

        - `email_address: optional string or null`

          format: email

      - `SystemActor object`

        Automated background processing performed by Anthropic systems, acting
        without a user or customer credential.

        - `type: optional "system_actor"`

          default: system_actor

        - `service: optional string or null`

          Name of the automated process that performed the action, when known.

      - `AgentActor object`

        An agent acting under its own identity rather than a user's.

        - `type: optional "agent_actor"`

          default: agent_actor

        - `agent_id: string`

          The agent's ID, such as "cagt_01HX...".

      - `AdminAPIKeyActor object`

        - `type: optional "admin_api_key_actor"`

          default: admin_api_key_actor

        - `admin_api_key_id: string`

        - `ip_address: string`

        - `user_agent: string`

      - `ServiceAccountActor object`

        - `type: optional "service_account_actor"`

          default: service_account_actor

        - `ip_address: string`

        - `service_account_id: string`

        - `user_agent: string`

      - `ScimDirectorySyncActor object`

        - `type: optional "scim_directory_sync_actor"`

          default: scim_directory_sync_actor

        - `directory_id: string`

        - `workos_event_id: string`

        - `idp_connection_type: optional string or null`

      - `FederatedIdentityActor object`

        A federated external workload authenticated via a verified OIDC token.

        Carries the verified issuer, subject, and audience claims from the
        presented JWT.

        - `type: optional "federated_identity_actor"`

          default: federated_identity_actor

        - `issuer: string`

        - `subject: string`

        - `audience: optional array of string`

        - `ip_address: optional string or null`

        - `user_agent: optional string or null`

      - `FederatedActor object`

        An external identity asserted by a trusted provider — a cloud-provider
        gateway or a customer-registered federation issuer — acting without an
        Anthropic-provisioned account or service account.

        - `type: optional "federated_actor"`

          default: federated_actor

        - `provider: Aws or Azure or Gcp or Oidc`

          - `Aws object`

            Asserting party: the AWS account the organization is bound to.

            - `type: optional "aws"`

              default: aws

            - `account_id: string`

            - `signed_principal: string`

              The AWS-signed ARN of the IAM principal that requested the token.

          - `Azure object`

            Asserting party: the Azure subscription the organization is bound to.

            - `type: optional "azure"`

              default: azure

            - `subscription_id: string`

          - `Gcp object`

            Asserting party: the GCP project the organization is bound to.

            - `type: optional "gcp"`

              default: gcp

            - `project_number: string`

          - `Oidc object`

            Asserting party: a customer-registered OIDC federation issuer.

            - `type: optional "oidc"`

              default: oidc

            - `issuer: optional string or null`

              The federation issuer's URL. Null when the presented credential failed verification.

        - `ip_address: optional string or null`

        - `subject: optional string or null`

          The provider's verified identifier for the caller; its form depends on the provider.

        - `user_agent: optional string or null`

      - `AttestedDeviceActor object`

        An attested mobile device authenticated via Apple App Attest.

        - `type: optional "attested_device_actor"`

          default: attested_device_actor

        - `external_client_id: string`

        - `kid_hash: string`

        - `ip_address: optional string or null`

        - `user_agent: optional string or null`

    - `admin_request_id: string`

      Tagged ID (`adrq_...`) of the request that was answered.

    - `decision: "approved" or "dismissed" or "unspecified"`

      Whether the request was approved or dismissed.

      - `"approved"`

      - `"dismissed"`

      - `"unspecified"`

    - `request_type: string`

      The kind of request that was answered, for example `role_upgrade`.

    - `id: optional string`

      Unique identifier for the activity, for example `activity_abcd1234`.

    - `created_at: optional string`

      When this activity occurred.

      format: date-time

    - `organization_id: optional string or null`

      ID of the organization this activity is associated with.

    - `organization_uuid: optional string or null`

      UUID of the organization where the activity occurred. Null when the activity is not tied to an organization (for example, login and logout events or calls to the Compliance API).

    - `requested_role: optional string or null`

      The role the member asked for, when the request was for a role.

    - `requester_user_id: optional string or null`

      ID of the member who filed the request; unset for request types that are not filed by a member account.

    - `resolution: optional "decision" or "unspecified" or null`

      How the request was resolved. `decision`: an admin of the organization approved or dismissed it. Omitted on records stored before this field existed. New values may be added over time.

      - `"decision"`

      - `"unspecified"`
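
Because `resolution` is omitted on older records and may gain values over time, a client is safer handling both cases explicitly. A minimal sketch, assuming the activity is a decoded JSON dictionary; the helper name `normalize_resolution` and the bucket names `not_recorded` and `other` are hypothetical and are not values the API returns.

```python
from typing import Any

# The values documented for `resolution`.
KNOWN_RESOLUTIONS = {"decision", "unspecified"}


def normalize_resolution(activity: dict[str, Any]) -> str:
    """Hypothetical helper: map `resolution` onto a closed set of buckets."""
    value = activity.get("resolution")
    if value is None:
        # Covers both an omitted field (older records) and an explicit null.
        return "not_recorded"  # hypothetical client-side bucket
    if value not in KNOWN_RESOLUTIONS:
        # Tolerate values added later instead of raising an error.
        return "other"  # hypothetical client-side bucket
    return value


print(normalize_resolution({"resolution": "decision"}))  # decision
print(normalize_resolution({}))  # not_recorded
```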

  - `AdminSetupChecklistStepDelegated object`

    A step of the Claude Enterprise admin setup checklist was delegated to a teammate, replacing any earlier delegation of that step. The teammate is either an organization member or an email address that has not yet joined the organization.

    - `type: optional "admin_setup_checklist_step_delegated"`

      default: admin_setup_checklist_step_delegated

    - `actor: APIActor or UserActor or UnauthenticatedUserActor or 9 more`

      - `APIActor object`

        - `type: optional "api_actor"`

          default: api_actor

        - `api_key_id: string`

        - `ip_address: string`

        - `user_agent: string`

      - `UserActor object`

        - `type: optional "user_actor"`

          default: user_actor

        - `email_address: string`

          format: email

        - `ip_address: string`

        - `user_agent: string`

        - `user_id: string`

      - `UnauthenticatedUserActor object`

        - `type: optional "unauthenticated_user_actor"`

          default: unauthenticated_user_actor

        - `ip_address: string`

        - `user_agent: string`

        - `unauthenticated_email_address: optional string or null`

          format: email

      - `AnthropicActor object`

        - `type: optional "anthropic_actor"`

          default: anthropic_actor

        - `email_address: optional string or null`

          format: email

      - `SystemActor object`

        Automated background processing performed by Anthropic systems, acting
        without a user or customer credential.

        - `type: optional "system_actor"`

          default: system_actor

        - `service: optional string or null`

          Name of the automated process that performed the action, when known.

      - `AgentActor object`

        An agent acting under its own identity rather than a user's.

        - `type: optional "agent_actor"`

          default: agent_actor

        - `agent_id: string`

          The agent's ID, such as "cagt_01HX...".

      - `AdminAPIKeyActor object`

        - `type: optional "admin_api_key_actor"`

          default: admin_api_key_actor

        - `admin_api_key_id: string`

        - `ip_address: string`

        - `user_agent: string`

      - `ServiceAccountActor object`

        - `type: optional "service_account_actor"`

          default: service_account_actor

        - `ip_address: string`

        - `service_account_id: string`

        - `user_agent: string`

      - `ScimDirectorySyncActor object`

        - `type: optional "scim_directory_sync_actor"`

          default: scim_directory_sync_actor

        - `directory_id: string`

        - `workos_event_id: string`

        - `idp_connection_type: optional string or null`

      - `FederatedIdentityActor object`

        A federated external workload authenticated via a verified OIDC token.

        Carries the verified issuer, subject, and audience claims from the
        presented JWT.

        - `type: optional "federated_identity_actor"`

          default: federated_identity_actor

        - `issuer: string`

        - `subject: string`

        - `audience: optional array of string`

        - `ip_address: optional string or null`

        - `user_agent: optional string or null`

      - `FederatedActor object`

        An external identity asserted by a trusted provider — a cloud-provider
        gateway or a customer-registered federation issuer — acting without an
        Anthropic-provisioned account or service account.

        - `type: optional "federated_actor"`

          default: federated_actor

        - `provider: Aws or Azure or Gcp or Oidc`

          - `Aws object`

            Asserting party: the AWS account the organization is bound to.

            - `type: optional "aws"`

              default: aws

            - `account_id: string`

            - `signed_principal: string`

              The AWS-signed ARN of the IAM principal that requested the token.

          - `Azure object`

            Asserting party: the Azure subscription the organization is bound to.

            - `type: optional "azure"`

              default: azure

            - `subscription_id: string`

          - `Gcp object`

            Asserting party: the GCP project the organization is bound to.

            - `type: optional "gcp"`

              default: gcp

            - `project_number: string`

          - `Oidc object`

            Asserting party: a customer-registered OIDC federation issuer.

            - `type: optional "oidc"`

              default: oidc

            - `issuer: optional string or null`

              The federation issuer's URL. Null when the presented credential failed verification.

        - `ip_address: optional string or null`

        - `subject: optional string or null`

          The provider's verified identifier for the caller; its form depends on the provider.

        - `user_agent: optional string or null`

      - `AttestedDeviceActor object`

        An attested mobile device authenticated via Apple App Attest.

        - `type: optional "attested_device_actor"`

          default: attested_device_actor

        - `external_client_id: string`

        - `kid_hash: string`

        - `ip_address: optional string or null`

        - `user_agent: optional string or null`

    - `step: string`

      The checklist step that was delegated, for example `enable_sso` or `verify_domain`.

    - `id: optional string`

      Unique identifier for the activity, for example `activity_abcd1234`.

    - `created_at: optional string`

      When this activity occurred.

      format: date-time

    - `delegate_email: optional string or null`

      Email address the step was delegated to; present only when the delegate is not yet an organization member.

    - `delegate_user_id: optional string or null`

      Tagged ID of the organization member the step was delegated to; absent when the step was delegated to an email address that has not joined the organization.

    - `organization_id: optional string or null`

      ID of the organization this activity is associated with.

    - `organization_uuid: optional string or null`

      UUID of the organization where the activity occurred. Null when the activity is not tied to an organization (for example, login and logout events or calls to the Compliance API).
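
The delegate is identified by `delegate_user_id` for members and by `delegate_email` for addresses that have not joined, so a client has to check both fields. A minimal sketch, assuming the activity is a decoded JSON dictionary; the helper name `delegate_of`, the `user` and `email` tags, and the sample values are hypothetical.

```python
from typing import Any, Optional


def delegate_of(activity: dict[str, Any]) -> Optional[tuple[str, str]]:
    """Hypothetical helper: return (kind, identifier) for the delegate."""
    if activity.get("delegate_user_id"):
        # The delegate is already an organization member.
        return ("user", activity["delegate_user_id"])
    if activity.get("delegate_email"):
        # The delegate has not joined the organization yet.
        return ("email", activity["delegate_email"])
    # Both fields are optional and nullable, so allow for neither being set.
    return None


# Hypothetical activity fragment; the address is a placeholder.
sample = {"step": "enable_sso", "delegate_email": "teammate@example.com"}
print(delegate_of(sample))  # ('email', 'teammate@example.com')
```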

  - `AdminSetupChecklistStepDelegationCancelled object`

    The delegation of a Claude Enterprise admin setup checklist step was cancelled.

    - `type: optional "admin_setup_checklist_step_delegation_cancelled"`

      default: admin_setup_checklist_step_delegation_cancelled

    - `actor: APIActor or UserActor or UnauthenticatedUserActor or 9 more`

      - `APIActor object`

        - `type: optional "api_actor"`

          default: api_actor

        - `api_key_id: string`

        - `ip_address: string`

        - `user_agent: string`

      - `UserActor object`

        - `type: optional "user_actor"`

          default: user_actor

        - `email_address: string`

          format: email

        - `ip_address: string`

        - `user_agent: string`

        - `user_id: string`

      - `UnauthenticatedUserActor object`

        - `type: optional "unauthenticated_user_actor"`

          default: unauthenticated_user_actor

        - `ip_address: string`

        - `user_agent: string`

        - `unauthenticated_email_address: optional string or null`

          format: email

      - `AnthropicActor object`

        - `type: optional "anthropic_actor"`

          default: anthropic_actor

        - `email_address: optional string or null`

          format: email

      - `SystemActor object`

        Automated background processing performed by Anthropic systems, acting
        without a user or customer credential.

        - `type: optional "system_actor"`

          default: system_actor

        - `service: optional string or null`

          Name of the automated process that performed the action, when known.

      - `AgentActor object`

        An agent acting under its own identity rather than a user's.

        - `type: optional "agent_actor"`

          default: agent_actor

        - `agent_id: string`

          The agent's ID, such as "cagt_01HX...".

      - `AdminAPIKeyActor object`

        - `type: optional "admin_api_key_actor"`

          default: admin_api_key_actor

        - `admin_api_key_id: string`

        - `ip_address: string`

        - `user_agent: string`

      - `ServiceAccountActor object`

        - `type: optional "service_account_actor"`

          default: service_account_actor

        - `ip_address: string`

        - `service_account_id: string`

        - `user_agent: string`

      - `ScimDirectorySyncActor object`

        - `type: optional "scim_directory_sync_actor"`

          default: scim_directory_sync_actor

        - `directory_id: string`

        - `workos_event_id: string`

        - `idp_connection_type: optional string or null`

      - `FederatedIdentityActor object`

        A federated external workload authenticated via a verified OIDC token.

        Carries the verified issuer, subject, and audience claims from the
        presented JWT.

        - `type: optional "federated_identity_actor"`

          default: federated_identity_actor

        - `issuer: string`

        - `subject: string`

        - `audience: optional array of string`

        - `ip_address: optional string or null`

        - `user_agent: optional string or null`

      - `FederatedActor object`

        An external identity asserted by a trusted provider — a cloud-provider
        gateway or a customer-registered federation issuer — acting without an
        Anthropic-provisioned account or service account.

        - `type: optional "federated_actor"`

          default: federated_actor

        - `provider: Aws or Azure or Gcp or Oidc`

          - `Aws object`

            Asserting party: the AWS account the organization is bound to.

            - `type: optional "aws"`

              default: aws

            - `account_id: string`

            - `signed_principal: string`

              The AWS-signed ARN of the IAM principal that requested the token.

          - `Azure object`

            Asserting party: the Azure subscription the organization is bound to.

            - `type: optional "azure"`

              default: azure

            - `subscription_id: string`

          - `Gcp object`

            Asserting party: the GCP project the organization is bound to.

            - `type: optional "gcp"`

              default: gcp

            - `project_number: string`

          - `Oidc object`

            Asserting party: a customer-registered OIDC federation issuer.

            - `type: optional "oidc"`

              default: oidc

            - `issuer: optional string or null`

              The federation issuer's URL. Null when the presented credential failed verification.

        - `ip_address: optional string or null`

        - `subject: optional string or null`

          The provider's verified identifier for the caller; its form depends on the provider.

        - `user_agent: optional string or null`

      - `AttestedDeviceActor object`

        An attested mobile device authenticated via Apple App Attest.

        - `type: optional "attested_device_actor"`

          default: attested_device_actor

        - `external_client_id: string`

        - `kid_hash: string`

        - `ip_address: optional string or null`

        - `user_agent: optional string or null`

    - `step: string`

      The checklist step whose delegation was cancelled.

    - `id: optional string`

      Unique identifier for the activity, e.g. "activity_abcd1234".

    - `created_at: optional string`

      When this activity occurred.

      format: date-time

    - `organization_id: optional string or null`

      ID of the organization this activity is associated with.

    - `organization_uuid: optional string or null`

      Organization UUID where the activity occurred. Null when the activity is not tied to an organization (for example, login and logout events or calls to the Compliance API).
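
The `provider` field of a `FederatedActor` is itself a union, and each variant names the asserting party with a different field. The following is a minimal sketch of how a client might turn it into a readable label, assuming the activity has already been decoded from JSON into a dictionary. The helper name `asserting_party`, the label wording, and the sample values are hypothetical.

```python
def asserting_party(actor: dict) -> str:
    """Hypothetical helper: describe who asserted a federated_actor's identity."""
    provider = actor["provider"]
    kind = provider.get("type")  # `type` is optional, so it may be missing
    if kind == "aws":
        return f"aws account {provider['account_id']} ({provider['signed_principal']})"
    if kind == "azure":
        return f"azure subscription {provider['subscription_id']}"
    if kind == "gcp":
        return f"gcp project {provider['project_number']}"
    if kind == "oidc":
        issuer = provider.get("issuer")
        # A null issuer means the presented credential failed verification.
        if issuer is None:
            return "oidc issuer (unverified or not reported)"
        return f"oidc issuer {issuer}"
    # Assumption: a missing or unrecognized type is reported, not guessed.
    return "unknown provider"


# Hypothetical sample values.
sample = {
    "type": "federated_actor",
    "provider": {"type": "gcp", "project_number": "123456789012"},
}
print(asserting_party(sample))  # gcp project 123456789012
```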

  - `AgeVerified object`

    User age was verified.

    This activity type is retired: this feed no longer records age
    verifications. Activities of this type recorded earlier are still returned.

    - `type: optional "age_verified"`

      default: age_verified

    - `actor: APIActor or UserActor or UnauthenticatedUserActor or 9 more`

      - `APIActor object`

        - `type: optional "api_actor"`

          default: api_actor

        - `api_key_id: string`

        - `ip_address: string`

        - `user_agent: string`

      - `UserActor object`

        - `type: optional "user_actor"`

          default: user_actor

        - `email_address: string`

          format: email

        - `ip_address: string`

        - `user_agent: string`

        - `user_id: string`

      - `UnauthenticatedUserActor object`

        - `type: optional "unauthenticated_user_actor"`

          default: unauthenticated_user_actor

        - `ip_address: string`

        - `user_agent: string`

        - `unauthenticated_email_address: optional string or null`

          format: email

      - `AnthropicActor object`

        - `type: optional "anthropic_actor"`

          default: anthropic_actor

        - `email_address: optional string or null`

          format: email

      - `SystemActor object`

        Automated background processing performed by Anthropic systems, acting
        without a user or customer credential.

        - `type: optional "system_actor"`

          default: system_actor

        - `service: optional string or null`

          Name of the automated process that performed the action, when known.

      - `AgentActor object`

        An agent acting under its own identity rather than a user's.

        - `type: optional "agent_actor"`

          default: agent_actor

        - `agent_id: string`

          The agent's ID, such as "cagt_01HX...".

      - `AdminAPIKeyActor object`

        - `type: optional "admin_api_key_actor"`

          default: admin_api_key_actor

        - `admin_api_key_id: string`

        - `ip_address: string`

        - `user_agent: string`

      - `ServiceAccountActor object`

        - `type: optional "service_account_actor"`

          default: service_account_actor

        - `ip_address: string`

        - `service_account_id: string`

        - `user_agent: string`

      - `ScimDirectorySyncActor object`

        - `type: optional "scim_directory_sync_actor"`

          default: scim_directory_sync_actor

        - `directory_id: string`

        - `workos_event_id: string`

        - `idp_connection_type: optional string or null`

      - `FederatedIdentityActor object`

        A federated external workload authenticated via a verified OIDC token.

        Carries the verified issuer, subject, and audience claims from the
        presented JWT.

        - `type: optional "federated_identity_actor"`

          default: federated_identity_actor

        - `issuer: string`

        - `subject: string`

        - `audience: optional array of string`

        - `ip_address: optional string or null`

        - `user_agent: optional string or null`

      - `FederatedActor object`

        An external identity asserted by a trusted provider — a cloud-provider
        gateway or a customer-registered federation issuer — acting without an
        Anthropic-provisioned account or service account.

        - `type: optional "federated_actor"`

          default: federated_actor

        - `provider: Aws or Azure or Gcp or Oidc`

          - `Aws object`

            Asserting party: the AWS account the organization is bound to.

            - `type: optional "aws"`

              default: aws

            - `account_id: string`

            - `signed_principal: string`

              The AWS-signed ARN of the IAM principal that requested the token.

          - `Azure object`

            Asserting party: the Azure subscription the organization is bound to.

            - `type: optional "azure"`

              default: azure

            - `subscription_id: string`

          - `Gcp object`

            Asserting party: the GCP project the organization is bound to.

            - `type: optional "gcp"`

              default: gcp

            - `project_number: string`

          - `Oidc object`

            Asserting party: a customer-registered OIDC federation issuer.

            - `type: optional "oidc"`

              default: oidc

            - `issuer: optional string or null`

              The federation issuer's URL. Null when the presented credential failed verification.

        - `ip_address: optional string or null`

        - `subject: optional string or null`

          The provider's verified identifier for the caller; its form depends on the provider.

        - `user_agent: optional string or null`

      - `AttestedDeviceActor object`

        An attested mobile device authenticated via Apple App Attest.

        - `type: optional "attested_device_actor"`

          default: attested_device_actor

        - `external_client_id: string`

        - `kid_hash: string`

        - `ip_address: optional string or null`

        - `user_agent: optional string or null`

    - `id: optional string`

      Unique identifier for the activity, e.g. "activity_abcd1234".

    - `created_at: optional string`

      When this activity occurred.

      format: date-time

    - `organization_id: optional string or null`

      ID of the organization this activity is associated with.

    - `organization_uuid: optional string or null`

      Organization UUID where the activity occurred. Null when the activity is not tied to an organization (for example, login and logout events or calls to the Compliance API).
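
The `actor` union has twelve variants that are distinguished by `type`. One way to get a single display identifier per actor is a lookup table from `type` to a field of that variant. This is a sketch: which field counts as the identifier for each variant is an assumption, and the names `ACTOR_ID_FIELD` and `actor_identifier` and the sample values are hypothetical. The sample uses the retired `age_verified` type, because earlier records of it are still returned.

```python
from typing import Optional

# Assumption: the most useful identifying field for each actor variant.
ACTOR_ID_FIELD = {
    "api_actor": "api_key_id",
    "user_actor": "user_id",
    "unauthenticated_user_actor": "unauthenticated_email_address",
    "anthropic_actor": "email_address",
    "system_actor": "service",
    "agent_actor": "agent_id",
    "admin_api_key_actor": "admin_api_key_id",
    "service_account_actor": "service_account_id",
    "scim_directory_sync_actor": "directory_id",
    "federated_identity_actor": "subject",
    "federated_actor": "subject",
    "attested_device_actor": "external_client_id",
}


def actor_identifier(actor: dict) -> Optional[str]:
    """Hypothetical helper: return the actor's identifier, or None if unavailable."""
    field = ACTOR_ID_FIELD.get(actor.get("type"))
    # Some of these fields are optional or nullable, so use .get().
    return actor.get(field) if field else None


# Hypothetical sample values.
activity = {
    "type": "age_verified",
    "actor": {
        "type": "user_actor",
        "email_address": "user@example.com",
        "ip_address": "192.0.2.10",
        "user_agent": "example-agent/1.0",
        "user_id": "example-user-id",
    },
}
print(actor_identifier(activity["actor"]))  # example-user-id
```

Returning `None` for a missing or unrecognized `type` keeps one unexpected record from stopping a whole export.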

  - `AnonymousMobileLoginAttempted object`

    An anonymous mobile login was attempted.

    - `type: optional "anonymous_mobile_login_attempted"`

      default: anonymous_mobile_login_attempted

    - `actor: APIActor or UserActor or UnauthenticatedUserActor or 9 more`

      - `APIActor object`

        - `type: optional "api_actor"`

          default: api_actor

        - `api_key_id: string`

        - `ip_address: string`

        - `user_agent: string`

      - `UserActor object`

        - `type: optional "user_actor"`

          default: user_actor

        - `email_address: string`

          format: email

        - `ip_address: string`

        - `user_agent: string`

        - `user_id: string`

      - `UnauthenticatedUserActor object`

        - `type: optional "unauthenticated_user_actor"`

          default: unauthenticated_user_actor

        - `ip_address: string`

        - `user_agent: string`

        - `unauthenticated_email_address: optional string or null`

          format: email

      - `AnthropicActor object`

        - `type: optional "anthropic_actor"`

          default: anthropic_actor

        - `email_address: optional string or null`

          format: email

      - `SystemActor object`

        Automated background processing performed by Anthropic systems, acting
        without a user or customer credential.

        - `type: optional "system_actor"`

          default: system_actor

        - `service: optional string or null`

          Name of the automated process that performed the action, when known.

      - `AgentActor object`

        An agent acting under its own identity rather than a user's.

        - `type: optional "agent_actor"`

          default: agent_actor

        - `agent_id: string`

          The agent's ID, such as "cagt_01HX...".

      - `AdminAPIKeyActor object`

        - `type: optional "admin_api_key_actor"`

          default: admin_api_key_actor

        - `admin_api_key_id: string`

        - `ip_address: string`

        - `user_agent: string`

      - `ServiceAccountActor object`

        - `type: optional "service_account_actor"`

          default: service_account_actor

        - `ip_address: string`

        - `service_account_id: string`

        - `user_agent: string`

      - `ScimDirectorySyncActor object`

        - `type: optional "scim_directory_sync_actor"`

          default: scim_directory_sync_actor

        - `directory_id: string`

        - `workos_event_id: string`

        - `idp_connection_type: optional string or null`

      - `FederatedIdentityActor object`

        A federated external workload authenticated via a verified OIDC token.

        Carries the verified issuer, subject, and audience claims from the
        presented JWT.

        - `type: optional "federated_identity_actor"`

          default: federated_identity_actor

        - `issuer: string`

        - `subject: string`

        - `audience: optional array of string`

        - `ip_address: optional string or null`

        - `user_agent: optional string or null`

      - `FederatedActor object`

        An external identity asserted by a trusted provider — a cloud-provider
        gateway or a customer-registered federation issuer — acting without an
        Anthropic-provisioned account or service account.

        - `type: optional "federated_actor"`

          default: federated_actor

        - `provider: Aws or Azure or Gcp or Oidc`

          - `Aws object`

            Asserting party: the AWS account the organization is bound to.

            - `type: optional "aws"`

              default: aws

            - `account_id: string`

            - `signed_principal: string`

              The AWS-signed ARN of the IAM principal that requested the token.

          - `Azure object`

            Asserting party: the Azure subscription the organization is bound to.

            - `type: optional "azure"`

              default: azure

            - `subscription_id: string`

          - `Gcp object`

            Asserting party: the GCP project the organization is bound to.

            - `type: optional "gcp"`

              default: gcp

            - `project_number: string`

          - `Oidc object`

            Asserting party: a customer-registered OIDC federation issuer.

            - `type: optional "oidc"`

              default: oidc

            - `issuer: optional string or null`

              The federation issuer's URL. Null when the presented credential failed verification.

        - `ip_address: optional string or null`

        - `subject: optional string or null`

          The provider's verified identifier for the caller; its form depends on the provider.

        - `user_agent: optional string or null`

      - `AttestedDeviceActor object`

        An attested mobile device authenticated via Apple App Attest.

        - `type: optional "attested_device_actor"`

          default: attested_device_actor

        - `external_client_id: string`

        - `kid_hash: string`

        - `ip_address: optional string or null`

        - `user_agent: optional string or null`

    - `id: optional string`

      Unique identifier for the activity, e.g. "activity_abcd1234".

    - `created_at: optional string`

      When this activity occurred.

      format: date-time

    - `organization_id: optional string or null`

      ID of the organization this activity is associated with.

    - `organization_uuid: optional string or null`

      Organization UUID where the activity occurred. Null when the activity is not tied to an organization (for example, login and logout events or calls to the Compliance API).
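
Because `organization_uuid` is optional and nullable, code that aggregates activities by organization needs a bucket for records with no organization. A minimal sketch, assuming the activities are already decoded into dictionaries; the helper name `group_by_organization` and the sample values are hypothetical.

```python
from collections import defaultdict


def group_by_organization(activities: list) -> dict:
    """Hypothetical helper: group activities by organization_uuid."""
    groups = defaultdict(list)
    for activity in activities:
        # Assumption: a null value and an absent field both go under the None key.
        groups[activity.get("organization_uuid")].append(activity)
    return dict(groups)


# Hypothetical sample values.
activities = [
    {"type": "anonymous_mobile_login_attempted", "organization_uuid": None},
    {"type": "api_key_created", "organization_uuid": "example-org-uuid"},
    {"type": "anonymous_mobile_login_attempted"},
]
groups = group_by_organization(activities)
print(len(groups[None]))  # 2
```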

  - `AnthropicAccess object`

    An Anthropic employee accessed customer data under a permitted access reason.

    - `type: optional "anthropic_access"`

      default: anthropic_access

    - `actor: APIActor or UserActor or UnauthenticatedUserActor or 9 more`

      - `APIActor object`

        - `type: optional "api_actor"`

          default: api_actor

        - `api_key_id: string`

        - `ip_address: string`

        - `user_agent: string`

      - `UserActor object`

        - `type: optional "user_actor"`

          default: user_actor

        - `email_address: string`

          format: email

        - `ip_address: string`

        - `user_agent: string`

        - `user_id: string`

      - `UnauthenticatedUserActor object`

        - `type: optional "unauthenticated_user_actor"`

          default: unauthenticated_user_actor

        - `ip_address: string`

        - `user_agent: string`

        - `unauthenticated_email_address: optional string or null`

          format: email

      - `AnthropicActor object`

        - `type: optional "anthropic_actor"`

          default: anthropic_actor

        - `email_address: optional string or null`

          format: email

      - `SystemActor object`

        Automated background processing performed by Anthropic systems, acting
        without a user or customer credential.

        - `type: optional "system_actor"`

          default: system_actor

        - `service: optional string or null`

          Name of the automated process that performed the action, when known.

      - `AgentActor object`

        An agent acting under its own identity rather than a user's.

        - `type: optional "agent_actor"`

          default: agent_actor

        - `agent_id: string`

          The agent's ID, such as "cagt_01HX...".

      - `AdminAPIKeyActor object`

        - `type: optional "admin_api_key_actor"`

          default: admin_api_key_actor

        - `admin_api_key_id: string`

        - `ip_address: string`

        - `user_agent: string`

      - `ServiceAccountActor object`

        - `type: optional "service_account_actor"`

          default: service_account_actor

        - `ip_address: string`

        - `service_account_id: string`

        - `user_agent: string`

      - `ScimDirectorySyncActor object`

        - `type: optional "scim_directory_sync_actor"`

          default: scim_directory_sync_actor

        - `directory_id: string`

        - `workos_event_id: string`

        - `idp_connection_type: optional string or null`

      - `FederatedIdentityActor object`

        A federated external workload authenticated via a verified OIDC token.

        Carries the verified issuer, subject, and audience claims from the
        presented JWT.

        - `type: optional "federated_identity_actor"`

          default: federated_identity_actor

        - `issuer: string`

        - `subject: string`

        - `audience: optional array of string`

        - `ip_address: optional string or null`

        - `user_agent: optional string or null`

      - `FederatedActor object`

        An external identity asserted by a trusted provider — a cloud-provider
        gateway or a customer-registered federation issuer — acting without an
        Anthropic-provisioned account or service account.

        - `type: optional "federated_actor"`

          default: federated_actor

        - `provider: Aws or Azure or Gcp or Oidc`

          - `Aws object`

            Asserting party: the AWS account the organization is bound to.

            - `type: optional "aws"`

              default: aws

            - `account_id: string`

            - `signed_principal: string`

              The AWS-signed ARN of the IAM principal that requested the token.

          - `Azure object`

            Asserting party: the Azure subscription the organization is bound to.

            - `type: optional "azure"`

              default: azure

            - `subscription_id: string`

          - `Gcp object`

            Asserting party: the GCP project the organization is bound to.

            - `type: optional "gcp"`

              default: gcp

            - `project_number: string`

          - `Oidc object`

            Asserting party: a customer-registered OIDC federation issuer.

            - `type: optional "oidc"`

              default: oidc

            - `issuer: optional string or null`

              The federation issuer's URL. Null when the presented credential failed verification.

        - `ip_address: optional string or null`

        - `subject: optional string or null`

          The provider's verified identifier for the caller; its form depends on the provider.

        - `user_agent: optional string or null`

      - `AttestedDeviceActor object`

        An attested mobile device authenticated via Apple App Attest.

        - `type: optional "attested_device_actor"`

          default: attested_device_actor

        - `external_client_id: string`

        - `kid_hash: string`

        - `ip_address: optional string or null`

        - `user_agent: optional string or null`

    - `reason_code: "incident_response" or "safety_review" or "unspecified"`

      The permitted access reason under which the data was accessed.

      - `"incident_response"`

      - `"safety_review"`

      - `"unspecified"`

    - `id: optional string`

      Unique identifier for the activity, e.g. "activity_abcd1234".

    - `accessed_at: optional string or null`

      When the data was accessed.

      format: date-time

    - `accessor_department: optional string or null`

      The team or department of the Anthropic employee who accessed the data.

    - `created_at: optional string`

      When this activity occurred.

      format: date-time

    - `organization_id: optional string or null`

      ID of the organization this activity is associated with.

    - `organization_uuid: optional string or null`

      Organization UUID where the activity occurred. Null when the activity is not tied to an organization (for example, login and logout events or calls to the Compliance API).

    - `resource_details: optional object or null`

      The resource that was accessed. Some records do not name one.

      - `type: string`

        The kind of resource, for example "message" (a Messages API request). More kinds will be added, so clients should accept any value.

      - `id: string`

        The resource's identifier as the organization knows it, e.g. the tagged ID "msg_01HX...".

    - `transparency_log_leaf_index: optional number or null`

      The organization-scoped leaf index of this activity in the transparency log, set when the activity was ingested through the tamper-evident log. This is an UNVERIFIED lookup hint: its presence is never evidence of log inclusion. Verify the log's inclusion proof before treating the activity as tamper-logged. Absent for activities recorded before transparency-log coverage began or outside that coverage.

    - `user_profile_id: optional string or null`

      Tagged ID of the user profile the accessed data was created under, e.g. "uprof_01HX...". Present only when the data was created under a user profile.

    - `workspace_id: optional string or null`

      Tagged workspace ID, e.g. "wrkspc_01HX...". Not set when the data is not attributed to a workspace.

    - `workspace_uuid: optional string or null`

      **Deprecated**

      The workspace's ID as a UUID. Deprecated: use `workspace_id` instead.
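
The `AnthropicAccess` fields carry three rules for clients: accept any `resource_details.type`, read `workspace_id` rather than the deprecated `workspace_uuid`, and never treat `transparency_log_leaf_index` as proof of inclusion. The sketch below applies them when flattening a record for a report. The helper name `summarize_access`, the output keys, and the sample values are hypothetical, and the inclusion-proof check itself is out of scope here.

```python
def summarize_access(activity: dict) -> dict:
    """Hypothetical helper: flatten an anthropic_access activity for reporting."""
    # resource_details may be absent or null when no resource is named.
    details = activity.get("resource_details") or {}
    return {
        "reason": activity["reason_code"],
        "accessed_at": activity.get("accessed_at"),
        # Pass the kind through unchanged, since new kinds will be added.
        "resource_type": details.get("type"),
        "resource_id": details.get("id"),
        # Read workspace_id only; workspace_uuid is deprecated.
        "workspace_id": activity.get("workspace_id"),
        # Lookup hint only. Index 0 is kept because no truthiness test is applied.
        "leaf_index_hint": activity.get("transparency_log_leaf_index"),
        # Assumption: stays False until a separate inclusion-proof check succeeds.
        "inclusion_verified": False,
    }


# Hypothetical sample values.
summary = summarize_access({
    "type": "anthropic_access",
    "reason_code": "safety_review",
    "resource_details": {"type": "message", "id": "msg_example"},
    "transparency_log_leaf_index": 0,
})
print(summary["resource_type"], summary["inclusion_verified"])  # message False
```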

  - `APIKeyCreated object`

    A new API key was created.

    - `type: optional "api_key_created"`

      default: api_key_created

    - `actor: APIActor or UserActor or UnauthenticatedUserActor or 9 more`

      - `APIActor object`

        - `type: optional "api_actor"`

          default: api_actor

        - `api_key_id: string`

        - `ip_address: string`

        - `user_agent: string`

      - `UserActor object`

        - `type: optional "user_actor"`

          default: user_actor

        - `email_address: string`

          format: email

        - `ip_address: string`

        - `user_agent: string`

        - `user_id: string`

      - `UnauthenticatedUserActor object`

        - `type: optional "unauthenticated_user_actor"`

          default: unauthenticated_user_actor

        - `ip_address: string`

        - `user_agent: string`

        - `unauthenticated_email_address: optional string or null`

          format: email

      - `AnthropicActor object`

        - `type: optional "anthropic_actor"`

          default: anthropic_actor

        - `email_address: optional string or null`

          format: email

      - `SystemActor object`

        Automated background processing performed by Anthropic systems, acting
        without a user or customer credential.

        - `type: optional "system_actor"`

          default: system_actor

        - `service: optional string or null`

          Name of the automated process that performed the action, when known.

      - `AgentActor object`

        An agent acting under its own identity rather than a user's.

        - `type: optional "agent_actor"`

          default: agent_actor

        - `agent_id: string`

          The agent's ID, such as "cagt_01HX...".

      - `AdminAPIKeyActor object`

        - `type: optional "admin_api_key_actor"`

          default: admin_api_key_actor

        - `admin_api_key_id: string`

        - `ip_address: string`

        - `user_agent: string`

      - `ServiceAccountActor object`

        - `type: optional "service_account_actor"`

          default: service_account_actor

        - `ip_address: string`

        - `service_account_id: string`

        - `user_agent: string`

      - `ScimDirectorySyncActor object`

        - `type: optional "scim_directory_sync_actor"`

          default: scim_directory_sync_actor

        - `directory_id: string`

        - `workos_event_id: string`

        - `idp_connection_type: optional string or null`

      - `FederatedIdentityActor object`

        A federated external workload authenticated via a verified OIDC token.

        Carries the verified issuer, subject, and audience claims from the
        presented JWT.

        - `type: optional "federated_identity_actor"`

          default: federated_identity_actor

        - `issuer: string`

        - `subject: string`

        - `audience: optional array of string`

        - `ip_address: optional string or null`

        - `user_agent: optional string or null`

      - `FederatedActor object`

        An external identity asserted by a trusted provider — a cloud-provider
        gateway or a customer-registered federation issuer — acting without an
        Anthropic-provisioned account or service account.

        - `type: optional "federated_actor"`

          default: federated_actor

        - `provider: Aws or Azure or Gcp or Oidc`

          - `Aws object`

            Asserting party: the AWS account the organization is bound to.

            - `type: optional "aws"`

              default: aws

            - `account_id: string`

            - `signed_principal: string`

              The AWS-signed ARN of the IAM principal that requested the token.

          - `Azure object`

            Asserting party: the Azure subscription the organization is bound to.

            - `type: optional "azure"`

              default: azure

            - `subscription_id: string`

          - `Gcp object`

            Asserting party: the GCP project the organization is bound to.

            - `type: optional "gcp"`

              default: gcp

            - `project_number: string`

          - `Oidc object`

            Asserting party: a customer-registered OIDC federation issuer.

            - `type: optional "oidc"`

              default: oidc

            - `issuer: optional string or null`

              The federation issuer's URL. Null when the presented credential failed verification.

        - `ip_address: optional string or null`

        - `subject: optional string or null`

          The provider's verified identifier for the caller; its form depends on the provider.

        - `user_agent: optional string or null`

      - `AttestedDeviceActor object`

        An attested mobile device authenticated via Apple App Attest.

        - `type: optional "attested_device_actor"`

          default: attested_device_actor

        - `external_client_id: string`

        - `kid_hash: string`

        - `ip_address: optional string or null`

        - `user_agent: optional string or null`

    - `api_key_id: string`

      The tagged ID of the created API key.

    - `id: optional string`

      Unique identifier for the activity, e.g. "activity_abcd1234".

    - `created_at: optional string`

      When this activity occurred.

      format: date-time

    - `organization_id: optional string or null`

      ID of the organization this activity is associated with.

    - `organization_uuid: optional string or null`

      Organization UUID where the activity occurred. Null when the activity is not tied to an organization (for example, login and logout events or calls to the Compliance API).

    - `restricted_to_organization: optional boolean or null`

      Whether the key was restricted to the creating organization rather than granted access across the whole parent organization.

    - `scopes: optional array of string`

      The scopes for this API key.
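
`restricted_to_organization` can be `true`, `false`, null, or absent, so a plain truthiness test would confuse an unreported value with a key that has access across the parent organization. A minimal sketch that keeps the cases apart; the helper name `key_reach`, its labels, and the sample values are hypothetical.

```python
def key_reach(activity: dict) -> str:
    """Hypothetical helper: classify the reach of a key from api_key_created."""
    restricted = activity.get("restricted_to_organization")
    if restricted is True:
        return "creating organization only"
    if restricted is False:
        return "whole parent organization"
    # Assumption: null or absent means the record does not say.
    return "not reported"


# Hypothetical sample values.
created = {
    "type": "api_key_created",
    "api_key_id": "example-key-id",
    "restricted_to_organization": False,
}
scopes = created.get("scopes", [])  # `scopes` is optional
print(key_reach(created), scopes)  # whole parent organization []
```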

  - `AppleWatchLoginSucceeded object`

    A user's Apple Watch was signed in to Claude through the Claude app on their iPhone.

    - `type: optional "apple_watch_login_succeeded"`

      default: apple_watch_login_succeeded

    - `actor: APIActor or UserActor or UnauthenticatedUserActor or 9 more`

      - `APIActor object`

        - `type: optional "api_actor"`

          default: api_actor

        - `api_key_id: string`

        - `ip_address: string`

        - `user_agent: string`

      - `UserActor object`

        - `type: optional "user_actor"`

          default: user_actor

        - `email_address: string`

          format: email

        - `ip_address: string`

        - `user_agent: string`

        - `user_id: string`

      - `UnauthenticatedUserActor object`

        - `type: optional "unauthenticated_user_actor"`

          default: unauthenticated_user_actor

        - `ip_address: string`

        - `user_agent: string`

        - `unauthenticated_email_address: optional string or null`

          format: email

      - `AnthropicActor object`

        - `type: optional "anthropic_actor"`

          default: anthropic_actor

        - `email_address: optional string or null`

          format: email

      - `SystemActor object`

        Automated background processing performed by Anthropic systems, acting
        without a user or customer credential.

        - `type: optional "system_actor"`

          default: system_actor

        - `service: optional string or null`

          Name of the automated process that performed the action, when known.

      - `AgentActor object`

        An agent acting under its own identity rather than a user's.

        - `type: optional "agent_actor"`

          default: agent_actor

        - `agent_id: string`

          The agent's ID, such as "cagt_01HX...".

      - `AdminAPIKeyActor object`

        - `type: optional "admin_api_key_actor"`

          default: admin_api_key_actor

        - `admin_api_key_id: string`

        - `ip_address: string`

        - `user_agent: string`

      - `ServiceAccountActor object`

        - `type: optional "service_account_actor"`

          default: service_account_actor

        - `ip_address: string`

        - `service_account_id: string`

        - `user_agent: string`

      - `ScimDirectorySyncActor object`

        - `type: optional "scim_directory_sync_actor"`

          default: scim_directory_sync_actor

        - `directory_id: string`

        - `workos_event_id: string`

        - `idp_connection_type: optional string or null`

      - `FederatedIdentityActor object`

        A federated external workload authenticated via a verified OIDC token.

        Carries the verified issuer, subject, and audience claims from the
        presented JWT.

        - `type: optional "federated_identity_actor"`

          default: federated_identity_actor

        - `issuer: string`

        - `subject: string`

        - `audience: optional array of string`

        - `ip_address: optional string or null`

        - `user_agent: optional string or null`

      - `FederatedActor object`

        An external identity asserted by a trusted provider — a cloud-provider
        gateway or a customer-registered federation issuer — acting without an
        Anthropic-provisioned account or service account.

        - `type: optional "federated_actor"`

          default: federated_actor

        - `provider: Aws or Azure or Gcp or Oidc`

          - `Aws object`

            Asserting party: the AWS account the organization is bound to.

            - `type: optional "aws"`

              default: aws

            - `account_id: string`

            - `signed_principal: string`

              The AWS-signed ARN of the IAM principal that requested the token.

          - `Azure object`

            Asserting party: the Azure subscription the organization is bound to.

            - `type: optional "azure"`

              default: azure

            - `subscription_id: string`

          - `Gcp object`

            Asserting party: the GCP project the organization is bound to.

            - `type: optional "gcp"`

              default: gcp

            - `project_number: string`

          - `Oidc object`

            Asserting party: a customer-registered OIDC federation issuer.

            - `type: optional "oidc"`

              default: oidc

            - `issuer: optional string or null`

              The federation issuer's URL. Null when the presented credential failed verification.

        - `ip_address: optional string or null`

        - `subject: optional string or null`

          The provider's verified identifier for the caller; its form depends on the provider.

        - `user_agent: optional string or null`

      - `AttestedDeviceActor object`

        An attested mobile device authenticated via Apple App Attest.

        - `type: optional "attested_device_actor"`

          default: attested_device_actor

        - `external_client_id: string`

        - `kid_hash: string`

        - `ip_address: optional string or null`

        - `user_agent: optional string or null`

    - `id: optional string`

      Unique identifier for the activity, e.g. "activity_abcd1234".

    - `created_at: optional string`

      When this activity occurred.

      format: date-time

    - `organization_id: optional string or null`

      ID of the organization this activity is associated with.

    - `organization_uuid: optional string or null`

      Organization UUID where the activity occurred. Null when the activity is not tied to an organization (for example, login and logout events or calls to the Compliance API).
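
To retrieve only activities such as this one, pass the `type` value to the `activity_types[]` query parameter. The sketch below builds the request path only, without authentication or paging. It assumes that multiple values are sent by repeating the parameter and that each `type` shown here is accepted as a filter value; the helper name `activities_path` is hypothetical.

```python
from urllib.parse import urlencode


def activities_path(types: list) -> str:
    """Hypothetical helper: build the list path filtered by activity type."""
    # Assumption: one `activity_types[]` pair per value. urlencode
    # percent-encodes the brackets as %5B%5D.
    query = urlencode([("activity_types[]", t) for t in types])
    base = "/v1/compliance/activities"
    return f"{base}?{query}" if query else base


path = activities_path(["apple_watch_login_succeeded"])
print(path)
# /v1/compliance/activities?activity_types%5B%5D=apple_watch_login_succeeded
```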

  - `ClaudeArtifactAccessFailed object`

    An attempt to access an artifact failed.

    - `type: optional "claude_artifact_access_failed"`

      default: claude_artifact_access_failed

    - `actor: APIActor or UserActor or UnauthenticatedUserActor or 9 more`

      - `APIActor object`

        - `type: optional "api_actor"`

          default: api_actor

        - `api_key_id: string`

        - `ip_address: string`

        - `user_agent: string`

      - `UserActor object`

        - `type: optional "user_actor"`

          default: user_actor

        - `email_address: string`

          format: email

        - `ip_address: string`

        - `user_agent: string`

        - `user_id: string`

      - `UnauthenticatedUserActor object`

        - `type: optional "unauthenticated_user_actor"`

          default: unauthenticated_user_actor

        - `ip_address: string`

        - `user_agent: string`

        - `unauthenticated_email_address: optional string or null`

          format: email

      - `AnthropicActor object`

        - `type: optional "anthropic_actor"`

          default: anthropic_actor

        - `email_address: optional string or null`

          format: email

      - `SystemActor object`

        Automated background processing performed by Anthropic systems, acting
        without a user or customer credential.

        - `type: optional "system_actor"`

          default: system_actor

        - `service: optional string or null`

          Name of the automated process that performed the action, when known.

      - `AgentActor object`

        An agent acting under its own identity rather than a user's.

        - `type: optional "agent_actor"`

          default: agent_actor

        - `agent_id: string`

          The agent's ID, such as "cagt_01HX...".

      - `AdminAPIKeyActor object`

        - `type: optional "admin_api_key_actor"`

          default: admin_api_key_actor

        - `admin_api_key_id: string`

        - `ip_address: string`

        - `user_agent: string`

      - `ServiceAccountActor object`

        - `type: optional "service_account_actor"`

          default: service_account_actor

        - `ip_address: string`

        - `service_account_id: string`

        - `user_agent: string`

      - `ScimDirectorySyncActor object`

        - `type: optional "scim_directory_sync_actor"`

          default: scim_directory_sync_actor

        - `directory_id: string`

        - `workos_event_id: string`

        - `idp_connection_type: optional string or null`

      - `FederatedIdentityActor object`

        A federated external workload authenticated via a verified OIDC token.

        Carries the verified issuer, subject, and audience claims from the
        presented JWT.

        - `type: optional "federated_identity_actor"`

          default: federated_identity_actor

        - `issuer: string`

        - `subject: string`

        - `audience: optional array of string`

        - `ip_address: optional string or null`

        - `user_agent: optional string or null`

      - `FederatedActor object`

        An external identity asserted by a trusted provider — a cloud-provider
        gateway or a customer-registered federation issuer — acting without an
        Anthropic-provisioned account or service account.

        - `type: optional "federated_actor"`

          default: federated_actor

        - `provider: Aws or Azure or Gcp or Oidc`

          - `Aws object`

            Asserting party: the AWS account the organization is bound to.

            - `type: optional "aws"`

              default: aws

            - `account_id: string`

            - `signed_principal: string`

              The AWS-signed ARN of the IAM principal that requested the token.

          - `Azure object`

            Asserting party: the Azure subscription the organization is bound to.

            - `type: optional "azure"`

              default: azure

            - `subscription_id: string`

          - `Gcp object`

            Asserting party: the GCP project the organization is bound to.

            - `type: optional "gcp"`

              default: gcp

            - `project_number: string`

          - `Oidc object`

            Asserting party: a customer-registered OIDC federation issuer.

            - `type: optional "oidc"`

              default: oidc

            - `issuer: optional string or null`

              The federation issuer's URL. Null when the presented credential failed verification.

        - `ip_address: optional string or null`

        - `subject: optional string or null`

          The provider's verified identifier for the caller; its form depends on the provider.

        - `user_agent: optional string or null`

      - `AttestedDeviceActor object`

        An attested mobile device authenticated via Apple App Attest.

        - `type: optional "attested_device_actor"`

          default: attested_device_actor

        - `external_client_id: string`

        - `kid_hash: string`

        - `ip_address: optional string or null`

        - `user_agent: optional string or null`

    - `id: optional string`

      Unique identifier for the activity, e.g. `activity_abcd1234`.

    - `claude_artifact_id: optional string or null`

      The artifact's identifier, when known.

    - `claude_artifact_version_id: optional string or null`

      The version of the artifact the user attempted to access, when known.

    - `created_at: optional string`

      When this activity occurred.

      format: date-time

    - `organization_id: optional string or null`

      ID of the organization this activity is associated with.

    - `organization_uuid: optional string or null`

      UUID of the organization where the activity occurred. Null when the activity is not tied to an organization (for example, login and logout events or calls to the Compliance API).

    - `reason: optional string or null`

      The reason access was denied, when recorded.
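
Each actor type carries a different identifying field, so grouping failed access attempts by actor means branching on `actor.type`. A minimal sketch, assuming `type` is present on both the activity and the actor; the choice of identifying field per actor type, the helper names, and the sample records are hypothetical.

```python
from collections import Counter

# Assumption: one representative identifying field per actor type.
ACTOR_ID_FIELD = {
    "api_actor": "api_key_id",
    "user_actor": "user_id",
    "unauthenticated_user_actor": "unauthenticated_email_address",
    "anthropic_actor": "email_address",
    "system_actor": "service",
    "agent_actor": "agent_id",
    "admin_api_key_actor": "admin_api_key_id",
    "service_account_actor": "service_account_id",
    "scim_directory_sync_actor": "directory_id",
    "federated_identity_actor": "subject",
    "federated_actor": "subject",
    "attested_device_actor": "external_client_id",
}


def actor_label(actor: dict) -> str:
    """Hypothetical helper: 'type:identifier', tolerating null identifiers."""
    kind = actor.get("type", "unknown_actor")
    field = ACTOR_ID_FIELD.get(kind)
    value = actor.get(field) if field else None
    return f"{kind}:{value or 'unidentified'}"


def failures_by_actor(activities: list) -> Counter:
    """Hypothetical helper: count failed artifact access attempts per actor."""
    return Counter(
        actor_label(a["actor"])
        for a in activities
        if a.get("type") == "claude_artifact_access_failed"
    )


# Hypothetical records, trimmed to the fields used here.
failed = "claude_artifact_access_failed"
sample = [
    {"type": failed, "actor": {"type": "user_actor", "user_id": "u1"}},
    {"type": failed, "actor": {"type": "user_actor", "user_id": "u1"}},
    {"type": failed, "actor": {"type": "unauthenticated_user_actor"}},
]
counts = failures_by_actor(sample)
print(counts["user_actor:u1"])  # 2
```

Several identifying fields are optional or nullable, so the label falls back to a placeholder instead of raising an error.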

  - `ClaudeArtifactCommented object`

    Comment activity on a published artifact, such as a comment being added, a thread's resolved state being changed, or a thread being deleted. The actor is the user who performed the action. The comment text itself is stored with the artifact and is not part of this record.

    - `type: optional "claude_artifact_commented"`

      default: claude_artifact_commented

    - `actor: APIActor or UserActor or UnauthenticatedUserActor or 9 more`

      - `APIActor object`

        - `type: optional "api_actor"`

          default: api_actor

        - `api_key_id: string`

        - `ip_address: string`

        - `user_agent: string`

      - `UserActor object`

        - `type: optional "user_actor"`

          default: user_actor

        - `email_address: string`

          format: email

        - `ip_address: string`

        - `user_agent: string`

        - `user_id: string`

      - `UnauthenticatedUserActor object`

        - `type: optional "unauthenticated_user_actor"`

          default: unauthenticated_user_actor

        - `ip_address: string`

        - `user_agent: string`

        - `unauthenticated_email_address: optional string or null`

          format: email

      - `AnthropicActor object`

        - `type: optional "anthropic_actor"`

          default: anthropic_actor

        - `email_address: optional string or null`

          format: email

      - `SystemActor object`

        Automated background processing performed by Anthropic systems, acting
        without a user or customer credential.

        - `type: optional "system_actor"`

          default: system_actor

        - `service: optional string or null`

          Name of the automated process that performed the action, when known.

      - `AgentActor object`

        An agent acting under its own identity rather than a user's.

        - `type: optional "agent_actor"`

          default: agent_actor

        - `agent_id: string`

          The agent's ID, such as "cagt_01HX...".

      - `AdminAPIKeyActor object`

        - `type: optional "admin_api_key_actor"`

          default: admin_api_key_actor

        - `admin_api_key_id: string`

        - `ip_address: string`

        - `user_agent: string`

      - `ServiceAccountActor object`

        - `type: optional "service_account_actor"`

          default: service_account_actor

        - `ip_address: string`

        - `service_account_id: string`

        - `user_agent: string`

      - `ScimDirectorySyncActor object`

        - `type: optional "scim_directory_sync_actor"`

          default: scim_directory_sync_actor

        - `directory_id: string`

        - `workos_event_id: string`

        - `idp_connection_type: optional string or null`

      - `FederatedIdentityActor object`

        A federated external workload authenticated via a verified OIDC token.

        Carries the verified issuer, subject, and audience claims from the
        presented JWT.

        - `type: optional "federated_identity_actor"`

          default: federated_identity_actor

        - `issuer: string`

        - `subject: string`

        - `audience: optional array of string`

        - `ip_address: optional string or null`

        - `user_agent: optional string or null`

      - `FederatedActor object`

        An external identity asserted by a trusted provider — a cloud-provider
        gateway or a customer-registered federation issuer — acting without an
        Anthropic-provisioned account or service account.

        - `type: optional "federated_actor"`

          default: federated_actor

        - `provider: Aws or Azure or Gcp or Oidc`

          - `Aws object`

            Asserting party: the AWS account the organization is bound to.

            - `type: optional "aws"`

              default: aws

            - `account_id: string`

            - `signed_principal: string`

              The AWS-signed ARN of the IAM principal that requested the token.

          - `Azure object`

            Asserting party: the Azure subscription the organization is bound to.

            - `type: optional "azure"`

              default: azure

            - `subscription_id: string`

          - `Gcp object`

            Asserting party: the GCP project the organization is bound to.

            - `type: optional "gcp"`

              default: gcp

            - `project_number: string`

          - `Oidc object`

            Asserting party: a customer-registered OIDC federation issuer.

            - `type: optional "oidc"`

              default: oidc

            - `issuer: optional string or null`

              The federation issuer's URL. Null when the presented credential failed verification.

        - `ip_address: optional string or null`

        - `subject: optional string or null`

          The provider's verified identifier for the caller; its form depends on the provider.

        - `user_agent: optional string or null`

      - `AttestedDeviceActor object`

        An attested mobile device authenticated via Apple App Attest.

        - `type: optional "attested_device_actor"`

          default: attested_device_actor

        - `external_client_id: string`

        - `kid_hash: string`

        - `ip_address: optional string or null`

        - `user_agent: optional string or null`

    - `claude_artifact_id: string`

      The artifact's identifier.

    - `comment_action: "activate_thread" or "asked_resolve" or "create_thread" or 12 more`

      The action recorded. Examples include a new comment thread; a reply to an existing thread; a thread resolved, reopened, or deleted; a thread's Claude activation granted or revoked; a comment's text rewritten by its author; an existing comment sent to or withdrawn from Claude; and a thread resolved by a Claude session.

      - `"activate_thread"`

      - `"asked_resolve"`

      - `"create_thread"`

      - `"deactivate_thread"`

      - `"delete_comment"`

      - `"delete_thread"`

      - `"edit_comment"`

      - `"move_thread"`

      - `"reopen"`

      - `"reply"`

      - `"resolve"`

      - `"send_to_claude"`

      - `"session_resolve"`

      - `"unsend_to_claude"`

      - `"unspecified"`

    - `id: optional string`

      Unique identifier for the activity, e.g. `activity_abcd1234`.

    - `actor_outside_organization: optional boolean or null`

      True when the person who acted belongs to an organization other than the one that owns the artifact, such as someone invited by email who accepted commenter or editor access. Absent on older events; treat absence as `false`.

    - `claude_artifact_comment_id: optional string or null`

      The comment's identifier. Present when the activity relates to a specific comment, for example a new comment, an author's edit of one, or an existing comment sent to or withdrawn from Claude. Absent for thread-level actions performed without a comment, such as resolving, reopening, or deleting a thread, changing its activation, or a resolve by a Claude session.

    - `claude_artifact_comment_thread_id: optional string or null`

      The comment thread's identifier.

    - `claude_artifact_version_id: optional string or null`

      The artifact version the comment activity applied to, when known.

    - `created_at: optional string`

      When this activity occurred.

      format: date-time

    - `organization_id: optional string or null`

      ID of the organization this activity is associated with.

    - `organization_uuid: optional string or null`

      UUID of the organization where the activity occurred. Null when the activity is not tied to an organization (for example, login and logout events or calls to the Compliance API).
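
Two fields on this activity carry meaning by being absent: `claude_artifact_comment_id` (absent for thread-level actions) and `actor_outside_organization` (absent on older events). This sketch normalizes both. Treating an explicit `null` the same as an absent field is an assumption, and the helper name, output keys, and sample records are hypothetical.

```python
def summarize_comment_activity(activity: dict) -> dict:
    """Hypothetical helper: flatten a claude_artifact_commented record."""
    # No comment ID means a thread-level action (assumption: null == absent).
    has_comment = activity.get("claude_artifact_comment_id") is not None
    return {
        "artifact": activity["claude_artifact_id"],  # required field
        "action": activity["comment_action"],  # required field
        "scope": "comment" if has_comment else "thread",
        # Only an explicit true counts; absent or null becomes False.
        "external": activity.get("actor_outside_organization") is True,
    }


# Hypothetical records, trimmed to the fields used here.
reply = summarize_comment_activity({
    "claude_artifact_id": "art_1",
    "comment_action": "reply",
    "claude_artifact_comment_id": "cmt_1",
    "actor_outside_organization": True,
})
resolve = summarize_comment_activity({
    "claude_artifact_id": "art_1",
    "comment_action": "resolve",
})
print(reply["scope"], reply["external"])  # comment True
print(resolve["scope"], resolve["external"])  # thread False
```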

  - `ClaudeArtifactCommentsViewed object`

    An artifact's comments were viewed.

    - `type: optional "claude_artifact_comments_viewed"`

      default: claude_artifact_comments_viewed

    - `actor: APIActor or UserActor or UnauthenticatedUserActor or 9 more`

      - `APIActor object`

        - `type: optional "api_actor"`

          default: api_actor

        - `api_key_id: string`

        - `ip_address: string`

        - `user_agent: string`

      - `UserActor object`

        - `type: optional "user_actor"`

          default: user_actor

        - `email_address: string`

          format: email

        - `ip_address: string`

        - `user_agent: string`

        - `user_id: string`

      - `UnauthenticatedUserActor object`

        - `type: optional "unauthenticated_user_actor"`

          default: unauthenticated_user_actor

        - `ip_address: string`

        - `user_agent: string`

        - `unauthenticated_email_address: optional string or null`

          format: email

      - `AnthropicActor object`

        - `type: optional "anthropic_actor"`

          default: anthropic_actor

        - `email_address: optional string or null`

          format: email

      - `SystemActor object`

        Automated background processing performed by Anthropic systems, acting
        without a user or customer credential.

        - `type: optional "system_actor"`

          default: system_actor

        - `service: optional string or null`

          Name of the automated process that performed the action, when known.

      - `AgentActor object`

        An agent acting under its own identity rather than a user's.

        - `type: optional "agent_actor"`

          default: agent_actor

        - `agent_id: string`

          The agent's ID, such as "cagt_01HX...".

      - `AdminAPIKeyActor object`

        - `type: optional "admin_api_key_actor"`

          default: admin_api_key_actor

        - `admin_api_key_id: string`

        - `ip_address: string`

        - `user_agent: string`

      - `ServiceAccountActor object`

        - `type: optional "service_account_actor"`

          default: service_account_actor

        - `ip_address: string`

        - `service_account_id: string`

        - `user_agent: string`

      - `ScimDirectorySyncActor object`

        - `type: optional "scim_directory_sync_actor"`

          default: scim_directory_sync_actor

        - `directory_id: string`

        - `workos_event_id: string`

        - `idp_connection_type: optional string or null`

      - `FederatedIdentityActor object`

        A federated external workload authenticated via a verified OIDC token.

        Carries the verified issuer, subject, and audience claims from the
        presented JWT.

        - `type: optional "federated_identity_actor"`

          default: federated_identity_actor

        - `issuer: string`

        - `subject: string`

        - `audience: optional array of string`

        - `ip_address: optional string or null`

        - `user_agent: optional string or null`

      - `FederatedActor object`

        An external identity asserted by a trusted provider — a cloud-provider
        gateway or a customer-registered federation issuer — acting without an
        Anthropic-provisioned account or service account.

        - `type: optional "federated_actor"`

          default: federated_actor

        - `provider: Aws or Azure or Gcp or Oidc`

          - `Aws object`

            Asserting party: the AWS account the organization is bound to.

            - `type: optional "aws"`

              default: aws

            - `account_id: string`

            - `signed_principal: string`

              The AWS-signed ARN of the IAM principal that requested the token.

          - `Azure object`

            Asserting party: the Azure subscription the organization is bound to.

            - `type: optional "azure"`

              default: azure

            - `subscription_id: string`

          - `Gcp object`

            Asserting party: the GCP project the organization is bound to.

            - `type: optional "gcp"`

              default: gcp

            - `project_number: string`

          - `Oidc object`

            Asserting party: a customer-registered OIDC federation issuer.

            - `type: optional "oidc"`

              default: oidc

            - `issuer: optional string or null`

              The federation issuer's URL. Null when the presented credential failed verification.

        - `ip_address: optional string or null`

        - `subject: optional string or null`

          The provider's verified identifier for the caller; its form depends on the provider.

        - `user_agent: optional string or null`

      - `AttestedDeviceActor object`

        An attested mobile device authenticated via Apple App Attest.

        - `type: optional "attested_device_actor"`

          default: attested_device_actor

        - `external_client_id: string`

        - `kid_hash: string`

        - `ip_address: optional string or null`

        - `user_agent: optional string or null`

    - `claude_artifact_id: string`

      The artifact's identifier.

    - `id: optional string`

      Unique identifier for the activity, e.g. `activity_abcd1234`.

    - `claude_artifact_version_id: optional string or null`

      The version of the artifact whose comments were served, when known.

    - `created_at: optional string`

      When this activity occurred.

      format: date-time

    - `organization_id: optional string or null`

      ID of the organization this activity is associated with.

    - `organization_uuid: optional string or null`

      UUID of the organization where the activity occurred. Null when the activity is not tied to an organization (for example, login and logout events or calls to the Compliance API).
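
One way to use these records is to collect the distinct users for whom a Claude app loaded the comments on each artifact version. A minimal sketch, counting only `user_actor` records; the helper name and sample records are hypothetical.

```python
from collections import defaultdict


def viewers_by_version(activities: list) -> dict:
    """Hypothetical helper: map (artifact, version) to a set of user IDs."""
    viewers = defaultdict(set)
    for a in activities:
        if a.get("type") != "claude_artifact_comments_viewed":
            continue
        if a["actor"].get("type") != "user_actor":
            continue  # other actor types are out of scope here
        # The version may be absent or null; those views share the None key.
        key = (a["claude_artifact_id"], a.get("claude_artifact_version_id"))
        viewers[key].add(a["actor"]["user_id"])
    return dict(viewers)


def view(user_id, version):
    """Build a hypothetical record trimmed to the fields used here."""
    return {
        "type": "claude_artifact_comments_viewed",
        "actor": {"type": "user_actor", "user_id": user_id},
        "claude_artifact_id": "art_1",
        "claude_artifact_version_id": version,
    }


result = viewers_by_version([view("u1", "v1"), view("u1", "v1"), view("u2", None)])
print(len(result[("art_1", "v1")]))  # 1
```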

  - `ClaudeArtifactCreated object`

    An artifact was created.

    - `type: optional "claude_artifact_created"`

      default: claude_artifact_created

    - `actor: APIActor or UserActor or UnauthenticatedUserActor or 9 more`

      - `APIActor object`

        - `type: optional "api_actor"`

          default: api_actor

        - `api_key_id: string`

        - `ip_address: string`

        - `user_agent: string`

      - `UserActor object`

        - `type: optional "user_actor"`

          default: user_actor

        - `email_address: string`

          format: email

        - `ip_address: string`

        - `user_agent: string`

        - `user_id: string`

      - `UnauthenticatedUserActor object`

        - `type: optional "unauthenticated_user_actor"`

          default: unauthenticated_user_actor

        - `ip_address: string`

        - `user_agent: string`

        - `unauthenticated_email_address: optional string or null`

          format: email

      - `AnthropicActor object`

        - `type: optional "anthropic_actor"`

          default: anthropic_actor

        - `email_address: optional string or null`

          format: email

      - `SystemActor object`

        Automated background processing performed by Anthropic systems, acting
        without a user or customer credential.

        - `type: optional "system_actor"`

          default: system_actor

        - `service: optional string or null`

          Name of the automated process that performed the action, when known.

      - `AgentActor object`

        An agent acting under its own identity rather than a user's.

        - `type: optional "agent_actor"`

          default: agent_actor

        - `agent_id: string`

          The agent's ID, such as "cagt_01HX...".

      - `AdminAPIKeyActor object`

        - `type: optional "admin_api_key_actor"`

          default: admin_api_key_actor

        - `admin_api_key_id: string`

        - `ip_address: string`

        - `user_agent: string`

      - `ServiceAccountActor object`

        - `type: optional "service_account_actor"`

          default: service_account_actor

        - `ip_address: string`

        - `service_account_id: string`

        - `user_agent: string`

      - `ScimDirectorySyncActor object`

        - `type: optional "scim_directory_sync_actor"`

          default: scim_directory_sync_actor

        - `directory_id: string`

        - `workos_event_id: string`

        - `idp_connection_type: optional string or null`

      - `FederatedIdentityActor object`

        A federated external workload authenticated via a verified OIDC token.

        Carries the verified issuer, subject, and audience claims from the
        presented JWT.

        - `type: optional "federated_identity_actor"`

          default: federated_identity_actor

        - `issuer: string`

        - `subject: string`

        - `audience: optional array of string`

        - `ip_address: optional string or null`

        - `user_agent: optional string or null`

      - `FederatedActor object`

        An external identity asserted by a trusted provider — a cloud-provider
        gateway or a customer-registered federation issuer — acting without an
        Anthropic-provisioned account or service account.

        - `type: optional "federated_actor"`

          default: federated_actor

        - `provider: Aws or Azure or Gcp or Oidc`

          - `Aws object`

            Asserting party: the AWS account the organization is bound to.

            - `type: optional "aws"`

              default: aws

            - `account_id: string`

            - `signed_principal: string`

              The AWS-signed ARN of the IAM principal that requested the token.

          - `Azure object`

            Asserting party: the Azure subscription the organization is bound to.

            - `type: optional "azure"`

              default: azure

            - `subscription_id: string`

          - `Gcp object`

            Asserting party: the GCP project the organization is bound to.

            - `type: optional "gcp"`

              default: gcp

            - `project_number: string`

          - `Oidc object`

            Asserting party: a customer-registered OIDC federation issuer.

            - `type: optional "oidc"`

              default: oidc

            - `issuer: optional string or null`

              The federation issuer's URL. Null when the presented credential failed verification.

        - `ip_address: optional string or null`

        - `subject: optional string or null`

          The provider's verified identifier for the caller; its form depends on the provider.

        - `user_agent: optional string or null`

      - `AttestedDeviceActor object`

        An attested mobile device authenticated via Apple App Attest.

        - `type: optional "attested_device_actor"`

          default: attested_device_actor

        - `external_client_id: string`

        - `kid_hash: string`

        - `ip_address: optional string or null`

        - `user_agent: optional string or null`

    - `claude_artifact_id: string`

      Tagged ID of the artifact that was created, e.g. "claude_artifact_01HX...".

    - `id: optional string`

      Unique identifier for the activity, e.g. `activity_abcd1234`.

    - `created_at: optional string`

      When this activity occurred.

      format: date-time

    - `organization_id: optional string or null`

      ID of the organization this activity is associated with.

    - `organization_uuid: optional string or null`

      UUID of the organization where the activity occurred. Null when the activity is not tied to an organization (for example, login and logout events or calls to the Compliance API).
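
`created_at` is an optional `date-time` string, so it needs parsing before it can be compared. This sketch indexes creation times by `claude_artifact_id`. It assumes RFC 3339 timestamps with a `Z` suffix or a numeric offset and that `type` is present; the helper names and sample records are hypothetical.

```python
from datetime import datetime
from typing import Optional


def parse_time(raw: Optional[str]) -> Optional[datetime]:
    """Hypothetical helper: parse an RFC 3339 timestamp (assumed format)."""
    if raw is None:
        return None
    # Python versions before 3.11 do not accept a trailing "Z".
    return datetime.fromisoformat(raw.replace("Z", "+00:00"))


def creation_times(activities: list) -> dict:
    """Hypothetical helper: map each artifact ID to its creation time."""
    return {
        a["claude_artifact_id"]: parse_time(a.get("created_at"))
        for a in activities
        if a.get("type") == "claude_artifact_created"
    }


# Hypothetical records, trimmed to the fields used here.
created = creation_times([
    {"type": "claude_artifact_created", "claude_artifact_id": "art_1",
     "created_at": "2025-01-02T03:04:05Z"},
    {"type": "claude_artifact_created", "claude_artifact_id": "art_2"},
])
print(created["art_1"].isoformat())  # 2025-01-02T03:04:05+00:00
```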

  - `ClaudePublishedArtifactDeleted object`

    A published artifact was deleted or unpublished by its creator, by an organization admin, through the Compliance API, or by Anthropic (for example, when it was removed for a policy violation). One artifact can have more than one of these activities, such as when its deletion is retried.

    - `type: optional "claude_published_artifact_deleted"`

      default: claude_published_artifact_deleted

    - `actor: APIActor or UserActor or UnauthenticatedUserActor or 9 more`

      - `APIActor object`

        - `type: optional "api_actor"`

          default: api_actor

        - `api_key_id: string`

        - `ip_address: string`

        - `user_agent: string`

      - `UserActor object`

        - `type: optional "user_actor"`

          default: user_actor

        - `email_address: string`

          format: email

        - `ip_address: string`

        - `user_agent: string`

        - `user_id: string`

      - `UnauthenticatedUserActor object`

        - `type: optional "unauthenticated_user_actor"`

          default: unauthenticated_user_actor

        - `ip_address: string`

        - `user_agent: string`

        - `unauthenticated_email_address: optional string or null`

          format: email

      - `AnthropicActor object`

        - `type: optional "anthropic_actor"`

          default: anthropic_actor

        - `email_address: optional string or null`

          format: email

      - `SystemActor object`

        Automated background processing performed by Anthropic systems, acting
        without a user or customer credential.

        - `type: optional "system_actor"`

          default: system_actor

        - `service: optional string or null`

          Name of the automated process that performed the action, when known.

      - `AgentActor object`

        An agent acting under its own identity rather than a user's.

        - `type: optional "agent_actor"`

          default: agent_actor

        - `agent_id: string`

          The agent's ID, such as "cagt_01HX...".

      - `AdminAPIKeyActor object`

        - `type: optional "admin_api_key_actor"`

          default: admin_api_key_actor

        - `admin_api_key_id: string`

        - `ip_address: string`

        - `user_agent: string`

      - `ServiceAccountActor object`

        - `type: optional "service_account_actor"`

          default: service_account_actor

        - `ip_address: string`

        - `service_account_id: string`

        - `user_agent: string`

      - `ScimDirectorySyncActor object`

        - `type: optional "scim_directory_sync_actor"`

          default: scim_directory_sync_actor

        - `directory_id: string`

        - `workos_event_id: string`

        - `idp_connection_type: optional string or null`

      - `FederatedIdentityActor object`

        A federated external workload authenticated via a verified OIDC token.

        Carries the verified issuer, subject, and audience claims from the
        presented JWT.

        - `type: optional "federated_identity_actor"`

          default: federated_identity_actor

        - `issuer: string`

        - `subject: string`

        - `audience: optional array of string`

        - `ip_address: optional string or null`

        - `user_agent: optional string or null`

      - `FederatedActor object`

        An external identity asserted by a trusted provider — a cloud-provider
        gateway or a customer-registered federation issuer — acting without an
        Anthropic-provisioned account or service account.

        - `type: optional "federated_actor"`

          default: federated_actor

        - `provider: Aws or Azure or Gcp or Oidc`

          - `Aws object`

            Asserting party: the AWS account the organization is bound to.

            - `type: optional "aws"`

              default: aws

            - `account_id: string`

            - `signed_principal: string`

              The AWS-signed ARN of the IAM principal that requested the token.

          - `Azure object`

            Asserting party: the Azure subscription the organization is bound to.

            - `type: optional "azure"`

              default: azure

            - `subscription_id: string`

          - `Gcp object`

            Asserting party: the GCP project the organization is bound to.

            - `type: optional "gcp"`

              default: gcp

            - `project_number: string`

          - `Oidc object`

            Asserting party: a customer-registered OIDC federation issuer.

            - `type: optional "oidc"`

              default: oidc

            - `issuer: optional string or null`

              The federation issuer's URL. Null when the presented credential failed verification.

        - `ip_address: optional string or null`

        - `subject: optional string or null`

          The provider's verified identifier for the caller; its form depends on the provider.

        - `user_agent: optional string or null`

      - `AttestedDeviceActor object`

        An attested mobile device authenticated via Apple App Attest.

        - `type: optional "attested_device_actor"`

          default: attested_device_actor

        - `external_client_id: string`

        - `kid_hash: string`

        - `ip_address: optional string or null`

        - `user_agent: optional string or null`

    - `claude_published_artifact_id: string`

      The published artifact's identifier.

    - `id: optional string`

      Unique identifier for the activity, e.g. `activity_abcd1234`.

    - `created_at: optional string`

      When this activity occurred.

      format: date-time

    - `organization_id: optional string or null`

      ID of the organization this activity is associated with.

    - `organization_uuid: optional string or null`

      UUID of the organization where the activity occurred. Null when the activity is not tied to an organization (for example, login and logout events or calls to the Compliance API).
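
Because one artifact can have several deletion activities, counting records can overstate the number of deleted artifacts. This sketch collapses them by `claude_published_artifact_id`. Keeping the earliest record is a design choice, RFC 3339 timestamps and a present `type` are assumptions, and the helper names and sample records are hypothetical.

```python
from datetime import datetime, timezone

# Records without created_at sort last.
LATEST = datetime.max.replace(tzinfo=timezone.utc)


def occurred_at(activity: dict) -> datetime:
    """Hypothetical helper; assumes RFC 3339 timestamps with an offset."""
    raw = activity.get("created_at")
    if raw is None:
        return LATEST
    return datetime.fromisoformat(raw.replace("Z", "+00:00"))


def first_deletions(activities: list) -> dict:
    """Hypothetical helper: keep the earliest deletion record per artifact."""
    deletions = [
        a for a in activities
        if a.get("type") == "claude_published_artifact_deleted"
    ]
    first = {}
    for a in sorted(deletions, key=occurred_at):
        # setdefault ignores later records, such as retried deletions.
        first.setdefault(a["claude_published_artifact_id"], a)
    return first


# Hypothetical records: the same artifact appears twice.
kind = "claude_published_artifact_deleted"
unique = first_deletions([
    {"type": kind, "id": "activity_2", "claude_published_artifact_id": "pub_1",
     "created_at": "2025-01-01T10:05:00Z"},
    {"type": kind, "id": "activity_1", "claude_published_artifact_id": "pub_1",
     "created_at": "2025-01-01T10:00:00Z"},
])
print(len(unique), unique["pub_1"]["id"])  # 1 activity_1
```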

  - `ClaudeArtifactPublished object`

    A new version of an artifact was published.

    For an artifact created in a chat, this is the action that made it publicly viewable. For an artifact created outside a chat, it is recorded when the artifact is saved, including saves of private artifacts and, for some artifacts, edits to stored content that create no new version. Such edits, and automatic saves made while a person keeps editing, may be recorded periodically for that person rather than once per save.

    Changes to who can access the artifact are recorded separately as `claude_artifact_sharing_updated`.

    - `type: optional "claude_artifact_published"`

      default: claude_artifact_published

    - `actor: APIActor or UserActor or UnauthenticatedUserActor or 9 more`

      - `APIActor object`

        - `type: optional "api_actor"`

          default: api_actor

        - `api_key_id: string`

        - `ip_address: string`

        - `user_agent: string`

      - `UserActor object`

        - `type: optional "user_actor"`

          default: user_actor

        - `email_address: string`

          format: email

        - `ip_address: string`

        - `user_agent: string`

        - `user_id: string`

      - `UnauthenticatedUserActor object`

        - `type: optional "unauthenticated_user_actor"`

          default: unauthenticated_user_actor

        - `ip_address: string`

        - `user_agent: string`

        - `unauthenticated_email_address: optional string or null`

          format: email

      - `AnthropicActor object`

        - `type: optional "anthropic_actor"`

          default: anthropic_actor

        - `email_address: optional string or null`

          format: email

      - `SystemActor object`

        Automated background processing performed by Anthropic systems, acting
        without a user or customer credential.

        - `type: optional "system_actor"`

          default: system_actor

        - `service: optional string or null`

          Name of the automated process that performed the action, when known.

      - `AgentActor object`

        An agent acting under its own identity rather than a user's.

        - `type: optional "agent_actor"`

          default: agent_actor

        - `agent_id: string`

          The agent's ID, such as "cagt_01HX...".

      - `AdminAPIKeyActor object`

        - `type: optional "admin_api_key_actor"`

          default: admin_api_key_actor

        - `admin_api_key_id: string`

        - `ip_address: string`

        - `user_agent: string`

      - `ServiceAccountActor object`

        - `type: optional "service_account_actor"`

          default: service_account_actor

        - `ip_address: string`

        - `service_account_id: string`

        - `user_agent: string`

      - `ScimDirectorySyncActor object`

        - `type: optional "scim_directory_sync_actor"`

          default: scim_directory_sync_actor

        - `directory_id: string`

        - `workos_event_id: string`

        - `idp_connection_type: optional string or null`

      - `FederatedIdentityActor object`

        A federated external workload authenticated via a verified OIDC token.

        Carries the verified issuer, subject, and audience claims from the
        presented JWT.

        - `type: optional "federated_identity_actor"`

          default: federated_identity_actor

        - `issuer: string`

        - `subject: string`

        - `audience: optional array of string`

        - `ip_address: optional string or null`

        - `user_agent: optional string or null`

      - `FederatedActor object`

        An external identity asserted by a trusted provider — a cloud-provider
        gateway or a customer-registered federation issuer — acting without an
        Anthropic-provisioned account or service account.

        - `type: optional "federated_actor"`

          default: federated_actor

        - `provider: Aws or Azure or Gcp or Oidc`

          - `Aws object`

            Asserting party: the AWS account the organization is bound to.

            - `type: optional "aws"`

              default: aws

            - `account_id: string`

            - `signed_principal: string`

              The AWS-signed ARN of the IAM principal that requested the token.

          - `Azure object`

            Asserting party: the Azure subscription the organization is bound to.

            - `type: optional "azure"`

              default: azure

            - `subscription_id: string`

          - `Gcp object`

            Asserting party: the GCP project the organization is bound to.

            - `type: optional "gcp"`

              default: gcp

            - `project_number: string`

          - `Oidc object`

            Asserting party: a customer-registered OIDC federation issuer.

            - `type: optional "oidc"`

              default: oidc

            - `issuer: optional string or null`

              The federation issuer's URL. Null when the presented credential failed verification.

        - `ip_address: optional string or null`

        - `subject: optional string or null`

          The provider's verified identifier for the caller; its form depends on the provider.

        - `user_agent: optional string or null`

      - `AttestedDeviceActor object`

        An attested mobile device authenticated via Apple App Attest.

        - `type: optional "attested_device_actor"`

          default: attested_device_actor

        - `external_client_id: string`

        - `kid_hash: string`

        - `ip_address: optional string or null`

        - `user_agent: optional string or null`

    - `artifact_type: string`

      Artifact type, such as code, html, or react.

    - `claude_published_artifact_id: string`

      The published artifact's identifier.

    - `id: optional string`

      Unique identifier for the activity, e.g. `activity_abcd1234`.

    - `actor_outside_organization: optional boolean or null`

      True when the person who published belongs to a different organization than the artifact's owner organization, such as someone invited by email who accepted editor access. Absent on older events; treat absence as false.

    - `claude_artifact_version_id: optional string or null`

      The version identifier recorded as live by this publish.

    - `created_at: optional string`

      When this activity occurred.

      format: date-time

    - `description: optional string or null`

      No longer populated: the gallery-card description supplied at publish time is intentionally omitted from this feed.

    - `is_redeploy: optional boolean or null`

      True when the publish updated an existing artifact; false when the publish created the artifact.

    - `organization_id: optional string or null`

      ID of the organization this activity is associated with.

    - `organization_uuid: optional string or null`

      Organization UUID where the activity occurred. Null when the activity is not tied to an organization (for example, login and logout events or calls to the Compliance API).

    - `title: string`

      **Deprecated**

      No longer populated. To recover the title, look it up by `claude_artifact_version_id`.

      For Code Artifacts (`claude_published_artifact_id` starts with `cart_`), find the artifact in List Code Artifacts. The title is the `name` of the `versions` entry whose `id` equals `claude_artifact_version_id`, as long as that version is still retained. A `name` equal to the version ID means the title is no longer kept.

      For other artifacts, look up `claude_artifact_version_id` with Get artifact metadata.

      `claude_artifact_version_id` is absent when the publish isn't linked to an artifact version, and neither lookup works once the artifact is deleted.
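
    The title lookup described for the deprecated `title` field can be sketched as below. The `TitleLookups` interface and its two methods are hypothetical stand-ins for List Code Artifacts and Get artifact metadata, assumed here to read from already fetched data and to return `undefined` for a deleted artifact. `resolveTitle` is also a hypothetical name.

    ```typescript
    // Hypothetical subset type for a claude_artifact_published activity.
    interface PublishedActivity {
      claude_published_artifact_id: string;
      claude_artifact_version_id?: string | null;
    }

    interface CodeArtifactVersion {
      id: string;
      name: string;
    }

    // Hypothetical wrappers around the two lookups; not real SDK calls.
    interface TitleLookups {
      codeArtifactVersions(artifactId: string): CodeArtifactVersion[] | undefined;
      titleFromMetadata(versionId: string): string | undefined;
    }

    function resolveTitle(
      activity: PublishedActivity,
      lookups: TitleLookups,
    ): string | undefined {
      const versionId = activity.claude_artifact_version_id;
      // The publish isn't linked to a version, so there is nothing to look up.
      if (!versionId) return undefined;

      const artifactId = activity.claude_published_artifact_id;
      if (artifactId.startsWith("cart_")) {
        const version = lookups
          .codeArtifactVersions(artifactId)
          ?.find((entry) => entry.id === versionId);
        // No match: version not retained. Name equal to ID: title not kept.
        if (!version || version.name === versionId) return undefined;
        return version.name;
      }
      return lookups.titleFromMetadata(versionId);
    }
    ```

    Returning `undefined` for every unrecoverable case keeps a version ID from being reported as if it were a title.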

  - `ClaudeArtifactSharingUpdated object`

    An artifact's sharing settings were updated.

    - `type: optional "claude_artifact_sharing_updated"`

      default: claude_artifact_sharing_updated

    - `actor: APIActor or UserActor or UnauthenticatedUserActor or 9 more`

      - `APIActor object`

        - `type: optional "api_actor"`

          default: api_actor

        - `api_key_id: string`

        - `ip_address: string`

        - `user_agent: string`

      - `UserActor object`

        - `type: optional "user_actor"`

          default: user_actor

        - `email_address: string`

          format: email

        - `ip_address: string`

        - `user_agent: string`

        - `user_id: string`

      - `UnauthenticatedUserActor object`

        - `type: optional "unauthenticated_user_actor"`

          default: unauthenticated_user_actor

        - `ip_address: string`

        - `user_agent: string`

        - `unauthenticated_email_address: optional string or null`

          format: email

      - `AnthropicActor object`

        - `type: optional "anthropic_actor"`

          default: anthropic_actor

        - `email_address: optional string or null`

          format: email

      - `SystemActor object`

        Automated background processing performed by Anthropic systems, acting
        without a user or customer credential.

        - `type: optional "system_actor"`

          default: system_actor

        - `service: optional string or null`

          Name of the automated process that performed the action, when known.

      - `AgentActor object`

        An agent acting under its own identity rather than a user's.

        - `type: optional "agent_actor"`

          default: agent_actor

        - `agent_id: string`

          The agent's ID, such as "cagt_01HX...".

      - `AdminAPIKeyActor object`

        - `type: optional "admin_api_key_actor"`

          default: admin_api_key_actor

        - `admin_api_key_id: string`

        - `ip_address: string`

        - `user_agent: string`

      - `ServiceAccountActor object`

        - `type: optional "service_account_actor"`

          default: service_account_actor

        - `ip_address: string`

        - `service_account_id: string`

        - `user_agent: string`

      - `ScimDirectorySyncActor object`

        - `type: optional "scim_directory_sync_actor"`

          default: scim_directory_sync_actor

        - `directory_id: string`

        - `workos_event_id: string`

        - `idp_connection_type: optional string or null`

      - `FederatedIdentityActor object`

        A federated external workload authenticated via a verified OIDC token.

        Carries the verified issuer, subject, and audience claims from the
        presented JWT.

        - `type: optional "federated_identity_actor"`

          default: federated_identity_actor

        - `issuer: string`

        - `subject: string`

        - `audience: optional array of string`

        - `ip_address: optional string or null`

        - `user_agent: optional string or null`

      - `FederatedActor object`

        An external identity asserted by a trusted provider — a cloud-provider
        gateway or a customer-registered federation issuer — acting without an
        Anthropic-provisioned account or service account.

        - `type: optional "federated_actor"`

          default: federated_actor

        - `provider: Aws or Azure or Gcp or Oidc`

          - `Aws object`

            Asserting party: the AWS account the organization is bound to.

            - `type: optional "aws"`

              default: aws

            - `account_id: string`

            - `signed_principal: string`

              The AWS-signed ARN of the IAM principal that requested the token.

          - `Azure object`

            Asserting party: the Azure subscription the organization is bound to.

            - `type: optional "azure"`

              default: azure

            - `subscription_id: string`

          - `Gcp object`

            Asserting party: the GCP project the organization is bound to.

            - `type: optional "gcp"`

              default: gcp

            - `project_number: string`

          - `Oidc object`

            Asserting party: a customer-registered OIDC federation issuer.

            - `type: optional "oidc"`

              default: oidc

            - `issuer: optional string or null`

              The federation issuer's URL. Null when the presented credential failed verification.

        - `ip_address: optional string or null`

        - `subject: optional string or null`

          The provider's verified identifier for the caller; its form depends on the provider.

        - `user_agent: optional string or null`

      - `AttestedDeviceActor object`

        An attested mobile device authenticated via Apple App Attest.

        - `type: optional "attested_device_actor"`

          default: attested_device_actor

        - `external_client_id: string`

        - `kid_hash: string`

        - `ip_address: optional string or null`

        - `user_agent: optional string or null`

    - `audience: array of Organization or Users or AnyoneWithLink`

      The artifact's own sharing audience after the change. If empty, the artifact itself is not shared with named users, its organization, or anyone with the link. People can still have access in other ways, such as through the folder that contains it or a folder above that one.

      Changes people make to a folder's sharing are recorded as `role_assignment_granted` and `role_assignment_revoked` activities on the folder. Moves are recorded as `claude_artifact_moved` and `claude_artifact_folder_moved`.

      - `Organization object`

        Sharing audience: visible to the owning organization.

        - `type: optional "organization"`

          default: organization

      - `Users object`

        Sharing audience: visible to an explicit allowlist of users.

        - `type: optional "users"`

          default: users

      - `AnyoneWithLink object`

        Sharing audience: anyone with the link, including anonymous viewers (an artifact shared to the open internet).

        - `type: optional "anyone_with_link"`

          default: anyone_with_link

    - `claude_artifact_id: string`

      The artifact's identifier.

    - `claude_artifact_version_id: string`

      The artifact version's identifier.

    - `id: optional string`

      Unique identifier for the activity, e.g. `activity_abcd1234`.

    - `created_at: optional string`

      When this activity occurred.

      format: date-time

    - `new_mode: optional string or null`

      The read-axis sharing mode after the change: `owner`, `users`, `org`, or `public` (anyone on the internet).

    - `new_user_count: optional number or null`

      The number of accounts on the explicit read allowlist after the change. Only meaningful when `new_mode` is `users`.

    - `new_write_mode: optional string or null`

      The write-axis sharing mode after the change: `owner`, `users`, or `org`.

    - `new_write_user_count: optional number or null`

      The number of accounts on the explicit write allowlist after the change. Only meaningful when `new_write_mode` is `users`.

    - `organization_id: optional string or null`

      ID of the organization this activity is associated with.

    - `organization_uuid: optional string or null`

      Organization UUID where the activity occurred. Null when the activity is not tied to an organization (for example, login and logout events or calls to the Compliance API).

    - `previous_mode: optional string or null`

      The read-axis sharing mode before the change: `owner`, `users`, `org`, or `public` (anyone on the internet).

    - `previous_read_agent_ids: optional array of string`

      The Claude agents (`cagt_…` identifiers) whose channel held view access to the artifact before the change. Empty when none.

    - `previous_read_group_ids: optional array of string`

      The admin-managed groups (`rbac_group_…` identifiers) whose members held view access to the artifact before the change. Edit access implies view access, so every `previous_write_group_ids` entry also appears here. Empty when none.

    - `previous_user_count: optional number or null`

      The number of accounts on the explicit read allowlist before the change. Only meaningful when `previous_mode` is `users`.

    - `previous_write_agent_ids: optional array of string`

      The Claude agents (`cagt_…` identifiers) whose channel held edit access to the artifact before the change. Empty when none.

    - `previous_write_group_ids: optional array of string`

      The admin-managed groups (`rbac_group_…` identifiers) whose members held edit access to the artifact before the change. Empty when none.

    - `previous_write_mode: optional string or null`

      The write-axis sharing mode before the change: `owner`, `users`, or `org`.

    - `previous_write_user_count: optional number or null`

      The number of accounts on the explicit write allowlist before the change. Only meaningful when `previous_write_mode` is `users`.

    - `read_agent_ids: optional array of string`

      The Claude agents (`cagt_…` identifiers) whose channel holds view access to the artifact after the change. Reflects the standing grants, so it is populated on every sharing update for an artifact shared with agents, not only when an agent grant changed. Empty when none.

    - `read_group_ids: optional array of string`

      The admin-managed groups (`rbac_group_…` identifiers) whose members hold view access to the artifact after the change (including every `write_group_ids` entry). Reflects the standing grants, so it is populated on every sharing update for an artifact shared with groups, not only when a group grant changed. Empty when none.

    - `write_agent_ids: optional array of string`

      The Claude agents (`cagt_…` identifiers) whose channel holds edit access to the artifact after the change. Reflects the standing grants, so it is populated on every sharing update for an artifact shared with agents, not only when an agent grant changed. Empty when none.

    - `write_group_ids: optional array of string`

      The admin-managed groups (`rbac_group_…` identifiers) whose members hold edit access to the artifact after the change. Reflects the standing grants, like `read_group_ids`. Empty when none.
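
    The group lists report standing grants rather than deltas, so finding what changed means comparing the `previous_*` list with the current one. A minimal sketch for the read axis follows. Field names come from this schema, while `summarizeSharingChange` and its output keys are hypothetical. The lists are optional in the schema, and the sketch falls back to an empty array when one is absent.

    ```typescript
    // Hypothetical subset type for a claude_artifact_sharing_updated activity.
    interface SharingUpdatedActivity {
      previous_mode?: string | null;
      new_mode?: string | null;
      new_user_count?: number | null;
      previous_read_group_ids?: string[];
      read_group_ids?: string[];
      write_group_ids?: string[];
    }

    function summarizeSharingChange(activity: SharingUpdatedActivity) {
      // The lists are optional; fall back to an empty array when one is absent.
      const before = activity.previous_read_group_ids ?? [];
      const after = activity.read_group_ids ?? [];
      const editors = activity.write_group_ids ?? [];

      return {
        // Also true when the previous mode is unknown (null or absent).
        becamePublic:
          activity.new_mode === "public" && activity.previous_mode !== "public",
        groupsGainingView: after.filter((id) => !before.includes(id)),
        groupsLosingView: before.filter((id) => !after.includes(id)),
        // read_group_ids includes every editor group, so subtract them.
        viewOnlyGroups: after.filter((id) => !editors.includes(id)),
        // The count is only meaningful when new_mode is "users".
        readAllowlistSize:
          activity.new_mode === "users" ? (activity.new_user_count ?? null) : null,
      };
    }
    ```

    The same before-and-after comparison applies to the write group lists and the agent ID lists. It does not account for access granted through a folder.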

  - `ClaudeArtifactViewed object`

    An artifact was viewed.

    - `type: optional "claude_artifact_viewed"`

      default: claude_artifact_viewed

    - `actor: APIActor or UserActor or UnauthenticatedUserActor or 9 more`

      - `APIActor object`

        - `type: optional "api_actor"`

          default: api_actor

        - `api_key_id: string`

        - `ip_address: string`

        - `user_agent: string`

      - `UserActor object`

        - `type: optional "user_actor"`

          default: user_actor

        - `email_address: string`

          format: email

        - `ip_address: string`

        - `user_agent: string`

        - `user_id: string`

      - `UnauthenticatedUserActor object`

        - `type: optional "unauthenticated_user_actor"`

          default: unauthenticated_user_actor

        - `ip_address: string`

        - `user_agent: string`

        - `unauthenticated_email_address: optional string or null`

          format: email

      - `AnthropicActor object`

        - `type: optional "anthropic_actor"`

          default: anthropic_actor

        - `email_address: optional string or null`

          format: email

      - `SystemActor object`

        Automated background processing performed by Anthropic systems, acting
        without a user or customer credential.

        - `type: optional "system_actor"`

          default: system_actor

        - `service: optional string or null`

          Name of the automated process that performed the action, when known.

      - `AgentActor object`

        An agent acting under its own identity rather than a user's.

        - `type: optional "agent_actor"`

          default: agent_actor

        - `agent_id: string`

          The agent's ID, such as "cagt_01HX...".

      - `AdminAPIKeyActor object`

        - `type: optional "admin_api_key_actor"`

          default: admin_api_key_actor

        - `admin_api_key_id: string`

        - `ip_address: string`

        - `user_agent: string`

      - `ServiceAccountActor object`

        - `type: optional "service_account_actor"`

          default: service_account_actor

        - `ip_address: string`

        - `service_account_id: string`

        - `user_agent: string`

      - `ScimDirectorySyncActor object`

        - `type: optional "scim_directory_sync_actor"`

          default: scim_directory_sync_actor

        - `directory_id: string`

        - `workos_event_id: string`

        - `idp_connection_type: optional string or null`

      - `FederatedIdentityActor object`

        A federated external workload authenticated via a verified OIDC token.

        Carries the verified issuer, subject, and audience claims from the
        presented JWT.

        - `type: optional "federated_identity_actor"`

          default: federated_identity_actor

        - `issuer: string`

        - `subject: string`

        - `audience: optional array of string`

        - `ip_address: optional string or null`

        - `user_agent: optional string or null`

      - `FederatedActor object`

        An external identity asserted by a trusted provider — a cloud-provider
        gateway or a customer-registered federation issuer — acting without an
        Anthropic-provisioned account or service account.

        - `type: optional "federated_actor"`

          default: federated_actor

        - `provider: Aws or Azure or Gcp or Oidc`

          - `Aws object`

            Asserting party: the AWS account the organization is bound to.

            - `type: optional "aws"`

              default: aws

            - `account_id: string`

            - `signed_principal: string`

              The AWS-signed ARN of the IAM principal that requested the token.

          - `Azure object`

            Asserting party: the Azure subscription the organization is bound to.

            - `type: optional "azure"`

              default: azure

            - `subscription_id: string`

          - `Gcp object`

            Asserting party: the GCP project the organization is bound to.

            - `type: optional "gcp"`

              default: gcp

            - `project_number: string`

          - `Oidc object`

            Asserting party: a customer-registered OIDC federation issuer.

            - `type: optional "oidc"`

              default: oidc

            - `issuer: optional string or null`

              The federation issuer's URL. Null when the presented credential failed verification.

        - `ip_address: optional string or null`

        - `subject: optional string or null`

          The provider's verified identifier for the caller; its form depends on the provider.

        - `user_agent: optional string or null`

      - `AttestedDeviceActor object`

        An attested mobile device authenticated via Apple App Attest.

        - `type: optional "attested_device_actor"`

          default: attested_device_actor

        - `external_client_id: string`

        - `kid_hash: string`

        - `ip_address: optional string or null`

        - `user_agent: optional string or null`

    - `claude_artifact_id: string`

      The artifact's identifier.

    - `id: optional string`

      Unique identifier for the activity, e.g. `activity_abcd1234`.

    - `claude_artifact_version_id: optional string or null`

      The version of the artifact the user was served, when known.

    - `created_at: optional string`

      When this activity occurred.

      format: date-time

    - `organization_id: optional string or null`

      ID of the organization this activity is associated with.

    - `organization_uuid: optional string or null`

      Organization UUID where the activity occurred. Null when the activity is not tied to an organization (for example, login and logout events or calls to the Compliance API).
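
    `actor` and the nested `provider` are both unions keyed by `type`, so reporting the actor on this activity means branching on that field. The sketch below covers five of the actor variants. The schema marks `type` optional, so the sketch handles only records that include it, and `describeProvider`, `describeActor`, and the label strings are hypothetical.

    ```typescript
    // These types cover records that include `type`. Only the fields read here are listed.
    type FederatedProvider =
      | { type: "aws"; account_id: string }
      | { type: "azure"; subscription_id: string }
      | { type: "gcp"; project_number: string }
      | { type: "oidc"; issuer?: string | null };

    type ViewerActor =
      | { type: "api_actor"; api_key_id: string }
      | { type: "user_actor"; email_address: string }
      | {
          type: "unauthenticated_user_actor";
          ip_address: string;
          unauthenticated_email_address?: string | null;
        }
      | { type: "system_actor"; service?: string | null }
      | { type: "federated_actor"; provider: FederatedProvider; subject?: string | null };

    // Hypothetical helper: names the asserting party.
    function describeProvider(provider: FederatedProvider): string {
      switch (provider.type) {
        case "aws":
          return `AWS account ${provider.account_id}`;
        case "azure":
          return `Azure subscription ${provider.subscription_id}`;
        case "gcp":
          return `GCP project ${provider.project_number}`;
        case "oidc":
          // A null issuer means the credential failed verification.
          return provider.issuer ?? "unverified OIDC issuer";
      }
    }

    // Hypothetical helper: builds a display label for the actor.
    function describeActor(actor: ViewerActor): string {
      switch (actor.type) {
        case "api_actor":
          return `API key ${actor.api_key_id}`;
        case "user_actor":
          return actor.email_address;
        case "unauthenticated_user_actor":
          // Fall back to the IP address when no email was recorded.
          return actor.unauthenticated_email_address ?? `anonymous (${actor.ip_address})`;
        case "system_actor":
          return actor.service ?? "system";
        case "federated_actor":
          return `${actor.subject ?? "unknown subject"} via ${describeProvider(actor.provider)}`;
      }
    }
    ```

    The remaining actor variants would each add one union member and one `case`.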

  - `AuditLogExportAccessed object`

    An audit log export file was accessed or downloaded through its signed URL.

    - `type: optional "audit_log_export_accessed"`

      default: audit_log_export_accessed

    - `actor: APIActor or UserActor or UnauthenticatedUserActor or 9 more`

      - `APIActor object`

        - `type: optional "api_actor"`

          default: api_actor

        - `api_key_id: string`

        - `ip_address: string`

        - `user_agent: string`

      - `UserActor object`

        - `type: optional "user_actor"`

          default: user_actor

        - `email_address: string`

          format: email

        - `ip_address: string`

        - `user_agent: string`

        - `user_id: string`

      - `UnauthenticatedUserActor object`

        - `type: optional "unauthenticated_user_actor"`

          default: unauthenticated_user_actor

        - `ip_address: string`

        - `user_agent: string`

        - `unauthenticated_email_address: optional string or null`

          format: email

      - `AnthropicActor object`

        - `type: optional "anthropic_actor"`

          default: anthropic_actor

        - `email_address: optional string or null`

          format: email

      - `SystemActor object`

        Automated background processing performed by Anthropic systems, acting
        without a user or customer credential.

        - `type: optional "system_actor"`

          default: system_actor

        - `service: optional string or null`

          Name of the automated process that performed the action, when known.

      - `AgentActor object`

        An agent acting under its own identity rather than a user's.

        - `type: optional "agent_actor"`

          default: agent_actor

        - `agent_id: string`

          The agent's ID, such as "cagt_01HX...".

      - `AdminAPIKeyActor object`

        - `type: optional "admin_api_key_actor"`

          default: admin_api_key_actor

        - `admin_api_key_id: string`

        - `ip_address: string`

        - `user_agent: string`

      - `ServiceAccountActor object`

        - `type: optional "service_account_actor"`

          default: service_account_actor

        - `ip_address: string`

        - `service_account_id: string`

        - `user_agent: string`

      - `ScimDirectorySyncActor object`

        - `type: optional "scim_directory_sync_actor"`

          default: scim_directory_sync_actor

        - `directory_id: string`

        - `workos_event_id: string`

        - `idp_connection_type: optional string or null`

      - `FederatedIdentityActor object`

        A federated external workload authenticated via a verified OIDC token.

        Carries the verified issuer, subject, and audience claims from the
        presented JWT.

        - `type: optional "federated_identity_actor"`

          default: federated_identity_actor

        - `issuer: string`

        - `subject: string`

        - `audience: optional array of string`

        - `ip_address: optional string or null`

        - `user_agent: optional string or null`

      - `FederatedActor object`

        An external identity asserted by a trusted provider — a cloud-provider
        gateway or a customer-registered federation issuer — acting without an
        Anthropic-provisioned account or service account.

        - `type: optional "federated_actor"`

          default: federated_actor

        - `provider: Aws or Azure or Gcp or Oidc`

          - `Aws object`

            Asserting party: the AWS account the organization is bound to.

            - `type: optional "aws"`

              default: aws

            - `account_id: string`

            - `signed_principal: string`

              The AWS-signed ARN of the IAM principal that requested the token.

          - `Azure object`

            Asserting party: the Azure subscription the organization is bound to.

            - `type: optional "azure"`

              default: azure

            - `subscription_id: string`

          - `Gcp object`

            Asserting party: the GCP project the organization is bound to.

            - `type: optional "gcp"`

              default: gcp

            - `project_number: string`

          - `Oidc object`

            Asserting party: a customer-registered OIDC federation issuer.

            - `type: optional "oidc"`

              default: oidc

            - `issuer: optional string or null`

              The federation issuer's URL. Null when the presented credential failed verification.

        - `ip_address: optional string or null`

        - `subject: optional string or null`

          The provider's verified identifier for the caller; its form depends on the provider.

        - `user_agent: optional string or null`

      - `AttestedDeviceActor object`

        An attested mobile device authenticated via Apple App Attest.

        - `type: optional "attested_device_actor"`

          default: attested_device_actor

        - `external_client_id: string`

        - `kid_hash: string`

        - `ip_address: optional string or null`

        - `user_agent: optional string or null`

    - `id: optional string`

      Unique identifier for the activity, e.g. `activity_abcd1234`.

    - `created_at: optional string`

      When this activity occurred.

      format: date-time

    - `organization_id: optional string or null`

      ID of the organization this activity is associated with.

    - `organization_uuid: optional string or null`

      Organization UUID where the activity occurred. Null when the activity is not tied to an organization (for example, login and logout events or calls to the Compliance API).
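
    To review export activity, a request can filter on both `audit_log_export_started` and `audit_log_export_accessed`. The sketch below builds only the path and query string; host, authentication, and paging are left out. It assumes the array filter is sent by repeating `activity_types[]` once per value, and `activitiesPath` is a hypothetical helper.

    ```typescript
    // Hypothetical helper: builds the request path with a type filter.
    function activitiesPath(activityTypes: string[]): string {
      const query = new URLSearchParams();
      for (const activityType of activityTypes) {
        // Assumption: one `activity_types[]` parameter per value.
        query.append("activity_types[]", activityType);
      }
      // URLSearchParams percent-encodes the brackets as %5B%5D.
      return `/v1/compliance/activities?${query.toString()}`;
    }

    const exportActivitiesPath = activitiesPath([
      "audit_log_export_started",
      "audit_log_export_accessed",
    ]);
    ```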

  - `AuditLogExportStarted object`

    An audit log export was initiated.

    - `type: optional "audit_log_export_started"`

      default: audit_log_export_started

    - `actor: APIActor or UserActor or UnauthenticatedUserActor or 9 more`

      - `APIActor object`

        - `type: optional "api_actor"`

          default: api_actor

        - `api_key_id: string`

        - `ip_address: string`

        - `user_agent: string`

      - `UserActor object`

        - `type: optional "user_actor"`

          default: user_actor

        - `email_address: string`

          format: email

        - `ip_address: string`

        - `user_agent: string`

        - `user_id: string`

      - `UnauthenticatedUserActor object`

        - `type: optional "unauthenticated_user_actor"`

          default: unauthenticated_user_actor

        - `ip_address: string`

        - `user_agent: string`

        - `unauthenticated_email_address: optional string or null`

          format: email

      - `AnthropicActor object`

        - `type: optional "anthropic_actor"`

          default: anthropic_actor

        - `email_address: optional string or null`

          format: email

      - `SystemActor object`

        Automated background processing performed by Anthropic systems, acting
        without a user or customer credential.

        - `type: optional "system_actor"`

          default: system_actor

        - `service: optional string or null`

          Name of the automated process that performed the action, when known.

      - `AgentActor object`

        An agent acting under its own identity rather than a user's.

        - `type: optional "agent_actor"`

          default: agent_actor

        - `agent_id: string`

          The agent's ID, such as "cagt_01HX...".

      - `AdminAPIKeyActor object`

        - `type: optional "admin_api_key_actor"`

          default: admin_api_key_actor

        - `admin_api_key_id: string`

        - `ip_address: string`

        - `user_agent: string`

      - `ServiceAccountActor object`

        - `type: optional "service_account_actor"`

          default: service_account_actor

        - `ip_address: string`

        - `service_account_id: string`

        - `user_agent: string`

      - `ScimDirectorySyncActor object`

        - `type: optional "scim_directory_sync_actor"`

          default: scim_directory_sync_actor

        - `directory_id: string`

        - `workos_event_id: string`

        - `idp_connection_type: optional string or null`

      - `FederatedIdentityActor object`

        A federated external workload authenticated via a verified OIDC token.

        Carries the verified issuer, subject, and audience claims from the
        presented JWT.

        - `type: optional "federated_identity_actor"`

          default: federated_identity_actor

        - `issuer: string`

        - `subject: string`

        - `audience: optional array of string`

        - `ip_address: optional string or null`

        - `user_agent: optional string or null`

      - `FederatedActor object`

        An external identity asserted by a trusted provider — a cloud-provider
        gateway or a customer-registered federation issuer — acting without an
        Anthropic-provisioned account or service account.

        - `type: optional "federated_actor"`

          default: federated_actor

        - `provider: Aws or Azure or Gcp or Oidc`

          - `Aws object`

            Asserting party: the AWS account the organization is bound to.

            - `type: optional "aws"`

              default: aws

            - `account_id: string`

            - `signed_principal: string`

              The AWS-signed ARN of the IAM principal that requested the token.

          - `Azure object`

            Asserting party: the Azure subscription the organization is bound to.

            - `type: optional "azure"`

              default: azure

            - `subscription_id: string`

          - `Gcp object`

            Asserting party: the GCP project the organization is bound to.

            - `type: optional "gcp"`

              default: gcp

            - `project_number: string`

          - `Oidc object`

            Asserting party: a customer-registered OIDC federation issuer.

            - `type: optional "oidc"`

              default: oidc

            - `issuer: optional string or null`

              The federation issuer's URL. Null when the presented credential failed verification.

        - `ip_address: optional string or null`

        - `subject: optional string or null`

          The provider's verified identifier for the caller; its form depends on the provider.

        - `user_agent: optional string or null`

      - `AttestedDeviceActor object`

        An attested mobile device authenticated via Apple App Attest.

        - `type: optional "attested_device_actor"`

          default: attested_device_actor

        - `external_client_id: string`

        - `kid_hash: string`

        - `ip_address: optional string or null`

        - `user_agent: optional string or null`

    - `id: optional string`

      Unique identifier for the activity, e.g. `activity_abcd1234`.

    - `created_at: optional string`

      When this activity occurred.

      format: date-time

    - `from_date: optional string or null`

      Start date of the export range.

    - `organization_id: optional string or null`

      ID of the organization this activity is associated with.

    - `organization_uuid: optional string or null`

      Organization UUID where the activity occurred. Null when the activity is not tied to an organization (for example, login and logout events or calls to the Compliance API).

    - `to_date: optional string or null`

      End date of the export range.
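
Each `actor` variant carries a different set of identifying fields, so a consumer typically branches on `type`. The following is a minimal sketch, assuming the activity has already been decoded from JSON into a `dict`. The helper `actor_label`, the label format, and the choice of identifying field per type are illustrative assumptions, not part of the API.

```python
from typing import Any

# Assumption: these are the fields most useful for identifying each actor type.
ACTOR_ID_FIELDS = {
    "api_actor": ("api_key_id",),
    "user_actor": ("user_id",),
    "unauthenticated_user_actor": ("unauthenticated_email_address",),
    "anthropic_actor": ("email_address",),
    "system_actor": ("service",),
    "agent_actor": ("agent_id",),
    "admin_api_key_actor": ("admin_api_key_id",),
    "service_account_actor": ("service_account_id",),
    "scim_directory_sync_actor": ("directory_id",),
    # An OIDC subject is only unique per issuer, so keep both.
    "federated_identity_actor": ("issuer", "subject"),
    "attested_device_actor": ("external_client_id",),
}

# Field naming the asserting party for each `provider` variant.
PROVIDER_ID_FIELDS = {
    "aws": "account_id",
    "azure": "subscription_id",
    "gcp": "project_number",
    "oidc": "issuer",
}


def actor_label(actor: dict[str, Any]) -> str:
    """Hypothetical helper: build a short display label for an actor."""
    actor_type = actor.get("type") or "unknown"
    if actor_type == "federated_actor":
        provider = actor["provider"]
        kind = provider.get("type") or "unknown"
        party = provider.get(PROVIDER_ID_FIELDS.get(kind, ""))
        values = [kind, party, actor.get("subject")]
    else:
        # Unrecognized types yield no fields instead of raising.
        values = [actor.get(f) for f in ACTOR_ID_FIELDS.get(actor_type, ())]
    # Optional fields can be null or absent; show "?" in their place.
    return " ".join([actor_type] + [value or "?" for value in values])
```

Falling back to the bare type name keeps the sketch working if a response contains an actor type it does not recognize.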

  - `BillingDetailUpdated object`

    One of the organization's billing details was changed: a value was set or removed, or a change Anthropic proposed was accepted or declined. The value itself is not included.

    - `type: optional "billing_detail_updated"`

      default: billing_detail_updated

    - `action: "proposal_accepted" or "proposal_declined" or "removed" or 2 more`

      What the member did to the billing detail named in `field`.

      - `"proposal_accepted"`

      - `"proposal_declined"`

      - `"removed"`

      - `"set"`

      - `"unspecified"`

    - `actor: APIActor or UserActor or UnauthenticatedUserActor or 9 more`

      - `APIActor object`

        - `type: optional "api_actor"`

          default: api_actor

        - `api_key_id: string`

        - `ip_address: string`

        - `user_agent: string`

      - `UserActor object`

        - `type: optional "user_actor"`

          default: user_actor

        - `email_address: string`

          format: email

        - `ip_address: string`

        - `user_agent: string`

        - `user_id: string`

      - `UnauthenticatedUserActor object`

        - `type: optional "unauthenticated_user_actor"`

          default: unauthenticated_user_actor

        - `ip_address: string`

        - `user_agent: string`

        - `unauthenticated_email_address: optional string or null`

          format: email

      - `AnthropicActor object`

        - `type: optional "anthropic_actor"`

          default: anthropic_actor

        - `email_address: optional string or null`

          format: email

      - `SystemActor object`

        Automated background processing performed by Anthropic systems, acting
        without a user or customer credential.

        - `type: optional "system_actor"`

          default: system_actor

        - `service: optional string or null`

          Name of the automated process that performed the action, when known.

      - `AgentActor object`

        An agent acting under its own identity rather than a user's.

        - `type: optional "agent_actor"`

          default: agent_actor

        - `agent_id: string`

          The agent's ID, such as "cagt_01HX...".

      - `AdminAPIKeyActor object`

        - `type: optional "admin_api_key_actor"`

          default: admin_api_key_actor

        - `admin_api_key_id: string`

        - `ip_address: string`

        - `user_agent: string`

      - `ServiceAccountActor object`

        - `type: optional "service_account_actor"`

          default: service_account_actor

        - `ip_address: string`

        - `service_account_id: string`

        - `user_agent: string`

      - `ScimDirectorySyncActor object`

        - `type: optional "scim_directory_sync_actor"`

          default: scim_directory_sync_actor

        - `directory_id: string`

        - `workos_event_id: string`

        - `idp_connection_type: optional string or null`

      - `FederatedIdentityActor object`

        A federated external workload authenticated via a verified OIDC token.

        Carries the verified issuer, subject, and audience claims from the
        presented JWT.

        - `type: optional "federated_identity_actor"`

          default: federated_identity_actor

        - `issuer: string`

        - `subject: string`

        - `audience: optional array of string`

        - `ip_address: optional string or null`

        - `user_agent: optional string or null`

      - `FederatedActor object`

        An external identity asserted by a trusted provider — a cloud-provider
        gateway or a customer-registered federation issuer — acting without an
        Anthropic-provisioned account or service account.

        - `type: optional "federated_actor"`

          default: federated_actor

        - `provider: Aws or Azure or Gcp or Oidc`

          - `Aws object`

            Asserting party: the AWS account the organization is bound to.

            - `type: optional "aws"`

              default: aws

            - `account_id: string`

            - `signed_principal: string`

              The AWS-signed ARN of the IAM principal that requested the token.

          - `Azure object`

            Asserting party: the Azure subscription the organization is bound to.

            - `type: optional "azure"`

              default: azure

            - `subscription_id: string`

          - `Gcp object`

            Asserting party: the GCP project the organization is bound to.

            - `type: optional "gcp"`

              default: gcp

            - `project_number: string`

          - `Oidc object`

            Asserting party: a customer-registered OIDC federation issuer.

            - `type: optional "oidc"`

              default: oidc

            - `issuer: optional string or null`

              The federation issuer's URL. Null when the presented credential failed verification.

        - `ip_address: optional string or null`

        - `subject: optional string or null`

          The provider's verified identifier for the caller; its form depends on the provider.

        - `user_agent: optional string or null`

      - `AttestedDeviceActor object`

        An attested mobile device authenticated via Apple App Attest.

        - `type: optional "attested_device_actor"`

          default: attested_device_actor

        - `external_client_id: string`

        - `kid_hash: string`

        - `ip_address: optional string or null`

        - `user_agent: optional string or null`

    - `field: "billing_address" or "currency" or "invoice_emails" or 5 more`

      The billing detail that was changed.

      - `"billing_address"`

      - `"currency"`

      - `"invoice_emails"`

      - `"legal_name"`

      - `"payment_terms"`

      - `"purchase_order"`

      - `"tax_ids"`

      - `"unspecified"`

    - `id: optional string`

      Unique identifier for the activity, e.g. `activity_abcd1234`.

    - `created_at: optional string`

      When this activity occurred.

      format: date-time

    - `organization_id: optional string or null`

      ID of the organization this activity is associated with.

    - `organization_uuid: optional string or null`

      Organization UUID where the activity occurred. Null when the activity is not tied to an organization (for example, login and logout events or calls to the Compliance API).
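
A `billing_detail_updated` activity reports which detail was touched (`field`) and how (`action`), but not the value. A minimal sketch that tallies `set`, `removed`, and `proposal_accepted` actions per field might look like this. The helper name `applied_billing_changes` is hypothetical.

```python
from collections import Counter
from typing import Any, Iterable

# "proposal_declined" and "unspecified" are deliberately left out.
APPLIED_ACTIONS = {"set", "removed", "proposal_accepted"}


def applied_billing_changes(activities: Iterable[dict[str, Any]]) -> Counter:
    """Hypothetical helper: count the selected actions per billing field."""
    return Counter(
        activity["field"]
        for activity in activities
        if activity.get("type") == "billing_detail_updated"
        and activity["action"] in APPLIED_ACTIONS
    )
```

Activities whose `action` is `"unspecified"` are not counted here, so they may be worth reviewing separately.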

  - `BillingEmailsUpdated object`

    The organization's billing email recipients were updated.

    - `type: optional "billing_emails_updated"`

      default: billing_emails_updated

    - `actor: APIActor or UserActor or UnauthenticatedUserActor or 9 more`

      - `APIActor object`

        - `type: optional "api_actor"`

          default: api_actor

        - `api_key_id: string`

        - `ip_address: string`

        - `user_agent: string`

      - `UserActor object`

        - `type: optional "user_actor"`

          default: user_actor

        - `email_address: string`

          format: email

        - `ip_address: string`

        - `user_agent: string`

        - `user_id: string`

      - `UnauthenticatedUserActor object`

        - `type: optional "unauthenticated_user_actor"`

          default: unauthenticated_user_actor

        - `ip_address: string`

        - `user_agent: string`

        - `unauthenticated_email_address: optional string or null`

          format: email

      - `AnthropicActor object`

        - `type: optional "anthropic_actor"`

          default: anthropic_actor

        - `email_address: optional string or null`

          format: email

      - `SystemActor object`

        Automated background processing performed by Anthropic systems, acting
        without a user or customer credential.

        - `type: optional "system_actor"`

          default: system_actor

        - `service: optional string or null`

          Name of the automated process that performed the action, when known.

      - `AgentActor object`

        An agent acting under its own identity rather than a user's.

        - `type: optional "agent_actor"`

          default: agent_actor

        - `agent_id: string`

          The agent's ID, such as "cagt_01HX...".

      - `AdminAPIKeyActor object`

        - `type: optional "admin_api_key_actor"`

          default: admin_api_key_actor

        - `admin_api_key_id: string`

        - `ip_address: string`

        - `user_agent: string`

      - `ServiceAccountActor object`

        - `type: optional "service_account_actor"`

          default: service_account_actor

        - `ip_address: string`

        - `service_account_id: string`

        - `user_agent: string`

      - `ScimDirectorySyncActor object`

        - `type: optional "scim_directory_sync_actor"`

          default: scim_directory_sync_actor

        - `directory_id: string`

        - `workos_event_id: string`

        - `idp_connection_type: optional string or null`

      - `FederatedIdentityActor object`

        A federated external workload authenticated via a verified OIDC token.

        Carries the verified issuer, subject, and audience claims from the
        presented JWT.

        - `type: optional "federated_identity_actor"`

          default: federated_identity_actor

        - `issuer: string`

        - `subject: string`

        - `audience: optional array of string`

        - `ip_address: optional string or null`

        - `user_agent: optional string or null`

      - `FederatedActor object`

        An external identity asserted by a trusted provider — a cloud-provider
        gateway or a customer-registered federation issuer — acting without an
        Anthropic-provisioned account or service account.

        - `type: optional "federated_actor"`

          default: federated_actor

        - `provider: Aws or Azure or Gcp or Oidc`

          - `Aws object`

            Asserting party: the AWS account the organization is bound to.

            - `type: optional "aws"`

              default: aws

            - `account_id: string`

            - `signed_principal: string`

              The AWS-signed ARN of the IAM principal that requested the token.

          - `Azure object`

            Asserting party: the Azure subscription the organization is bound to.

            - `type: optional "azure"`

              default: azure

            - `subscription_id: string`

          - `Gcp object`

            Asserting party: the GCP project the organization is bound to.

            - `type: optional "gcp"`

              default: gcp

            - `project_number: string`

          - `Oidc object`

            Asserting party: a customer-registered OIDC federation issuer.

            - `type: optional "oidc"`

              default: oidc

            - `issuer: optional string or null`

              The federation issuer's URL. Null when the presented credential failed verification.

        - `ip_address: optional string or null`

        - `subject: optional string or null`

          The provider's verified identifier for the caller; its form depends on the provider.

        - `user_agent: optional string or null`

      - `AttestedDeviceActor object`

        An attested mobile device authenticated via Apple App Attest.

        - `type: optional "attested_device_actor"`

          default: attested_device_actor

        - `external_client_id: string`

        - `kid_hash: string`

        - `ip_address: optional string or null`

        - `user_agent: optional string or null`

    - `id: optional string`

      Unique identifier for the activity, e.g. `activity_abcd1234`.

    - `cc_email_count: optional number or null`

      Number of 'cc' email recipients.

    - `created_at: optional string`

      When this activity occurred.

      format: date-time

    - `organization_id: optional string or null`

      ID of the organization this activity is associated with.

    - `organization_uuid: optional string or null`

      Organization UUID where the activity occurred. Null when the activity is not tied to an organization (for example, login and logout events or calls to the Compliance API).

    - `primary_email_set: optional boolean or null`

      Whether a primary billing email is configured.

    - `to_email_count: optional number or null`

      Number of 'to' email recipients.
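
The counts and the `primary_email_set` flag on `billing_emails_updated` are all optional and nullable, so a missing value should not be confused with zero or `false`. This is a minimal sketch; the helper `summarize_billing_emails` and its output format are hypothetical.

```python
from typing import Any


def summarize_billing_emails(activity: dict[str, Any]) -> str:
    """Hypothetical helper: describe a billing_emails_updated activity."""

    def count(name: str) -> str:
        # Null or absent is shown as "unknown", which differs from 0.
        value = activity.get(name)
        return "unknown" if value is None else str(value)

    primary = activity.get("primary_email_set")
    primary_text = "unknown" if primary is None else ("yes" if primary else "no")
    return (
        f"to={count('to_email_count')} "
        f"cc={count('cc_email_count')} "
        f"primary={primary_text}"
    )
```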

  - `CcrAgentCreated object`

    A Claude Code agent was created.

    - `type: optional "ccr_agent_created"`

      default: ccr_agent_created

    - `actor: APIActor or UserActor or UnauthenticatedUserActor or 9 more`

      - `APIActor object`

        - `type: optional "api_actor"`

          default: api_actor

        - `api_key_id: string`

        - `ip_address: string`

        - `user_agent: string`

      - `UserActor object`

        - `type: optional "user_actor"`

          default: user_actor

        - `email_address: string`

          format: email

        - `ip_address: string`

        - `user_agent: string`

        - `user_id: string`

      - `UnauthenticatedUserActor object`

        - `type: optional "unauthenticated_user_actor"`

          default: unauthenticated_user_actor

        - `ip_address: string`

        - `user_agent: string`

        - `unauthenticated_email_address: optional string or null`

          format: email

      - `AnthropicActor object`

        - `type: optional "anthropic_actor"`

          default: anthropic_actor

        - `email_address: optional string or null`

          format: email

      - `SystemActor object`

        Automated background processing performed by Anthropic systems, acting
        without a user or customer credential.

        - `type: optional "system_actor"`

          default: system_actor

        - `service: optional string or null`

          Name of the automated process that performed the action, when known.

      - `AgentActor object`

        An agent acting under its own identity rather than a user's.

        - `type: optional "agent_actor"`

          default: agent_actor

        - `agent_id: string`

          The agent's ID, such as "cagt_01HX...".

      - `AdminAPIKeyActor object`

        - `type: optional "admin_api_key_actor"`

          default: admin_api_key_actor

        - `admin_api_key_id: string`

        - `ip_address: string`

        - `user_agent: string`

      - `ServiceAccountActor object`

        - `type: optional "service_account_actor"`

          default: service_account_actor

        - `ip_address: string`

        - `service_account_id: string`

        - `user_agent: string`

      - `ScimDirectorySyncActor object`

        - `type: optional "scim_directory_sync_actor"`

          default: scim_directory_sync_actor

        - `directory_id: string`

        - `workos_event_id: string`

        - `idp_connection_type: optional string or null`

      - `FederatedIdentityActor object`

        A federated external workload authenticated via a verified OIDC token.

        Carries the verified issuer, subject, and audience claims from the
        presented JWT.

        - `type: optional "federated_identity_actor"`

          default: federated_identity_actor

        - `issuer: string`

        - `subject: string`

        - `audience: optional array of string`

        - `ip_address: optional string or null`

        - `user_agent: optional string or null`

      - `FederatedActor object`

        An external identity asserted by a trusted provider — a cloud-provider
        gateway or a customer-registered federation issuer — acting without an
        Anthropic-provisioned account or service account.

        - `type: optional "federated_actor"`

          default: federated_actor

        - `provider: Aws or Azure or Gcp or Oidc`

          - `Aws object`

            Asserting party: the AWS account the organization is bound to.

            - `type: optional "aws"`

              default: aws

            - `account_id: string`

            - `signed_principal: string`

              The AWS-signed ARN of the IAM principal that requested the token.

          - `Azure object`

            Asserting party: the Azure subscription the organization is bound to.

            - `type: optional "azure"`

              default: azure

            - `subscription_id: string`

          - `Gcp object`

            Asserting party: the GCP project the organization is bound to.

            - `type: optional "gcp"`

              default: gcp

            - `project_number: string`

          - `Oidc object`

            Asserting party: a customer-registered OIDC federation issuer.

            - `type: optional "oidc"`

              default: oidc

            - `issuer: optional string or null`

              The federation issuer's URL. Null when the presented credential failed verification.

        - `ip_address: optional string or null`

        - `subject: optional string or null`

          The provider's verified identifier for the caller; its form depends on the provider.

        - `user_agent: optional string or null`

      - `AttestedDeviceActor object`

        An attested mobile device authenticated via Apple App Attest.

        - `type: optional "attested_device_actor"`

          default: attested_device_actor

        - `external_client_id: string`

        - `kid_hash: string`

        - `ip_address: optional string or null`

        - `user_agent: optional string or null`

    - `agent_id: string`

      ID of the agent that was created, e.g. "cagt_01HX...".

    - `default_source_urls_truncated: boolean`

      Whether `default_source_urls` was capped and omits some of the granted repositories.

    - `display_name: string`

      The agent's display name at creation time.

    - `omitted_source_url_count: number`

      Number of default repository entries omitted from `default_source_urls` because they could not be safely rendered as credential-free URLs. A non-zero value with an empty list means repositories were granted but could not be displayed, not that all repositories were removed.

    - `slug: string`

      The agent's URL-safe identifier, unique within the organization.

    - `id: optional string`

      Unique identifier for the activity, e.g. `activity_abcd1234`.

    - `created_at: optional string`

      When this activity occurred.

      format: date-time

    - `default_source_urls: optional array of string`

      The repository URLs the agent works on by default, reduced to scheme, host, and path. Credentials and query parameters are never included. An empty list with a zero `omitted_source_url_count` means the agent was created without any default repositories; an empty list with a non-zero count means repositories were granted but could not be safely rendered. At most 100 entries are included; `default_source_urls_truncated` indicates when more were granted.

    - `delegation_result_policy: optional string or null`

      For Claude Tag tasks that use a member's personal connectors, whether members review results before Claude posts them: `"choice"` (each member chooses), `"review"` (members review every result), or `"direct"` (reviewing every result is not offered). Owners set it for the whole organization, on the organization-level agent, but a value stored earlier on a workspace's or channel's agent can still apply there. Takes effect only on the Enterprise plan. Omitted when the agent has no value of its own.

    - `guest_policy: optional string or null`

      Whether the agent responds in Slack channels that include guest users and in Slack Connect channels shared with other organizations: `"allow"`, `"restrict"`, or `"channel"` (the agent responds using only that channel's own content and configuration). In Slack Connect channels, `"allow"` gives at most `"channel"` access. Omitted when the agent inherits the default policy.

    - `organization_id: optional string or null`

      ID of the organization this activity is associated with.

    - `organization_uuid: optional string or null`

      Organization UUID where the activity occurred. Null when the activity is not tied to an organization (for example, login and logout events or calls to the Compliance API).

    - `slack_alias: optional string or null`

      The Slack trigger word that routes mentions to this agent. An empty value means the agent responds to bare "@Claude" mentions. Omitted when the agent is not addressable from Slack.
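
Several `ccr_agent_created` fields distinguish an empty value from an omitted one, or only make sense when read together. The sketch below shows one way to apply those rules. The three helper names and their return strings are hypothetical.

```python
from typing import Any, Optional


def repository_status(activity: dict[str, Any]) -> str:
    """Hypothetical helper: say how far default_source_urls can be trusted."""
    urls = activity.get("default_source_urls") or []
    omitted = activity["omitted_source_url_count"]
    # Unrenderable entries or the 100-entry cap mean some grants are hidden.
    if omitted > 0 or activity["default_source_urls_truncated"]:
        return "incomplete"
    return "complete" if urls else "none"


def slack_trigger(activity: dict[str, Any]) -> Optional[str]:
    """Hypothetical helper: return the Slack trigger, or None if not addressable."""
    alias = activity.get("slack_alias")
    if alias is None:  # Omitted when the agent is not addressable from Slack.
        return None
    # An empty alias means the agent answers bare mentions.
    return alias or "@Claude"


def max_guest_access(activity: dict[str, Any], slack_connect: bool) -> str:
    """Hypothetical helper: upper bound on the guest policy for a channel."""
    policy = activity.get("guest_policy")
    if policy is None:  # Omitted when the agent inherits the default policy.
        return "inherited"
    # Slack Connect channels cap "allow" at "channel".
    if slack_connect and policy == "allow":
        return "channel"
    return policy
```

Checking `alias is None` rather than truthiness matters here, because an empty `slack_alias` is a meaningful value.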

  - `CcrAgentDeleted object`

    A Claude Code agent was deleted.

    - `type: optional "ccr_agent_deleted"`

      default: ccr_agent_deleted

    - `actor: APIActor or UserActor or UnauthenticatedUserActor or 9 more`

      - `APIActor object`

        - `type: optional "api_actor"`

          default: api_actor

        - `api_key_id: string`

        - `ip_address: string`

        - `user_agent: string`

      - `UserActor object`

        - `type: optional "user_actor"`

          default: user_actor

        - `email_address: string`

          format: email

        - `ip_address: string`

        - `user_agent: string`

        - `user_id: string`

      - `UnauthenticatedUserActor object`

        - `type: optional "unauthenticated_user_actor"`

          default: unauthenticated_user_actor

        - `ip_address: string`

        - `user_agent: string`

        - `unauthenticated_email_address: optional string or null`

          format: email

      - `AnthropicActor object`

        - `type: optional "anthropic_actor"`

          default: anthropic_actor

        - `email_address: optional string or null`

          format: email

      - `SystemActor object`

        Automated background processing performed by Anthropic systems, acting
        without a user or customer credential.

        - `type: optional "system_actor"`

          default: system_actor

        - `service: optional string or null`

          Name of the automated process that performed the action, when known.

      - `AgentActor object`

        An agent acting under its own identity rather than a user's.

        - `type: optional "agent_actor"`

          default: agent_actor

        - `agent_id: string`

          The agent's ID, such as "cagt_01HX...".

      - `AdminAPIKeyActor object`

        - `type: optional "admin_api_key_actor"`

          default: admin_api_key_actor

        - `admin_api_key_id: string`

        - `ip_address: string`

        - `user_agent: string`

      - `ServiceAccountActor object`

        - `type: optional "service_account_actor"`

          default: service_account_actor

        - `ip_address: string`

        - `service_account_id: string`

        - `user_agent: string`

      - `ScimDirectorySyncActor object`

        - `type: optional "scim_directory_sync_actor"`

          default: scim_directory_sync_actor

        - `directory_id: string`

        - `workos_event_id: string`

        - `idp_connection_type: optional string or null`

      - `FederatedIdentityActor object`

        A federated external workload authenticated via a verified OIDC token.

        Carries the verified issuer, subject, and audience claims from the
        presented JWT.

        - `type: optional "federated_identity_actor"`

          default: federated_identity_actor

        - `issuer: string`

        - `subject: string`

        - `audience: optional array of string`

        - `ip_address: optional string or null`

        - `user_agent: optional string or null`

      - `FederatedActor object`

        An external identity asserted by a trusted provider — a cloud-provider
        gateway or a customer-registered federation issuer — acting without an
        Anthropic-provisioned account or service account.

        - `type: optional "federated_actor"`

          default: federated_actor

        - `provider: Aws or Azure or Gcp or Oidc`

          - `Aws object`

            Asserting party: the AWS account the organization is bound to.

            - `type: optional "aws"`

              default: aws

            - `account_id: string`

            - `signed_principal: string`

              The AWS-signed ARN of the IAM principal that requested the token.

          - `Azure object`

            Asserting party: the Azure subscription the organization is bound to.

            - `type: optional "azure"`

              default: azure

            - `subscription_id: string`

          - `Gcp object`

            Asserting party: the GCP project the organization is bound to.

            - `type: optional "gcp"`

              default: gcp

            - `project_number: string`

          - `Oidc object`

            Asserting party: a customer-registered OIDC federation issuer.

            - `type: optional "oidc"`

              default: oidc

            - `issuer: optional string or null`

              The federation issuer's URL. Null when the presented credential failed verification.

        - `ip_address: optional string or null`

        - `subject: optional string or null`

          The provider's verified identifier for the caller; its form depends on the provider.

        - `user_agent: optional string or null`

      - `AttestedDeviceActor object`

        An attested mobile device authenticated via Apple App Attest.

        - `type: optional "attested_device_actor"`

          default: attested_device_actor

        - `external_client_id: string`

        - `kid_hash: string`

        - `ip_address: optional string or null`

        - `user_agent: optional string or null`

    - `agent_id: string`

      ID of the agent that was deleted, e.g. "cagt_01HX...".

    - `cascaded_agent_ids_truncated: boolean`

      True when the request that deleted `agent_id` also deleted more agents than `cascaded_agent_ids` lists (the list is capped at 100). Always false on an event whose `cascaded_from_agent_id` is set.

    - `id: optional string`

      Unique identifier for the activity, e.g. `activity_abcd1234`.

    - `cascaded_agent_ids: optional array of string`

      Agents assigned to individual Slack channels that the same request also deleted because `agent_id` was the agent assigned to their entire Slack workspace. Each of them normally also has its own event, whose `cascaded_from_agent_id` is this `agent_id`; that event can be dated later than this one. Older deletions may have no such events at all, and other deletions may be missing some of them. To count deleted agents without counting one twice, count distinct agent IDs across `agent_id` and this list. Empty when no such agents were deleted, and always empty on an event whose `cascaded_from_agent_id` is set. Capped at 100 entries; `cascaded_agent_ids_truncated` is true when more were deleted.

    - `cascaded_from_agent_id: optional string or null`

      When set, the ID of the Slack workspace's dedicated agent whose deletion attempt caused this agent to be deleted. That parent agent's own deletion may have failed after the cascade committed; to confirm it succeeded, check for a separate event whose `agent_id` equals this `cascaded_from_agent_id`. Unset on a direct deletion.

    - `created_at: optional string`

      When this activity occurred.

      format: date-time

    - `organization_id: optional string or null`

      ID of the organization this activity is associated with.

    - `organization_uuid: optional string or null`

      Organization UUID where the activity occurred. Null when the activity is not tied to an organization (for example, login and logout events or calls to the Compliance API).
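
A cascaded deletion can appear both in the parent's `cascaded_agent_ids` and as an event of its own, and the parent's deletion may itself have failed. A minimal sketch of both checks follows, assuming all pages for the period of interest have already been collected into one list and that each activity includes its `type`. The helper `summarize_deletions` and the `DeletionSummary` type are hypothetical.

```python
from typing import Any, Iterable, NamedTuple


class DeletionSummary(NamedTuple):
    deleted: set[str]  # Distinct IDs of agents known to be deleted.
    may_be_incomplete: bool  # True if any cascade list hit the 100-entry cap.
    unconfirmed_parents: set[str]  # Parents with no deletion event of their own.


def summarize_deletions(activities: Iterable[dict[str, Any]]) -> DeletionSummary:
    """Hypothetical helper: deduplicate ccr_agent_deleted activities."""
    with_own_event: set[str] = set()
    cascaded: set[str] = set()
    parents: set[str] = set()
    truncated = False
    for activity in activities:
        if activity.get("type") != "ccr_agent_deleted":
            continue
        with_own_event.add(activity["agent_id"])
        cascaded.update(activity.get("cascaded_agent_ids") or [])
        truncated = truncated or activity["cascaded_agent_ids_truncated"]
        parent = activity.get("cascaded_from_agent_id")
        if parent:
            parents.add(parent)
    # The set union counts each agent once, however many events mention it.
    return DeletionSummary(
        deleted=with_own_event | cascaded,
        may_be_incomplete=truncated,
        unconfirmed_parents=parents - with_own_event,
    )
```

When `may_be_incomplete` is true, `len(deleted)` is best read as a lower bound. A parent can also look unconfirmed simply because its event falls outside the collected period.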

  - `CcrAgentProxyAnthropicOidcTokenExchanged object`

    The Claude Code agent proxy exchanged a minted identity token for short-lived credentials in the organization's own cloud. Recorded only for exchange targets such as `"aws"` and `"gcp"`; the `"direct"` target has no exchange step. One event is recorded per exchange call, so a request served from the proxy's exchanged-credential cache does not exchange again and is not recorded here. For per-request detail on the traffic the credentials were injected into, see the agent proxy network events.

    - `type: optional "ccr_agent_proxy_anthropic_oidc_token_exchanged"`

      default: ccr_agent_proxy_anthropic_oidc_token_exchanged

    - `actor: APIActor or UserActor or UnauthenticatedUserActor or 9 more`

      - `APIActor object`

        - `type: optional "api_actor"`

          default: api_actor

        - `api_key_id: string`

        - `ip_address: string`

        - `user_agent: string`

      - `UserActor object`

        - `type: optional "user_actor"`

          default: user_actor

        - `email_address: string`

          format: email

        - `ip_address: string`

        - `user_agent: string`

        - `user_id: string`

      - `UnauthenticatedUserActor object`

        - `type: optional "unauthenticated_user_actor"`

          default: unauthenticated_user_actor

        - `ip_address: string`

        - `user_agent: string`

        - `unauthenticated_email_address: optional string or null`

          format: email

      - `AnthropicActor object`

        - `type: optional "anthropic_actor"`

          default: anthropic_actor

        - `email_address: optional string or null`

          format: email

      - `SystemActor object`

        Automated background processing performed by Anthropic systems, acting
        without a user or customer credential.

        - `type: optional "system_actor"`

          default: system_actor

        - `service: optional string or null`

          Name of the automated process that performed the action, when known.

      - `AgentActor object`

        An agent acting under its own identity rather than a user's.

        - `type: optional "agent_actor"`

          default: agent_actor

        - `agent_id: string`

          The agent's ID, such as "cagt_01HX...".

      - `AdminAPIKeyActor object`

        - `type: optional "admin_api_key_actor"`

          default: admin_api_key_actor

        - `admin_api_key_id: string`

        - `ip_address: string`

        - `user_agent: string`

      - `ServiceAccountActor object`

        - `type: optional "service_account_actor"`

          default: service_account_actor

        - `ip_address: string`

        - `service_account_id: string`

        - `user_agent: string`

      - `ScimDirectorySyncActor object`

        - `type: optional "scim_directory_sync_actor"`

          default: scim_directory_sync_actor

        - `directory_id: string`

        - `workos_event_id: string`

        - `idp_connection_type: optional string or null`

      - `FederatedIdentityActor object`

        A federated external workload authenticated via a verified OIDC token.

        Carries the verified issuer, subject, and audience claims from the
        presented JWT.

        - `type: optional "federated_identity_actor"`

          default: federated_identity_actor

        - `issuer: string`

        - `subject: string`

        - `audience: optional array of string`

        - `ip_address: optional string or null`

        - `user_agent: optional string or null`

      - `FederatedActor object`

        An external identity asserted by a trusted provider (a cloud-provider
        gateway or a customer-registered federation issuer), acting without an
        Anthropic-provisioned account or service account.

        - `type: optional "federated_actor"`

          default: federated_actor

        - `provider: Aws or Azure or Gcp or Oidc`

          - `Aws object`

            Asserting party: the AWS account the organization is bound to.

            - `type: optional "aws"`

              default: aws

            - `account_id: string`

            - `signed_principal: string`

              The AWS-signed ARN of the IAM principal that requested the token.

          - `Azure object`

            Asserting party: the Azure subscription the organization is bound to.

            - `type: optional "azure"`

              default: azure

            - `subscription_id: string`

          - `Gcp object`

            Asserting party: the GCP project the organization is bound to.

            - `type: optional "gcp"`

              default: gcp

            - `project_number: string`

          - `Oidc object`

            Asserting party: a customer-registered OIDC federation issuer.

            - `type: optional "oidc"`

              default: oidc

            - `issuer: optional string or null`

              The federation issuer's URL. Null when the presented credential failed verification.

        - `ip_address: optional string or null`

        - `subject: optional string or null`

          The provider's verified identifier for the caller; its form depends on the provider.

        - `user_agent: optional string or null`

      - `AttestedDeviceActor object`

        An attested mobile device authenticated via Apple App Attest.

        - `type: optional "attested_device_actor"`

          default: attested_device_actor

        - `external_client_id: string`

        - `kid_hash: string`

        - `ip_address: optional string or null`

        - `user_agent: optional string or null`
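
      Each actor variant has its own `type` value, so a client can treat `actor` as a discriminated union. The following is a minimal sketch covering five of the variants. The schema marks `type` as optional; the `describeActor` helper and its label format are hypothetical.

      ```typescript
      // A subset of the actor variants; fields not used here are omitted.
      // `type` is optional in the schema.
      type Actor =
        | { type?: "api_actor"; api_key_id: string }
        | { type?: "user_actor"; user_id: string }
        | { type?: "agent_actor"; agent_id: string }
        | { type?: "system_actor"; service?: string | null }
        | { type?: "federated_identity_actor"; issuer: string; subject: string };

      // Hypothetical helper: builds a short label for an audit report.
      function describeActor(actor: Actor): string {
        switch (actor.type) {
          case "api_actor":
            return `api_key:${actor.api_key_id}`;
          case "user_actor":
            return `user:${actor.user_id}`;
          case "agent_actor":
            return `agent:${actor.agent_id}`;
          case "system_actor":
            // `service` is only populated when the process is known.
            return `system:${actor.service ?? "unknown"}`;
          case "federated_identity_actor":
            return `federated:${actor.issuer}#${actor.subject}`;
          default:
            // Variants not modeled above fall back to their raw type.
            return `other:${(actor as { type?: string }).type ?? "unknown"}`;
        }
      }
      ```

      The `default` branch lets the helper return a usable label for the variants it does not model.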

    - `agent_id: string`

      The Claude Code agent that owns the session, e.g. "cagt_01HX...". Empty when the session is not owned by an agent.

    - `credential_id: string`

      The credential row the exchange ran for, e.g. "apc_01HX...".

    - `profile_id: string`

      The agent proxy profile the credential belongs to, e.g. "capp_01HX...".

    - `role_arn: string`

      The IAM role the token was exchanged for ("aws" target), e.g. "arn:aws:iam::123456789012:role/example-role". Empty for other targets.

    - `role_session_name: string`

      The role session name the temporary credentials were issued under ("aws" target), matching the session name recorded in the organization's own AWS CloudTrail log. Empty for other targets.

    - `service_account: string`

      The Google Cloud service account the federated token was exchanged for ("gcp" target), e.g. "example@example-project.iam.gserviceaccount.com". Empty for other targets and when the federated token was used directly.

    - `session_id: string`

      The Claude Code session whose request triggered the exchange, e.g. "cse_01HX..." or "session_01HX...". The ID appears in whichever tagged form the session's credential presented.

    - `target: string`

      The credential's configured target, e.g. "aws" or "gcp".

    - `id: optional string`

      Unique identifier for the activity, e.g. "activity_abcd1234".

    - `created_at: optional string`

      When this activity occurred.

      format: date-time

    - `credentials_expire_at: optional string or null`

      When the exchanged cloud credentials expire. Unset when the cloud provider did not return a lifetime; such credentials were used for the single triggering request and not cached.

      format: date-time

    - `organization_id: optional string or null`

      Organization ID this activity is associated with.

    - `organization_uuid: optional string or null`

      Organization UUID where the activity occurred. Null when the activity is not tied to an organization (for example, login and logout events or calls to the Compliance API).

    - `slack_threads: optional array of object`

      The Slack threads in the session's provenance, when the session originated from Slack. At most 64 entries are included.

      - `channel_id: string`

        The Slack channel ID, e.g. "C0123ABCDE".

      - `enterprise_id: string`

        The Slack Enterprise Grid organization ID, e.g. "E0123ABCDE". Empty for workspaces that are not part of an Enterprise Grid.

      - `team_id: string`

        The Slack workspace (team) ID, e.g. "T0123ABCDE".

      - `thread_ts: string`

        The Slack thread timestamp within the channel, e.g. "1714000000.123456". Empty when no thread is recorded, for example when the session is bound to a whole channel or began before its thread existed.
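
    Which cloud-side fields are populated depends on `target`, and an unset `credentials_expire_at` marks credentials that were not cached. A minimal sketch of reading these fields together might look like this; the type names, the `summarizeExchange` helper, and its output shape are hypothetical.

    ```typescript
    // Only the fields used below; the type names are hypothetical.
    interface TokenExchanged {
      target: string;
      role_arn: string;
      role_session_name: string;
      service_account: string;
      credentials_expire_at?: string | null;
    }

    interface ExchangeSummary {
      principal: string | null; // Cloud identity, when the event records one.
      singleUse: boolean; // True when the credentials were not cached.
    }

    // Hypothetical helper: picks the identity field that applies to the target.
    function summarizeExchange(e: TokenExchanged): ExchangeSummary {
      let principal: string | null = null;
      if (e.target === "aws") {
        // The session name matches the one recorded in AWS CloudTrail.
        principal = `${e.role_arn} (session ${e.role_session_name})`;
      } else if (e.target === "gcp" && e.service_account !== "") {
        // An empty value means the federated token was used directly.
        principal = e.service_account;
      }
      // `== null` covers both an absent field and an explicit null.
      return { principal, singleUse: e.credentials_expire_at == null };
    }
    ```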

  - `CcrAgentProxyAnthropicOidcTokenMinted object`

    The Claude Code agent proxy minted a short-lived identity token for an `anthropic_oidc` credential. One event is recorded per fresh token issuance; a request served from the proxy's short-lived token cache does not mint a new token and is not recorded here. Per-request detail for traffic the credential was injected into is available in the agent proxy network events.

    - `type: optional "ccr_agent_proxy_anthropic_oidc_token_minted"`

      default: ccr_agent_proxy_anthropic_oidc_token_minted

    - `actor: APIActor or UserActor or UnauthenticatedUserActor or 9 more`

      - `APIActor object`

        - `type: optional "api_actor"`

          default: api_actor

        - `api_key_id: string`

        - `ip_address: string`

        - `user_agent: string`

      - `UserActor object`

        - `type: optional "user_actor"`

          default: user_actor

        - `email_address: string`

          format: email

        - `ip_address: string`

        - `user_agent: string`

        - `user_id: string`

      - `UnauthenticatedUserActor object`

        - `type: optional "unauthenticated_user_actor"`

          default: unauthenticated_user_actor

        - `ip_address: string`

        - `user_agent: string`

        - `unauthenticated_email_address: optional string or null`

          format: email

      - `AnthropicActor object`

        - `type: optional "anthropic_actor"`

          default: anthropic_actor

        - `email_address: optional string or null`

          format: email

      - `SystemActor object`

        Automated background processing performed by Anthropic systems, acting
        without a user or customer credential.

        - `type: optional "system_actor"`

          default: system_actor

        - `service: optional string or null`

          Name of the automated process that performed the action, when known.

      - `AgentActor object`

        An agent acting under its own identity rather than a user's.

        - `type: optional "agent_actor"`

          default: agent_actor

        - `agent_id: string`

          The agent's ID, such as "cagt_01HX...".

      - `AdminAPIKeyActor object`

        - `type: optional "admin_api_key_actor"`

          default: admin_api_key_actor

        - `admin_api_key_id: string`

        - `ip_address: string`

        - `user_agent: string`

      - `ServiceAccountActor object`

        - `type: optional "service_account_actor"`

          default: service_account_actor

        - `ip_address: string`

        - `service_account_id: string`

        - `user_agent: string`

      - `ScimDirectorySyncActor object`

        - `type: optional "scim_directory_sync_actor"`

          default: scim_directory_sync_actor

        - `directory_id: string`

        - `workos_event_id: string`

        - `idp_connection_type: optional string or null`

      - `FederatedIdentityActor object`

        A federated external workload authenticated via a verified OIDC token.

        Carries the verified issuer, subject, and audience claims from the
        presented JWT.

        - `type: optional "federated_identity_actor"`

          default: federated_identity_actor

        - `issuer: string`

        - `subject: string`

        - `audience: optional array of string`

        - `ip_address: optional string or null`

        - `user_agent: optional string or null`

      - `FederatedActor object`

        An external identity asserted by a trusted provider (a cloud-provider
        gateway or a customer-registered federation issuer), acting without an
        Anthropic-provisioned account or service account.

        - `type: optional "federated_actor"`

          default: federated_actor

        - `provider: Aws or Azure or Gcp or Oidc`

          - `Aws object`

            Asserting party: the AWS account the organization is bound to.

            - `type: optional "aws"`

              default: aws

            - `account_id: string`

            - `signed_principal: string`

              The AWS-signed ARN of the IAM principal that requested the token.

          - `Azure object`

            Asserting party: the Azure subscription the organization is bound to.

            - `type: optional "azure"`

              default: azure

            - `subscription_id: string`

          - `Gcp object`

            Asserting party: the GCP project the organization is bound to.

            - `type: optional "gcp"`

              default: gcp

            - `project_number: string`

          - `Oidc object`

            Asserting party: a customer-registered OIDC federation issuer.

            - `type: optional "oidc"`

              default: oidc

            - `issuer: optional string or null`

              The federation issuer's URL. Null when the presented credential failed verification.

        - `ip_address: optional string or null`

        - `subject: optional string or null`

          The provider's verified identifier for the caller; its form depends on the provider.

        - `user_agent: optional string or null`

      - `AttestedDeviceActor object`

        An attested mobile device authenticated via Apple App Attest.

        - `type: optional "attested_device_actor"`

          default: attested_device_actor

        - `external_client_id: string`

        - `kid_hash: string`

        - `ip_address: optional string or null`

        - `user_agent: optional string or null`

    - `agent_id: string`

      The Claude Code agent that owns the session, e.g. "cagt_01HX...". Empty when the session is not owned by an agent.

    - `audience: string`

      The minted token's audience: the fixed token-exchange audience for the "aws" target, the credential row's Google workload identity pool provider URL for the "gcp" target, or the row's configured audience for the "direct" target.

    - `credential_id: string`

      The credential row the token was minted for, e.g. "apc_01HX...".

    - `issuance_path: "broker_report" or "direct" or "proxy_record" or "unspecified"`

      Which record of the issuance this event represents. Set to `unspecified` on events published before this field existed.

      - `"broker_report"`

      - `"direct"`

      - `"proxy_record"`

      - `"unspecified"`

    - `mint_jti: string`

      The identifier of the mint attempt, a bare UUID. One mint through the Claude Tag mint broker produces two minted events that carry the same value: the broker's own report and the agent proxy's record. To count issuances, count distinct `report_id` values across the broker's reports. Each non-empty value belongs to at most one issued token. Empty on events for mints that did not go through the broker.

    - `profile_id: string`

      The agent proxy profile the credential belongs to, e.g. "capp_01HX...".

    - `report_id: string`

      The identifier of the mint broker's report, a bare UUID. The broker generates it once per report and delivery retries repeat it, so events that share a `report_id` are duplicates of one report and count as one issuance. Present on `broker_report` events only.

    - `session_id: string`

      The Claude Code session whose request triggered the mint, e.g. "cse_01HX..." or "session_01HX...". The ID appears in whichever tagged form the session's credential presented.

    - `target: string`

      The credential's configured target, e.g. "aws", "gcp", or "direct".

    - `test_mint: string`

      Set when the token was minted by the gateway verification test that runs while an admin registers a custom-gateway audience: "wrong_subject" for the probe token the gateway must reject, "right_subject" for the control token it must accept. Empty for tokens minted for live sessions.

    - `id: optional string`

      Unique identifier for the activity, e.g. "activity_abcd1234".

    - `created_at: optional string`

      When this activity occurred.

      format: date-time

    - `grant_source: optional "bundle_attach_rule" or "profile_binding" or "unspecified" or null`

      What allowed the session to use the credential's profile for this mint: "profile_binding" (a binding of the profile covers the session, such as a binding to its organization or agent; reported even when a rule also applies) or "bundle_attach_rule" (a rule attached the profile to the session's Slack channel). Values may be added over time. Set only on the mint broker's reports, whose `issuance_path` is `broker_report`. Absent on other events and on events published before this field existed.

      - `"bundle_attach_rule"`

      - `"profile_binding"`

      - `"unspecified"`

    - `organization_id: optional string or null`

      Organization ID this activity is associated with.

    - `organization_uuid: optional string or null`

      Organization UUID where the activity occurred. Null when the activity is not tied to an organization (for example, login and logout events or calls to the Compliance API).

    - `slack_threads: optional array of object`

      The Slack threads in the session's provenance, when the session originated from Slack. At most 64 entries are included.

      - `channel_id: string`

        The Slack channel ID, e.g. "C0123ABCDE".

      - `enterprise_id: string`

        The Slack Enterprise Grid organization ID, e.g. "E0123ABCDE". Empty for workspaces that are not part of an Enterprise Grid.

      - `team_id: string`

        The Slack workspace (team) ID, e.g. "T0123ABCDE".

      - `thread_ts: string`

        The Slack thread timestamp within the channel, e.g. "1714000000.123456". Empty when no thread is recorded, for example when the session is bound to a whole channel or began before its thread existed.

    - `token_expires_at: optional string or null`

      When the minted token expires.

      format: date-time

    - `token_jti: optional string or null`

      The issued token's unique identifier (its `jti` claim), for matching this event to the token a gateway or cloud provider received. This is not the same value as `mint_jti`. Set only for live sessions, when `issuance_path` is `proxy_record` or `direct` and the identifier could be read.
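
    Because one brokered mint can appear as several events, counting raw events overstates issuances. The following minimal sketch counts brokered mints by distinct `report_id`; the `MintedEvent` type and `countIssuances` helper are hypothetical.

    ```typescript
    // Only the fields used below; the type name is hypothetical.
    interface MintedEvent {
      issuance_path: "broker_report" | "direct" | "proxy_record" | "unspecified";
      report_id: string;
    }

    // Hypothetical helper: counts brokered issuances rather than events.
    function countIssuances(events: MintedEvent[]): number {
      const reportIds = new Set<string>();
      for (const e of events) {
        if (e.issuance_path === "broker_report") {
          // Delivery retries repeat report_id, so the set collapses them.
          reportIds.add(e.report_id);
        }
        // Other events are skipped.
      }
      return reportIds.size;
    }
    ```

    To count only live-session tokens, filter out events with a non-empty `test_mint` first.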

  - `CcrAgentProxyCredentialCreated object`

    A Claude Code agent proxy credential was created. Credentials hold the secrets that the agent proxy injects into requests sent by Claude Code sessions to approved external services; each credential belongs to an agent proxy profile. Audit events carry only credential names and settings, never the secret material itself.

    - `type: optional "ccr_agent_proxy_credential_created"`

      default: ccr_agent_proxy_credential_created

    - `actor: APIActor or UserActor or UnauthenticatedUserActor or 9 more`

      - `APIActor object`

        - `type: optional "api_actor"`

          default: api_actor

        - `api_key_id: string`

        - `ip_address: string`

        - `user_agent: string`

      - `UserActor object`

        - `type: optional "user_actor"`

          default: user_actor

        - `email_address: string`

          format: email

        - `ip_address: string`

        - `user_agent: string`

        - `user_id: string`

      - `UnauthenticatedUserActor object`

        - `type: optional "unauthenticated_user_actor"`

          default: unauthenticated_user_actor

        - `ip_address: string`

        - `user_agent: string`

        - `unauthenticated_email_address: optional string or null`

          format: email

      - `AnthropicActor object`

        - `type: optional "anthropic_actor"`

          default: anthropic_actor

        - `email_address: optional string or null`

          format: email

      - `SystemActor object`

        Automated background processing performed by Anthropic systems, acting
        without a user or customer credential.

        - `type: optional "system_actor"`

          default: system_actor

        - `service: optional string or null`

          Name of the automated process that performed the action, when known.

      - `AgentActor object`

        An agent acting under its own identity rather than a user's.

        - `type: optional "agent_actor"`

          default: agent_actor

        - `agent_id: string`

          The agent's ID, such as "cagt_01HX...".

      - `AdminAPIKeyActor object`

        - `type: optional "admin_api_key_actor"`

          default: admin_api_key_actor

        - `admin_api_key_id: string`

        - `ip_address: string`

        - `user_agent: string`

      - `ServiceAccountActor object`

        - `type: optional "service_account_actor"`

          default: service_account_actor

        - `ip_address: string`

        - `service_account_id: string`

        - `user_agent: string`

      - `ScimDirectorySyncActor object`

        - `type: optional "scim_directory_sync_actor"`

          default: scim_directory_sync_actor

        - `directory_id: string`

        - `workos_event_id: string`

        - `idp_connection_type: optional string or null`

      - `FederatedIdentityActor object`

        A federated external workload authenticated via a verified OIDC token.

        Carries the verified issuer, subject, and audience claims from the
        presented JWT.

        - `type: optional "federated_identity_actor"`

          default: federated_identity_actor

        - `issuer: string`

        - `subject: string`

        - `audience: optional array of string`

        - `ip_address: optional string or null`

        - `user_agent: optional string or null`

      - `FederatedActor object`

        An external identity asserted by a trusted provider (a cloud-provider
        gateway or a customer-registered federation issuer), acting without an
        Anthropic-provisioned account or service account.

        - `type: optional "federated_actor"`

          default: federated_actor

        - `provider: Aws or Azure or Gcp or Oidc`

          - `Aws object`

            Asserting party: the AWS account the organization is bound to.

            - `type: optional "aws"`

              default: aws

            - `account_id: string`

            - `signed_principal: string`

              The AWS-signed ARN of the IAM principal that requested the token.

          - `Azure object`

            Asserting party: the Azure subscription the organization is bound to.

            - `type: optional "azure"`

              default: azure

            - `subscription_id: string`

          - `Gcp object`

            Asserting party: the GCP project the organization is bound to.

            - `type: optional "gcp"`

              default: gcp

            - `project_number: string`

          - `Oidc object`

            Asserting party: a customer-registered OIDC federation issuer.

            - `type: optional "oidc"`

              default: oidc

            - `issuer: optional string or null`

              The federation issuer's URL. Null when the presented credential failed verification.

        - `ip_address: optional string or null`

        - `subject: optional string or null`

          The provider's verified identifier for the caller; its form depends on the provider.

        - `user_agent: optional string or null`

      - `AttestedDeviceActor object`

        An attested mobile device authenticated via Apple App Attest.

        - `type: optional "attested_device_actor"`

          default: attested_device_actor

        - `external_client_id: string`

        - `kid_hash: string`

        - `ip_address: optional string or null`

        - `user_agent: optional string or null`

    - `credential_id: string`

      The credential that was created, e.g. "apc_01HX...".

    - `credential_type: string`

      The kind of credential, e.g. "bearer", "basic", "github_app", or "mtls".

    - `display_name: string`

      The credential's display name.

    - `host_constraint_truncated: boolean`

      Whether `host_constraint` was capped and omits some of the configured host name patterns.

    - `profile_id: string`

      The agent proxy profile the credential belongs to, e.g. "capp_01HX...".

    - `id: optional string`

      Unique identifier for the activity, e.g. "activity_abcd1234".

    - `authorization_basis: optional object or null`

      How the actor was authorized to create this credential. Absent on system-initiated operations and on credentials created via a provisioning link.

      - `slack_channel_id: string`

        The Slack channel the credential's agent proxy profile is bound to, e.g. "C01ABC...".

      - `slack_enterprise_id: string`

        The Slack Enterprise Grid organization containing the workspace, e.g. "E01ABC...". Empty when the workspace does not belong to an Enterprise Grid organization.

      - `slack_team_id: string`

        The Slack workspace the credential's agent proxy profile is bound to, e.g. "T01ABC...".

      - `via_entitlement_leg: boolean`

        True when the actor's permission came from a custom role assigned in Roles & permissions. False when it came from a built-in Owner or Admin role.

      - `via_full_manage: boolean`

        True when the actor held the organization-wide Claude Tag management permission. False when the actor was instead authorized for the Slack channel identified by `slack_channel_id`, either via the per-channel `claude_tag_channel:manage` permission or, when `via_account_assignment` is true, via a direct channel-manager assignment.

      - `granting_role_ids: optional array of string`

        The tagged IDs of the custom roles that granted the actor the per-channel `claude_tag_channel:manage` permission, e.g. "rbac_role_01HX...". Empty when `via_full_manage` is true (the actor was authorized by the organization-wide permission, so no per-channel role grant was evaluated) and when `via_account_assignment` is true (no role stands behind a direct assignment).

      - `via_account_assignment: optional boolean or null`

        True when the actor was authorized because an owner or admin assigned them directly as a manager of the Slack channel identified by `slack_channel_id` (see `ccr_channel_manager_added`), rather than through a permission held via a role. When true, `via_full_manage` and `via_entitlement_leg` are false and `granting_role_ids` is empty. Absent on events recorded before direct channel-manager assignments existed; treat absence as false.
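
      The `via_*` flags above distinguish three authorization paths. A minimal sketch of classifying them follows; the `classifyAuthorization` helper and the path labels it returns are hypothetical, not API values.

      ```typescript
      // Only the fields used below; the type name is hypothetical.
      interface AuthorizationBasis {
        via_full_manage: boolean;
        via_account_assignment?: boolean | null;
      }

      // Hypothetical labels for reporting.
      type AuthorizationPath =
        | "not_recorded"
        | "organization_wide"
        | "direct_assignment"
        | "per_channel_permission";

      function classifyAuthorization(
        basis: AuthorizationBasis | null | undefined
      ): AuthorizationPath {
        // The whole object may be absent or null.
        if (basis == null) return "not_recorded";
        if (basis.via_full_manage) return "organization_wide";
        // Absent or null on older events, which counts as false.
        if (basis.via_account_assignment === true) return "direct_assignment";
        // Remaining case: the claude_tag_channel:manage permission.
        return "per_channel_permission";
      }
      ```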

    - `created_at: optional string`

      When this activity occurred.

      format: date-time

    - `host_constraint: optional array of string`

      The host name patterns the credential may be sent to, e.g. "api.example.com" or "*.example.com". At most 100 entries are included; `host_constraint_truncated` indicates when the configured set is larger.

    - `organization_id: optional string or null`

      Organization ID this activity is associated with.

    - `organization_uuid: optional string or null`

      Organization UUID where the activity occurred. Null when the activity is not tied to an organization (for example, login and logout events or calls to the Compliance API).
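
    Because `host_constraint` is capped at 100 entries, a pattern missing from a truncated list may still be configured. This minimal sketch returns a three-way answer for an exact pattern lookup and does not expand wildcards. It assumes an absent `host_constraint` says nothing about the configuration; the `hasHostPattern` helper is hypothetical.

    ```typescript
    // Only the fields used below; the type name is hypothetical.
    interface CredentialCreated {
      host_constraint?: string[];
      host_constraint_truncated: boolean;
    }

    // Hypothetical helper: exact string lookup, no wildcard matching.
    function hasHostPattern(
      e: CredentialCreated,
      pattern: string
    ): "yes" | "no" | "unknown" {
      // Assumption: an absent list is treated as inconclusive.
      if (e.host_constraint === undefined) return "unknown";
      if (e.host_constraint.includes(pattern)) return "yes";
      // A truncated list omits some configured patterns.
      return e.host_constraint_truncated ? "unknown" : "no";
    }
    ```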

  - `CcrAgentProxyCredentialDeleted object`

    A Claude Code agent proxy credential was deleted. Its secret material was removed and can no longer be sent to any host.

    - `type: optional "ccr_agent_proxy_credential_deleted"`

      default: ccr_agent_proxy_credential_deleted

    - `actor: APIActor or UserActor or UnauthenticatedUserActor or 9 more`

      - `APIActor object`

        - `type: optional "api_actor"`

          default: api_actor

        - `api_key_id: string`

        - `ip_address: string`

        - `user_agent: string`

      - `UserActor object`

        - `type: optional "user_actor"`

          default: user_actor

        - `email_address: string`

          format: email

        - `ip_address: string`

        - `user_agent: string`

        - `user_id: string`

      - `UnauthenticatedUserActor object`

        - `type: optional "unauthenticated_user_actor"`

          default: unauthenticated_user_actor

        - `ip_address: string`

        - `user_agent: string`

        - `unauthenticated_email_address: optional string or null`

          format: email

      - `AnthropicActor object`

        - `type: optional "anthropic_actor"`

          default: anthropic_actor

        - `email_address: optional string or null`

          format: email

      - `SystemActor object`

        Automated background processing performed by Anthropic systems, acting
        without a user or customer credential.

        - `type: optional "system_actor"`

          default: system_actor

        - `service: optional string or null`

          Name of the automated process that performed the action, when known.

      - `AgentActor object`

        An agent acting under its own identity rather than a user's.

        - `type: optional "agent_actor"`

          default: agent_actor

        - `agent_id: string`

          The agent's ID, such as "cagt_01HX...".

      - `AdminAPIKeyActor object`

        - `type: optional "admin_api_key_actor"`

          default: admin_api_key_actor

        - `admin_api_key_id: string`

        - `ip_address: string`

        - `user_agent: string`

      - `ServiceAccountActor object`

        - `type: optional "service_account_actor"`

          default: service_account_actor

        - `ip_address: string`

        - `service_account_id: string`

        - `user_agent: string`

      - `ScimDirectorySyncActor object`

        - `type: optional "scim_directory_sync_actor"`

          default: scim_directory_sync_actor

        - `directory_id: string`

        - `workos_event_id: string`

        - `idp_connection_type: optional string or null`

      - `FederatedIdentityActor object`

        A federated external workload authenticated via a verified OIDC token.

        Carries the verified issuer, subject, and audience claims from the
        presented JWT.

        - `type: optional "federated_identity_actor"`

          default: federated_identity_actor

        - `issuer: string`

        - `subject: string`

        - `audience: optional array of string`

        - `ip_address: optional string or null`

        - `user_agent: optional string or null`

      - `FederatedActor object`

        An external identity asserted by a trusted provider (a cloud-provider
        gateway or a customer-registered federation issuer), acting without an
        Anthropic-provisioned account or service account.

        - `type: optional "federated_actor"`

          default: federated_actor

        - `provider: Aws or Azure or Gcp or Oidc`

          - `Aws object`

            Asserting party: the AWS account the organization is bound to.

            - `type: optional "aws"`

              default: aws

            - `account_id: string`

            - `signed_principal: string`

              The AWS-signed ARN of the IAM principal that requested the token.

          - `Azure object`

            Asserting party: the Azure subscription the organization is bound to.

            - `type: optional "azure"`

              default: azure

            - `subscription_id: string`

          - `Gcp object`

            Asserting party: the GCP project the organization is bound to.

            - `type: optional "gcp"`

              default: gcp

            - `project_number: string`

          - `Oidc object`

            Asserting party: a customer-registered OIDC federation issuer.

            - `type: optional "oidc"`

              default: oidc

            - `issuer: optional string or null`

              The federation issuer's URL. Null when the presented credential failed verification.

        - `ip_address: optional string or null`

        - `subject: optional string or null`

          The provider's verified identifier for the caller; its form depends on the provider.

        - `user_agent: optional string or null`

      - `AttestedDeviceActor object`

        An attested mobile device authenticated via Apple App Attest.

        - `type: optional "attested_device_actor"`

          default: attested_device_actor

        - `external_client_id: string`

        - `kid_hash: string`

        - `ip_address: optional string or null`

        - `user_agent: optional string or null`

    - `credential_id: string`

      The credential that was deleted, e.g. "apc_01HX...".

    - `profile_id: string`

      The agent proxy profile the credential belonged to, e.g. "capp_01HX...". Included so the deletion can be correlated with the profile's other audit events after the credential row no longer exists.

    - `id: optional string`

      Unique identifier for the activity, e.g. "activity_abcd1234".

    - `authorization_basis: optional object or null`

      How the actor was authorized to delete this credential.

      - `slack_channel_id: string`

        The Slack channel the credential's agent proxy profile is bound to, e.g. "C01ABC...".

      - `slack_enterprise_id: string`

        The Slack Enterprise Grid organization containing the workspace, e.g. "E01ABC...". Empty when the workspace does not belong to an Enterprise Grid organization.

      - `slack_team_id: string`

        The Slack workspace the credential's agent proxy profile is bound to, e.g. "T01ABC...".

      - `via_entitlement_leg: boolean`

        True when the actor's permission came from a custom role assigned in Roles & permissions. False when it came from a built-in Owner or Admin role.

      - `via_full_manage: boolean`

        True when the actor held the organization-wide Claude Tag management permission. False when the actor was instead authorized for the Slack channel identified by `slack_channel_id`, either via the per-channel `claude_tag_channel:manage` permission or, when `via_account_assignment` is true, via a direct channel-manager assignment.

      - `granting_role_ids: optional array of string`

        The tagged IDs of the custom roles that granted the actor the per-channel `claude_tag_channel:manage` permission, e.g. "rbac_role_01HX...". Empty when `via_full_manage` is true (the actor was authorized by the organization-wide permission, so no per-channel role grant was evaluated) and when `via_account_assignment` is true (no role stands behind a direct assignment).

      - `via_account_assignment: optional boolean or null`

        True when the actor was authorized because an owner or admin assigned them directly as a manager of the Slack channel identified by `slack_channel_id` (see `ccr_channel_manager_added`), rather than through a permission held via a role. When true, `via_full_manage` and `via_entitlement_leg` are false and `granting_role_ids` is empty. Absent on events recorded before direct channel-manager assignments existed; treat absence as false.

    - `created_at: optional string`

      When this activity occurred.

      format: date-time

    - `organization_id: optional string or null`

      Organization ID this activity is associated with.

    - `organization_uuid: optional string or null`

      Organization UUID where the activity occurred. Null when the activity is not tied to an organization (for example, login and logout events or calls to the Compliance API).
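
The flags in `authorization_basis` combine into a small number of authorization paths. A minimal sketch of reading them, assuming the activity has already been parsed from JSON into a dictionary. The function `authorization_path` and the labels it returns are hypothetical, and treating a null `via_account_assignment` the same as an absent one is an assumption.

```python
from typing import Any, Mapping, Optional


def authorization_path(basis: Optional[Mapping[str, Any]]) -> str:
    """Hypothetical helper: return an illustrative label, not an API value."""
    if basis is None:
        # authorization_basis is optional and nullable.
        return "not_recorded"
    # Absence means false; treating null as false too is an assumption.
    if basis.get("via_account_assignment"):
        return "direct_channel_assignment"
    # Organization-wide permission versus the per-channel permission.
    scope = "org_wide" if basis["via_full_manage"] else "per_channel"
    # Custom role versus a built-in Owner or Admin role.
    source = "custom_role" if basis["via_entitlement_leg"] else "built_in_role"
    return f"{scope}:{source}"


# Made-up basis from an event that predates direct assignments.
example_basis = {"via_full_manage": False, "via_entitlement_leg": True}
print(authorization_path(example_basis))  # per_channel:custom_role
```

Checking `via_account_assignment` first matters: when it is true, both other flags are false, which would otherwise be misread as a per-channel grant from a built-in role.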

  - `CcrAgentProxyCredentialRotated object`

    A Claude Code agent proxy credential's secret material was replaced. The replacement keeps the same name, profile, and allowed hosts under a new credential identifier, and everything that referenced the old credential now uses the replacement.

    - `type: optional "ccr_agent_proxy_credential_rotated"`

      default: ccr_agent_proxy_credential_rotated

    - `actor: APIActor or UserActor or UnauthenticatedUserActor or 9 more`

      - `APIActor object`

        - `type: optional "api_actor"`

          default: api_actor

        - `api_key_id: string`

        - `ip_address: string`

        - `user_agent: string`

      - `UserActor object`

        - `type: optional "user_actor"`

          default: user_actor

        - `email_address: string`

          format: email

        - `ip_address: string`

        - `user_agent: string`

        - `user_id: string`

      - `UnauthenticatedUserActor object`

        - `type: optional "unauthenticated_user_actor"`

          default: unauthenticated_user_actor

        - `ip_address: string`

        - `user_agent: string`

        - `unauthenticated_email_address: optional string or null`

          format: email

      - `AnthropicActor object`

        - `type: optional "anthropic_actor"`

          default: anthropic_actor

        - `email_address: optional string or null`

          format: email

      - `SystemActor object`

        Automated background processing performed by Anthropic systems, acting
        without a user or customer credential.

        - `type: optional "system_actor"`

          default: system_actor

        - `service: optional string or null`

          Name of the automated process that performed the action, when known.

      - `AgentActor object`

        An agent acting under its own identity rather than a user's.

        - `type: optional "agent_actor"`

          default: agent_actor

        - `agent_id: string`

          The agent's ID, such as "cagt_01HX...".

      - `AdminAPIKeyActor object`

        - `type: optional "admin_api_key_actor"`

          default: admin_api_key_actor

        - `admin_api_key_id: string`

        - `ip_address: string`

        - `user_agent: string`

      - `ServiceAccountActor object`

        - `type: optional "service_account_actor"`

          default: service_account_actor

        - `ip_address: string`

        - `service_account_id: string`

        - `user_agent: string`

      - `ScimDirectorySyncActor object`

        - `type: optional "scim_directory_sync_actor"`

          default: scim_directory_sync_actor

        - `directory_id: string`

        - `workos_event_id: string`

        - `idp_connection_type: optional string or null`

      - `FederatedIdentityActor object`

        A federated external workload authenticated via a verified OIDC token.

        Carries the verified issuer, subject, and audience claims from the
        presented JWT.

        - `type: optional "federated_identity_actor"`

          default: federated_identity_actor

        - `issuer: string`

        - `subject: string`

        - `audience: optional array of string`

        - `ip_address: optional string or null`

        - `user_agent: optional string or null`

      - `FederatedActor object`

        An external identity asserted by a trusted provider (a cloud-provider
        gateway or a customer-registered federation issuer), acting without an
        Anthropic-provisioned account or service account.

        - `type: optional "federated_actor"`

          default: federated_actor

        - `provider: Aws or Azure or Gcp or Oidc`

          - `Aws object`

            Asserting party: the AWS account the organization is bound to.

            - `type: optional "aws"`

              default: aws

            - `account_id: string`

            - `signed_principal: string`

              The AWS-signed ARN of the IAM principal that requested the token.

          - `Azure object`

            Asserting party: the Azure subscription the organization is bound to.

            - `type: optional "azure"`

              default: azure

            - `subscription_id: string`

          - `Gcp object`

            Asserting party: the GCP project the organization is bound to.

            - `type: optional "gcp"`

              default: gcp

            - `project_number: string`

          - `Oidc object`

            Asserting party: a customer-registered OIDC federation issuer.

            - `type: optional "oidc"`

              default: oidc

            - `issuer: optional string or null`

              The federation issuer's URL. Null when the presented credential failed verification.

        - `ip_address: optional string or null`

        - `subject: optional string or null`

          The provider's verified identifier for the caller; its form depends on the provider.

        - `user_agent: optional string or null`

      - `AttestedDeviceActor object`

        An attested mobile device authenticated via Apple App Attest.

        - `type: optional "attested_device_actor"`

          default: attested_device_actor

        - `external_client_id: string`

        - `kid_hash: string`

        - `ip_address: optional string or null`

        - `user_agent: optional string or null`

    - `credential_id: string`

      The replacement credential, e.g. "apc_01HX...".

    - `credential_type: string`

      The kind of credential, e.g. "bearer", "basic", "github_app", "mtls".

    - `destinations_repointed: number`

      The number of agent proxy destinations that referenced the old credential and now reference the replacement.

    - `display_name: string`

      The credential's display name.

    - `previous_credential_id: string`

      The credential that was replaced, e.g. "apc_01HX...".

    - `profile_id: string`

      The agent proxy profile the credential belongs to, e.g. "capp_01HX...".

    - `rules_repointed: number`

      The number of agent proxy rules that referenced the old credential and now reference the replacement.

    - `id: optional string`

      Unique identifier for the activity, e.g. "activity_abcd1234".

    - `authorization_basis: optional object or null`

      How the actor was authorized to rotate this credential. Absent on automatic rotations initiated by the system rather than by a user.

      - `slack_channel_id: string`

        The Slack channel the credential's agent proxy profile is bound to, e.g. "C01ABC...".

      - `slack_enterprise_id: string`

        The Slack Enterprise Grid organization containing the workspace, e.g. "E01ABC...". Empty when the workspace does not belong to an Enterprise Grid organization.

      - `slack_team_id: string`

        The Slack workspace the credential's agent proxy profile is bound to, e.g. "T01ABC...".

      - `via_entitlement_leg: boolean`

        True when the actor's permission came from a custom role assigned in Roles & permissions. False when it came from a built-in Owner or Admin role, or when `via_account_assignment` is true.

      - `via_full_manage: boolean`

        True when the actor held the organization-wide Claude Tag management permission. False when the actor was instead authorized for the Slack channel identified by `slack_channel_id`, either via the per-channel `claude_tag_channel:manage` permission or, when `via_account_assignment` is true, via a direct channel-manager assignment.

      - `granting_role_ids: optional array of string`

        The tagged IDs of the custom roles that granted the actor the per-channel `claude_tag_channel:manage` permission, e.g. "rbac_role_01HX...". Empty when `via_full_manage` is true (the actor was authorized by the organization-wide permission, so no per-channel role grant was evaluated) and when `via_account_assignment` is true (no role stands behind a direct assignment).

      - `via_account_assignment: optional boolean or null`

        True when the actor was authorized because an owner or admin assigned them directly as a manager of the Slack channel identified by `slack_channel_id` (see `ccr_channel_manager_added`), rather than through a permission held via a role. When true, `via_full_manage` and `via_entitlement_leg` are false and `granting_role_ids` is empty. Absent on events recorded before direct channel-manager assignments existed; treat absence as false.

    - `created_at: optional string`

      When this activity occurred.

      format: date-time

    - `organization_id: optional string or null`

      Organization ID this activity is associated with.

    - `organization_uuid: optional string or null`

      Organization UUID where the activity occurred. Null when the activity is not tied to an organization (for example, login and logout events or calls to the Compliance API).
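
Because each rotation issues a new credential identifier, an ID seen in an older event may no longer name the live credential. One way to resolve it is to follow the `previous_credential_id` to `credential_id` links. This is a sketch that assumes every relevant rotation event has been fetched and that each credential is replaced at most once; `latest_credential_id` and the sample IDs are hypothetical.

```python
from typing import Any, Iterable, Mapping


def latest_credential_id(
    credential_id: str, activities: Iterable[Mapping[str, Any]]
) -> str:
    """Hypothetical helper: follow rotation links to the newest known ID."""
    # Assumption: each credential is replaced at most once.
    replaced_by = {
        a["previous_credential_id"]: a["credential_id"]
        for a in activities
        if a.get("type") == "ccr_agent_proxy_credential_rotated"
    }
    seen = {credential_id}
    while credential_id in replaced_by:
        credential_id = replaced_by[credential_id]
        # Guard against looping forever on unexpected input.
        if credential_id in seen:
            raise ValueError("cycle in rotation history")
        seen.add(credential_id)
    return credential_id


# Made-up IDs; the order of the events does not matter here.
rotations = [
    {"type": "ccr_agent_proxy_credential_rotated",
     "previous_credential_id": "apc_b", "credential_id": "apc_c"},
    {"type": "ccr_agent_proxy_credential_rotated",
     "previous_credential_id": "apc_a", "credential_id": "apc_b"},
]
print(latest_credential_id("apc_a", rotations))  # apc_c
```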

  - `CcrAgentProxyCredentialUpdated object`

    A Claude Code agent proxy credential's settings were updated. Only the display name and the allowed host patterns can be updated; replacing the secret material requires a rotation.

    - `type: optional "ccr_agent_proxy_credential_updated"`

      default: ccr_agent_proxy_credential_updated

    - `actor: APIActor or UserActor or UnauthenticatedUserActor or 9 more`

      - `APIActor object`

        - `type: optional "api_actor"`

          default: api_actor

        - `api_key_id: string`

        - `ip_address: string`

        - `user_agent: string`

      - `UserActor object`

        - `type: optional "user_actor"`

          default: user_actor

        - `email_address: string`

          format: email

        - `ip_address: string`

        - `user_agent: string`

        - `user_id: string`

      - `UnauthenticatedUserActor object`

        - `type: optional "unauthenticated_user_actor"`

          default: unauthenticated_user_actor

        - `ip_address: string`

        - `user_agent: string`

        - `unauthenticated_email_address: optional string or null`

          format: email

      - `AnthropicActor object`

        - `type: optional "anthropic_actor"`

          default: anthropic_actor

        - `email_address: optional string or null`

          format: email

      - `SystemActor object`

        Automated background processing performed by Anthropic systems, acting
        without a user or customer credential.

        - `type: optional "system_actor"`

          default: system_actor

        - `service: optional string or null`

          Name of the automated process that performed the action, when known.

      - `AgentActor object`

        An agent acting under its own identity rather than a user's.

        - `type: optional "agent_actor"`

          default: agent_actor

        - `agent_id: string`

          The agent's ID, such as "cagt_01HX...".

      - `AdminAPIKeyActor object`

        - `type: optional "admin_api_key_actor"`

          default: admin_api_key_actor

        - `admin_api_key_id: string`

        - `ip_address: string`

        - `user_agent: string`

      - `ServiceAccountActor object`

        - `type: optional "service_account_actor"`

          default: service_account_actor

        - `ip_address: string`

        - `service_account_id: string`

        - `user_agent: string`

      - `ScimDirectorySyncActor object`

        - `type: optional "scim_directory_sync_actor"`

          default: scim_directory_sync_actor

        - `directory_id: string`

        - `workos_event_id: string`

        - `idp_connection_type: optional string or null`

      - `FederatedIdentityActor object`

        A federated external workload authenticated via a verified OIDC token.

        Carries the verified issuer, subject, and audience claims from the
        presented JWT.

        - `type: optional "federated_identity_actor"`

          default: federated_identity_actor

        - `issuer: string`

        - `subject: string`

        - `audience: optional array of string`

        - `ip_address: optional string or null`

        - `user_agent: optional string or null`

      - `FederatedActor object`

        An external identity asserted by a trusted provider (a cloud-provider
        gateway or a customer-registered federation issuer), acting without an
        Anthropic-provisioned account or service account.

        - `type: optional "federated_actor"`

          default: federated_actor

        - `provider: Aws or Azure or Gcp or Oidc`

          - `Aws object`

            Asserting party: the AWS account the organization is bound to.

            - `type: optional "aws"`

              default: aws

            - `account_id: string`

            - `signed_principal: string`

              The AWS-signed ARN of the IAM principal that requested the token.

          - `Azure object`

            Asserting party: the Azure subscription the organization is bound to.

            - `type: optional "azure"`

              default: azure

            - `subscription_id: string`

          - `Gcp object`

            Asserting party: the GCP project the organization is bound to.

            - `type: optional "gcp"`

              default: gcp

            - `project_number: string`

          - `Oidc object`

            Asserting party: a customer-registered OIDC federation issuer.

            - `type: optional "oidc"`

              default: oidc

            - `issuer: optional string or null`

              The federation issuer's URL. Null when the presented credential failed verification.

        - `ip_address: optional string or null`

        - `subject: optional string or null`

          The provider's verified identifier for the caller; its form depends on the provider.

        - `user_agent: optional string or null`

      - `AttestedDeviceActor object`

        An attested mobile device authenticated via Apple App Attest.

        - `type: optional "attested_device_actor"`

          default: attested_device_actor

        - `external_client_id: string`

        - `kid_hash: string`

        - `ip_address: optional string or null`

        - `user_agent: optional string or null`

    - `credential_id: string`

      The credential that was updated, e.g. "apc_01HX...".

    - `display_name: string`

      The credential's display name after the update.

    - `host_constraint_truncated: boolean`

      Whether `host_constraint` was capped and omits some of the configured host name patterns.

    - `profile_id: string`

      The agent proxy profile the credential belongs to, e.g. "capp_01HX...".

    - `id: optional string`

      Unique identifier for the activity, e.g. "activity_abcd1234".

    - `authorization_basis: optional object or null`

      How the actor was authorized to update this credential.

      - `slack_channel_id: string`

        The Slack channel the credential's agent proxy profile is bound to, e.g. "C01ABC...".

      - `slack_enterprise_id: string`

        The Slack Enterprise Grid organization containing the workspace, e.g. "E01ABC...". Empty when the workspace does not belong to an Enterprise Grid organization.

      - `slack_team_id: string`

        The Slack workspace the credential's agent proxy profile is bound to, e.g. "T01ABC...".

      - `via_entitlement_leg: boolean`

        True when the actor's permission came from a custom role assigned in Roles & permissions. False when it came from a built-in Owner or Admin role, or when `via_account_assignment` is true.

      - `via_full_manage: boolean`

        True when the actor held the organization-wide Claude Tag management permission. False when the actor was instead authorized for the Slack channel identified by `slack_channel_id`, either via the per-channel `claude_tag_channel:manage` permission or, when `via_account_assignment` is true, via a direct channel-manager assignment.

      - `granting_role_ids: optional array of string`

        The tagged IDs of the custom roles that granted the actor the per-channel `claude_tag_channel:manage` permission, e.g. "rbac_role_01HX...". Empty when `via_full_manage` is true (the actor was authorized by the organization-wide permission, so no per-channel role grant was evaluated) and when `via_account_assignment` is true (no role stands behind a direct assignment).

      - `via_account_assignment: optional boolean or null`

        True when the actor was authorized because an owner or admin assigned them directly as a manager of the Slack channel identified by `slack_channel_id` (see `ccr_channel_manager_added`), rather than through a permission held via a role. When true, `via_full_manage` and `via_entitlement_leg` are false and `granting_role_ids` is empty. Absent on events recorded before direct channel-manager assignments existed; treat absence as false.

    - `created_at: optional string`

      When this activity occurred.

      format: date-time

    - `host_constraint: optional array of string`

      The host name patterns the credential may be sent to after the update, e.g. "api.example.com" or "*.example.com". Populated only when the update changed them. At most 100 entries are included; `host_constraint_truncated` indicates when the configured set is larger.

    - `organization_id: optional string or null`

      Organization ID this activity is associated with.

    - `organization_uuid: optional string or null`

      Organization UUID where the activity occurred. Null when the activity is not tied to an organization (for example, login and logout events or calls to the Compliance API).

    - `updated_fields: optional array of string`

      Names of the settings included in the update: "display_name", "host_constraint".
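
Since `host_constraint` is populated only when it changed and may be capped, a consumer that tracks a credential's settings has to carry earlier values forward and remember whether the list is complete. A minimal sketch, assuming update events for one credential are applied oldest first and that an absent or empty `host_constraint` means the hosts did not change. `CredentialView` and `apply_update` are hypothetical names.

```python
from dataclasses import dataclass, replace
from typing import Any, Mapping, Optional, Tuple


@dataclass(frozen=True)
class CredentialView:
    """Hypothetical local record of a credential's last known settings."""
    display_name: str = ""
    hosts: Optional[Tuple[str, ...]] = None  # None until a host list is seen
    hosts_complete: bool = False


def apply_update(view: CredentialView, activity: Mapping[str, Any]) -> CredentialView:
    # display_name is always present and reflects the post-update value.
    view = replace(view, display_name=activity["display_name"])
    hosts = activity.get("host_constraint")
    # Assumption: absent or empty means unchanged, so keep the earlier list.
    if hosts:
        view = replace(
            view,
            hosts=tuple(hosts),
            hosts_complete=not activity["host_constraint_truncated"],
        )
    return view


# Made-up events, oldest first: a host change, then a rename.
view = CredentialView()
for event in [
    {"display_name": "ci", "host_constraint": ["*.example.com"],
     "host_constraint_truncated": False},
    {"display_name": "ci-prod", "host_constraint_truncated": False},
]:
    view = apply_update(view, event)
```

When `hosts_complete` is false, the stored patterns are only a subset of the configured set and should not be treated as the full allowlist.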

  - `CcrAgentProxyDestinationCreated object`

    An agent proxy destination was created. A destination is a server to which a rule can send a session's allowed outbound requests instead of the host each request names.

    - `type: optional "ccr_agent_proxy_destination_created"`

      default: ccr_agent_proxy_destination_created

    - `actor: APIActor or UserActor or UnauthenticatedUserActor or 9 more`

      - `APIActor object`

        - `type: optional "api_actor"`

          default: api_actor

        - `api_key_id: string`

        - `ip_address: string`

        - `user_agent: string`

      - `UserActor object`

        - `type: optional "user_actor"`

          default: user_actor

        - `email_address: string`

          format: email

        - `ip_address: string`

        - `user_agent: string`

        - `user_id: string`

      - `UnauthenticatedUserActor object`

        - `type: optional "unauthenticated_user_actor"`

          default: unauthenticated_user_actor

        - `ip_address: string`

        - `user_agent: string`

        - `unauthenticated_email_address: optional string or null`

          format: email

      - `AnthropicActor object`

        - `type: optional "anthropic_actor"`

          default: anthropic_actor

        - `email_address: optional string or null`

          format: email

      - `SystemActor object`

        Automated background processing performed by Anthropic systems, acting
        without a user or customer credential.

        - `type: optional "system_actor"`

          default: system_actor

        - `service: optional string or null`

          Name of the automated process that performed the action, when known.

      - `AgentActor object`

        An agent acting under its own identity rather than a user's.

        - `type: optional "agent_actor"`

          default: agent_actor

        - `agent_id: string`

          The agent's ID, such as "cagt_01HX...".

      - `AdminAPIKeyActor object`

        - `type: optional "admin_api_key_actor"`

          default: admin_api_key_actor

        - `admin_api_key_id: string`

        - `ip_address: string`

        - `user_agent: string`

      - `ServiceAccountActor object`

        - `type: optional "service_account_actor"`

          default: service_account_actor

        - `ip_address: string`

        - `service_account_id: string`

        - `user_agent: string`

      - `ScimDirectorySyncActor object`

        - `type: optional "scim_directory_sync_actor"`

          default: scim_directory_sync_actor

        - `directory_id: string`

        - `workos_event_id: string`

        - `idp_connection_type: optional string or null`

      - `FederatedIdentityActor object`

        A federated external workload authenticated via a verified OIDC token.

        Carries the verified issuer, subject, and audience claims from the
        presented JWT.

        - `type: optional "federated_identity_actor"`

          default: federated_identity_actor

        - `issuer: string`

        - `subject: string`

        - `audience: optional array of string`

        - `ip_address: optional string or null`

        - `user_agent: optional string or null`

      - `FederatedActor object`

        An external identity asserted by a trusted provider (a cloud-provider
        gateway or a customer-registered federation issuer), acting without an
        Anthropic-provisioned account or service account.

        - `type: optional "federated_actor"`

          default: federated_actor

        - `provider: Aws or Azure or Gcp or Oidc`

          - `Aws object`

            Asserting party: the AWS account the organization is bound to.

            - `type: optional "aws"`

              default: aws

            - `account_id: string`

            - `signed_principal: string`

              The AWS-signed ARN of the IAM principal that requested the token.

          - `Azure object`

            Asserting party: the Azure subscription the organization is bound to.

            - `type: optional "azure"`

              default: azure

            - `subscription_id: string`

          - `Gcp object`

            Asserting party: the GCP project the organization is bound to.

            - `type: optional "gcp"`

              default: gcp

            - `project_number: string`

          - `Oidc object`

            Asserting party: a customer-registered OIDC federation issuer.

            - `type: optional "oidc"`

              default: oidc

            - `issuer: optional string or null`

              The federation issuer's URL. Null when the presented credential failed verification.

        - `ip_address: optional string or null`

        - `subject: optional string or null`

          The provider's verified identifier for the caller; its form depends on the provider.

        - `user_agent: optional string or null`

      - `AttestedDeviceActor object`

        An attested mobile device authenticated via Apple App Attest.

        - `type: optional "attested_device_actor"`

          default: attested_device_actor

        - `external_client_id: string`

        - `kid_hash: string`

        - `ip_address: optional string or null`

        - `user_agent: optional string or null`

    - `custom_ca_configured: boolean`

      Whether a certificate authority bundle is configured on the destination for checking its server certificate.

    - `destination_id: string`

      The destination that was created, e.g. "apd_01HX...".

    - `profile_id: string`

      The agent proxy profile the destination belongs to, e.g. "capp_01HX...".

    - `id: optional string`

      Unique identifier for the activity, e.g. "activity_abcd1234".

    - `client_tls_credential_id: optional string or null`

      The managed credential presented as the client certificate when connecting to the destination, e.g. "apc_01HX..."; unset when none is presented.

    - `created_at: optional string`

      When this activity occurred.

      format: date-time

    - `organization_id: optional string or null`

      Organization ID this activity is associated with.

    - `organization_uuid: optional string or null`

      Organization UUID where the activity occurred. Null when the activity is not tied to an organization (for example, login and logout events or calls to the Compliance API).
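
The `actor` union carries a different identifying field for each actor type, so a log line for this activity has to branch on `actor.type`. The sketch below summarizes who created a destination and its TLS settings. The choice of which field best identifies each actor is an assumption, and `ACTOR_ID_FIELD`, `summarize_destination_created`, and the output format are hypothetical.

```python
from typing import Any, Mapping

# Assumption: one reasonable identifying field per actor type.
ACTOR_ID_FIELD = {
    "api_actor": "api_key_id",
    "user_actor": "user_id",
    "unauthenticated_user_actor": "unauthenticated_email_address",
    "anthropic_actor": "email_address",
    "system_actor": "service",
    "agent_actor": "agent_id",
    "admin_api_key_actor": "admin_api_key_id",
    "service_account_actor": "service_account_id",
    "scim_directory_sync_actor": "directory_id",
    "federated_identity_actor": "subject",
    "federated_actor": "subject",
    "attested_device_actor": "external_client_id",
}


def summarize_destination_created(activity: Mapping[str, Any]) -> str:
    """Hypothetical helper: build a one-line summary for an audit log."""
    actor = activity["actor"]
    actor_type = actor.get("type", "unknown")
    field = ACTOR_ID_FIELD.get(actor_type)
    # Some identifying fields are optional or null, so fall back to "-".
    actor_id = (actor.get(field) if field else None) or "-"
    custom_ca = "yes" if activity["custom_ca_configured"] else "no"
    client_cert = activity.get("client_tls_credential_id") or "none"
    return (
        f"{actor_type}:{actor_id} created {activity['destination_id']} "
        f"custom_ca={custom_ca} client_cert={client_cert}"
    )


# Made-up activity with placeholder IDs.
created = {
    "actor": {"type": "agent_actor", "agent_id": "cagt_x"},
    "destination_id": "apd_x",
    "custom_ca_configured": True,
}
print(summarize_destination_created(created))
```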

  - `CcrAgentProxyDestinationDeleted object`

    An agent proxy destination was deleted.

    - `type: optional "ccr_agent_proxy_destination_deleted"`

      default: ccr_agent_proxy_destination_deleted

    - `actor: APIActor or UserActor or UnauthenticatedUserActor or 9 more`

      - `APIActor object`

        - `type: optional "api_actor"`

          default: api_actor

        - `api_key_id: string`

        - `ip_address: string`

        - `user_agent: string`

      - `UserActor object`

        - `type: optional "user_actor"`

          default: user_actor

        - `email_address: string`

          format: email

        - `ip_address: string`

        - `user_agent: string`

        - `user_id: string`

      - `UnauthenticatedUserActor object`

        - `type: optional "unauthenticated_user_actor"`

          default: unauthenticated_user_actor

        - `ip_address: string`

        - `user_agent: string`

        - `unauthenticated_email_address: optional string or null`

          format: email

      - `AnthropicActor object`

        - `type: optional "anthropic_actor"`

          default: anthropic_actor

        - `email_address: optional string or null`

          format: email

      - `SystemActor object`

        Automated background processing performed by Anthropic systems, acting
        without a user or customer credential.

        - `type: optional "system_actor"`

          default: system_actor

        - `service: optional string or null`

          Name of the automated process that performed the action, when known.

      - `AgentActor object`

        An agent acting under its own identity rather than a user's.

        - `type: optional "agent_actor"`

          default: agent_actor

        - `agent_id: string`

          The agent's ID, such as "cagt_01HX...".

      - `AdminAPIKeyActor object`

        - `type: optional "admin_api_key_actor"`

          default: admin_api_key_actor

        - `admin_api_key_id: string`

        - `ip_address: string`

        - `user_agent: string`

      - `ServiceAccountActor object`

        - `type: optional "service_account_actor"`

          default: service_account_actor

        - `ip_address: string`

        - `service_account_id: string`

        - `user_agent: string`

      - `ScimDirectorySyncActor object`

        - `type: optional "scim_directory_sync_actor"`

          default: scim_directory_sync_actor

        - `directory_id: string`

        - `workos_event_id: string`

        - `idp_connection_type: optional string or null`

      - `FederatedIdentityActor object`

        A federated external workload authenticated via a verified OIDC token.

        Carries the verified issuer, subject, and audience claims from the
        presented JWT.

        - `type: optional "federated_identity_actor"`

          default: federated_identity_actor

        - `issuer: string`

        - `subject: string`

        - `audience: optional array of string`

        - `ip_address: optional string or null`

        - `user_agent: optional string or null`

      - `FederatedActor object`

        An external identity asserted by a trusted provider (a cloud-provider
        gateway or a customer-registered federation issuer), acting without an
        Anthropic-provisioned account or service account.

        - `type: optional "federated_actor"`

          default: federated_actor

        - `provider: Aws or Azure or Gcp or Oidc`

          - `Aws object`

            Asserting party: the AWS account the organization is bound to.

            - `type: optional "aws"`

              default: aws

            - `account_id: string`

            - `signed_principal: string`

              The AWS-signed ARN of the IAM principal that requested the token.

          - `Azure object`

            Asserting party: the Azure subscription the organization is bound to.

            - `type: optional "azure"`

              default: azure

            - `subscription_id: string`

          - `Gcp object`

            Asserting party: the GCP project the organization is bound to.

            - `type: optional "gcp"`

              default: gcp

            - `project_number: string`

          - `Oidc object`

            Asserting party: a customer-registered OIDC federation issuer.

            - `type: optional "oidc"`

              default: oidc

            - `issuer: optional string or null`

              The federation issuer's URL. Null when the presented credential failed verification.

        - `ip_address: optional string or null`

        - `subject: optional string or null`

          The provider's verified identifier for the caller; its form depends on the provider.

        - `user_agent: optional string or null`

      - `AttestedDeviceActor object`

        An attested mobile device authenticated via Apple App Attest.

        - `type: optional "attested_device_actor"`

          default: attested_device_actor

        - `external_client_id: string`

        - `kid_hash: string`

        - `ip_address: optional string or null`

        - `user_agent: optional string or null`

    - `deleted_with_profile: boolean`

      True when this deletion happened as part of deleting the whole profile (`profile_id` names the deleted profile). At most one of `deleted_with_profile` and `cascade_trigger_credential_id` is set. When `deleted_with_profile` is false and `cascade_trigger_credential_id` is unset, the deletion was a direct `DeleteAgentProxyDestination` call.

    - `destination_id: string`

      The destination that was deleted, e.g. "apd_01HX...".

    - `profile_id: string`

      The agent proxy profile the destination belonged to, e.g. "capp_01HX...".

    - `id: optional string`

      Unique identifier for the activity, e.g. "activity_abcd1234".

    - `cascade_trigger_credential_id: optional string or null`

      Set when this deletion was triggered by a cascading `DeleteAgentProxyCredential` (the destination's `client_tls_credential` was the deleted credential). Unset for a direct `DeleteAgentProxyDestination` call and for the profile-delete cascade (see `deleted_with_profile`).

    - `created_at: optional string`

      When this activity occurred.

      format: date-time

    - `organization_id: optional string or null`

      Organization ID this activity is associated with.

    - `organization_uuid: optional string or null`

      Organization UUID where the activity occurred. Null when the activity is not tied to an organization (for example, login and logout events or calls to the Compliance API).
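
    Because at most one of the two cascade fields is set, a consumer can map each destination deletion to a single cause. The following is a minimal sketch, where "unset" means `false` for `deleted_with_profile` and absent or null for `cascade_trigger_credential_id`. The `deletionCause` helper and its labels are hypothetical and are not part of the API.

    ```typescript
    // Only the fields needed for classification are modeled here.
    interface DestinationDeletedActivity {
      deleted_with_profile: boolean;
      cascade_trigger_credential_id?: string | null;
    }

    // Hypothetical labels, not values returned by the API.
    type DeletionCause = "profile_cascade" | "credential_cascade" | "direct";

    // Hypothetical helper: reports why a destination was deleted.
    function deletionCause(activity: DestinationDeletedActivity): DeletionCause {
      if (activity.deleted_with_profile) return "profile_cascade";
      // An absent or null value counts as unset.
      if (activity.cascade_trigger_credential_id != null) return "credential_cascade";
      return "direct";
    }

    console.log(deletionCause({ deleted_with_profile: false })); // direct
    ```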

  - `CcrAgentProxyNetworkEventsListed object`

    A Claude Code network activity export was accessed for the UTC hour given in `hour`.

    - `type: optional "ccr_agent_proxy_network_events_listed"`

      default: ccr_agent_proxy_network_events_listed

    - `actor: APIActor or UserActor or UnauthenticatedUserActor or 9 more`

      - `APIActor object`

        - `type: optional "api_actor"`

          default: api_actor

        - `api_key_id: string`

        - `ip_address: string`

        - `user_agent: string`

      - `UserActor object`

        - `type: optional "user_actor"`

          default: user_actor

        - `email_address: string`

          format: email

        - `ip_address: string`

        - `user_agent: string`

        - `user_id: string`

      - `UnauthenticatedUserActor object`

        - `type: optional "unauthenticated_user_actor"`

          default: unauthenticated_user_actor

        - `ip_address: string`

        - `user_agent: string`

        - `unauthenticated_email_address: optional string or null`

          format: email

      - `AnthropicActor object`

        - `type: optional "anthropic_actor"`

          default: anthropic_actor

        - `email_address: optional string or null`

          format: email

      - `SystemActor object`

        Automated background processing performed by Anthropic systems, acting
        without a user or customer credential.

        - `type: optional "system_actor"`

          default: system_actor

        - `service: optional string or null`

          Name of the automated process that performed the action, when known.

      - `AgentActor object`

        An agent acting under its own identity rather than a user's.

        - `type: optional "agent_actor"`

          default: agent_actor

        - `agent_id: string`

          The agent's ID, such as "cagt_01HX...".

      - `AdminAPIKeyActor object`

        - `type: optional "admin_api_key_actor"`

          default: admin_api_key_actor

        - `admin_api_key_id: string`

        - `ip_address: string`

        - `user_agent: string`

      - `ServiceAccountActor object`

        - `type: optional "service_account_actor"`

          default: service_account_actor

        - `ip_address: string`

        - `service_account_id: string`

        - `user_agent: string`

      - `ScimDirectorySyncActor object`

        - `type: optional "scim_directory_sync_actor"`

          default: scim_directory_sync_actor

        - `directory_id: string`

        - `workos_event_id: string`

        - `idp_connection_type: optional string or null`

      - `FederatedIdentityActor object`

        A federated external workload authenticated via a verified OIDC token.

        Carries the verified issuer, subject, and audience claims from the
        presented JWT.

        - `type: optional "federated_identity_actor"`

          default: federated_identity_actor

        - `issuer: string`

        - `subject: string`

        - `audience: optional array of string`

        - `ip_address: optional string or null`

        - `user_agent: optional string or null`

      - `FederatedActor object`

        An external identity asserted by a trusted provider — a cloud-provider
        gateway or a customer-registered federation issuer — acting without an
        Anthropic-provisioned account or service account.

        - `type: optional "federated_actor"`

          default: federated_actor

        - `provider: Aws or Azure or Gcp or Oidc`

          - `Aws object`

            Asserting party: the AWS account the organization is bound to.

            - `type: optional "aws"`

              default: aws

            - `account_id: string`

            - `signed_principal: string`

              The AWS-signed ARN of the IAM principal that requested the token.

          - `Azure object`

            Asserting party: the Azure subscription the organization is bound to.

            - `type: optional "azure"`

              default: azure

            - `subscription_id: string`

          - `Gcp object`

            Asserting party: the GCP project the organization is bound to.

            - `type: optional "gcp"`

              default: gcp

            - `project_number: string`

          - `Oidc object`

            Asserting party: a customer-registered OIDC federation issuer.

            - `type: optional "oidc"`

              default: oidc

            - `issuer: optional string or null`

              The federation issuer's URL. Null when the presented credential failed verification.

        - `ip_address: optional string or null`

        - `subject: optional string or null`

          The provider's verified identifier for the caller; its form depends on the provider.

        - `user_agent: optional string or null`

      - `AttestedDeviceActor object`

        An attested mobile device authenticated via Apple App Attest.

        - `type: optional "attested_device_actor"`

          default: attested_device_actor

        - `external_client_id: string`

        - `kid_hash: string`

        - `ip_address: optional string or null`

        - `user_agent: optional string or null`
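
      The actor variants above are distinguished by `type`, and `FederatedActor` nests a second union in `provider`. The following is a minimal sketch of handling both levels. It models only some variants and fields, and it assumes `type` is present in responses even though the schema marks it optional. The helpers and their output format are hypothetical.

      ```typescript
      // Assumption: `type` is present on every actor and provider.
      type Provider =
        | { type: "aws"; account_id: string; signed_principal: string }
        | { type: "azure"; subscription_id: string }
        | { type: "gcp"; project_number: string }
        | { type: "oidc"; issuer?: string | null };

      // A subset of the actor variants, with a subset of their fields.
      type Actor =
        | { type: "api_actor"; api_key_id: string }
        | { type: "user_actor"; user_id: string }
        | { type: "agent_actor"; agent_id: string }
        | { type: "system_actor"; service?: string | null }
        | { type: "federated_actor"; provider: Provider };

      // Hypothetical helper: names the party that asserted a federated identity.
      function describeProvider(provider: Provider): string {
        switch (provider.type) {
          case "aws":
            return `aws:${provider.account_id}`;
          case "azure":
            return `azure:${provider.subscription_id}`;
          case "gcp":
            return `gcp:${provider.project_number}`;
          case "oidc":
            // The issuer is null when the credential failed verification.
            return `oidc:${provider.issuer ?? "no-issuer"}`;
        }
      }

      // Hypothetical helper: builds a short label for an audit log line.
      function describeActor(actor: Actor): string {
        switch (actor.type) {
          case "api_actor":
            return `api key ${actor.api_key_id}`;
          case "user_actor":
            return `user ${actor.user_id}`;
          case "agent_actor":
            return `agent ${actor.agent_id}`;
          case "system_actor":
            return `system ${actor.service ?? "(unknown service)"}`;
          case "federated_actor":
            return `federated ${describeProvider(actor.provider)}`;
          default:
            // Reached at runtime for variants this sketch does not model.
            return "unrecognized actor";
        }
      }
      ```

      The `default` branch keeps unmodeled variants from producing an undefined label.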

    - `failed: boolean`

      True when the export request did not complete successfully.

    - `id: optional string`

      Unique identifier for the activity, e.g. "activity_abcd1234".

    - `created_at: optional string`

      When this activity occurred.

      format: date-time

    - `hour: optional string or null`

      The UTC hour that was exported.

      format: date-time

    - `organization_id: optional string or null`

      Organization ID this activity is associated with.

    - `organization_uuid: optional string or null`

      Organization UUID where the activity occurred. Null when the activity is not tied to an organization (for example, login and logout events or calls to the Compliance API).
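
    Combining `hour` and `failed` shows which hours were requested but never exported successfully. The following is a minimal sketch, assuming the same hour can appear in several activities (for example, after a retry). The `hoursWithOnlyFailures` helper is hypothetical.

    ```typescript
    interface NetworkEventsListedActivity {
      failed: boolean;
      hour?: string | null;
    }

    // Hypothetical helper: returns hours whose export requests all failed.
    function hoursWithOnlyFailures(activities: NetworkEventsListedActivity[]): string[] {
      const succeeded: Record<string, boolean> = {};
      for (const activity of activities) {
        // `hour` is optional, so activities without it cannot be attributed.
        if (!activity.hour) continue;
        // Normalize so equivalent timestamps share one key.
        const key = new Date(activity.hour).toISOString();
        // Assumption: an hour may repeat; one success is enough to clear it.
        succeeded[key] = succeeded[key] === true || !activity.failed;
      }
      return Object.keys(succeeded)
        .filter((hour) => !succeeded[hour])
        .sort();
    }
    ```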

  - `CcrAgentProxyProfileBound object`

    A Claude Code agent proxy profile was bound to a scope, applying its policy to Claude Code sessions in that scope.

    - `type: optional "ccr_agent_proxy_profile_bound"`

      default: ccr_agent_proxy_profile_bound

    - `actor: APIActor or UserActor or UnauthenticatedUserActor or 9 more`

      - `APIActor object`

        - `type: optional "api_actor"`

          default: api_actor

        - `api_key_id: string`

        - `ip_address: string`

        - `user_agent: string`

      - `UserActor object`

        - `type: optional "user_actor"`

          default: user_actor

        - `email_address: string`

          format: email

        - `ip_address: string`

        - `user_agent: string`

        - `user_id: string`

      - `UnauthenticatedUserActor object`

        - `type: optional "unauthenticated_user_actor"`

          default: unauthenticated_user_actor

        - `ip_address: string`

        - `user_agent: string`

        - `unauthenticated_email_address: optional string or null`

          format: email

      - `AnthropicActor object`

        - `type: optional "anthropic_actor"`

          default: anthropic_actor

        - `email_address: optional string or null`

          format: email

      - `SystemActor object`

        Automated background processing performed by Anthropic systems, acting
        without a user or customer credential.

        - `type: optional "system_actor"`

          default: system_actor

        - `service: optional string or null`

          Name of the automated process that performed the action, when known.

      - `AgentActor object`

        An agent acting under its own identity rather than a user's.

        - `type: optional "agent_actor"`

          default: agent_actor

        - `agent_id: string`

          The agent's ID, such as "cagt_01HX...".

      - `AdminAPIKeyActor object`

        - `type: optional "admin_api_key_actor"`

          default: admin_api_key_actor

        - `admin_api_key_id: string`

        - `ip_address: string`

        - `user_agent: string`

      - `ServiceAccountActor object`

        - `type: optional "service_account_actor"`

          default: service_account_actor

        - `ip_address: string`

        - `service_account_id: string`

        - `user_agent: string`

      - `ScimDirectorySyncActor object`

        - `type: optional "scim_directory_sync_actor"`

          default: scim_directory_sync_actor

        - `directory_id: string`

        - `workos_event_id: string`

        - `idp_connection_type: optional string or null`

      - `FederatedIdentityActor object`

        A federated external workload authenticated via a verified OIDC token.

        Carries the verified issuer, subject, and audience claims from the
        presented JWT.

        - `type: optional "federated_identity_actor"`

          default: federated_identity_actor

        - `issuer: string`

        - `subject: string`

        - `audience: optional array of string`

        - `ip_address: optional string or null`

        - `user_agent: optional string or null`

      - `FederatedActor object`

        An external identity asserted by a trusted provider — a cloud-provider
        gateway or a customer-registered federation issuer — acting without an
        Anthropic-provisioned account or service account.

        - `type: optional "federated_actor"`

          default: federated_actor

        - `provider: Aws or Azure or Gcp or Oidc`

          - `Aws object`

            Asserting party: the AWS account the organization is bound to.

            - `type: optional "aws"`

              default: aws

            - `account_id: string`

            - `signed_principal: string`

              The AWS-signed ARN of the IAM principal that requested the token.

          - `Azure object`

            Asserting party: the Azure subscription the organization is bound to.

            - `type: optional "azure"`

              default: azure

            - `subscription_id: string`

          - `Gcp object`

            Asserting party: the GCP project the organization is bound to.

            - `type: optional "gcp"`

              default: gcp

            - `project_number: string`

          - `Oidc object`

            Asserting party: a customer-registered OIDC federation issuer.

            - `type: optional "oidc"`

              default: oidc

            - `issuer: optional string or null`

              The federation issuer's URL. Null when the presented credential failed verification.

        - `ip_address: optional string or null`

        - `subject: optional string or null`

          The provider's verified identifier for the caller; its form depends on the provider.

        - `user_agent: optional string or null`

      - `AttestedDeviceActor object`

        An attested mobile device authenticated via Apple App Attest.

        - `type: optional "attested_device_actor"`

          default: attested_device_actor

        - `external_client_id: string`

        - `kid_hash: string`

        - `ip_address: optional string or null`

        - `user_agent: optional string or null`

    - `profile_id: string`

      The profile that was bound, e.g. "capp_01HX...".

    - `scope_id: string`

      The identifier of the scope the profile was bound to.

    - `scope_kind: string`

      The kind of scope the profile was bound to: "organization", "environment", "account", or "agent".

    - `id: optional string`

      Unique identifier for the activity, e.g. "activity_abcd1234".

    - `created_at: optional string`

      When this activity occurred.

      format: date-time

    - `organization_id: optional string or null`

      Organization ID this activity is associated with.

    - `organization_uuid: optional string or null`

      Organization UUID where the activity occurred. Null when the activity is not tied to an organization (for example, login and logout events or calls to the Compliance API).
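
    Bind, unbind, and profile-delete activities can be replayed in time order to approximate which profiles are bound to which scopes. The following is a minimal sketch, assuming the input covers the complete history, every activity carries `type` and `created_at` (both optional in the schema), and a binding is identified by `profile_id`, `scope_kind`, and `scope_id` together. The `replayBindings` helper is hypothetical.

    ```typescript
    interface Binding {
      profile_id: string;
      scope_kind: string;
      scope_id: string;
    }

    // Assumption: `type` and `created_at` are present on every activity.
    type ProfileActivity =
      | (Binding & {
          type: "ccr_agent_proxy_profile_bound" | "ccr_agent_proxy_profile_unbound";
          created_at: string;
        })
      | { type: "ccr_agent_proxy_profile_deleted"; profile_id: string; created_at: string };

    // Hypothetical helper: returns the bindings left after replaying the history.
    function replayBindings(activities: ProfileActivity[]): Binding[] {
      // Sort a copy oldest-first instead of relying on the order of the feed.
      const ordered = activities
        .slice()
        .sort((a, b) => Date.parse(a.created_at) - Date.parse(b.created_at));

      let active: Binding[] = [];
      for (const activity of ordered) {
        if (activity.type === "ccr_agent_proxy_profile_deleted") {
          // Deleting a profile removes it from everything it was bound to.
          const deletedId = activity.profile_id;
          active = active.filter((b) => b.profile_id !== deletedId);
          continue;
        }
        const { profile_id, scope_kind, scope_id } = activity;
        // Drop any matching binding: this handles unbinds and repeated binds.
        active = active.filter(
          (b) =>
            b.profile_id !== profile_id ||
            b.scope_kind !== scope_kind ||
            b.scope_id !== scope_id,
        );
        if (activity.type === "ccr_agent_proxy_profile_bound") {
          active.push({ profile_id, scope_kind, scope_id });
        }
      }
      return active;
    }
    ```

    If the history is incomplete, the result reflects only the activities that were read.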

  - `CcrAgentProxyProfileCreated object`

    A Claude Code agent proxy profile was created. Agent proxy profiles are named, reusable bundles of access policy that administrators bind to parts of the organization.

    - `type: optional "ccr_agent_proxy_profile_created"`

      default: ccr_agent_proxy_profile_created

    - `actor: APIActor or UserActor or UnauthenticatedUserActor or 9 more`

      - `APIActor object`

        - `type: optional "api_actor"`

          default: api_actor

        - `api_key_id: string`

        - `ip_address: string`

        - `user_agent: string`

      - `UserActor object`

        - `type: optional "user_actor"`

          default: user_actor

        - `email_address: string`

          format: email

        - `ip_address: string`

        - `user_agent: string`

        - `user_id: string`

      - `UnauthenticatedUserActor object`

        - `type: optional "unauthenticated_user_actor"`

          default: unauthenticated_user_actor

        - `ip_address: string`

        - `user_agent: string`

        - `unauthenticated_email_address: optional string or null`

          format: email

      - `AnthropicActor object`

        - `type: optional "anthropic_actor"`

          default: anthropic_actor

        - `email_address: optional string or null`

          format: email

      - `SystemActor object`

        Automated background processing performed by Anthropic systems, acting
        without a user or customer credential.

        - `type: optional "system_actor"`

          default: system_actor

        - `service: optional string or null`

          Name of the automated process that performed the action, when known.

      - `AgentActor object`

        An agent acting under its own identity rather than a user's.

        - `type: optional "agent_actor"`

          default: agent_actor

        - `agent_id: string`

          The agent's ID, such as "cagt_01HX...".

      - `AdminAPIKeyActor object`

        - `type: optional "admin_api_key_actor"`

          default: admin_api_key_actor

        - `admin_api_key_id: string`

        - `ip_address: string`

        - `user_agent: string`

      - `ServiceAccountActor object`

        - `type: optional "service_account_actor"`

          default: service_account_actor

        - `ip_address: string`

        - `service_account_id: string`

        - `user_agent: string`

      - `ScimDirectorySyncActor object`

        - `type: optional "scim_directory_sync_actor"`

          default: scim_directory_sync_actor

        - `directory_id: string`

        - `workos_event_id: string`

        - `idp_connection_type: optional string or null`

      - `FederatedIdentityActor object`

        A federated external workload authenticated via a verified OIDC token.

        Carries the verified issuer, subject, and audience claims from the
        presented JWT.

        - `type: optional "federated_identity_actor"`

          default: federated_identity_actor

        - `issuer: string`

        - `subject: string`

        - `audience: optional array of string`

        - `ip_address: optional string or null`

        - `user_agent: optional string or null`

      - `FederatedActor object`

        An external identity asserted by a trusted provider — a cloud-provider
        gateway or a customer-registered federation issuer — acting without an
        Anthropic-provisioned account or service account.

        - `type: optional "federated_actor"`

          default: federated_actor

        - `provider: Aws or Azure or Gcp or Oidc`

          - `Aws object`

            Asserting party: the AWS account the organization is bound to.

            - `type: optional "aws"`

              default: aws

            - `account_id: string`

            - `signed_principal: string`

              The AWS-signed ARN of the IAM principal that requested the token.

          - `Azure object`

            Asserting party: the Azure subscription the organization is bound to.

            - `type: optional "azure"`

              default: azure

            - `subscription_id: string`

          - `Gcp object`

            Asserting party: the GCP project the organization is bound to.

            - `type: optional "gcp"`

              default: gcp

            - `project_number: string`

          - `Oidc object`

            Asserting party: a customer-registered OIDC federation issuer.

            - `type: optional "oidc"`

              default: oidc

            - `issuer: optional string or null`

              The federation issuer's URL. Null when the presented credential failed verification.

        - `ip_address: optional string or null`

        - `subject: optional string or null`

          The provider's verified identifier for the caller; its form depends on the provider.

        - `user_agent: optional string or null`

      - `AttestedDeviceActor object`

        An attested mobile device authenticated via Apple App Attest.

        - `type: optional "attested_device_actor"`

          default: attested_device_actor

        - `external_client_id: string`

        - `kid_hash: string`

        - `ip_address: optional string or null`

        - `user_agent: optional string or null`

    - `display_name: string`

      The profile's display name at creation time.

    - `profile_id: string`

      The profile that was created, e.g. "capp_01HX...".

    - `slug: string`

      The profile's URL-safe identifier, unique within the organization.

    - `id: optional string`

      Unique identifier for the activity, e.g. "activity_abcd1234".

    - `created_at: optional string`

      When this activity occurred.

      format: date-time

    - `github_access: optional array of object`

      The GitHub repository access the profile grants, one entry per GitHub App installation. Empty when the profile grants no GitHub access.

      - `access_mode: string`

        How repository access is granted: "none" (no access), "list" (exactly the repositories in `repos`, plus those in `read_only_repo_ids` for reading only), or "all" (a legacy value for policies created before per-repository grants were required; it can no longer be assigned).

      - `github_installation_id: number`

        The GitHub App installation the access applies to.

      - `repo_count: number`

        The total number of repositories the profile can read and write to, including any omitted from `repos`.

      - `repos_truncated: boolean`

        Whether `repos` was capped and omits some of the granted repositories.

      - `ghe_configuration_id: optional number or null`

        The GitHub host configuration this installation belongs to. Distinguishes installations with the same numeric installation ID across github.com and GitHub Enterprise Server hosts. Absent for github.com installations.

      - `read_only_repo_count: optional number or null`

        The total number of repositories the profile can read but not write to. Not included when there are none.

      - `read_only_repo_ids: optional array of number`

        The numeric GitHub repository IDs the profile can read but not write to. These repositories are not included in `repos`, `repo_ids`, or `repo_count`. At most 100 IDs are included; `read_only_repo_count` gives the full number.

      - `repo_ids: optional array of number`

        The numeric GitHub repository IDs the profile can read and write to, in the same order as `repos` (and subject to the same 100-entry cap). These IDs are the authoritative identity of the granted repositories: access is enforced against them, not against the display names in `repos`.

      - `repos: optional array of string`

        Repository names (`owner/name`) the profile can read and write to, populated when `access_mode` is "list". Names are display-only labels resolved when the event was recorded and may lag a repository rename; the entries in `repo_ids` are the authoritative identity of the granted repositories. A repository whose name is unavailable is listed as its numeric GitHub repository ID instead. At most 100 entries are included; `repos_truncated` indicates when the granted set is larger.

    - `organization_id: optional string or null`

      Organization ID this activity is associated with.

    - `organization_uuid: optional string or null`

      Organization UUID where the activity occurred. Null when the activity is not tied to an organization (for example, login and logout events or calls to the Compliance API).
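
    Since both ID lists in `github_access` are capped at 100 entries, a repository missing from them is not necessarily denied. The following is a minimal sketch of reading one entry by repository ID rather than by name. It assumes the caller has already selected the entry for the right installation and host, and it reports the legacy "all" mode as undetermined. The `recordedAccess` helper and its labels are hypothetical.

    ```typescript
    // Only the fields needed for the check are modeled here.
    interface GitHubAccessEntry {
      access_mode: string;
      repos_truncated: boolean;
      repo_ids?: number[];
      read_only_repo_ids?: number[];
      read_only_repo_count?: number | null;
    }

    // Hypothetical labels, not values returned by the API.
    type RecordedAccess = "read_write" | "read_only" | "none" | "undetermined";

    // Hypothetical helper: what this entry shows for one repository ID.
    function recordedAccess(entry: GitHubAccessEntry, repoId: number): RecordedAccess {
      if (entry.access_mode === "none") return "none";
      // Assumption: "all" and unknown modes cannot be resolved from the lists.
      if (entry.access_mode !== "list") return "undetermined";

      const readWrite = entry.repo_ids ?? [];
      const readOnly = entry.read_only_repo_ids ?? [];
      if (readWrite.indexOf(repoId) !== -1) return "read_write";
      if (readOnly.indexOf(repoId) !== -1) return "read_only";

      // Not listed: only conclusive when neither list was capped.
      const readOnlyTruncated = readOnly.length < (entry.read_only_repo_count ?? 0);
      return entry.repos_truncated || readOnlyTruncated ? "undetermined" : "none";
    }
    ```

    To select the entry, match on both `ghe_configuration_id` and `github_installation_id`, because installation IDs can repeat across hosts.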

  - `CcrAgentProxyProfileDeleted object`

    A Claude Code agent proxy profile was deleted, removing its policy from everything it was bound to.

    - `type: optional "ccr_agent_proxy_profile_deleted"`

      default: ccr_agent_proxy_profile_deleted

    - `actor: APIActor or UserActor or UnauthenticatedUserActor or 9 more`

      - `APIActor object`

        - `type: optional "api_actor"`

          default: api_actor

        - `api_key_id: string`

        - `ip_address: string`

        - `user_agent: string`

      - `UserActor object`

        - `type: optional "user_actor"`

          default: user_actor

        - `email_address: string`

          format: email

        - `ip_address: string`

        - `user_agent: string`

        - `user_id: string`

      - `UnauthenticatedUserActor object`

        - `type: optional "unauthenticated_user_actor"`

          default: unauthenticated_user_actor

        - `ip_address: string`

        - `user_agent: string`

        - `unauthenticated_email_address: optional string or null`

          format: email

      - `AnthropicActor object`

        - `type: optional "anthropic_actor"`

          default: anthropic_actor

        - `email_address: optional string or null`

          format: email

      - `SystemActor object`

        Automated background processing performed by Anthropic systems, acting
        without a user or customer credential.

        - `type: optional "system_actor"`

          default: system_actor

        - `service: optional string or null`

          Name of the automated process that performed the action, when known.

      - `AgentActor object`

        An agent acting under its own identity rather than a user's.

        - `type: optional "agent_actor"`

          default: agent_actor

        - `agent_id: string`

          The agent's ID, such as "cagt_01HX...".

      - `AdminAPIKeyActor object`

        - `type: optional "admin_api_key_actor"`

          default: admin_api_key_actor

        - `admin_api_key_id: string`

        - `ip_address: string`

        - `user_agent: string`

      - `ServiceAccountActor object`

        - `type: optional "service_account_actor"`

          default: service_account_actor

        - `ip_address: string`

        - `service_account_id: string`

        - `user_agent: string`

      - `ScimDirectorySyncActor object`

        - `type: optional "scim_directory_sync_actor"`

          default: scim_directory_sync_actor

        - `directory_id: string`

        - `workos_event_id: string`

        - `idp_connection_type: optional string or null`

      - `FederatedIdentityActor object`

        A federated external workload authenticated via a verified OIDC token.

        Carries the verified issuer, subject, and audience claims from the
        presented JWT.

        - `type: optional "federated_identity_actor"`

          default: federated_identity_actor

        - `issuer: string`

        - `subject: string`

        - `audience: optional array of string`

        - `ip_address: optional string or null`

        - `user_agent: optional string or null`

      - `FederatedActor object`

        An external identity asserted by a trusted provider — a cloud-provider
        gateway or a customer-registered federation issuer — acting without an
        Anthropic-provisioned account or service account.

        - `type: optional "federated_actor"`

          default: federated_actor

        - `provider: Aws or Azure or Gcp or Oidc`

          - `Aws object`

            Asserting party: the AWS account the organization is bound to.

            - `type: optional "aws"`

              default: aws

            - `account_id: string`

            - `signed_principal: string`

              The AWS-signed ARN of the IAM principal that requested the token.

          - `Azure object`

            Asserting party: the Azure subscription the organization is bound to.

            - `type: optional "azure"`

              default: azure

            - `subscription_id: string`

          - `Gcp object`

            Asserting party: the GCP project the organization is bound to.

            - `type: optional "gcp"`

              default: gcp

            - `project_number: string`

          - `Oidc object`

            Asserting party: a customer-registered OIDC federation issuer.

            - `type: optional "oidc"`

              default: oidc

            - `issuer: optional string or null`

              The federation issuer's URL. Null when the presented credential failed verification.

        - `ip_address: optional string or null`

        - `subject: optional string or null`

          The provider's verified identifier for the caller; its form depends on the provider.

        - `user_agent: optional string or null`

      - `AttestedDeviceActor object`

        An attested mobile device authenticated via Apple App Attest.

        - `type: optional "attested_device_actor"`

          default: attested_device_actor

        - `external_client_id: string`

        - `kid_hash: string`

        - `ip_address: optional string or null`

        - `user_agent: optional string or null`

    - `deleted_credential_count: number`

      Number of credentials deleted together with the profile (deleting a profile also deletes the credentials attached to it). Each deleted credential also emits its own `ccr_agent_proxy_credential_deleted` activity, up to 100 per profile deletion. Best-effort: when `deleted_credentials_unknown` is true, the count could not be determined, and 0 here does not mean the profile had no credentials.

    - `deleted_credentials_unknown: boolean`

      True when the number of credentials deleted with the profile could not be determined. In that case, `deleted_credential_count` is 0 and no per-credential deletion activities were emitted, even though the deletion may have destroyed credentials.

    - `deleted_destination_count: number`

      Number of destinations deleted together with the profile. Each deleted destination also emits its own `ccr_agent_proxy_destination_deleted` activity with `deleted_with_profile` set, up to 100 per profile deletion. Best-effort: when `deleted_destinations_unknown` is true, the count could not be determined, and 0 here does not mean the profile had no destinations.

    - `deleted_destinations_unknown: boolean`

      True when the number of destinations deleted with the profile could not be determined. Same semantics as `deleted_credentials_unknown`.

    - `deleted_rule_count: number`

      Number of rules deleted together with the profile. Each deleted rule also emits its own `ccr_agent_proxy_rule_deleted` activity with `deleted_with_profile` set, up to 100 per profile deletion. Best-effort: when `deleted_rules_unknown` is true, the count could not be determined, and 0 here does not mean the profile had no rules.

    - `deleted_rules_unknown: boolean`

      True when the number of rules deleted with the profile could not be determined. Same semantics as `deleted_credentials_unknown`.

    - `profile_id: string`

      The profile that was deleted, e.g. "capp_01HX...".

    - `id: optional string`

      Unique identifier for the activity, e.g. "activity_abcd1234".

    - `created_at: optional string`

      When this activity occurred.

      format: date-time

    - `organization_id: optional string or null`

      Organization ID this activity is associated with.

    - `organization_uuid: optional string or null`

      Organization UUID where the activity occurred. Null when the activity is not tied to an organization (for example, login and logout events or calls to the Compliance API).
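
    Each count is meaningful only together with its `*_unknown` flag, and per-item activities stop at 100. The following is a minimal sketch that turns each pair into a nullable count plus the most per-item activities to look for when reconciling. It assumes the 100-activity cap applies separately to credentials, destinations, and rules. The helpers and their result shape are hypothetical.

    ```typescript
    interface ProfileDeletedActivity {
      deleted_credential_count: number;
      deleted_credentials_unknown: boolean;
      deleted_destination_count: number;
      deleted_destinations_unknown: boolean;
      deleted_rule_count: number;
      deleted_rules_unknown: boolean;
    }

    // Hypothetical result shape: `deleted` is null when the count is unknown.
    interface CascadeSummary {
      deleted: number | null;
      maxItemActivities: number;
    }

    // Assumption: the cap applies separately to each resource kind.
    const ITEM_ACTIVITY_CAP = 100;

    // Hypothetical helper: interprets one count together with its flag.
    function summarizeCascade(count: number, unknown: boolean): CascadeSummary {
      // An unknown count is reported as 0 and emits no per-item activities.
      if (unknown) return { deleted: null, maxItemActivities: 0 };
      return { deleted: count, maxItemActivities: Math.min(count, ITEM_ACTIVITY_CAP) };
    }

    // Hypothetical helper: applies the same rule to all three resource kinds.
    function summarizeProfileDeletion(a: ProfileDeletedActivity) {
      return {
        credentials: summarizeCascade(a.deleted_credential_count, a.deleted_credentials_unknown),
        destinations: summarizeCascade(a.deleted_destination_count, a.deleted_destinations_unknown),
        rules: summarizeCascade(a.deleted_rule_count, a.deleted_rules_unknown),
      };
    }
    ```

    Using `null` for the unknown case keeps it from being summed or displayed as a confirmed zero.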

  - `CcrAgentProxyProfileUnbound object`

    A Claude Code agent proxy profile was unbound from a scope, removing its policy from Claude Code sessions in that scope.

    - `type: optional "ccr_agent_proxy_profile_unbound"`

      default: ccr_agent_proxy_profile_unbound

    - `actor: APIActor or UserActor or UnauthenticatedUserActor or 9 more`

      - `APIActor object`

        - `type: optional "api_actor"`

          default: api_actor

        - `api_key_id: string`

        - `ip_address: string`

        - `user_agent: string`

      - `UserActor object`

        - `type: optional "user_actor"`

          default: user_actor

        - `email_address: string`

          format: email

        - `ip_address: string`

        - `user_agent: string`

        - `user_id: string`

      - `UnauthenticatedUserActor object`

        - `type: optional "unauthenticated_user_actor"`

          default: unauthenticated_user_actor

        - `ip_address: string`

        - `user_agent: string`

        - `unauthenticated_email_address: optional string or null`

          format: email

      - `AnthropicActor object`

        - `type: optional "anthropic_actor"`

          default: anthropic_actor

        - `email_address: optional string or null`

          format: email

      - `SystemActor object`

        Automated background processing performed by Anthropic systems, acting
        without a user or customer credential.

        - `type: optional "system_actor"`

          default: system_actor

        - `service: optional string or null`

          Name of the automated process that performed the action, when known.

      - `AgentActor object`

        An agent acting under its own identity rather than a user's.

        - `type: optional "agent_actor"`

          default: agent_actor

        - `agent_id: string`

          The agent's ID, such as "cagt_01HX...".

      - `AdminAPIKeyActor object`

        - `type: optional "admin_api_key_actor"`

          default: admin_api_key_actor

        - `admin_api_key_id: string`

        - `ip_address: string`

        - `user_agent: string`

      - `ServiceAccountActor object`

        - `type: optional "service_account_actor"`

          default: service_account_actor

        - `ip_address: string`

        - `service_account_id: string`

        - `user_agent: string`

      - `ScimDirectorySyncActor object`

        - `type: optional "scim_directory_sync_actor"`

          default: scim_directory_sync_actor

        - `directory_id: string`

        - `workos_event_id: string`

        - `idp_connection_type: optional string or null`

      - `FederatedIdentityActor object`

        A federated external workload authenticated via a verified OIDC token.

        Carries the verified issuer, subject, and audience claims from the
        presented JWT.

        - `type: optional "federated_identity_actor"`

          default: federated_identity_actor

        - `issuer: string`

        - `subject: string`

        - `audience: optional array of string`

        - `ip_address: optional string or null`

        - `user_agent: optional string or null`

      - `FederatedActor object`

        An external identity asserted by a trusted provider — a cloud-provider
        gateway or a customer-registered federation issuer — acting without an
        Anthropic-provisioned account or service account.

        - `type: optional "federated_actor"`

          default: federated_actor

        - `provider: Aws or Azure or Gcp or Oidc`

          - `Aws object`

            Asserting party: the AWS account the organization is bound to.

            - `type: optional "aws"`

              default: aws

            - `account_id: string`

            - `signed_principal: string`

              The AWS-signed ARN of the IAM principal that requested the token.

          - `Azure object`

            Asserting party: the Azure subscription the organization is bound to.

            - `type: optional "azure"`

              default: azure

            - `subscription_id: string`

          - `Gcp object`

            Asserting party: the GCP project the organization is bound to.

            - `type: optional "gcp"`

              default: gcp

            - `project_number: string`

          - `Oidc object`

            Asserting party: a customer-registered OIDC federation issuer.

            - `type: optional "oidc"`

              default: oidc

            - `issuer: optional string or null`

              The federation issuer's URL. Null when the presented credential failed verification.

        - `ip_address: optional string or null`

        - `subject: optional string or null`

          The provider's verified identifier for the caller; its form depends on the provider.

        - `user_agent: optional string or null`

      - `AttestedDeviceActor object`

        An attested mobile device authenticated via Apple App Attest.

        - `type: optional "attested_device_actor"`

          default: attested_device_actor

        - `external_client_id: string`

        - `kid_hash: string`

        - `ip_address: optional string or null`

        - `user_agent: optional string or null`

    - `profile_id: string`

      The profile that was unbound, e.g. "capp_01HX...".

    - `scope_id: string`

      The identifier of the scope the profile was unbound from.

    - `scope_kind: string`

      The kind of scope the profile was unbound from: "organization", "environment", "account", or "agent".

    - `id: optional string`

      Unique identifier for the activity, e.g. "activity_abcd1234".

    - `created_at: optional string`

      When this activity occurred.

      format: date-time

    - `organization_id: optional string or null`

      ID of the organization this activity is associated with.

    - `organization_uuid: optional string or null`

      Organization UUID where the activity occurred. Null when the activity is not tied to an organization (for example, login and logout events or calls to the Compliance API).
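
    The fields above can be turned into a one-line audit summary. This is a minimal sketch, assuming the activity has already been parsed from JSON; the type names and the helpers `describeProvider` and `summarizeUnbind` are hypothetical, and only the fields they read are modeled.

    ```typescript
    // Hypothetical types that mirror the `provider` variants of `FederatedActor`.
    type Provider =
      | { type?: "aws"; account_id: string; signed_principal: string }
      | { type?: "azure"; subscription_id: string }
      | { type?: "gcp"; project_number: string }
      | { type?: "oidc"; issuer?: string | null };

    // Hypothetical subset of the activity. Only federated actors carry `provider`.
    interface ProfileUnbound {
      actor: { type?: string; provider?: Provider };
      profile_id: string;
      scope_id: string;
      scope_kind: string;
    }

    // Hypothetical helper. `type` is optional, so narrow on each variant's required field.
    function describeProvider(p: Provider): string {
      if ("signed_principal" in p) return `AWS principal ${p.signed_principal}`;
      if ("subscription_id" in p) return `Azure subscription ${p.subscription_id}`;
      if ("project_number" in p) return `GCP project ${p.project_number}`;
      // `issuer` is null when the presented credential failed verification.
      return p.issuer ? `OIDC issuer ${p.issuer}` : "unverified OIDC issuer";
    }

    // Hypothetical helper. Falls back to the actor type for non-federated actors.
    function summarizeUnbind(a: ProfileUnbound): string {
      const who = a.actor.provider
        ? describeProvider(a.actor.provider)
        : (a.actor.type ?? "unknown actor");
      return `${who} unbound ${a.profile_id} from ${a.scope_kind} ${a.scope_id}`;
    }
    ```

    The sketch keeps `scope_kind` as a plain string, matching the schema, so an unexpected value is printed rather than rejected.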

  - `CcrAgentProxyProfileUpdated object`

    A Claude Code agent proxy profile's configuration was updated.

    - `type: optional "ccr_agent_proxy_profile_updated"`

      default: ccr_agent_proxy_profile_updated

    - `actor: APIActor or UserActor or UnauthenticatedUserActor or 9 more`

      - `APIActor object`

        - `type: optional "api_actor"`

          default: api_actor

        - `api_key_id: string`

        - `ip_address: string`

        - `user_agent: string`

      - `UserActor object`

        - `type: optional "user_actor"`

          default: user_actor

        - `email_address: string`

          format: email

        - `ip_address: string`

        - `user_agent: string`

        - `user_id: string`

      - `UnauthenticatedUserActor object`

        - `type: optional "unauthenticated_user_actor"`

          default: unauthenticated_user_actor

        - `ip_address: string`

        - `user_agent: string`

        - `unauthenticated_email_address: optional string or null`

          format: email

      - `AnthropicActor object`

        - `type: optional "anthropic_actor"`

          default: anthropic_actor

        - `email_address: optional string or null`

          format: email

      - `SystemActor object`

        Automated background processing performed by Anthropic systems, acting
        without a user or customer credential.

        - `type: optional "system_actor"`

          default: system_actor

        - `service: optional string or null`

          Name of the automated process that performed the action, when known.

      - `AgentActor object`

        An agent acting under its own identity rather than a user's.

        - `type: optional "agent_actor"`

          default: agent_actor

        - `agent_id: string`

          The agent's ID, such as "cagt_01HX...".

      - `AdminAPIKeyActor object`

        - `type: optional "admin_api_key_actor"`

          default: admin_api_key_actor

        - `admin_api_key_id: string`

        - `ip_address: string`

        - `user_agent: string`

      - `ServiceAccountActor object`

        - `type: optional "service_account_actor"`

          default: service_account_actor

        - `ip_address: string`

        - `service_account_id: string`

        - `user_agent: string`

      - `ScimDirectorySyncActor object`

        - `type: optional "scim_directory_sync_actor"`

          default: scim_directory_sync_actor

        - `directory_id: string`

        - `workos_event_id: string`

        - `idp_connection_type: optional string or null`

      - `FederatedIdentityActor object`

        A federated external workload authenticated via a verified OIDC token.

        Carries the verified issuer, subject, and audience claims from the
        presented JWT.

        - `type: optional "federated_identity_actor"`

          default: federated_identity_actor

        - `issuer: string`

        - `subject: string`

        - `audience: optional array of string`

        - `ip_address: optional string or null`

        - `user_agent: optional string or null`

      - `FederatedActor object`

        An external identity asserted by a trusted provider — a cloud-provider
        gateway or a customer-registered federation issuer — acting without an
        Anthropic-provisioned account or service account.

        - `type: optional "federated_actor"`

          default: federated_actor

        - `provider: Aws or Azure or Gcp or Oidc`

          - `Aws object`

            Asserting party: the AWS account the organization is bound to.

            - `type: optional "aws"`

              default: aws

            - `account_id: string`

            - `signed_principal: string`

              The AWS-signed ARN of the IAM principal that requested the token.

          - `Azure object`

            Asserting party: the Azure subscription the organization is bound to.

            - `type: optional "azure"`

              default: azure

            - `subscription_id: string`

          - `Gcp object`

            Asserting party: the GCP project the organization is bound to.

            - `type: optional "gcp"`

              default: gcp

            - `project_number: string`

          - `Oidc object`

            Asserting party: a customer-registered OIDC federation issuer.

            - `type: optional "oidc"`

              default: oidc

            - `issuer: optional string or null`

              The federation issuer's URL. Null when the presented credential failed verification.

        - `ip_address: optional string or null`

        - `subject: optional string or null`

          The provider's verified identifier for the caller; its form depends on the provider.

        - `user_agent: optional string or null`

      - `AttestedDeviceActor object`

        An attested mobile device authenticated via Apple App Attest.

        - `type: optional "attested_device_actor"`

          default: attested_device_actor

        - `external_client_id: string`

        - `kid_hash: string`

        - `ip_address: optional string or null`

        - `user_agent: optional string or null`

    - `profile_id: string`

      The profile that was updated, e.g. "capp_01HX...".

    - `id: optional string`

      Unique identifier for the activity, e.g. "activity_abcd1234".

    - `created_at: optional string`

      When this activity occurred.

      format: date-time

    - `github_access_changes: optional array of object`

      How the profile's GitHub repository access changed, one entry per GitHub App installation whose access changed. Empty when the update did not change GitHub access.

      - `access_mode: string`

        How repository access is granted after the change: "none", "list", or "all". "none" grants no access. "list" restricts access to an explicit repository list; `repos_added` and `repos_removed` carry this change's delta, and `repo_count` carries the post-change total. "all" is a legacy value for policies created before per-repository grants were required; it can no longer be assigned.

      - `github_installation_id: number`

        The GitHub App installation the change applies to.

      - `repo_count: number`

        The total number of repositories the profile can read and write to after the change.

      - `repos_truncated: boolean`

        Whether `repos_added` or `repos_removed` was capped and omits some of the changed repositories.

      - `ghe_configuration_id: optional number or null`

        The GitHub host configuration this installation belongs to. Distinguishes installations with the same numeric installation ID across github.com and GitHub Enterprise Server hosts. Absent for github.com installations.

      - `previous_access_mode: optional string or null`

        How repository access was granted before the change. Present only when the access mode changed.

      - `read_only_repo_count: optional number or null`

        The total number of repositories the profile can read but not write to after the change. Not included when there were no read-only repositories either before or after the change, or when the number is not known.

      - `read_only_repo_ids_added: optional array of number`

        The numeric GitHub IDs of the repositories that became read-only: the profile can now read them but not write to them. A repository the profile could previously write to also appears in `repo_ids_removed`, unless the access mode was "all". At most 100 IDs are included; `read_only_repo_ids_truncated` indicates when more changed.

      - `read_only_repo_ids_removed: optional array of number`

        The numeric GitHub IDs of the repositories that are no longer read-only: the profile can now write to them, or can no longer read them. At most 100 IDs are included. Empty when `read_only_repo_count` is not included.

      - `read_only_repo_ids_truncated: optional boolean or null`

        Whether `read_only_repo_ids_added` or `read_only_repo_ids_removed` was capped and omits some of the changed repositories. Not included when `read_only_repo_count` is not included.

      - `repo_ids_added: optional array of number`

        The numeric GitHub IDs of the added repositories, in the same order as `repos_added` (and subject to the same 100-entry cap). These IDs are the authoritative identity of the added repositories: access is enforced against them, not against the display names in `repos_added`.

      - `repo_ids_removed: optional array of number`

        The numeric GitHub IDs of the removed repositories, in the same order as `repos_removed` (and subject to the same 100-entry cap). These IDs are the authoritative identity of the removed repositories.

      - `repos_added: optional array of string`

        Names (owner/name) of the repositories the profile can now read and write to. Names are display-only labels resolved when the event was recorded and may lag a repository rename; the entries in `repo_ids_added` are the authoritative identity of the added repositories. A repository whose name is unavailable is listed by its numeric GitHub repository ID instead. At most 100 entries are included; `repos_truncated` indicates when more were added. Empty when the change involves "all" access, which grants every repository regardless of any explicit list.

      - `repos_removed: optional array of string`

        Names (owner/name) of the repositories the profile can no longer write to. Same rendering, cap, and "all" handling as `repos_added`; `repo_ids_removed` carries the authoritative identity of the removed repositories.

    - `organization_id: optional string or null`

      ID of the organization this activity is associated with.

    - `organization_uuid: optional string or null`

      Organization UUID where the activity occurred. Null when the activity is not tied to an organization (for example, login and logout events or calls to the Compliance API).

    - `plugin_ids_added: optional array of string`

      The IDs of the plugins the update added to the profile, e.g. "plugin_01HX...", in sorted order. At most 100 entries are included; `plugin_ids_incomplete` indicates when the list may be incomplete. Empty when the update added no plugin. May also be empty when the organization uses customer-managed encryption keys, or when it is not known whether it does.

    - `plugin_ids_incomplete: optional boolean or null`

      Whether `plugin_ids_added` or `plugin_ids_removed` may omit some of the changed plugins. This happens when a list was capped; a changed entry was not a plugin identifier; plugins were added automatically when a credential was connected; the change could not be determined; or both lists were left empty because the organization uses customer-managed encryption keys (or it is not known whether it does). False when the update did not set the profile's plugins. Events recorded before these fields existed do not include this field.

    - `plugin_ids_removed: optional array of string`

      The IDs of the plugins the update removed from the profile. Same order, cap, and empty cases as `plugin_ids_added`.

    - `updated_fields: optional array of string`

      Names of the configuration fields included in the update, e.g. "display_name", "github_installation_permissions".
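
    The caps and "all" handling above mean the ID lists are not always a full record of the change. The following is a minimal sketch of one way to read them, assuming parsed activity objects; the type name and the helpers `installationKey`, `downgradedRepos`, and `pluginListsComplete` are hypothetical.

    ```typescript
    // Hypothetical subset of one `github_access_changes` entry.
    interface GithubAccessChange {
      access_mode: string;
      github_installation_id: number;
      repos_truncated: boolean;
      ghe_configuration_id?: number | null;
      previous_access_mode?: string | null;
      read_only_repo_ids_added?: number[];
      read_only_repo_ids_truncated?: boolean | null;
      repo_ids_removed?: number[];
    }

    // Hypothetical helper. Installation IDs can repeat across hosts, so include the host.
    function installationKey(c: GithubAccessChange): string {
      return `${c.ghe_configuration_id ?? "github.com"}:${c.github_installation_id}`;
    }

    // Hypothetical helper. A repository that went from writable to read-only
    // appears in both `repo_ids_removed` and `read_only_repo_ids_added`.
    function downgradedRepos(c: GithubAccessChange): { ids: number[]; mayBeIncomplete: boolean } {
      const removed = new Set<number>(c.repo_ids_removed ?? []);
      const ids = (c.read_only_repo_ids_added ?? []).filter((id) => removed.has(id));
      // Capped lists omit entries, and changes involving "all" leave the added/removed lists empty.
      const involvesAll = c.access_mode === "all" || c.previous_access_mode === "all";
      const mayBeIncomplete =
        involvesAll || c.repos_truncated || c.read_only_repo_ids_truncated === true;
      return { ids, mayBeIncomplete };
    }

    // Hypothetical helper. Older events omit the flag, so only an explicit false counts.
    function pluginListsComplete(a: { plugin_ids_incomplete?: boolean | null }): boolean {
      return a.plugin_ids_incomplete === false;
    }
    ```

    The sketch compares numeric IDs rather than names because names may lag a rename. It does not handle a missing `read_only_repo_count`, which can mean either that there were no read-only repositories or that the number is not known.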

  - `CcrAgentProxyProvisioningCredentialRejected object`

    An organization owner rejected a credential that a teammate submitted via an agent proxy provisioning link: the credential and its disabled rule were deleted and the link was revoked. The actor is the owner; the submitter is recorded for attribution.

    - `type: optional "ccr_agent_proxy_provisioning_credential_rejected"`

      default: ccr_agent_proxy_provisioning_credential_rejected

    - `actor: APIActor or UserActor or UnauthenticatedUserActor or 9 more`

      - `APIActor object`

        - `type: optional "api_actor"`

          default: api_actor

        - `api_key_id: string`

        - `ip_address: string`

        - `user_agent: string`

      - `UserActor object`

        - `type: optional "user_actor"`

          default: user_actor

        - `email_address: string`

          format: email

        - `ip_address: string`

        - `user_agent: string`

        - `user_id: string`

      - `UnauthenticatedUserActor object`

        - `type: optional "unauthenticated_user_actor"`

          default: unauthenticated_user_actor

        - `ip_address: string`

        - `user_agent: string`

        - `unauthenticated_email_address: optional string or null`

          format: email

      - `AnthropicActor object`

        - `type: optional "anthropic_actor"`

          default: anthropic_actor

        - `email_address: optional string or null`

          format: email

      - `SystemActor object`

        Automated background processing performed by Anthropic systems, acting
        without a user or customer credential.

        - `type: optional "system_actor"`

          default: system_actor

        - `service: optional string or null`

          Name of the automated process that performed the action, when known.

      - `AgentActor object`

        An agent acting under its own identity rather than a user's.

        - `type: optional "agent_actor"`

          default: agent_actor

        - `agent_id: string`

          The agent's ID, such as "cagt_01HX...".

      - `AdminAPIKeyActor object`

        - `type: optional "admin_api_key_actor"`

          default: admin_api_key_actor

        - `admin_api_key_id: string`

        - `ip_address: string`

        - `user_agent: string`

      - `ServiceAccountActor object`

        - `type: optional "service_account_actor"`

          default: service_account_actor

        - `ip_address: string`

        - `service_account_id: string`

        - `user_agent: string`

      - `ScimDirectorySyncActor object`

        - `type: optional "scim_directory_sync_actor"`

          default: scim_directory_sync_actor

        - `directory_id: string`

        - `workos_event_id: string`

        - `idp_connection_type: optional string or null`

      - `FederatedIdentityActor object`

        A federated external workload authenticated via a verified OIDC token.

        Carries the verified issuer, subject, and audience claims from the
        presented JWT.

        - `type: optional "federated_identity_actor"`

          default: federated_identity_actor

        - `issuer: string`

        - `subject: string`

        - `audience: optional array of string`

        - `ip_address: optional string or null`

        - `user_agent: optional string or null`

      - `FederatedActor object`

        An external identity asserted by a trusted provider — a cloud-provider
        gateway or a customer-registered federation issuer — acting without an
        Anthropic-provisioned account or service account.

        - `type: optional "federated_actor"`

          default: federated_actor

        - `provider: Aws or Azure or Gcp or Oidc`

          - `Aws object`

            Asserting party: the AWS account the organization is bound to.

            - `type: optional "aws"`

              default: aws

            - `account_id: string`

            - `signed_principal: string`

              The AWS-signed ARN of the IAM principal that requested the token.

          - `Azure object`

            Asserting party: the Azure subscription the organization is bound to.

            - `type: optional "azure"`

              default: azure

            - `subscription_id: string`

          - `Gcp object`

            Asserting party: the GCP project the organization is bound to.

            - `type: optional "gcp"`

              default: gcp

            - `project_number: string`

          - `Oidc object`

            Asserting party: a customer-registered OIDC federation issuer.

            - `type: optional "oidc"`

              default: oidc

            - `issuer: optional string or null`

              The federation issuer's URL. Null when the presented credential failed verification.

        - `ip_address: optional string or null`

        - `subject: optional string or null`

          The provider's verified identifier for the caller; its form depends on the provider.

        - `user_agent: optional string or null`

      - `AttestedDeviceActor object`

        An attested mobile device authenticated via Apple App Attest.

        - `type: optional "attested_device_actor"`

          default: attested_device_actor

        - `external_client_id: string`

        - `kid_hash: string`

        - `ip_address: optional string or null`

        - `user_agent: optional string or null`

    - `credential_id: string`

      The credential the member submitted, e.g. "apc_01HX...".

    - `link_id: string`

      The provisioning link's identifier.

    - `profile_id: string`

      The agent proxy profile the credential belonged to, e.g. "capp_01HX...".

    - `rule_id: string`

      The disabled rule that was deleted alongside the credential, e.g. "apr_01HX...".

    - `submitted_by_user_id: string`

      The tagged account ID of the user who originally submitted the credential, e.g. "user_01HX...".

    - `id: optional string`

      Unique identifier for the activity, e.g. "activity_abcd1234".

    - `created_at: optional string`

      When this activity occurred.

      format: date-time

    - `organization_id: optional string or null`

      ID of the organization this activity is associated with.

    - `organization_uuid: optional string or null`

      Organization UUID where the activity occurred. Null when the activity is not tied to an organization (for example, login and logout events or calls to the Compliance API).
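
    Because this activity involves two people, an audit record should keep them apart: `actor` is the owner who rejected the credential, and `submitted_by_user_id` is the teammate who submitted it. A minimal sketch, assuming a parsed activity; the type name, the helper `toRejectionRecord`, and its output shape are hypothetical.

    ```typescript
    // Hypothetical subset of the activity's fields.
    interface CredentialRejected {
      actor: { type?: string; user_id?: string };
      credential_id: string;
      link_id: string;
      rule_id: string;
      submitted_by_user_id: string;
    }

    // Hypothetical helper that separates the rejecting owner from the submitter.
    function toRejectionRecord(a: CredentialRejected) {
      return {
        // Of the actor variants, only `UserActor` has `user_id`; others map to null.
        rejectedBy: a.actor.user_id ?? null,
        submittedBy: a.submitted_by_user_id,
        // The credential and its disabled rule were deleted; the link was revoked.
        deletedIds: [a.credential_id, a.rule_id],
        revokedLinkId: a.link_id,
      };
    }
    ```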

  - `CcrAgentProxyProvisioningLinkEnabled object`

    An organization owner enabled a credential that a teammate submitted via an agent proxy provisioning link: the disabled rule created at submission was switched to enforce, so the credential now takes traffic. The actor is the owner; the submitter is the actor on the prior `ccr_agent_proxy_provisioning_link_submitted` event.

    - `type: optional "ccr_agent_proxy_provisioning_link_enabled"`

      default: ccr_agent_proxy_provisioning_link_enabled

    - `actor: APIActor or UserActor or UnauthenticatedUserActor or 9 more`

      - `APIActor object`

        - `type: optional "api_actor"`

          default: api_actor

        - `api_key_id: string`

        - `ip_address: string`

        - `user_agent: string`

      - `UserActor object`

        - `type: optional "user_actor"`

          default: user_actor

        - `email_address: string`

          format: email

        - `ip_address: string`

        - `user_agent: string`

        - `user_id: string`

      - `UnauthenticatedUserActor object`

        - `type: optional "unauthenticated_user_actor"`

          default: unauthenticated_user_actor

        - `ip_address: string`

        - `user_agent: string`

        - `unauthenticated_email_address: optional string or null`

          format: email

      - `AnthropicActor object`

        - `type: optional "anthropic_actor"`

          default: anthropic_actor

        - `email_address: optional string or null`

          format: email

      - `SystemActor object`

        Automated background processing performed by Anthropic systems, acting
        without a user or customer credential.

        - `type: optional "system_actor"`

          default: system_actor

        - `service: optional string or null`

          Name of the automated process that performed the action, when known.

      - `AgentActor object`

        An agent acting under its own identity rather than a user's.

        - `type: optional "agent_actor"`

          default: agent_actor

        - `agent_id: string`

          The agent's ID, such as "cagt_01HX...".

      - `AdminAPIKeyActor object`

        - `type: optional "admin_api_key_actor"`

          default: admin_api_key_actor

        - `admin_api_key_id: string`

        - `ip_address: string`

        - `user_agent: string`

      - `ServiceAccountActor object`

        - `type: optional "service_account_actor"`

          default: service_account_actor

        - `ip_address: string`

        - `service_account_id: string`

        - `user_agent: string`

      - `ScimDirectorySyncActor object`

        - `type: optional "scim_directory_sync_actor"`

          default: scim_directory_sync_actor

        - `directory_id: string`

        - `workos_event_id: string`

        - `idp_connection_type: optional string or null`

      - `FederatedIdentityActor object`

        A federated external workload authenticated via a verified OIDC token.

        Carries the verified issuer, subject, and audience claims from the
        presented JWT.

        - `type: optional "federated_identity_actor"`

          default: federated_identity_actor

        - `issuer: string`

        - `subject: string`

        - `audience: optional array of string`

        - `ip_address: optional string or null`

        - `user_agent: optional string or null`

      - `FederatedActor object`

        An external identity asserted by a trusted provider — a cloud-provider
        gateway or a customer-registered federation issuer — acting without an
        Anthropic-provisioned account or service account.

        - `type: optional "federated_actor"`

          default: federated_actor

        - `provider: Aws or Azure or Gcp or Oidc`

          - `Aws object`

            Asserting party: the AWS account the organization is bound to.

            - `type: optional "aws"`

              default: aws

            - `account_id: string`

            - `signed_principal: string`

              The AWS-signed ARN of the IAM principal that requested the token.

          - `Azure object`

            Asserting party: the Azure subscription the organization is bound to.

            - `type: optional "azure"`

              default: azure

            - `subscription_id: string`

          - `Gcp object`

            Asserting party: the GCP project the organization is bound to.

            - `type: optional "gcp"`

              default: gcp

            - `project_number: string`

          - `Oidc object`

            Asserting party: a customer-registered OIDC federation issuer.

            - `type: optional "oidc"`

              default: oidc

            - `issuer: optional string or null`

              The federation issuer's URL. Null when the presented credential failed verification.

        - `ip_address: optional string or null`

        - `subject: optional string or null`

          The provider's verified identifier for the caller; its form depends on the provider.

        - `user_agent: optional string or null`

      - `AttestedDeviceActor object`

        An attested mobile device authenticated via Apple App Attest.

        - `type: optional "attested_device_actor"`

          default: attested_device_actor

        - `external_client_id: string`

        - `kid_hash: string`

        - `ip_address: optional string or null`

        - `user_agent: optional string or null`

    - `credential_id: string`

      The credential the member submitted, e.g. "apc_01HX...".

    - `link_id: string`

      The provisioning link's identifier.

    - `profile_id: string`

      The agent proxy profile the credential belongs to, e.g. "capp_01HX...".

    - `rule_id: string`

      The rule that was switched to enforce, e.g. "apr_01HX...".

    - `id: optional string`

      Unique identifier for the activity, e.g. "activity_abcd1234".

    - `created_at: optional string`

      When this activity occurred.

      format: date-time

    - `organization_id: optional string or null`

      ID of the organization this activity is associated with.

    - `organization_uuid: optional string or null`

      Organization UUID where the activity occurred. Null when the activity is not tied to an organization (for example, login and logout events or calls to the Compliance API).
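
    This activity does not name the submitter, so finding them means looking up the prior submission event. A minimal sketch, assuming the `ccr_agent_proxy_provisioning_link_submitted` event carries the same `link_id` and is present in the activities already fetched; the type name and the helper `findSubmitter` are hypothetical.

    ```typescript
    // Hypothetical subset of the fields read from each activity.
    interface LinkActivity {
      type?: string;
      link_id?: string; // Assumption: the submitted event includes `link_id`.
      actor: { user_id?: string };
    }

    // Hypothetical helper. Returns the submitter's user ID, or null if the
    // submission event is not in `activities` or its actor has no `user_id`.
    function findSubmitter(linkId: string, activities: LinkActivity[]): string | null {
      const submitted = activities.find(
        (a) => a.type === "ccr_agent_proxy_provisioning_link_submitted" && a.link_id === linkId,
      );
      return submitted?.actor.user_id ?? null;
    }
    ```

    The submission may be on a different page than the enable event, so collect all relevant pages before joining them.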

  - `CcrAgentProxyProvisioningLinkGenerated object`

    An organization owner generated a one-time agent proxy credential provisioning link so a teammate can submit a credential into the target agent proxy profile without holding the owner role.

    - `type: optional "ccr_agent_proxy_provisioning_link_generated"`

      default: ccr_agent_proxy_provisioning_link_generated

    - `actor: APIActor or UserActor or UnauthenticatedUserActor or 9 more`

      - `APIActor object`

        - `type: optional "api_actor"`

          default: api_actor

        - `api_key_id: string`

        - `ip_address: string`

        - `user_agent: string`

      - `UserActor object`

        - `type: optional "user_actor"`

          default: user_actor

        - `email_address: string`

          format: email

        - `ip_address: string`

        - `user_agent: string`

        - `user_id: string`

      - `UnauthenticatedUserActor object`

        - `type: optional "unauthenticated_user_actor"`

          default: unauthenticated_user_actor

        - `ip_address: string`

        - `user_agent: string`

        - `unauthenticated_email_address: optional string or null`

          format: email

      - `AnthropicActor object`

        - `type: optional "anthropic_actor"`

          default: anthropic_actor

        - `email_address: optional string or null`

          format: email

      - `SystemActor object`

        Automated background processing performed by Anthropic systems, acting
        without a user or customer credential.

        - `type: optional "system_actor"`

          default: system_actor

        - `service: optional string or null`

          Name of the automated process that performed the action, when known.

      - `AgentActor object`

        An agent acting under its own identity rather than a user's.

        - `type: optional "agent_actor"`

          default: agent_actor

        - `agent_id: string`

          The agent's ID, such as "cagt_01HX...".

      - `AdminAPIKeyActor object`

        - `type: optional "admin_api_key_actor"`

          default: admin_api_key_actor

        - `admin_api_key_id: string`

        - `ip_address: string`

        - `user_agent: string`

      - `ServiceAccountActor object`

        - `type: optional "service_account_actor"`

          default: service_account_actor

        - `ip_address: string`

        - `service_account_id: string`

        - `user_agent: string`

      - `ScimDirectorySyncActor object`

        - `type: optional "scim_directory_sync_actor"`

          default: scim_directory_sync_actor

        - `directory_id: string`

        - `workos_event_id: string`

        - `idp_connection_type: optional string or null`

      - `FederatedIdentityActor object`

        A federated external workload authenticated via a verified OIDC token.

        Carries the verified issuer, subject, and audience claims from the
        presented JWT.

        - `type: optional "federated_identity_actor"`

          default: federated_identity_actor

        - `issuer: string`

        - `subject: string`

        - `audience: optional array of string`

        - `ip_address: optional string or null`

        - `user_agent: optional string or null`

      - `FederatedActor object`

        An external identity asserted by a trusted provider — a cloud-provider
        gateway or a customer-registered federation issuer — acting without an
        Anthropic-provisioned account or service account.

        - `type: optional "federated_actor"`

          default: federated_actor

        - `provider: Aws or Azure or Gcp or Oidc`

          - `Aws object`

            Asserting party: the AWS account the organization is bound to.

            - `type: optional "aws"`

              default: aws

            - `account_id: string`

            - `signed_principal: string`

              The AWS-signed ARN of the IAM principal that requested the token.

          - `Azure object`

            Asserting party: the Azure subscription the organization is bound to.

            - `type: optional "azure"`

              default: azure

            - `subscription_id: string`

          - `Gcp object`

            Asserting party: the GCP project the organization is bound to.

            - `type: optional "gcp"`

              default: gcp

            - `project_number: string`

          - `Oidc object`

            Asserting party: a customer-registered OIDC federation issuer.

            - `type: optional "oidc"`

              default: oidc

            - `issuer: optional string or null`

              The federation issuer's URL. Null when the presented credential failed verification.

        - `ip_address: optional string or null`

        - `subject: optional string or null`

          The provider's verified identifier for the caller; its form depends on the provider.

        - `user_agent: optional string or null`

      - `AttestedDeviceActor object`

        An attested mobile device authenticated via Apple App Attest.

        - `type: optional "attested_device_actor"`

          default: attested_device_actor

        - `external_client_id: string`

        - `kid_hash: string`

        - `ip_address: optional string or null`

        - `user_agent: optional string or null`

    - `link_id: string`

      The provisioning link's identifier, for correlating activities only. Redeeming the link requires an organization member's session, so this identifier is not a bearer credential.

    - `profile_id: string`

      The agent proxy profile the submitted credential will be created in, e.g. "capp_01HX...".

    - `id: optional string`

      Unique identifier for the activity, e.g. "activity_abcd1234".

    - `created_at: optional string`

      When this activity occurred.

      format: date-time

    - `organization_id: optional string or null`

      ID of the organization this activity is associated with.

    - `organization_uuid: optional string or null`

      Organization UUID where the activity occurred. Null when the activity is not tied to an organization (for example, login and logout events or calls to the Compliance API).
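
The `provider` object on a federated actor carries different fields for each asserting party, so a consumer has to branch on its `type`. Here is a minimal sketch of that branching. The `describe_provider` helper, its label format, and the sample values are hypothetical. The schema marks `type` optional, so a missing `type` falls through to a generic label, and the helper treats a missing `issuer` the same as a null one.

```python
def describe_provider(provider: dict) -> str:
    """Hypothetical helper: build a one-line label for a `provider` object."""
    # The schema marks `type` optional, so it is read with `.get`.
    kind = provider.get("type")
    if kind == "aws":
        return f"aws:{provider['account_id']} as {provider['signed_principal']}"
    if kind == "azure":
        return f"azure:{provider['subscription_id']}"
    if kind == "gcp":
        return f"gcp:{provider['project_number']}"
    if kind == "oidc":
        # A null issuer means the presented credential failed verification.
        # This helper gives an absent issuer the same label.
        issuer = provider.get("issuer")
        return f"oidc:{issuer}" if issuer else "oidc:unverified"
    # Fall back to a generic label for any type not handled above.
    return f"unknown:{kind}"


# Hypothetical sample values.
print(describe_provider({"type": "gcp", "project_number": "123456"}))  # gcp:123456
print(describe_provider({"type": "oidc", "issuer": None}))  # oidc:unverified
```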

  - `CcrAgentProxyProvisioningLinkRevoked object`

    An organization owner revoked an unfilled agent proxy provisioning link.

    - `type: optional "ccr_agent_proxy_provisioning_link_revoked"`

      default: ccr_agent_proxy_provisioning_link_revoked

    - `actor: APIActor or UserActor or UnauthenticatedUserActor or 9 more`

      - `APIActor object`

        - `type: optional "api_actor"`

          default: api_actor

        - `api_key_id: string`

        - `ip_address: string`

        - `user_agent: string`

      - `UserActor object`

        - `type: optional "user_actor"`

          default: user_actor

        - `email_address: string`

          format: email

        - `ip_address: string`

        - `user_agent: string`

        - `user_id: string`

      - `UnauthenticatedUserActor object`

        - `type: optional "unauthenticated_user_actor"`

          default: unauthenticated_user_actor

        - `ip_address: string`

        - `user_agent: string`

        - `unauthenticated_email_address: optional string or null`

          format: email

      - `AnthropicActor object`

        - `type: optional "anthropic_actor"`

          default: anthropic_actor

        - `email_address: optional string or null`

          format: email

      - `SystemActor object`

        Automated background processing performed by Anthropic systems, acting
        without a user or customer credential.

        - `type: optional "system_actor"`

          default: system_actor

        - `service: optional string or null`

          Name of the automated process that performed the action, when known.

      - `AgentActor object`

        An agent acting under its own identity rather than a user's.

        - `type: optional "agent_actor"`

          default: agent_actor

        - `agent_id: string`

          The agent's ID, such as "cagt_01HX...".

      - `AdminAPIKeyActor object`

        - `type: optional "admin_api_key_actor"`

          default: admin_api_key_actor

        - `admin_api_key_id: string`

        - `ip_address: string`

        - `user_agent: string`

      - `ServiceAccountActor object`

        - `type: optional "service_account_actor"`

          default: service_account_actor

        - `ip_address: string`

        - `service_account_id: string`

        - `user_agent: string`

      - `ScimDirectorySyncActor object`

        - `type: optional "scim_directory_sync_actor"`

          default: scim_directory_sync_actor

        - `directory_id: string`

        - `workos_event_id: string`

        - `idp_connection_type: optional string or null`

      - `FederatedIdentityActor object`

        A federated external workload authenticated via a verified OIDC token.

        Carries the verified issuer, subject, and audience claims from the
        presented JWT.

        - `type: optional "federated_identity_actor"`

          default: federated_identity_actor

        - `issuer: string`

        - `subject: string`

        - `audience: optional array of string`

        - `ip_address: optional string or null`

        - `user_agent: optional string or null`

      - `FederatedActor object`

        An external identity asserted by a trusted provider — a cloud-provider
        gateway or a customer-registered federation issuer — acting without an
        Anthropic-provisioned account or service account.

        - `type: optional "federated_actor"`

          default: federated_actor

        - `provider: Aws or Azure or Gcp or Oidc`

          - `Aws object`

            Asserting party: the AWS account the organization is bound to.

            - `type: optional "aws"`

              default: aws

            - `account_id: string`

            - `signed_principal: string`

              The AWS-signed ARN of the IAM principal that requested the token.

          - `Azure object`

            Asserting party: the Azure subscription the organization is bound to.

            - `type: optional "azure"`

              default: azure

            - `subscription_id: string`

          - `Gcp object`

            Asserting party: the GCP project the organization is bound to.

            - `type: optional "gcp"`

              default: gcp

            - `project_number: string`

          - `Oidc object`

            Asserting party: a customer-registered OIDC federation issuer.

            - `type: optional "oidc"`

              default: oidc

            - `issuer: optional string or null`

              The federation issuer's URL. Null when the presented credential failed verification.

        - `ip_address: optional string or null`

        - `subject: optional string or null`

          The provider's verified identifier for the caller; its form depends on the provider.

        - `user_agent: optional string or null`

      - `AttestedDeviceActor object`

        An attested mobile device authenticated via Apple App Attest.

        - `type: optional "attested_device_actor"`

          default: attested_device_actor

        - `external_client_id: string`

        - `kid_hash: string`

        - `ip_address: optional string or null`

        - `user_agent: optional string or null`

    - `link_id: string`

      The provisioning link's identifier.

    - `profile_id: string`

      The agent proxy profile the link targeted, e.g. "capp_01HX...".

    - `id: optional string`

      Unique identifier for the activity, e.g. "activity_abcd1234".

    - `created_at: optional string`

      When this activity occurred.

      format: date-time

    - `organization_id: optional string or null`

      ID of the organization this activity is associated with.

    - `organization_uuid: optional string or null`

      Organization UUID where the activity occurred. Null when the activity is not tied to an organization (for example, login and logout events or calls to the Compliance API).
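
The `actor` field is a union of twelve shapes, and the fields that identify the caller vary between them. One way to reduce them to a single label is sketched here. The type strings and field names come from the schema above; the choice of which field best identifies each actor, the `actor_label` helper, and the sample values are the example's own.

```python
# The field this example picks as the identifier for each actor type.
# `anthropic_actor` is left out because its `email_address` is always null.
ACTOR_ID_FIELD = {
    "api_actor": "api_key_id",
    "user_actor": "user_id",
    "unauthenticated_user_actor": "unauthenticated_email_address",
    "system_actor": "service",
    "agent_actor": "agent_id",
    "admin_api_key_actor": "admin_api_key_id",
    "service_account_actor": "service_account_id",
    "scim_directory_sync_actor": "directory_id",
    "federated_identity_actor": "subject",
    "federated_actor": "subject",
    "attested_device_actor": "external_client_id",
}


def actor_label(actor: dict) -> str:
    """Hypothetical helper: return "type:identifier", or only the type."""
    kind = actor.get("type", "unknown")
    field = ACTOR_ID_FIELD.get(kind)
    # Some identifier fields are optional or nullable, so the value can be missing.
    value = actor.get(field) if field else None
    return f"{kind}:{value}" if value else kind


# Hypothetical sample values.
print(actor_label({"type": "user_actor", "user_id": "u1"}))  # user_actor:u1
print(actor_label({"type": "system_actor", "service": None}))  # system_actor
```

A lookup table keeps the mapping in one place, and an actor type missing from the table still produces a usable label.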

  - `CcrAgentProxyProvisioningLinkSubmitted object`

    A teammate submitted a credential via an agent proxy provisioning link. The submission creates the credential and a disabled rule; the credential takes traffic only after an organization owner enables it. This event records the link's part of the lifecycle; the credential's creation also emits `ccr_agent_proxy_credential_created`.

    - `type: optional "ccr_agent_proxy_provisioning_link_submitted"`

      default: ccr_agent_proxy_provisioning_link_submitted

    - `actor: APIActor or UserActor or UnauthenticatedUserActor or 9 more`

      - `APIActor object`

        - `type: optional "api_actor"`

          default: api_actor

        - `api_key_id: string`

        - `ip_address: string`

        - `user_agent: string`

      - `UserActor object`

        - `type: optional "user_actor"`

          default: user_actor

        - `email_address: string`

          format: email

        - `ip_address: string`

        - `user_agent: string`

        - `user_id: string`

      - `UnauthenticatedUserActor object`

        - `type: optional "unauthenticated_user_actor"`

          default: unauthenticated_user_actor

        - `ip_address: string`

        - `user_agent: string`

        - `unauthenticated_email_address: optional string or null`

          format: email

      - `AnthropicActor object`

        - `type: optional "anthropic_actor"`

          default: anthropic_actor

        - `email_address: optional string or null`

          format: email

      - `SystemActor object`

        Automated background processing performed by Anthropic systems, acting
        without a user or customer credential.

        - `type: optional "system_actor"`

          default: system_actor

        - `service: optional string or null`

          Name of the automated process that performed the action, when known.

      - `AgentActor object`

        An agent acting under its own identity rather than a user's.

        - `type: optional "agent_actor"`

          default: agent_actor

        - `agent_id: string`

          The agent's ID, such as "cagt_01HX...".

      - `AdminAPIKeyActor object`

        - `type: optional "admin_api_key_actor"`

          default: admin_api_key_actor

        - `admin_api_key_id: string`

        - `ip_address: string`

        - `user_agent: string`

      - `ServiceAccountActor object`

        - `type: optional "service_account_actor"`

          default: service_account_actor

        - `ip_address: string`

        - `service_account_id: string`

        - `user_agent: string`

      - `ScimDirectorySyncActor object`

        - `type: optional "scim_directory_sync_actor"`

          default: scim_directory_sync_actor

        - `directory_id: string`

        - `workos_event_id: string`

        - `idp_connection_type: optional string or null`

      - `FederatedIdentityActor object`

        A federated external workload authenticated via a verified OIDC token.

        Carries the verified issuer, subject, and audience claims from the
        presented JWT.

        - `type: optional "federated_identity_actor"`

          default: federated_identity_actor

        - `issuer: string`

        - `subject: string`

        - `audience: optional array of string`

        - `ip_address: optional string or null`

        - `user_agent: optional string or null`

      - `FederatedActor object`

        An external identity asserted by a trusted provider — a cloud-provider
        gateway or a customer-registered federation issuer — acting without an
        Anthropic-provisioned account or service account.

        - `type: optional "federated_actor"`

          default: federated_actor

        - `provider: Aws or Azure or Gcp or Oidc`

          - `Aws object`

            Asserting party: the AWS account the organization is bound to.

            - `type: optional "aws"`

              default: aws

            - `account_id: string`

            - `signed_principal: string`

              The AWS-signed ARN of the IAM principal that requested the token.

          - `Azure object`

            Asserting party: the Azure subscription the organization is bound to.

            - `type: optional "azure"`

              default: azure

            - `subscription_id: string`

          - `Gcp object`

            Asserting party: the GCP project the organization is bound to.

            - `type: optional "gcp"`

              default: gcp

            - `project_number: string`

          - `Oidc object`

            Asserting party: a customer-registered OIDC federation issuer.

            - `type: optional "oidc"`

              default: oidc

            - `issuer: optional string or null`

              The federation issuer's URL. Null when the presented credential failed verification.

        - `ip_address: optional string or null`

        - `subject: optional string or null`

          The provider's verified identifier for the caller; its form depends on the provider.

        - `user_agent: optional string or null`

      - `AttestedDeviceActor object`

        An attested mobile device authenticated via Apple App Attest.

        - `type: optional "attested_device_actor"`

          default: attested_device_actor

        - `external_client_id: string`

        - `kid_hash: string`

        - `ip_address: optional string or null`

        - `user_agent: optional string or null`

    - `credential_id: string`

      The credential that was created, e.g. "apc_01HX...".

    - `credential_type: string`

      The kind of credential, e.g. "bearer" or "basic".

    - `link_id: string`

      The provisioning link's identifier.

    - `profile_id: string`

      The agent proxy profile the credential was created in, e.g. "capp_01HX...".

    - `id: optional string`

      Unique identifier for the activity, e.g. "activity_abcd1234".

    - `created_at: optional string`

      When this activity occurred.

      format: date-time

    - `host_constraint: optional array of string`

      The host name patterns the credential may be sent to.

    - `organization_id: optional string or null`

      ID of the organization this activity is associated with.

    - `organization_uuid: optional string or null`

      Organization UUID where the activity occurred. Null when the activity is not tied to an organization (for example, login and logout events or calls to the Compliance API).
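
Because a link submission emits both this activity and `ccr_agent_proxy_credential_created`, a report can join the two to tell link-provisioned credentials from the rest. This is a minimal sketch, assuming the credential-created activity also carries a `credential_id` field; the helper name and sample IDs are hypothetical.

```python
SUBMITTED = "ccr_agent_proxy_provisioning_link_submitted"
CREATED = "ccr_agent_proxy_credential_created"


def credential_origins(activities: list) -> dict:
    """Hypothetical helper: map each created credential to its link_id, or None."""
    # First pass: record which link each submitted credential came through.
    link_by_credential = {
        a["credential_id"]: a["link_id"]
        for a in activities
        if a.get("type") == SUBMITTED
    }
    # Second pass: look up every created credential.
    # Assumption: the created activity exposes `credential_id`.
    return {
        a["credential_id"]: link_by_credential.get(a["credential_id"])
        for a in activities
        if a.get("type") == CREATED
    }


# Hypothetical sample activities, trimmed to the fields used above.
sample = [
    {"type": CREATED, "credential_id": "cred-1"},
    {"type": SUBMITTED, "credential_id": "cred-1", "link_id": "link-1"},
    {"type": CREATED, "credential_id": "cred-2"},
]
print(credential_origins(sample))  # {'cred-1': 'link-1', 'cred-2': None}
```

The two passes make the result independent of the order of the activities. Collect all pages before joining, since the two activities may not land on the same page.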

  - `CcrAgentProxyRuleCreated object`

    An agent proxy rule was created. A rule decides what happens to a session's outbound requests that match it.

    - `type: optional "ccr_agent_proxy_rule_created"`

      default: ccr_agent_proxy_rule_created

    - `action: "allow" or "deny" or "require_approval" or "unspecified"`

      What the rule does with a matching request.

      - `"allow"`

      - `"deny"`

      - `"require_approval"`

      - `"unspecified"`

    - `actor: APIActor or UserActor or UnauthenticatedUserActor or 9 more`

      - `APIActor object`

        - `type: optional "api_actor"`

          default: api_actor

        - `api_key_id: string`

        - `ip_address: string`

        - `user_agent: string`

      - `UserActor object`

        - `type: optional "user_actor"`

          default: user_actor

        - `email_address: string`

          format: email

        - `ip_address: string`

        - `user_agent: string`

        - `user_id: string`

      - `UnauthenticatedUserActor object`

        - `type: optional "unauthenticated_user_actor"`

          default: unauthenticated_user_actor

        - `ip_address: string`

        - `user_agent: string`

        - `unauthenticated_email_address: optional string or null`

          format: email

      - `AnthropicActor object`

        - `type: optional "anthropic_actor"`

          default: anthropic_actor

        - `email_address: optional string or null`

          format: email

      - `SystemActor object`

        Automated background processing performed by Anthropic systems, acting
        without a user or customer credential.

        - `type: optional "system_actor"`

          default: system_actor

        - `service: optional string or null`

          Name of the automated process that performed the action, when known.

      - `AgentActor object`

        An agent acting under its own identity rather than a user's.

        - `type: optional "agent_actor"`

          default: agent_actor

        - `agent_id: string`

          The agent's ID, such as "cagt_01HX...".

      - `AdminAPIKeyActor object`

        - `type: optional "admin_api_key_actor"`

          default: admin_api_key_actor

        - `admin_api_key_id: string`

        - `ip_address: string`

        - `user_agent: string`

      - `ServiceAccountActor object`

        - `type: optional "service_account_actor"`

          default: service_account_actor

        - `ip_address: string`

        - `service_account_id: string`

        - `user_agent: string`

      - `ScimDirectorySyncActor object`

        - `type: optional "scim_directory_sync_actor"`

          default: scim_directory_sync_actor

        - `directory_id: string`

        - `workos_event_id: string`

        - `idp_connection_type: optional string or null`

      - `FederatedIdentityActor object`

        A federated external workload authenticated via a verified OIDC token.

        Carries the verified issuer, subject, and audience claims from the
        presented JWT.

        - `type: optional "federated_identity_actor"`

          default: federated_identity_actor

        - `issuer: string`

        - `subject: string`

        - `audience: optional array of string`

        - `ip_address: optional string or null`

        - `user_agent: optional string or null`

      - `FederatedActor object`

        An external identity asserted by a trusted provider — a cloud-provider
        gateway or a customer-registered federation issuer — acting without an
        Anthropic-provisioned account or service account.

        - `type: optional "federated_actor"`

          default: federated_actor

        - `provider: Aws or Azure or Gcp or Oidc`

          - `Aws object`

            Asserting party: the AWS account the organization is bound to.

            - `type: optional "aws"`

              default: aws

            - `account_id: string`

            - `signed_principal: string`

              The AWS-signed ARN of the IAM principal that requested the token.

          - `Azure object`

            Asserting party: the Azure subscription the organization is bound to.

            - `type: optional "azure"`

              default: azure

            - `subscription_id: string`

          - `Gcp object`

            Asserting party: the GCP project the organization is bound to.

            - `type: optional "gcp"`

              default: gcp

            - `project_number: string`

          - `Oidc object`

            Asserting party: a customer-registered OIDC federation issuer.

            - `type: optional "oidc"`

              default: oidc

            - `issuer: optional string or null`

              The federation issuer's URL. Null when the presented credential failed verification.

        - `ip_address: optional string or null`

        - `subject: optional string or null`

          The provider's verified identifier for the caller; its form depends on the provider.

        - `user_agent: optional string or null`

      - `AttestedDeviceActor object`

        An attested mobile device authenticated via Apple App Attest.

        - `type: optional "attested_device_actor"`

          default: attested_device_actor

        - `external_client_id: string`

        - `kid_hash: string`

        - `ip_address: optional string or null`

        - `user_agent: optional string or null`

    - `has_condition: boolean`

      Whether the rule has a custom condition expression that narrows the requests it matches beyond the host name patterns, ports, methods, and paths.

    - `hosts_truncated: boolean`

      Whether `hosts` was capped and omits some of the configured host name patterns.

    - `injects_credential: boolean`

      Whether the rule adds a managed credential to the requests it allows.

    - `mode: "disabled" or "enforce" or "shadow" or "unspecified"`

      Whether the rule is enforced (`enforce`), only observed (`shadow`), or switched off (`disabled`).

      - `"disabled"`

      - `"enforce"`

      - `"shadow"`

      - `"unspecified"`

    - `path_pattern_count: number`

      How many request path patterns (prefixes or regular expressions) narrow the requests the rule matches; 0 when the rule matches every path.

    - `ports_truncated: boolean`

      Whether `ports` was capped and omits some of the configured ports.

    - `priority: number`

      The rule's position in the evaluation order of the profile's rules: a lower number is evaluated first, and the first matching rule decides the request.

    - `profile_id: string`

      The agent proxy profile the rule belongs to, e.g. "capp_01HX...".

    - `protocol: "http" or "mysql" or "postgres" or 3 more`

      The kind of connection the rule applies to.

      - `"http"`

      - `"mysql"`

      - `"postgres"`

      - `"ssh"`

      - `"tcp"`

      - `"unspecified"`

    - `rule_id: string`

      The rule that was created, e.g. "apr_01HX...".

    - `id: optional string`

      Unique identifier for the activity, e.g. "activity_abcd1234".

    - `created_at: optional string`

      When this activity occurred.

      format: date-time

    - `hosts: optional array of string`

      The host name patterns the rule matches, in canonical form (lowercase, internationalized names in their ASCII encoding), e.g. "api.example.com" or "*.example.com". At most 100 entries are included; `hosts_truncated` indicates when the configured set is larger.

    - `injected_credential_id: optional string or null`

      The managed credential the rule adds to the requests it allows, e.g. "apc_01HX...". Unset when the rule adds none.

    - `methods: optional array of string`

      The HTTP methods the rule matches, e.g. `GET`. Empty when the rule matches every method.

    - `mutation_kinds: optional array of "inject_credential" or "route_to" or "set_header" or 2 more`

      The kinds of change the rule makes to the requests it allows, each listed once.

      - `"inject_credential"`

      - `"route_to"`

      - `"set_header"`

      - `"strip_header"`

      - `"unspecified"`

    - `organization_id: optional string or null`

      ID of the organization this activity is associated with.

    - `organization_uuid: optional string or null`

      Organization UUID where the activity occurred. Null when the activity is not tied to an organization (for example, login and logout events or calls to the Compliance API).

    - `ports: optional array of number`

      The TCP ports the rule matches, e.g. 443. At most 100 entries are included; `ports_truncated` indicates when the configured set is larger.

    - `route_to_destination_id: optional string or null`

      The configured destination the rule sends allowed requests to instead of the host they name, e.g. "apd_01HX...". Unset when the rule reroutes nothing.
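
The lowest-priority-first, first-match evaluation can be approximated from these fields, but only partly: the activity omits the path patterns and the condition expression, and it may truncate `hosts` and `ports`. The sketch below returns `"unknown"` when those gaps could change the outcome, or when a rule records no `hosts`. It is not the proxy's matcher. Empty `ports` match every port, and `shadow` rules are only observed while `disabled` rules are switched off. The helper names and sample rules are hypothetical.

```python
from typing import Optional


def canonical_host(host: str) -> str:
    """Lowercase the host and ASCII-encode internationalized names."""
    return host.lower().encode("idna").decode("ascii")


def decide(rules: list, host: str, port: int, method: str) -> Optional[str]:
    """Hypothetical helper: estimate the action for one HTTP request."""
    host = canonical_host(host)
    for rule in sorted(rules, key=lambda r: r["priority"]):  # lowest first
        # Shadow rules are only observed; disabled rules are switched off.
        if rule["mode"] != "enforce" or rule["protocol"] != "http":
            continue
        methods = rule.get("methods") or []
        if methods and method not in methods:  # empty means every method
            continue
        hosts = rule.get("hosts") or []
        ports = rule.get("ports") or []
        host_ok = any(
            host == p or (p.startswith("*.") and host.endswith(p[1:]))
            for p in hosts
        )
        # This helper returns "unknown" for the bare domain of a "*." pattern.
        bare = any(p == f"*.{host}" for p in hosts)
        port_ok = not ports or port in ports  # empty means every port
        # A miss only rules the rule out when the list is recorded and complete.
        if hosts and not host_ok and not bare and not rule["hosts_truncated"]:
            continue
        if not port_ok and not rule["ports_truncated"]:
            continue
        # The rule may match; it is certain only if nothing hidden affects it.
        hidden = rule["has_condition"] or rule["path_pattern_count"] > 0
        return rule["action"] if host_ok and port_ok and not hidden else "unknown"
    return None  # no recorded rule matches


# Hypothetical sample rules, trimmed to the fields used above.
BASE = {
    "mode": "enforce",
    "protocol": "http",
    "ports": [443],
    "hosts_truncated": False,
    "ports_truncated": False,
    "has_condition": False,
    "path_pattern_count": 0,
}
rules = [
    {**BASE, "priority": 20, "action": "allow", "hosts": ["*.example.com"]},
    {**BASE, "priority": 10, "action": "deny", "hosts": ["api.example.com"],
     "methods": ["DELETE"]},
]
print(decide(rules, "API.example.com", 443, "DELETE"))  # deny
print(decide(rules, "API.example.com", 443, "GET"))  # allow
```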

  - `CcrAgentProxyRuleDeleted object`

    An agent proxy rule was deleted.

    - `type: optional "ccr_agent_proxy_rule_deleted"`

      default: ccr_agent_proxy_rule_deleted

    - `actor: APIActor or UserActor or UnauthenticatedUserActor or 9 more`

      - `APIActor object`

        - `type: optional "api_actor"`

          default: api_actor

        - `api_key_id: string`

        - `ip_address: string`

        - `user_agent: string`

      - `UserActor object`

        - `type: optional "user_actor"`

          default: user_actor

        - `email_address: string`

          format: email

        - `ip_address: string`

        - `user_agent: string`

        - `user_id: string`

      - `UnauthenticatedUserActor object`

        - `type: optional "unauthenticated_user_actor"`

          default: unauthenticated_user_actor

        - `ip_address: string`

        - `user_agent: string`

        - `unauthenticated_email_address: optional string or null`

          format: email

      - `AnthropicActor object`

        - `type: optional "anthropic_actor"`

          default: anthropic_actor

        - `email_address: optional string or null`

          format: email

      - `SystemActor object`

        Automated background processing performed by Anthropic systems, acting
        without a user or customer credential.

        - `type: optional "system_actor"`

          default: system_actor

        - `service: optional string or null`

          Name of the automated process that performed the action, when known.

      - `AgentActor object`

        An agent acting under its own identity rather than a user's.

        - `type: optional "agent_actor"`

          default: agent_actor

        - `agent_id: string`

          The agent's ID, such as "cagt_01HX...".

      - `AdminAPIKeyActor object`

        - `type: optional "admin_api_key_actor"`

          default: admin_api_key_actor

        - `admin_api_key_id: string`

        - `ip_address: string`

        - `user_agent: string`

      - `ServiceAccountActor object`

        - `type: optional "service_account_actor"`

          default: service_account_actor

        - `ip_address: string`

        - `service_account_id: string`

        - `user_agent: string`

      - `ScimDirectorySyncActor object`

        - `type: optional "scim_directory_sync_actor"`

          default: scim_directory_sync_actor

        - `directory_id: string`

        - `workos_event_id: string`

        - `idp_connection_type: optional string or null`

      - `FederatedIdentityActor object`

        A federated external workload authenticated via a verified OIDC token.

        Carries the verified issuer, subject, and audience claims from the
        presented JWT.

        - `type: optional "federated_identity_actor"`

          default: federated_identity_actor

        - `issuer: string`

        - `subject: string`

        - `audience: optional array of string`

        - `ip_address: optional string or null`

        - `user_agent: optional string or null`

      - `FederatedActor object`

        An external identity asserted by a trusted provider — a cloud-provider
        gateway or a customer-registered federation issuer — acting without an
        Anthropic-provisioned account or service account.

        - `type: optional "federated_actor"`

          default: federated_actor

        - `provider: Aws or Azure or Gcp or Oidc`

          - `Aws object`

            Asserting party: the AWS account the organization is bound to.

            - `type: optional "aws"`

              default: aws

            - `account_id: string`

            - `signed_principal: string`

              The AWS-signed ARN of the IAM principal that requested the token.

          - `Azure object`

            Asserting party: the Azure subscription the organization is bound to.

            - `type: optional "azure"`

              default: azure

            - `subscription_id: string`

          - `Gcp object`

            Asserting party: the GCP project the organization is bound to.

            - `type: optional "gcp"`

              default: gcp

            - `project_number: string`

          - `Oidc object`

            Asserting party: a customer-registered OIDC federation issuer.

            - `type: optional "oidc"`

              default: oidc

            - `issuer: optional string or null`

              The federation issuer's URL. Null when the presented credential failed verification.

        - `ip_address: optional string or null`

        - `subject: optional string or null`

          The provider's verified identifier for the caller; its form depends on the provider.

        - `user_agent: optional string or null`

      - `AttestedDeviceActor object`

        An attested mobile device authenticated via Apple App Attest.

        - `type: optional "attested_device_actor"`

          default: attested_device_actor

        - `external_client_id: string`

        - `kid_hash: string`

        - `ip_address: optional string or null`

        - `user_agent: optional string or null`

    - `deleted_with_profile: boolean`

      True when this deletion happened as part of deleting the whole profile (`profile_id` names the deleted profile). At most one of `deleted_with_profile` and `cascade_trigger_credential_id` is set. When neither is set, the deletion came from a direct `DeleteAgentProxyRule` call or a provisioning-link rejection (`RejectAgentProxyProvisionedCredential`). A rejection also emits `CcrAgentProxyProvisioningCredentialRejected` with the same `rule_id` in the same batch.

    - `profile_id: string`

      The agent proxy profile the rule belonged to, e.g. "capp_01HX...".

    - `rule_id: string`

      The rule that was deleted, e.g. "apr_01HX...".

    - `id: optional string`

      Unique identifier for the activity, e.g. "activity_abcd1234".

    - `cascade_trigger_credential_id: optional string or null`

      Set when this deletion was triggered by a cascading DeleteAgentProxyCredential (the rule inject_credential-referenced the deleted credential). Unset for a direct DeleteAgentProxyRule call, for the profile-delete cascade (see deleted_with_profile), and for a provisioning-link reject that removed the provisioned rule.

    - `created_at: optional string`

      When this activity occurred.

      format: date-time

    - `organization_id: optional string or null`

      ID of the organization this activity is associated with.

    - `organization_uuid: optional string or null`

      Organization UUID where the activity occurred. Null when the activity is not tied to an organization (for example, login and logout events or calls to the Compliance API).
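
The four deletion causes described for `deleted_with_profile` and `cascade_trigger_credential_id` can be told apart as sketched here. The type string for the rejection activity is an assumption inferred from the naming pattern of the other types; the helper name, the cause labels, and the sample IDs are hypothetical.

```python
# Assumption: snake_case form of CcrAgentProxyProvisioningCredentialRejected.
REJECTED = "ccr_agent_proxy_provisioning_credential_rejected"


def deletion_cause(deleted: dict, related: list) -> str:
    """Hypothetical helper: classify a rule-deleted activity by its cause."""
    if deleted["deleted_with_profile"]:
        return "profile_deleted"
    if deleted.get("cascade_trigger_credential_id"):
        return "credential_deleted"
    # Neither field is set: a rejection with the same rule_id separates the
    # provisioning-link case from a direct delete.
    rejected = any(
        a.get("type") == REJECTED and a.get("rule_id") == deleted["rule_id"]
        for a in related
    )
    return "provisioning_rejected" if rejected else "direct_delete"


# Hypothetical sample activities, trimmed to the fields used above.
event = {"rule_id": "rule-1", "deleted_with_profile": False}
rejection = {"type": REJECTED, "rule_id": "rule-1"}
print(deletion_cause(event, []))  # direct_delete
print(deletion_cause(event, [rejection]))  # provisioning_rejected
```

The last distinction depends on `related` containing the rejection activity, so include that type when filtering with `activity_types[]`.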

  - `CcrAgentProxyRuleUpdated object`

    An agent proxy rule was updated. An update replaces everything the rule matches and does, so the host name patterns here are the rule's complete set after the update.

    - `type: optional "ccr_agent_proxy_rule_updated"`

      default: ccr_agent_proxy_rule_updated

    - `action: "allow" or "deny" or "require_approval" or "unspecified"`

      What the rule does with a matching request.

      - `"allow"`

      - `"deny"`

      - `"require_approval"`

      - `"unspecified"`

    - `actor: APIActor or UserActor or UnauthenticatedUserActor or 9 more`

      - `APIActor object`

        - `type: optional "api_actor"`

          default: api_actor

        - `api_key_id: string`

        - `ip_address: string`

        - `user_agent: string`

      - `UserActor object`

        - `type: optional "user_actor"`

          default: user_actor

        - `email_address: string`

          format: email

        - `ip_address: string`

        - `user_agent: string`

        - `user_id: string`

      - `UnauthenticatedUserActor object`

        - `type: optional "unauthenticated_user_actor"`

          default: unauthenticated_user_actor

        - `ip_address: string`

        - `user_agent: string`

        - `unauthenticated_email_address: optional string or null`

          format: email

      - `AnthropicActor object`

        - `type: optional "anthropic_actor"`

          default: anthropic_actor

        - `email_address: optional string or null`

          format: email

      - `SystemActor object`

        Automated background processing performed by Anthropic systems, acting
        without a user or customer credential.

        - `type: optional "system_actor"`

          default: system_actor

        - `service: optional string or null`

          Name of the automated process that performed the action, when known.

      - `AgentActor object`

        An agent acting under its own identity rather than a user's.

        - `type: optional "agent_actor"`

          default: agent_actor

        - `agent_id: string`

          The agent's ID, such as "cagt_01HX...".

      - `AdminAPIKeyActor object`

        - `type: optional "admin_api_key_actor"`

          default: admin_api_key_actor

        - `admin_api_key_id: string`

        - `ip_address: string`

        - `user_agent: string`

      - `ServiceAccountActor object`

        - `type: optional "service_account_actor"`

          default: service_account_actor

        - `ip_address: string`

        - `service_account_id: string`

        - `user_agent: string`

      - `ScimDirectorySyncActor object`

        - `type: optional "scim_directory_sync_actor"`

          default: scim_directory_sync_actor

        - `directory_id: string`

        - `workos_event_id: string`

        - `idp_connection_type: optional string or null`

      - `FederatedIdentityActor object`

        A federated external workload authenticated via a verified OIDC token.

        Carries the verified issuer, subject, and audience claims from the
        presented JWT.

        - `type: optional "federated_identity_actor"`

          default: federated_identity_actor

        - `issuer: string`

        - `subject: string`

        - `audience: optional array of string`

        - `ip_address: optional string or null`

        - `user_agent: optional string or null`

      - `FederatedActor object`

        An external identity asserted by a trusted provider (a cloud-provider
        gateway or a customer-registered federation issuer) that acts without
        an Anthropic-provisioned account or service account.

        - `type: optional "federated_actor"`

          default: federated_actor

        - `provider: Aws or Azure or Gcp or Oidc`

          - `Aws object`

            Asserting party: the AWS account the organization is bound to.

            - `type: optional "aws"`

              default: aws

            - `account_id: string`

            - `signed_principal: string`

              The AWS-signed ARN of the IAM principal that requested the token.

          - `Azure object`

            Asserting party: the Azure subscription the organization is bound to.

            - `type: optional "azure"`

              default: azure

            - `subscription_id: string`

          - `Gcp object`

            Asserting party: the GCP project the organization is bound to.

            - `type: optional "gcp"`

              default: gcp

            - `project_number: string`

          - `Oidc object`

            Asserting party: a customer-registered OIDC federation issuer.

            - `type: optional "oidc"`

              default: oidc

            - `issuer: optional string or null`

              The federation issuer's URL. Null when the presented credential failed verification.

        - `ip_address: optional string or null`

        - `subject: optional string or null`

          The provider's verified identifier for the caller; its form depends on the provider.

        - `user_agent: optional string or null`
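
        Each `provider` variant identifies its asserting party through a different field, so a consumer would typically branch on `provider.type`. A minimal sketch, with a fallback for a missing `type` (the schema marks it optional); the `Provider` type, the `assertingParty` helper, and the label format are hypothetical:

        ```typescript
        // Hand-written type mirroring the provider fields (not an SDK export).
        // The schema marks `type` optional.
        type Provider =
          | { type?: "aws"; account_id: string; signed_principal: string }
          | { type?: "azure"; subscription_id: string }
          | { type?: "gcp"; project_number: string }
          | { type?: "oidc"; issuer?: string | null };

        // Hypothetical helper: returns a short label for the asserting party.
        function assertingParty(provider: Provider): string {
          switch (provider.type) {
            case "aws":
              return `aws:${provider.account_id}`;
            case "azure":
              return `azure:${provider.subscription_id}`;
            case "gcp":
              return `gcp:${provider.project_number}`;
            case "oidc":
              // A null issuer means the credential failed verification.
              return provider.issuer == null
                ? "oidc:(no verified issuer)"
                : `oidc:${provider.issuer}`;
            default:
              return "unknown";
          }
        }

        console.log(assertingParty({ type: "oidc", issuer: null }));
        // prints "oidc:(no verified issuer)"
        ```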

      - `AttestedDeviceActor object`

        An attested mobile device authenticated via Apple App Attest.

        - `type: optional "attested_device_actor"`

          default: attested_device_actor

        - `external_client_id: string`

        - `kid_hash: string`

        - `ip_address: optional string or null`

        - `user_agent: optional string or null`
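
      The actor variants share no common ID field, so an audit log that needs one "who did this" column has to pick a field per `type`. One possible sketch follows; the choice of field for each variant, the `actorLabel` helper, and the sample values are assumptions for illustration:

      ```typescript
      // Assumption: the field chosen here is the most useful identifier per type.
      const ID_FIELD: Record<string, string> = {
        api_actor: "api_key_id",
        user_actor: "user_id",
        unauthenticated_user_actor: "ip_address",
        anthropic_actor: "email_address",
        system_actor: "service",
        agent_actor: "agent_id",
        admin_api_key_actor: "admin_api_key_id",
        service_account_actor: "service_account_id",
        scim_directory_sync_actor: "directory_id",
        federated_identity_actor: "subject",
        federated_actor: "subject",
        attested_device_actor: "external_client_id",
      };

      // Hypothetical helper: returns "type:identifier", or just the type when
      // the identifier is missing, null, or the type is not in the table.
      function actorLabel(actor: Record<string, unknown>): string {
        const kind = typeof actor.type === "string" ? actor.type : "unknown_actor";
        const field: string | undefined = ID_FIELD[kind];
        const value = field === undefined ? undefined : actor[field];
        return typeof value === "string" && value !== "" ? `${kind}:${value}` : kind;
      }

      console.log(actorLabel({ type: "system_actor", service: null }));
      // prints "system_actor"
      ```

      Falling back to the bare type keeps the label usable for variants whose identifier is nullable, such as `service` or `subject`.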

    - `has_condition: boolean`

      Whether the rule carries a custom condition expression that narrows the requests it matches beyond its host name patterns, ports, methods, and paths.

    - `hosts_truncated: boolean`

      Whether `hosts` was capped and omits some of the configured host name patterns.

    - `injects_credential: boolean`

      Whether the rule adds a managed credential to the requests it allows.

    - `mode: "disabled" or "enforce" or "shadow" or "unspecified"`

      Whether the rule is enforced (`enforce`), only observed (`shadow`), or switched off (`disabled`).

      - `"disabled"`

      - `"enforce"`

      - `"shadow"`

      - `"unspecified"`

    - `path_pattern_count: number`

      How many request path patterns (prefixes or regular expressions) narrow the requests the rule matches after the update; 0 when the rule matches every path.

    - `ports_truncated: boolean`

      Whether `ports` was capped and omits some of the configured ports.

    - `priority: number`

      The rule's position in the profile's evaluation order: rules with a lower number are evaluated first, and the first matching rule decides the request.

    - `profile_id: string`

      The agent proxy profile the rule belongs to, e.g. "capp_01HX...".

    - `protocol: "http" or "mysql" or "postgres" or 3 more`

      The kind of connection the rule applies to.

      - `"http"`

      - `"mysql"`

      - `"postgres"`

      - `"ssh"`

      - `"tcp"`

      - `"unspecified"`

    - `rule_id: string`

      The rule that was updated, e.g. "apr_01HX...".

    - `version: number`

      The rule's version after the update; it increases by one on every update.

    - `id: optional string`

      Unique identifier for the activity, e.g. "activity_abcd1234".

    - `created_at: optional string`

      When this activity occurred.

      format: date-time

    - `hosts: optional array of string`

      The host name patterns the rule matches after the update, in canonical form (lowercase, internationalized names in their ASCII encoding). At most 100 entries are included; `hosts_truncated` indicates when the configured set is larger.

    - `injected_credential_id: optional string or null`

      The managed credential the rule adds to the requests it allows, e.g. "apc_01HX...". Unset when the rule adds none.

    - `methods: optional array of string`

      The HTTP methods the rule matches after the update, e.g. `GET`. Empty when the rule matches every method.

    - `mutation_kinds: optional array of "inject_credential" or "route_to" or "set_header" or 2 more`

      The kinds of change the rule makes to the requests it allows after the update, each listed once.

      - `"inject_credential"`

      - `"route_to"`

      - `"set_header"`

      - `"strip_header"`

      - `"unspecified"`

    - `organization_id: optional string or null`

      ID of the organization this activity is associated with.

    - `organization_uuid: optional string or null`

      Organization UUID where the activity occurred. Null when the activity is not tied to an organization (for example, login and logout events or calls to the Compliance API).

    - `ports: optional array of number`

      The TCP ports the rule matches, e.g. 443. At most 100 entries are included; `ports_truncated` indicates when the configured set is larger.

    - `route_to_destination_id: optional string or null`

      The configured destination the rule sends allowed requests to instead of the host they name, e.g. "apd_01HX...". Unset when the rule does not reroute requests.
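
    Several of these fields encode "match everything" or "incomplete list" implicitly, and `version` increases by one per update, so skipped numbers point to updates a consumer has not seen. A minimal sketch of reading both; the `RuleUpdate` type, both helpers, and the sample values are hypothetical:

    ```typescript
    // Hand-written subset of the activity's fields (not an SDK export).
    interface RuleUpdate {
      rule_id: string;
      version: number;
      hosts?: string[];
      hosts_truncated: boolean;
      ports?: number[];
      ports_truncated: boolean;
      methods?: string[];
      path_pattern_count: number;
      has_condition: boolean;
    }

    // Joins a capped list and flags it when entries were omitted.
    function capped(items: Array<string | number>, truncated: boolean): string {
      const text = items.length > 0 ? items.join(",") : "(none listed)";
      return truncated ? `${text} (truncated)` : text;
    }

    // Hypothetical helper: one-line summary of what the rule matches.
    function describeScope(u: RuleUpdate): string {
      // An empty `ports` or `methods` array matches all of them.
      return [
        `hosts=${capped(u.hosts ?? [], u.hosts_truncated)}`,
        `ports=${u.ports?.length === 0 ? "any" : capped(u.ports ?? [], u.ports_truncated)}`,
        `methods=${u.methods?.length === 0 ? "any" : capped(u.methods ?? [], false)}`,
        `paths=${u.path_pattern_count === 0 ? "any" : u.path_pattern_count}`,
        `condition=${u.has_condition ? "yes" : "no"}`,
      ].join("; ");
    }

    // Hypothetical helper: versions missing between the lowest and highest seen.
    function missingVersions(versions: number[]): number[] {
      const sorted = [...versions].sort((a, b) => a - b);
      const missing: number[] = [];
      for (let i = 1; i < sorted.length; i++) {
        for (let v = sorted[i - 1] + 1; v < sorted[i]; v++) missing.push(v);
      }
      return missing;
    }

    console.log(missingVersions([2, 5, 3]).join(",")); // prints "4"
    ```

    Call `missingVersions` once per `rule_id`, since each rule has its own version sequence.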

  - `CcrAgentSlackAccessScopeCreated object`

    A Claude Code agent was granted access to read or write in an additional Slack channel beyond the one it is assigned to.

    - `type: optional "ccr_agent_slack_access_scope_created"`

      default: ccr_agent_slack_access_scope_created

    - `actor: APIActor or UserActor or UnauthenticatedUserActor or 9 more`

      - `APIActor object`

        - `type: optional "api_actor"`

          default: api_actor

        - `api_key_id: string`

        - `ip_address: string`

        - `user_agent: string`

      - `UserActor object`

        - `type: optional "user_actor"`

          default: user_actor

        - `email_address: string`

          format: email

        - `ip_address: string`

        - `user_agent: string`

        - `user_id: string`

      - `UnauthenticatedUserActor object`

        - `type: optional "unauthenticated_user_actor"`

          default: unauthenticated_user_actor

        - `ip_address: string`

        - `user_agent: string`

        - `unauthenticated_email_address: optional string or null`

          format: email

      - `AnthropicActor object`

        - `type: optional "anthropic_actor"`

          default: anthropic_actor

        - `email_address: optional string or null`

          format: email

      - `SystemActor object`

        Automated background processing performed by Anthropic systems, acting
        without a user or customer credential.

        - `type: optional "system_actor"`

          default: system_actor

        - `service: optional string or null`

          Name of the automated process that performed the action, when known.

      - `AgentActor object`

        An agent acting under its own identity rather than a user's.

        - `type: optional "agent_actor"`

          default: agent_actor

        - `agent_id: string`

          The agent's ID, such as "cagt_01HX...".

      - `AdminAPIKeyActor object`

        - `type: optional "admin_api_key_actor"`

          default: admin_api_key_actor

        - `admin_api_key_id: string`

        - `ip_address: string`

        - `user_agent: string`

      - `ServiceAccountActor object`

        - `type: optional "service_account_actor"`

          default: service_account_actor

        - `ip_address: string`

        - `service_account_id: string`

        - `user_agent: string`

      - `ScimDirectorySyncActor object`

        - `type: optional "scim_directory_sync_actor"`

          default: scim_directory_sync_actor

        - `directory_id: string`

        - `workos_event_id: string`

        - `idp_connection_type: optional string or null`

      - `FederatedIdentityActor object`

        A federated external workload authenticated via a verified OIDC token.

        Carries the verified issuer, subject, and audience claims from the
        presented JWT.

        - `type: optional "federated_identity_actor"`

          default: federated_identity_actor

        - `issuer: string`

        - `subject: string`

        - `audience: optional array of string`

        - `ip_address: optional string or null`

        - `user_agent: optional string or null`

      - `FederatedActor object`

        An external identity asserted by a trusted provider (a cloud-provider
        gateway or a customer-registered federation issuer) that acts without
        an Anthropic-provisioned account or service account.

        - `type: optional "federated_actor"`

          default: federated_actor

        - `provider: Aws or Azure or Gcp or Oidc`

          - `Aws object`

            Asserting party: the AWS account the organization is bound to.

            - `type: optional "aws"`

              default: aws

            - `account_id: string`

            - `signed_principal: string`

              The AWS-signed ARN of the IAM principal that requested the token.

          - `Azure object`

            Asserting party: the Azure subscription the organization is bound to.

            - `type: optional "azure"`

              default: azure

            - `subscription_id: string`

          - `Gcp object`

            Asserting party: the GCP project the organization is bound to.

            - `type: optional "gcp"`

              default: gcp

            - `project_number: string`

          - `Oidc object`

            Asserting party: a customer-registered OIDC federation issuer.

            - `type: optional "oidc"`

              default: oidc

            - `issuer: optional string or null`

              The federation issuer's URL. Null when the presented credential failed verification.

        - `ip_address: optional string or null`

        - `subject: optional string or null`

          The provider's verified identifier for the caller; its form depends on the provider.

        - `user_agent: optional string or null`

      - `AttestedDeviceActor object`

        An attested mobile device authenticated via Apple App Attest.

        - `type: optional "attested_device_actor"`

          default: attested_device_actor

        - `external_client_id: string`

        - `kid_hash: string`

        - `ip_address: optional string or null`

        - `user_agent: optional string or null`

    - `agent_id: string`

      The agent that was granted access, e.g. "cagt_01HX...".

    - `can_write: boolean`

      Whether the grant includes permission to post messages in the channel, in addition to reading it.

    - `slack_channel_id: string`

      The Slack channel the agent was granted access to, e.g. "C01ABC...". Empty when the grant covers the entire workspace.

    - `slack_team_id: string`

      The Slack workspace containing the channel, e.g. "T01ABC...".

    - `id: optional string`

      Unique identifier for the activity, e.g. "activity_abcd1234".

    - `created_at: optional string`

      When this activity occurred.

      format: date-time

    - `organization_id: optional string or null`

      ID of the organization this activity is associated with.

    - `organization_uuid: optional string or null`

      Organization UUID where the activity occurred. Null when the activity is not tied to an organization (for example, login and logout events or calls to the Compliance API).
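
    An empty `slack_channel_id` signals a workspace-wide grant rather than missing data, so it is worth handling explicitly. A minimal sketch; the `AccessGrant` type, the `describeGrant` helper, and the IDs are hypothetical:

    ```typescript
    // Hand-written subset of the activity's fields (not an SDK export).
    interface AccessGrant {
      agent_id: string;
      can_write: boolean;
      slack_channel_id: string;
      slack_team_id: string;
    }

    // Hypothetical helper: states the permission level and the grant's reach.
    function describeGrant(g: AccessGrant): string {
      const level = g.can_write ? "read/write" : "read-only";
      const target =
        g.slack_channel_id === ""
          ? `entire workspace ${g.slack_team_id}` // Empty channel: whole workspace.
          : `channel ${g.slack_channel_id} in ${g.slack_team_id}`;
      return `${g.agent_id}: ${level} on ${target}`;
    }

    // Placeholder IDs for illustration only.
    console.log(
      describeGrant({
        agent_id: "cagt_example",
        can_write: true,
        slack_channel_id: "",
        slack_team_id: "T_EXAMPLE",
      }),
    );
    // prints "cagt_example: read/write on entire workspace T_EXAMPLE"
    ```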

  - `CcrAgentSlackAccessScopeDeleted object`

    A Claude Code agent's access to an additional Slack channel was revoked.

    - `type: optional "ccr_agent_slack_access_scope_deleted"`

      default: ccr_agent_slack_access_scope_deleted

    - `actor: APIActor or UserActor or UnauthenticatedUserActor or 9 more`

      - `APIActor object`

        - `type: optional "api_actor"`

          default: api_actor

        - `api_key_id: string`

        - `ip_address: string`

        - `user_agent: string`

      - `UserActor object`

        - `type: optional "user_actor"`

          default: user_actor

        - `email_address: string`

          format: email

        - `ip_address: string`

        - `user_agent: string`

        - `user_id: string`

      - `UnauthenticatedUserActor object`

        - `type: optional "unauthenticated_user_actor"`

          default: unauthenticated_user_actor

        - `ip_address: string`

        - `user_agent: string`

        - `unauthenticated_email_address: optional string or null`

          format: email

      - `AnthropicActor object`

        - `type: optional "anthropic_actor"`

          default: anthropic_actor

        - `email_address: optional string or null`

          format: email

      - `SystemActor object`

        Automated background processing performed by Anthropic systems, acting
        without a user or customer credential.

        - `type: optional "system_actor"`

          default: system_actor

        - `service: optional string or null`

          Name of the automated process that performed the action, when known.

      - `AgentActor object`

        An agent acting under its own identity rather than a user's.

        - `type: optional "agent_actor"`

          default: agent_actor

        - `agent_id: string`

          The agent's ID, such as "cagt_01HX...".

      - `AdminAPIKeyActor object`

        - `type: optional "admin_api_key_actor"`

          default: admin_api_key_actor

        - `admin_api_key_id: string`

        - `ip_address: string`

        - `user_agent: string`

      - `ServiceAccountActor object`

        - `type: optional "service_account_actor"`

          default: service_account_actor

        - `ip_address: string`

        - `service_account_id: string`

        - `user_agent: string`

      - `ScimDirectorySyncActor object`

        - `type: optional "scim_directory_sync_actor"`

          default: scim_directory_sync_actor

        - `directory_id: string`

        - `workos_event_id: string`

        - `idp_connection_type: optional string or null`

      - `FederatedIdentityActor object`

        A federated external workload authenticated via a verified OIDC token.

        Carries the verified issuer, subject, and audience claims from the
        presented JWT.

        - `type: optional "federated_identity_actor"`

          default: federated_identity_actor

        - `issuer: string`

        - `subject: string`

        - `audience: optional array of string`

        - `ip_address: optional string or null`

        - `user_agent: optional string or null`

      - `FederatedActor object`

        An external identity asserted by a trusted provider (a cloud-provider
        gateway or a customer-registered federation issuer) that acts without
        an Anthropic-provisioned account or service account.

        - `type: optional "federated_actor"`

          default: federated_actor

        - `provider: Aws or Azure or Gcp or Oidc`

          - `Aws object`

            Asserting party: the AWS account the organization is bound to.

            - `type: optional "aws"`

              default: aws

            - `account_id: string`

            - `signed_principal: string`

              The AWS-signed ARN of the IAM principal that requested the token.

          - `Azure object`

            Asserting party: the Azure subscription the organization is bound to.

            - `type: optional "azure"`

              default: azure

            - `subscription_id: string`

          - `Gcp object`

            Asserting party: the GCP project the organization is bound to.

            - `type: optional "gcp"`

              default: gcp

            - `project_number: string`

          - `Oidc object`

            Asserting party: a customer-registered OIDC federation issuer.

            - `type: optional "oidc"`

              default: oidc

            - `issuer: optional string or null`

              The federation issuer's URL. Null when the presented credential failed verification.

        - `ip_address: optional string or null`

        - `subject: optional string or null`

          The provider's verified identifier for the caller; its form depends on the provider.

        - `user_agent: optional string or null`

      - `AttestedDeviceActor object`

        An attested mobile device authenticated via Apple App Attest.

        - `type: optional "attested_device_actor"`

          default: attested_device_actor

        - `external_client_id: string`

        - `kid_hash: string`

        - `ip_address: optional string or null`

        - `user_agent: optional string or null`

    - `agent_id: string`

      The agent whose access was revoked, e.g. "cagt_01HX...".

    - `slack_channel_id: string`

      The Slack channel the agent lost access to, e.g. "C01ABC...". Empty when the revoked grant covered the entire workspace.

    - `slack_team_id: string`

      The Slack workspace containing the channel, e.g. "T01ABC...".

    - `id: optional string`

      Unique identifier for the activity, e.g. "activity_abcd1234".

    - `created_at: optional string`

      When this activity occurred.

      format: date-time

    - `organization_id: optional string or null`

      ID of the organization this activity is associated with.

    - `organization_uuid: optional string or null`

      Organization UUID where the activity occurred. Null when the activity is not tied to an organization (for example, login and logout events or calls to the Compliance API).
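
    Replaying created and deleted access-scope activities in time order gives an estimate of which grants remain in effect. `type` and `created_at` are optional, so this sketch skips activities that lack either one. It tracks access by agent, workspace, and channel, and needs input that covers the full history; the type and helper names are hypothetical:

    ```typescript
    // Hand-written subset of both activity types (not an SDK export).
    // `type` and `created_at` are optional.
    interface ScopeActivity {
      type?:
        | "ccr_agent_slack_access_scope_created"
        | "ccr_agent_slack_access_scope_deleted";
      agent_id: string;
      slack_team_id: string;
      slack_channel_id: string;
      created_at?: string;
    }

    // Hypothetical helper: returns the grants left after replaying all activities.
    function activeGrants(activities: ScopeActivity[]): ScopeActivity[] {
      const ordered = activities
        .filter((a) => a.type !== undefined && a.created_at !== undefined)
        .sort((a, b) => Date.parse(a.created_at!) - Date.parse(b.created_at!));
      const grants = new Map<string, ScopeActivity>();
      for (const a of ordered) {
        // Track access by agent, workspace, and channel.
        const key = [a.agent_id, a.slack_team_id, a.slack_channel_id].join("|");
        if (a.type === "ccr_agent_slack_access_scope_created") {
          grants.set(key, a);
        } else {
          grants.delete(key);
        }
      }
      return Array.from(grants.values());
    }
    ```

    Sorting by `created_at` first keeps the result independent of the order in which pages were fetched.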

  - `CcrAgentSlackBindingCreated object`

    A Claude Code agent was assigned to a Slack channel or workspace as its dedicated agent.

    - `type: optional "ccr_agent_slack_binding_created"`

      default: ccr_agent_slack_binding_created

    - `actor: APIActor or UserActor or UnauthenticatedUserActor or 9 more`

      - `APIActor object`

        - `type: optional "api_actor"`

          default: api_actor

        - `api_key_id: string`

        - `ip_address: string`

        - `user_agent: string`

      - `UserActor object`

        - `type: optional "user_actor"`

          default: user_actor

        - `email_address: string`

          format: email

        - `ip_address: string`

        - `user_agent: string`

        - `user_id: string`

      - `UnauthenticatedUserActor object`

        - `type: optional "unauthenticated_user_actor"`

          default: unauthenticated_user_actor

        - `ip_address: string`

        - `user_agent: string`

        - `unauthenticated_email_address: optional string or null`

          format: email

      - `AnthropicActor object`

        - `type: optional "anthropic_actor"`

          default: anthropic_actor

        - `email_address: optional string or null`

          format: email

      - `SystemActor object`

        Automated background processing performed by Anthropic systems, acting
        without a user or customer credential.

        - `type: optional "system_actor"`

          default: system_actor

        - `service: optional string or null`

          Name of the automated process that performed the action, when known.

      - `AgentActor object`

        An agent acting under its own identity rather than a user's.

        - `type: optional "agent_actor"`

          default: agent_actor

        - `agent_id: string`

          The agent's ID, such as "cagt_01HX...".

      - `AdminAPIKeyActor object`

        - `type: optional "admin_api_key_actor"`

          default: admin_api_key_actor

        - `admin_api_key_id: string`

        - `ip_address: string`

        - `user_agent: string`

      - `ServiceAccountActor object`

        - `type: optional "service_account_actor"`

          default: service_account_actor

        - `ip_address: string`

        - `service_account_id: string`

        - `user_agent: string`

      - `ScimDirectorySyncActor object`

        - `type: optional "scim_directory_sync_actor"`

          default: scim_directory_sync_actor

        - `directory_id: string`

        - `workos_event_id: string`

        - `idp_connection_type: optional string or null`

      - `FederatedIdentityActor object`

        A federated external workload authenticated via a verified OIDC token.

        Carries the verified issuer, subject, and audience claims from the
        presented JWT.

        - `type: optional "federated_identity_actor"`

          default: federated_identity_actor

        - `issuer: string`

        - `subject: string`

        - `audience: optional array of string`

        - `ip_address: optional string or null`

        - `user_agent: optional string or null`

      - `FederatedActor object`

        An external identity asserted by a trusted provider (a cloud-provider
        gateway or a customer-registered federation issuer) that acts without
        an Anthropic-provisioned account or service account.

        - `type: optional "federated_actor"`

          default: federated_actor

        - `provider: Aws or Azure or Gcp or Oidc`

          - `Aws object`

            Asserting party: the AWS account the organization is bound to.

            - `type: optional "aws"`

              default: aws

            - `account_id: string`

            - `signed_principal: string`

              The AWS-signed ARN of the IAM principal that requested the token.

          - `Azure object`

            Asserting party: the Azure subscription the organization is bound to.

            - `type: optional "azure"`

              default: azure

            - `subscription_id: string`

          - `Gcp object`

            Asserting party: the GCP project the organization is bound to.

            - `type: optional "gcp"`

              default: gcp

            - `project_number: string`

          - `Oidc object`

            Asserting party: a customer-registered OIDC federation issuer.

            - `type: optional "oidc"`

              default: oidc

            - `issuer: optional string or null`

              The federation issuer's URL. Null when the presented credential failed verification.

        - `ip_address: optional string or null`

        - `subject: optional string or null`

          The provider's verified identifier for the caller; its form depends on the provider.

        - `user_agent: optional string or null`

      - `AttestedDeviceActor object`

        An attested mobile device authenticated via Apple App Attest.

        - `type: optional "attested_device_actor"`

          default: attested_device_actor

        - `external_client_id: string`

        - `kid_hash: string`

        - `ip_address: optional string or null`

        - `user_agent: optional string or null`

    - `agent_id: string`

      The agent the binding was created for, e.g. "cagt_01HX...".

    - `slack_channel_id: string`

      The Slack channel the agent was assigned to, e.g. "C01ABC...". Empty when the agent was assigned to the entire workspace.

    - `slack_team_id: string`

      The Slack workspace the agent was assigned to, e.g. "T01ABC...".

    - `id: optional string`

      Unique identifier for the activity, e.g. "activity_abcd1234".

    - `created_at: optional string`

      When this activity occurred.

      format: date-time

    - `organization_id: optional string or null`

      ID of the organization this activity is associated with.

    - `organization_uuid: optional string or null`

      Organization UUID where the activity occurred. Null when the activity is not tied to an organization (for example, login and logout events or calls to the Compliance API).
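
    To retrieve only binding activities, pass their `type` values through the `activity_types[]` query parameter. A minimal sketch that builds the request path, assuming these `type` values are accepted by the filter and that the parameter is repeated once per value; `activitiesPath` is a hypothetical helper, and the base URL and authentication are omitted:

    ```typescript
    // Hypothetical helper: builds the path and query string for a filtered list.
    function activitiesPath(types: string[]): string {
      const params = new URLSearchParams();
      // Assumption: the array parameter is sent as one repeated key per value.
      for (const t of types) params.append("activity_types[]", t);
      return `/v1/compliance/activities?${params.toString()}`;
    }

    // URLSearchParams percent-encodes the brackets as %5B%5D.
    console.log(
      activitiesPath([
        "ccr_agent_slack_binding_created",
        "ccr_agent_slack_binding_deleted",
      ]),
    );
    ```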

  - `CcrAgentSlackBindingDeleted object`

    A Claude Code agent's assignment to a Slack channel or workspace was removed.

    - `type: optional "ccr_agent_slack_binding_deleted"`

      default: ccr_agent_slack_binding_deleted

    - `actor: APIActor or UserActor or UnauthenticatedUserActor or 9 more`

      - `APIActor object`

        - `type: optional "api_actor"`

          default: api_actor

        - `api_key_id: string`

        - `ip_address: string`

        - `user_agent: string`

      - `UserActor object`

        - `type: optional "user_actor"`

          default: user_actor

        - `email_address: string`

          format: email

        - `ip_address: string`

        - `user_agent: string`

        - `user_id: string`

      - `UnauthenticatedUserActor object`

        - `type: optional "unauthenticated_user_actor"`

          default: unauthenticated_user_actor

        - `ip_address: string`

        - `user_agent: string`

        - `unauthenticated_email_address: optional string or null`

          format: email

      - `AnthropicActor object`

        - `type: optional "anthropic_actor"`

          default: anthropic_actor

        - `email_address: optional string or null`

          format: email

      - `SystemActor object`

        Automated background processing performed by Anthropic systems, acting
        without a user or customer credential.

        - `type: optional "system_actor"`

          default: system_actor

        - `service: optional string or null`

          Name of the automated process that performed the action, when known.

      - `AgentActor object`

        An agent acting under its own identity rather than a user's.

        - `type: optional "agent_actor"`

          default: agent_actor

        - `agent_id: string`

          The agent's ID, such as "cagt_01HX...".

      - `AdminAPIKeyActor object`

        - `type: optional "admin_api_key_actor"`

          default: admin_api_key_actor

        - `admin_api_key_id: string`

        - `ip_address: string`

        - `user_agent: string`

      - `ServiceAccountActor object`

        - `type: optional "service_account_actor"`

          default: service_account_actor

        - `ip_address: string`

        - `service_account_id: string`

        - `user_agent: string`

      - `ScimDirectorySyncActor object`

        - `type: optional "scim_directory_sync_actor"`

          default: scim_directory_sync_actor

        - `directory_id: string`

        - `workos_event_id: string`

        - `idp_connection_type: optional string or null`

      - `FederatedIdentityActor object`

        A federated external workload authenticated via a verified OIDC token.

        Carries the verified issuer, subject, and audience claims from the
        presented JWT.

        - `type: optional "federated_identity_actor"`

          default: federated_identity_actor

        - `issuer: string`

        - `subject: string`

        - `audience: optional array of string`

        - `ip_address: optional string or null`

        - `user_agent: optional string or null`

      - `FederatedActor object`

        An external identity asserted by a trusted provider (a cloud-provider
        gateway or a customer-registered federation issuer) that acts without
        an Anthropic-provisioned account or service account.

        - `type: optional "federated_actor"`

          default: federated_actor

        - `provider: Aws or Azure or Gcp or Oidc`

          - `Aws object`

            Asserting party: the AWS account the organization is bound to.

            - `type: optional "aws"`

              default: aws

            - `account_id: string`

            - `signed_principal: string`

              The AWS-signed ARN of the IAM principal that requested the token.

          - `Azure object`

            Asserting party: the Azure subscription the organization is bound to.

            - `type: optional "azure"`

              default: azure

            - `subscription_id: string`

          - `Gcp object`

            Asserting party: the GCP project the organization is bound to.

            - `type: optional "gcp"`

              default: gcp

            - `project_number: string`

          - `Oidc object`

            Asserting party: a customer-registered OIDC federation issuer.

            - `type: optional "oidc"`

              default: oidc

            - `issuer: optional string or null`

              The federation issuer's URL. Null when the presented credential failed verification.

        - `ip_address: optional string or null`

        - `subject: optional string or null`

          The provider's verified identifier for the caller; its form depends on the provider.

        - `user_agent: optional string or null`

      - `AttestedDeviceActor object`

        An attested mobile device authenticated via Apple App Attest.

        - `type: optional "attested_device_actor"`

          default: attested_device_actor

        - `external_client_id: string`

        - `kid_hash: string`

        - `ip_address: optional string or null`

        - `user_agent: optional string or null`

    - `agent_id: string`

      The agent the binding was removed from, e.g. "cagt_01HX...".

    - `slack_channel_id: string`

      The Slack channel the agent was unassigned from, e.g. "C01ABC...". Empty when the assignment covered the entire workspace.

    - `slack_team_id: string`

      The Slack workspace the agent was unassigned from, e.g. "T01ABC...".

    - `id: optional string`

      Unique identifier for the activity, e.g. "activity_abcd1234".

    - `created_at: optional string`

      When this activity occurred.

      format: date-time

    - `organization_id: optional string or null`

      ID of the organization this activity is associated with.

    - `organization_uuid: optional string or null`

      Organization UUID where the activity occurred. Null when the activity is not tied to an organization (for example, login and logout events or calls to the Compliance API).
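
    Pairing each binding's created activity with the next matching deleted activity yields the periods during which an agent was assigned. A rough sketch that skips activities without `type` or `created_at` (both are optional) and matches activities on agent, workspace, and channel; the types and `bindingPeriods` are hypothetical:

    ```typescript
    // Hand-written subset of both activity types (not an SDK export).
    // `type` and `created_at` are optional in the schema.
    interface BindingActivity {
      type?: "ccr_agent_slack_binding_created" | "ccr_agent_slack_binding_deleted";
      agent_id: string;
      slack_team_id: string;
      slack_channel_id: string;
      created_at?: string;
    }

    interface BindingPeriod {
      key: string;
      start: string;
      end: string | null; // null while no deletion has been seen.
    }

    // Hypothetical helper: pairs creations with the deletions that close them.
    function bindingPeriods(activities: BindingActivity[]): BindingPeriod[] {
      const ordered = activities
        .filter(
          (a): a is Required<BindingActivity> =>
            a.type !== undefined && a.created_at !== undefined,
        )
        .sort((a, b) => Date.parse(a.created_at) - Date.parse(b.created_at));
      const active = new Map<string, BindingPeriod>();
      const periods: BindingPeriod[] = [];
      for (const a of ordered) {
        // Match creations and deletions on agent, workspace, and channel.
        const key = [a.agent_id, a.slack_team_id, a.slack_channel_id].join("|");
        const current = active.get(key);
        if (a.type === "ccr_agent_slack_binding_created") {
          if (current === undefined) {
            const period: BindingPeriod = { key, start: a.created_at, end: null };
            active.set(key, period);
            periods.push(period);
          }
        } else if (current !== undefined) {
          current.end = a.created_at;
          active.delete(key);
        }
      }
      return periods;
    }
    ```

    A deletion with no matching creation in the input is ignored, which can happen when the queried range starts after the binding was created.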

  - `CcrAgentUpdated object`

    A Claude Code agent's configuration was updated. Also emitted, with `updated_fields` set to only `["is_virtual"]`, when an auto-provisioned agent is promoted to a configured one, either by an update request targeting it or by binding an agent proxy profile to it.
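
    To separate likely promotions from ordinary configuration changes, check whether `updated_fields` includes `is_virtual`, which can appear alone or beside other changed fields. A minimal sketch, where `updated_fields` is an array of strings that may be absent; `looksLikePromotion` is a hypothetical helper:

    ```typescript
    // `updated_fields` is an optional array of field names.
    interface AgentUpdate {
      updated_fields?: string[];
    }

    // Hypothetical helper: true when "is_virtual" is among the entries.
    function looksLikePromotion(update: AgentUpdate): boolean {
      const fields = update.updated_fields ?? [];
      return fields.includes("is_virtual");
    }

    console.log(looksLikePromotion({ updated_fields: ["is_virtual"] })); // prints true
    ```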

    - `type: optional "ccr_agent_updated"`

      default: ccr_agent_updated

    - `actor: APIActor or UserActor or UnauthenticatedUserActor or 9 more`

      - `APIActor object`

        - `type: optional "api_actor"`

          default: api_actor

        - `api_key_id: string`

        - `ip_address: string`

        - `user_agent: string`

      - `UserActor object`

        - `type: optional "user_actor"`

          default: user_actor

        - `email_address: string`

          format: email

        - `ip_address: string`

        - `user_agent: string`

        - `user_id: string`

      - `UnauthenticatedUserActor object`

        - `type: optional "unauthenticated_user_actor"`

          default: unauthenticated_user_actor

        - `ip_address: string`

        - `user_agent: string`

        - `unauthenticated_email_address: optional string or null`

          format: email

      - `AnthropicActor object`

        - `type: optional "anthropic_actor"`

          default: anthropic_actor

        - `email_address: optional string or null`

          format: email

      - `SystemActor object`

        Automated background processing performed by Anthropic systems, acting
        without a user or customer credential.

        - `type: optional "system_actor"`

          default: system_actor

        - `service: optional string or null`

          Name of the automated process that performed the action, when known.

      - `AgentActor object`

        An agent acting under its own identity rather than a user's.

        - `type: optional "agent_actor"`

          default: agent_actor

        - `agent_id: string`

          The agent's ID, such as "cagt_01HX...".

      - `AdminAPIKeyActor object`

        - `type: optional "admin_api_key_actor"`

          default: admin_api_key_actor

        - `admin_api_key_id: string`

        - `ip_address: string`

        - `user_agent: string`

      - `ServiceAccountActor object`

        - `type: optional "service_account_actor"`

          default: service_account_actor

        - `ip_address: string`

        - `service_account_id: string`

        - `user_agent: string`

      - `ScimDirectorySyncActor object`

        - `type: optional "scim_directory_sync_actor"`

          default: scim_directory_sync_actor

        - `directory_id: string`

        - `workos_event_id: string`

        - `idp_connection_type: optional string or null`

      - `FederatedIdentityActor object`

        A federated external workload authenticated via a verified OIDC token.

        Carries the verified issuer, subject, and audience claims from the
        presented JWT.

        - `type: optional "federated_identity_actor"`

          default: federated_identity_actor

        - `issuer: string`

        - `subject: string`

        - `audience: optional array of string`

        - `ip_address: optional string or null`

        - `user_agent: optional string or null`

      - `FederatedActor object`

        An external identity asserted by a trusted provider — a cloud-provider
        gateway or a customer-registered federation issuer — acting without an
        Anthropic-provisioned account or service account.

        - `type: optional "federated_actor"`

          default: federated_actor

        - `provider: Aws or Azure or Gcp or Oidc`

          - `Aws object`

            Asserting party: the AWS account the organization is bound to.

            - `type: optional "aws"`

              default: aws

            - `account_id: string`

            - `signed_principal: string`

              The AWS-signed ARN of the IAM principal that requested the token.

          - `Azure object`

            Asserting party: the Azure subscription the organization is bound to.

            - `type: optional "azure"`

              default: azure

            - `subscription_id: string`

          - `Gcp object`

            Asserting party: the GCP project the organization is bound to.

            - `type: optional "gcp"`

              default: gcp

            - `project_number: string`

          - `Oidc object`

            Asserting party: a customer-registered OIDC federation issuer.

            - `type: optional "oidc"`

              default: oidc

            - `issuer: optional string or null`

              The federation issuer's URL. Null when the presented credential failed verification.

        - `ip_address: optional string or null`

        - `subject: optional string or null`

          The provider's verified identifier for the caller; its form depends on the provider.

        - `user_agent: optional string or null`

      - `AttestedDeviceActor object`

        An attested mobile device authenticated via Apple App Attest.

        - `type: optional "attested_device_actor"`

          default: attested_device_actor

        - `external_client_id: string`

        - `kid_hash: string`

        - `ip_address: optional string or null`

        - `user_agent: optional string or null`

    - `agent_id: string`

      The agent that was updated, e.g. "cagt_01HX...".

    - `default_source_urls_truncated: boolean`

      Whether `default_source_urls` was capped and omits some of the granted repositories.

    - `omitted_source_url_count: number`

      Number of default repository entries omitted from `default_source_urls` because they could not be safely rendered as credential-free URLs. A non-zero value with an empty list means repositories were granted but could not be displayed; it does not mean that all repositories were removed.

    - `id: optional string`

      Unique identifier for the activity, e.g. "activity_abcd1234".

    - `created_at: optional string`

      When this activity occurred.

      format: date-time

    - `default_source_urls: optional array of string`

      The agent's default repository URLs after the update, reduced to scheme, host, and path; credentials and query parameters are never included. Populated only when the update changed them, that is, when "default_source_urls" appears in `updated_fields`. If it appears there, the list is empty, and `omitted_source_url_count` is 0, all default repositories were removed. At most 100 entries are included; `default_source_urls_truncated` indicates when more were granted.

    - `delegation_result_policy: optional string or null`

      The agent's review policy, after the update, for Claude Tag tasks that use a member's personal connectors: "choice" (each member chooses), "review" (members review every result), "direct" (reviewing every result is not offered), or "default" (the update removed the agent's own value). Owners set it for the whole organization, on the organization-level agent. Takes effect only on the Enterprise plan. Present only when the update included it.

    - `guest_policy: optional string or null`

      The agent's response policy, after the update, for Slack channels that include guest users and for Slack Connect channels shared with other organizations: "allow", "restrict", "channel" (the agent responds, using only that channel's own content and configuration), or "default" (the update removed the agent-specific policy, so the agent inherits the surrounding default). In Slack Connect channels, "allow" gives at most "channel" access. Present only when the update changed it.

    - `organization_id: optional string or null`

      Organization ID this activity is associated with.

    - `organization_uuid: optional string or null`

      Organization UUID where the activity occurred. Null when the activity is not tied to an organization (for example, login and logout events or calls to the Compliance API).

    - `slack_alias: optional string or null`

      The agent's Slack trigger word after the update. Present only when the update changed it. An empty value means the agent responds to bare "@Claude" mentions.

    - `updated_fields: optional array of string`

      Names of the configuration fields included in the update, e.g. "display_name", "system_prompt_addendum", "guest_policy". Includes "is_virtual" when this update was the first administrator action on an auto-provisioned agent, which is a durable state change even when no other field was supplied.
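
    Reading the repository change correctly means combining `updated_fields`, `default_source_urls`, `default_source_urls_truncated`, and `omitted_source_url_count`. The following is a minimal sketch of that logic. The field names come from this schema; the type names, function names, and result labels are hypothetical, and treating an absent array as empty is an assumption.

    ```typescript
    // Subset of the ccr_agent_updated fields (interface name is hypothetical).
    interface AgentUpdatedActivity {
      agent_id: string;
      default_source_urls_truncated: boolean;
      omitted_source_url_count: number;
      default_source_urls?: string[];
      updated_fields?: string[];
    }

    // Hypothetical labels for the possible outcomes.
    type RepoChange = "unchanged" | "all_removed" | "partial_list" | "complete_list";

    function classifyRepoChange(a: AgentUpdatedActivity): RepoChange {
      // Assumption: an absent updated_fields array is treated as empty.
      if (!(a.updated_fields ?? []).includes("default_source_urls")) {
        return "unchanged";
      }
      // Capped or omitted entries mean the visible list is not the full grant.
      if (a.default_source_urls_truncated || a.omitted_source_url_count > 0) {
        return "partial_list";
      }
      // Nothing was hidden, so an empty list means every repository was removed.
      const urls = a.default_source_urls ?? [];
      return urls.length === 0 ? "all_removed" : "complete_list";
    }

    // True when this update promoted an auto-provisioned agent.
    function isPromotion(a: AgentUpdatedActivity): boolean {
      return (a.updated_fields ?? []).includes("is_virtual");
    }
    ```

    Checking for omitted entries before checking for an empty list keeps an undisplayable grant from being reported as a removal.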

  - `CcrChannelManagerAdded object`

    An organization owner or admin assigned an organization member to manage the Claude-in-Slack configuration of one Slack channel.

    - `type: optional "ccr_channel_manager_added"`

      default: ccr_channel_manager_added

    - `actor: APIActor or UserActor or UnauthenticatedUserActor or 9 more`

      - `APIActor object`

        - `type: optional "api_actor"`

          default: api_actor

        - `api_key_id: string`

        - `ip_address: string`

        - `user_agent: string`

      - `UserActor object`

        - `type: optional "user_actor"`

          default: user_actor

        - `email_address: string`

          format: email

        - `ip_address: string`

        - `user_agent: string`

        - `user_id: string`

      - `UnauthenticatedUserActor object`

        - `type: optional "unauthenticated_user_actor"`

          default: unauthenticated_user_actor

        - `ip_address: string`

        - `user_agent: string`

        - `unauthenticated_email_address: optional string or null`

          format: email

      - `AnthropicActor object`

        - `type: optional "anthropic_actor"`

          default: anthropic_actor

        - `email_address: optional string or null`

          format: email

      - `SystemActor object`

        Automated background processing performed by Anthropic systems, acting
        without a user or customer credential.

        - `type: optional "system_actor"`

          default: system_actor

        - `service: optional string or null`

          Name of the automated process that performed the action, when known.

      - `AgentActor object`

        An agent acting under its own identity rather than a user's.

        - `type: optional "agent_actor"`

          default: agent_actor

        - `agent_id: string`

          The agent's ID, such as "cagt_01HX...".

      - `AdminAPIKeyActor object`

        - `type: optional "admin_api_key_actor"`

          default: admin_api_key_actor

        - `admin_api_key_id: string`

        - `ip_address: string`

        - `user_agent: string`

      - `ServiceAccountActor object`

        - `type: optional "service_account_actor"`

          default: service_account_actor

        - `ip_address: string`

        - `service_account_id: string`

        - `user_agent: string`

      - `ScimDirectorySyncActor object`

        - `type: optional "scim_directory_sync_actor"`

          default: scim_directory_sync_actor

        - `directory_id: string`

        - `workos_event_id: string`

        - `idp_connection_type: optional string or null`

      - `FederatedIdentityActor object`

        A federated external workload authenticated via a verified OIDC token.

        Carries the verified issuer, subject, and audience claims from the
        presented JWT.

        - `type: optional "federated_identity_actor"`

          default: federated_identity_actor

        - `issuer: string`

        - `subject: string`

        - `audience: optional array of string`

        - `ip_address: optional string or null`

        - `user_agent: optional string or null`

      - `FederatedActor object`

        An external identity asserted by a trusted provider — a cloud-provider
        gateway or a customer-registered federation issuer — acting without an
        Anthropic-provisioned account or service account.

        - `type: optional "federated_actor"`

          default: federated_actor

        - `provider: Aws or Azure or Gcp or Oidc`

          - `Aws object`

            Asserting party: the AWS account the organization is bound to.

            - `type: optional "aws"`

              default: aws

            - `account_id: string`

            - `signed_principal: string`

              The AWS-signed ARN of the IAM principal that requested the token.

          - `Azure object`

            Asserting party: the Azure subscription the organization is bound to.

            - `type: optional "azure"`

              default: azure

            - `subscription_id: string`

          - `Gcp object`

            Asserting party: the GCP project the organization is bound to.

            - `type: optional "gcp"`

              default: gcp

            - `project_number: string`

          - `Oidc object`

            Asserting party: a customer-registered OIDC federation issuer.

            - `type: optional "oidc"`

              default: oidc

            - `issuer: optional string or null`

              The federation issuer's URL. Null when the presented credential failed verification.

        - `ip_address: optional string or null`

        - `subject: optional string or null`

          The provider's verified identifier for the caller; its form depends on the provider.

        - `user_agent: optional string or null`

      - `AttestedDeviceActor object`

        An attested mobile device authenticated via Apple App Attest.

        - `type: optional "attested_device_actor"`

          default: attested_device_actor

        - `external_client_id: string`

        - `kid_hash: string`

        - `ip_address: optional string or null`

        - `user_agent: optional string or null`

    - `agent_id: string`

      ID of the channel's Claude agent ("cagt_...") that the assignment is recorded against.

    - `slack_channel_id: string`

      The Slack channel the member may now manage, e.g. "C01ABC...".

    - `slack_team_id: string`

      The Slack workspace containing the channel, e.g. "T01ABC...".

    - `user_id: string`

      Tagged ID of the member who was assigned.

    - `id: optional string`

      Unique identifier for the activity, e.g. "activity_abcd1234".

    - `created_at: optional string`

      When this activity occurred.

      format: date-time

    - `organization_id: optional string or null`

      Organization ID this activity is associated with.

    - `organization_uuid: optional string or null`

      Organization UUID where the activity occurred. Null when the activity is not tied to an organization (for example, login and logout events or calls to the Compliance API).
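
    The `actor` union is distinguished by its `type` value, which tells you which other fields are present. This sketch turns an assignment into a one-line audit summary. The `type` values and field names come from this schema; the helper names, the output format, and the choice of which field labels an actor are the example's own.

    ```typescript
    // Loose view of the actor union (interface names are hypothetical).
    interface Actor {
      type?: string;
      [field: string]: unknown;
    }

    interface ChannelManagerAddedActivity {
      actor: Actor;
      slack_team_id: string;
      slack_channel_id: string;
      user_id: string;
    }

    // The field chosen to label an actor variant.
    // anthropic_actor is left out: its email_address is always null.
    const ACTOR_ID_FIELD: Record<string, string> = {
      api_actor: "api_key_id",
      user_actor: "email_address",
      unauthenticated_user_actor: "unauthenticated_email_address",
      system_actor: "service",
      agent_actor: "agent_id",
      admin_api_key_actor: "admin_api_key_id",
      service_account_actor: "service_account_id",
      scim_directory_sync_actor: "directory_id",
      federated_identity_actor: "subject",
      federated_actor: "subject",
      attested_device_actor: "external_client_id",
    };

    function actorLabel(actor: Actor): string {
      // "unknown_actor" is a hypothetical placeholder for a missing type.
      const type = actor.type ?? "unknown_actor";
      const field = ACTOR_ID_FIELD[type];
      const value = field ? actor[field] : undefined;
      // Fall back to the bare type when the field is null or absent.
      return typeof value === "string" ? `${type}:${value}` : type;
    }

    function describeAssignment(a: ChannelManagerAddedActivity): string {
      const channel = `${a.slack_team_id}/${a.slack_channel_id}`;
      return `${actorLabel(a.actor)} assigned ${a.user_id} to ${channel}`;
    }
    ```

    A lookup table with a fallback also tolerates actor types the client does not recognize.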

  - `CcrChannelManagerRemoved object`

    An organization owner or admin removed an organization member's assignment to manage the Claude-in-Slack configuration of one Slack channel.

    - `type: optional "ccr_channel_manager_removed"`

      default: ccr_channel_manager_removed

    - `actor: APIActor or UserActor or UnauthenticatedUserActor or 9 more`

      - `APIActor object`

        - `type: optional "api_actor"`

          default: api_actor

        - `api_key_id: string`

        - `ip_address: string`

        - `user_agent: string`

      - `UserActor object`

        - `type: optional "user_actor"`

          default: user_actor

        - `email_address: string`

          format: email

        - `ip_address: string`

        - `user_agent: string`

        - `user_id: string`

      - `UnauthenticatedUserActor object`

        - `type: optional "unauthenticated_user_actor"`

          default: unauthenticated_user_actor

        - `ip_address: string`

        - `user_agent: string`

        - `unauthenticated_email_address: optional string or null`

          format: email

      - `AnthropicActor object`

        - `type: optional "anthropic_actor"`

          default: anthropic_actor

        - `email_address: optional string or null`

          format: email

      - `SystemActor object`

        Automated background processing performed by Anthropic systems, acting
        without a user or customer credential.

        - `type: optional "system_actor"`

          default: system_actor

        - `service: optional string or null`

          Name of the automated process that performed the action, when known.

      - `AgentActor object`

        An agent acting under its own identity rather than a user's.

        - `type: optional "agent_actor"`

          default: agent_actor

        - `agent_id: string`

          The agent's ID, such as "cagt_01HX...".

      - `AdminAPIKeyActor object`

        - `type: optional "admin_api_key_actor"`

          default: admin_api_key_actor

        - `admin_api_key_id: string`

        - `ip_address: string`

        - `user_agent: string`

      - `ServiceAccountActor object`

        - `type: optional "service_account_actor"`

          default: service_account_actor

        - `ip_address: string`

        - `service_account_id: string`

        - `user_agent: string`

      - `ScimDirectorySyncActor object`

        - `type: optional "scim_directory_sync_actor"`

          default: scim_directory_sync_actor

        - `directory_id: string`

        - `workos_event_id: string`

        - `idp_connection_type: optional string or null`

      - `FederatedIdentityActor object`

        A federated external workload authenticated via a verified OIDC token.

        Carries the verified issuer, subject, and audience claims from the
        presented JWT.

        - `type: optional "federated_identity_actor"`

          default: federated_identity_actor

        - `issuer: string`

        - `subject: string`

        - `audience: optional array of string`

        - `ip_address: optional string or null`

        - `user_agent: optional string or null`

      - `FederatedActor object`

        An external identity asserted by a trusted provider — a cloud-provider
        gateway or a customer-registered federation issuer — acting without an
        Anthropic-provisioned account or service account.

        - `type: optional "federated_actor"`

          default: federated_actor

        - `provider: Aws or Azure or Gcp or Oidc`

          - `Aws object`

            Asserting party: the AWS account the organization is bound to.

            - `type: optional "aws"`

              default: aws

            - `account_id: string`

            - `signed_principal: string`

              The AWS-signed ARN of the IAM principal that requested the token.

          - `Azure object`

            Asserting party: the Azure subscription the organization is bound to.

            - `type: optional "azure"`

              default: azure

            - `subscription_id: string`

          - `Gcp object`

            Asserting party: the GCP project the organization is bound to.

            - `type: optional "gcp"`

              default: gcp

            - `project_number: string`

          - `Oidc object`

            Asserting party: a customer-registered OIDC federation issuer.

            - `type: optional "oidc"`

              default: oidc

            - `issuer: optional string or null`

              The federation issuer's URL. Null when the presented credential failed verification.

        - `ip_address: optional string or null`

        - `subject: optional string or null`

          The provider's verified identifier for the caller; its form depends on the provider.

        - `user_agent: optional string or null`

      - `AttestedDeviceActor object`

        An attested mobile device authenticated via Apple App Attest.

        - `type: optional "attested_device_actor"`

          default: attested_device_actor

        - `external_client_id: string`

        - `kid_hash: string`

        - `ip_address: optional string or null`

        - `user_agent: optional string or null`

    - `agent_id: string`

      ID of the channel's Claude agent ("cagt_...") that the assignment was recorded against.

    - `slack_channel_id: string`

      The Slack channel the member managed, e.g. "C01ABC...".

    - `slack_team_id: string`

      The Slack workspace containing the channel, e.g. "T01ABC...".

    - `user_id: string`

      Tagged ID of the member whose assignment was removed.

    - `id: optional string`

      Unique identifier for the activity, e.g. "activity_abcd1234".

    - `created_at: optional string`

      When this activity occurred.

      format: date-time

    - `organization_id: optional string or null`

      Organization ID this activity is associated with.

    - `organization_uuid: optional string or null`

      Organization UUID where the activity occurred. Null when the activity is not tied to an organization (for example, login and logout events or calls to the Compliance API).
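
    Because `ccr_channel_manager_added` and `ccr_channel_manager_removed` share the same channel and member fields, a client could replay them in time order to estimate who manages each channel. This is a minimal sketch, assuming the input holds the complete history and that every activity has `type` and `created_at` set (both are optional in the schema). The type and function names are hypothetical.

    ```typescript
    // Assumption: type and created_at are present on every activity.
    interface ChannelManagerEvent {
      type: "ccr_channel_manager_added" | "ccr_channel_manager_removed";
      created_at: string;
      slack_team_id: string;
      slack_channel_id: string;
      user_id: string;
    }

    // Returns a map from "team/channel" to the set of managing member IDs.
    function currentManagers(events: ChannelManagerEvent[]): Map<string, Set<string>> {
      // Sort a copy oldest first so later events override earlier ones.
      const ordered = events
        .slice()
        .sort((a, b) => Date.parse(a.created_at) - Date.parse(b.created_at));

      const managers = new Map<string, Set<string>>();
      for (const e of ordered) {
        const key = `${e.slack_team_id}/${e.slack_channel_id}`;
        const members = managers.get(key) ?? new Set<string>();
        if (e.type === "ccr_channel_manager_added") {
          members.add(e.user_id);
        } else {
          members.delete(e.user_id);
        }
        // Keep only channels that still have at least one manager.
        if (members.size > 0) {
          managers.set(key, members);
        } else {
          managers.delete(key);
        }
      }
      return managers;
    }
    ```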

  - `CcrCrossSessionMessageAccepted object`

    A message from one of a user's Claude Code cloud sessions was accepted into another of that user's sessions, one that requires a trusted device. Because a cloud session has no device, the server checked that the sending session also requires a trusted device. The message text is not recorded.

    - `type: optional "ccr_cross_session_message_accepted"`

      default: ccr_cross_session_message_accepted

    - `actor: APIActor or UserActor or UnauthenticatedUserActor or 9 more`

      - `APIActor object`

        - `type: optional "api_actor"`

          default: api_actor

        - `api_key_id: string`

        - `ip_address: string`

        - `user_agent: string`

      - `UserActor object`

        - `type: optional "user_actor"`

          default: user_actor

        - `email_address: string`

          format: email

        - `ip_address: string`

        - `user_agent: string`

        - `user_id: string`

      - `UnauthenticatedUserActor object`

        - `type: optional "unauthenticated_user_actor"`

          default: unauthenticated_user_actor

        - `ip_address: string`

        - `user_agent: string`

        - `unauthenticated_email_address: optional string or null`

          format: email

      - `AnthropicActor object`

        - `type: optional "anthropic_actor"`

          default: anthropic_actor

        - `email_address: optional string or null`

          format: email

      - `SystemActor object`

        Automated background processing performed by Anthropic systems, acting
        without a user or customer credential.

        - `type: optional "system_actor"`

          default: system_actor

        - `service: optional string or null`

          Name of the automated process that performed the action, when known.

      - `AgentActor object`

        An agent acting under its own identity rather than a user's.

        - `type: optional "agent_actor"`

          default: agent_actor

        - `agent_id: string`

          The agent's ID, such as "cagt_01HX...".

      - `AdminAPIKeyActor object`

        - `type: optional "admin_api_key_actor"`

          default: admin_api_key_actor

        - `admin_api_key_id: string`

        - `ip_address: string`

        - `user_agent: string`

      - `ServiceAccountActor object`

        - `type: optional "service_account_actor"`

          default: service_account_actor

        - `ip_address: string`

        - `service_account_id: string`

        - `user_agent: string`

      - `ScimDirectorySyncActor object`

        - `type: optional "scim_directory_sync_actor"`

          default: scim_directory_sync_actor

        - `directory_id: string`

        - `workos_event_id: string`

        - `idp_connection_type: optional string or null`

      - `FederatedIdentityActor object`

        A federated external workload authenticated via a verified OIDC token.

        Carries the verified issuer, subject, and audience claims from the
        presented JWT.

        - `type: optional "federated_identity_actor"`

          default: federated_identity_actor

        - `issuer: string`

        - `subject: string`

        - `audience: optional array of string`

        - `ip_address: optional string or null`

        - `user_agent: optional string or null`

      - `FederatedActor object`

        An external identity asserted by a trusted provider — a cloud-provider
        gateway or a customer-registered federation issuer — acting without an
        Anthropic-provisioned account or service account.

        - `type: optional "federated_actor"`

          default: federated_actor

        - `provider: Aws or Azure or Gcp or Oidc`

          - `Aws object`

            Asserting party: the AWS account the organization is bound to.

            - `type: optional "aws"`

              default: aws

            - `account_id: string`

            - `signed_principal: string`

              The AWS-signed ARN of the IAM principal that requested the token.

          - `Azure object`

            Asserting party: the Azure subscription the organization is bound to.

            - `type: optional "azure"`

              default: azure

            - `subscription_id: string`

          - `Gcp object`

            Asserting party: the GCP project the organization is bound to.

            - `type: optional "gcp"`

              default: gcp

            - `project_number: string`

          - `Oidc object`

            Asserting party: a customer-registered OIDC federation issuer.

            - `type: optional "oidc"`

              default: oidc

            - `issuer: optional string or null`

              The federation issuer's URL. Null when the presented credential failed verification.

        - `ip_address: optional string or null`

        - `subject: optional string or null`

          The provider's verified identifier for the caller; its form depends on the provider.

        - `user_agent: optional string or null`

      - `AttestedDeviceActor object`

        An attested mobile device authenticated via Apple App Attest.

        - `type: optional "attested_device_actor"`

          default: attested_device_actor

        - `external_client_id: string`

        - `kid_hash: string`

        - `ip_address: optional string or null`

        - `user_agent: optional string or null`

    - `message_id: string`

      ID of the message as it appears in the receiving session's transcript, e.g. "csev_01HX...".

    - `sender_session_id: string`

      The session that sent the message, e.g. "cse_01HX...".

    - `target_session_id: string`

      The session that received the message, e.g. "cse_01HX...".

    - `id: optional string`

      Unique identifier for the activity, e.g. "activity_abcd1234".

    - `created_at: optional string`

      When this activity occurred.

      format: date-time

    - `organization_id: optional string or null`

      Organization ID this activity is associated with.

    - `organization_uuid: optional string or null`

      Organization UUID where the activity occurred. Null when the activity is not tied to an organization (for example, login and logout events or calls to the Compliance API).
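
    The message text is not recorded, so an audit works from the sender, target, and message IDs. One possible approach, sketched here, groups message IDs by sender and target session. The interface name, function name, and key format are hypothetical.

    ```typescript
    // Subset of the ccr_cross_session_message_accepted fields (name is hypothetical).
    interface CrossSessionMessageActivity {
      message_id: string;
      sender_session_id: string;
      target_session_id: string;
    }

    // Returns a map from "sender -> target" (hypothetical key format) to message IDs.
    function messagesBySessionPair(
      activities: CrossSessionMessageActivity[],
    ): Map<string, Set<string>> {
      const pairs = new Map<string, Set<string>>();
      for (const a of activities) {
        // Direction matters: A -> B is kept separate from B -> A.
        const key = `${a.sender_session_id} -> ${a.target_session_id}`;
        const ids = pairs.get(key) ?? new Set<string>();
        // A Set ignores repeats, such as the same page being fetched twice.
        ids.add(a.message_id);
        pairs.set(key, ids);
      }
      return pairs;
    }
    ```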

  - `CcrRoleChannelAssignmentDeleted object`

    CcrRoleChannelAssignmentDeleted is emitted when an org owner/admin removes an RBAC role's channel assignment row (the role reverts to granting zero channels).

    - `type: optional "ccr_role_channel_assignment_deleted"`

      default: ccr_role_channel_assignment_deleted

    - `actor: APIActor or UserActor or UnauthenticatedUserActor or 9 more`

      - `APIActor object`

        - `type: optional "api_actor"`

          default: api_actor

        - `api_key_id: string`

        - `ip_address: string`

        - `user_agent: string`

      - `UserActor object`

        - `type: optional "user_actor"`

          default: user_actor

        - `email_address: string`

          format: email

        - `ip_address: string`

        - `user_agent: string`

        - `user_id: string`

      - `UnauthenticatedUserActor object`

        - `type: optional "unauthenticated_user_actor"`

          default: unauthenticated_user_actor

        - `ip_address: string`

        - `user_agent: string`

        - `unauthenticated_email_address: optional string or null`

          format: email

      - `AnthropicActor object`

        - `type: optional "anthropic_actor"`

          default: anthropic_actor

        - `email_address: optional string or null`

          format: email

      - `SystemActor object`

        Automated background processing performed by Anthropic systems, acting
        without a user or customer credential.

        - `type: optional "system_actor"`

          default: system_actor

        - `service: optional string or null`

          Name of the automated process that performed the action, when known.

      - `AgentActor object`

        An agent acting under its own identity rather than a user's.

        - `type: optional "agent_actor"`

          default: agent_actor

        - `agent_id: string`

          The agent's ID, such as "cagt_01HX...".

      - `AdminAPIKeyActor object`

        - `type: optional "admin_api_key_actor"`

          default: admin_api_key_actor

        - `admin_api_key_id: string`

        - `ip_address: string`

        - `user_agent: string`

      - `ServiceAccountActor object`

        - `type: optional "service_account_actor"`

          default: service_account_actor

        - `ip_address: string`

        - `service_account_id: string`

        - `user_agent: string`

      - `ScimDirectorySyncActor object`

        - `type: optional "scim_directory_sync_actor"`

          default: scim_directory_sync_actor

        - `directory_id: string`

        - `workos_event_id: string`

        - `idp_connection_type: optional string or null`

      - `FederatedIdentityActor object`

        A federated external workload authenticated via a verified OIDC token.

        Carries the verified issuer, subject, and audience claims from the
        presented JWT.

        - `type: optional "federated_identity_actor"`

          default: federated_identity_actor

        - `issuer: string`

        - `subject: string`

        - `audience: optional array of string`

        - `ip_address: optional string or null`

        - `user_agent: optional string or null`

      - `FederatedActor object`

        An external identity asserted by a trusted provider — a cloud-provider
        gateway or a customer-registered federation issuer — acting without an
        Anthropic-provisioned account or service account.

        - `type: optional "federated_actor"`

          default: federated_actor

        - `provider: Aws or Azure or Gcp or Oidc`

          - `Aws object`

            Asserting party: the AWS account the organization is bound to.

            - `type: optional "aws"`

              default: aws

            - `account_id: string`

            - `signed_principal: string`

              The AWS-signed ARN of the IAM principal that requested the token.

          - `Azure object`

            Asserting party: the Azure subscription the organization is bound to.

            - `type: optional "azure"`

              default: azure

            - `subscription_id: string`

          - `Gcp object`

            Asserting party: the GCP project the organization is bound to.

            - `type: optional "gcp"`

              default: gcp

            - `project_number: string`

          - `Oidc object`

            Asserting party: a customer-registered OIDC federation issuer.

            - `type: optional "oidc"`

              default: oidc

            - `issuer: optional string or null`

              The federation issuer's URL. Null when the presented credential failed verification.

        - `ip_address: optional string or null`

        - `subject: optional string or null`

          The provider's verified identifier for the caller; its form depends on the provider.

        - `user_agent: optional string or null`

      - `AttestedDeviceActor object`

        An attested mobile device authenticated via Apple App Attest.

        - `type: optional "attested_device_actor"`

          default: attested_device_actor

        - `external_client_id: string`

        - `kid_hash: string`

        - `ip_address: optional string or null`

        - `user_agent: optional string or null`

    - `previous_channel_count: number`

      Number of (team, channel) pairs assigned to the role before the deletion.

    - `role_id: string`

      Tagged ID of the role whose channel assignment was removed.

    - `id: optional string`

      Unique identifier for the activity, e.g. "activity_abcd1234".

    - `created_at: optional string`

      When this activity occurred.

      format: date-time

    - `organization_id: optional string or null`

      Organization ID this activity is associated with.

    - `organization_uuid: optional string or null`

      Organization UUID where the activity occurred. Null when the activity is not tied to an organization (for example, login and logout events or calls to the Compliance API).
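
    A deletion leaves the role with zero channels, so `previous_channel_count` is the number of (team, channel) pairs the role lost. This sketch totals that number per role, which may help when reviewing access changes. The interface and function names are hypothetical, and it assumes the input contains no duplicate activities.

    ```typescript
    // Subset of the ccr_role_channel_assignment_deleted fields (name is hypothetical).
    interface RoleAssignmentDeletedActivity {
      role_id: string;
      previous_channel_count: number;
    }

    // Returns [role_id, pairs revoked] entries, largest total first.
    // Assumption: each deletion appears exactly once in the input.
    function revokedPairsByRole(
      activities: RoleAssignmentDeletedActivity[],
    ): Array<[string, number]> {
      const totals = new Map<string, number>();
      for (const a of activities) {
        totals.set(a.role_id, (totals.get(a.role_id) ?? 0) + a.previous_channel_count);
      }
      return Array.from(totals.entries())
        .filter(([, count]) => count > 0) // skip roles that lost no channels
        .sort((a, b) => b[1] - a[1]);
    }
    ```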

  - `CcrRoleChannelAssignmentUpdated object`

    CcrRoleChannelAssignmentUpdated is emitted when an org owner/admin sets or replaces the list of Slack channels an RBAC role's holders may configure via the delegated Claude-in-Slack channel-manage surface.

    - `type: optional "ccr_role_channel_assignment_updated"`

      default: ccr_role_channel_assignment_updated

    - `actor: APIActor or UserActor or UnauthenticatedUserActor or 9 more`

      - `APIActor object`

        - `type: optional "api_actor"`

          default: api_actor

        - `api_key_id: string`

        - `ip_address: string`

        - `user_agent: string`

      - `UserActor object`

        - `type: optional "user_actor"`

          default: user_actor

        - `email_address: string`

          format: email

        - `ip_address: string`

        - `user_agent: string`

        - `user_id: string`

      - `UnauthenticatedUserActor object`

        - `type: optional "unauthenticated_user_actor"`

          default: unauthenticated_user_actor

        - `ip_address: string`

        - `user_agent: string`

        - `unauthenticated_email_address: optional string or null`

          format: email

      - `AnthropicActor object`

        - `type: optional "anthropic_actor"`

          default: anthropic_actor

        - `email_address: optional string or null`

          format: email

      - `SystemActor object`

        Automated background processing performed by Anthropic systems, acting
        without a user or customer credential.

        - `type: optional "system_actor"`

          default: system_actor

        - `service: optional string or null`

          Name of the automated process that performed the action, when known.

      - `AgentActor object`

        An agent acting under its own identity rather than a user's.

        - `type: optional "agent_actor"`

          default: agent_actor

        - `agent_id: string`

          The agent's ID, such as "cagt_01HX...".

      - `AdminAPIKeyActor object`

        - `type: optional "admin_api_key_actor"`

          default: admin_api_key_actor

        - `admin_api_key_id: string`

        - `ip_address: string`

        - `user_agent: string`

      - `ServiceAccountActor object`

        - `type: optional "service_account_actor"`

          default: service_account_actor

        - `ip_address: string`

        - `service_account_id: string`

        - `user_agent: string`

      - `ScimDirectorySyncActor object`

        - `type: optional "scim_directory_sync_actor"`

          default: scim_directory_sync_actor

        - `directory_id: string`

        - `workos_event_id: string`

        - `idp_connection_type: optional string or null`

      - `FederatedIdentityActor object`

        A federated external workload authenticated via a verified OIDC token.

        Carries the verified issuer, subject, and audience claims from the
        presented JWT.

        - `type: optional "federated_identity_actor"`

          default: federated_identity_actor

        - `issuer: string`

        - `subject: string`

        - `audience: optional array of string`

        - `ip_address: optional string or null`

        - `user_agent: optional string or null`

      - `FederatedActor object`

        An external identity asserted by a trusted provider — a cloud-provider
        gateway or a customer-registered federation issuer — acting without an
        Anthropic-provisioned account or service account.

        - `type: optional "federated_actor"`

          default: federated_actor

        - `provider: Aws or Azure or Gcp or Oidc`

          - `Aws object`

            Asserting party: the AWS account the organization is bound to.

            - `type: optional "aws"`

              default: aws

            - `account_id: string`

            - `signed_principal: string`

              The AWS-signed ARN of the IAM principal that requested the token.

          - `Azure object`

            Asserting party: the Azure subscription the organization is bound to.

            - `type: optional "azure"`

              default: azure

            - `subscription_id: string`

          - `Gcp object`

            Asserting party: the GCP project the organization is bound to.

            - `type: optional "gcp"`

              default: gcp

            - `project_number: string`

          - `Oidc object`

            Asserting party: a customer-registered OIDC federation issuer.

            - `type: optional "oidc"`

              default: oidc

            - `issuer: optional string or null`

              The federation issuer's URL. Null when the presented credential failed verification.

        - `ip_address: optional string or null`

        - `subject: optional string or null`

          The provider's verified identifier for the caller; its form depends on the provider.

        - `user_agent: optional string or null`

      - `AttestedDeviceActor object`

        An attested mobile device authenticated via Apple App Attest.

        - `type: optional "attested_device_actor"`

          default: attested_device_actor

        - `external_client_id: string`

        - `kid_hash: string`

        - `ip_address: optional string or null`

        - `user_agent: optional string or null`

    - `channel_count: number`

      Number of channels assigned after the update.

    - `previous_channel_count: number`

      Number of channels assigned before the update.

    - `role_id: string`

      Tagged ID of the role whose channel assignment was updated.

    - `id: optional string`

      Unique identifier for the activity, e.g. "activity_abcd1234".

    - `agent_ids: optional array of string`

      IDs of the channel-silo agents ("cagt_...") assigned after the update. Capped at 100 entries; `channel_count` carries the uncapped total.

    - `created_at: optional string`

      When this activity occurred.

      format: date-time

    - `organization_id: optional string or null`

      ID of the organization this activity is associated with.

    - `organization_uuid: optional string or null`

      UUID of the organization where the activity occurred. Null when the activity is not tied to an organization (for example, login and logout events or calls to the Compliance API).
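
    Since `agent_ids` is capped at 100 entries, comparing its length with `channel_count` is one way to tell whether the list is complete. This minimal sketch assumes one `agent_ids` entry per assigned channel; the `summarizeAssignment` helper and the sample values are hypothetical.

    ```typescript
    // Subset of the fields on this activity type.
    interface RoleChannelAssignmentUpdated {
      role_id: string;
      channel_count: number;
      previous_channel_count: number;
      agent_ids?: string[];
    }

    // Hypothetical helper. Assumes one agent ID per assigned channel.
    function summarizeAssignment(activity: RoleChannelAssignmentUpdated) {
      const listed = activity.agent_ids?.length ?? 0;
      return {
        roleId: activity.role_id,
        // Positive when the role gained channels overall, negative when it lost them.
        netChange: activity.channel_count - activity.previous_channel_count,
        // True when fewer agent IDs are listed than the uncapped total.
        agentListIncomplete: listed < activity.channel_count,
      };
    }

    // Placeholder data: 100 listed agents out of 120 assigned channels.
    const sampleAgentIds: string[] = [];
    for (let i = 0; i < 100; i++) {
      sampleAgentIds.push(`cagt_example_${i}`);
    }
    const assignmentSummary = summarizeAssignment({
      role_id: "example_role",
      channel_count: 120,
      previous_channel_count: 90,
      agent_ids: sampleAgentIds,
    });
    console.log(assignmentSummary);
    ```

    A `netChange` of zero does not mean nothing changed: the list may have been replaced with different channels of the same count.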

  - `CcrRoutineTagsUpdated object`

    The tags on a Claude Code routine (also called a scheduled task in the apps) were updated: values were set or changed for some tag keys, or removed from others.

    - `type: optional "ccr_routine_tags_updated"`

      default: ccr_routine_tags_updated

    - `actor: APIActor or UserActor or UnauthenticatedUserActor or 9 more`

      - `APIActor object`

        - `type: optional "api_actor"`

          default: api_actor

        - `api_key_id: string`

        - `ip_address: string`

        - `user_agent: string`

      - `UserActor object`

        - `type: optional "user_actor"`

          default: user_actor

        - `email_address: string`

          format: email

        - `ip_address: string`

        - `user_agent: string`

        - `user_id: string`

      - `UnauthenticatedUserActor object`

        - `type: optional "unauthenticated_user_actor"`

          default: unauthenticated_user_actor

        - `ip_address: string`

        - `user_agent: string`

        - `unauthenticated_email_address: optional string or null`

          format: email

      - `AnthropicActor object`

        - `type: optional "anthropic_actor"`

          default: anthropic_actor

        - `email_address: optional string or null`

          format: email

      - `SystemActor object`

        Automated background processing performed by Anthropic systems, acting
        without a user or customer credential.

        - `type: optional "system_actor"`

          default: system_actor

        - `service: optional string or null`

          Name of the automated process that performed the action, when known.

      - `AgentActor object`

        An agent acting under its own identity rather than a user's.

        - `type: optional "agent_actor"`

          default: agent_actor

        - `agent_id: string`

          The agent's ID, such as "cagt_01HX...".

      - `AdminAPIKeyActor object`

        - `type: optional "admin_api_key_actor"`

          default: admin_api_key_actor

        - `admin_api_key_id: string`

        - `ip_address: string`

        - `user_agent: string`

      - `ServiceAccountActor object`

        - `type: optional "service_account_actor"`

          default: service_account_actor

        - `ip_address: string`

        - `service_account_id: string`

        - `user_agent: string`

      - `ScimDirectorySyncActor object`

        - `type: optional "scim_directory_sync_actor"`

          default: scim_directory_sync_actor

        - `directory_id: string`

        - `workos_event_id: string`

        - `idp_connection_type: optional string or null`

      - `FederatedIdentityActor object`

        A federated external workload authenticated via a verified OIDC token.

        Carries the verified issuer, subject, and audience claims from the
        presented JWT.

        - `type: optional "federated_identity_actor"`

          default: federated_identity_actor

        - `issuer: string`

        - `subject: string`

        - `audience: optional array of string`

        - `ip_address: optional string or null`

        - `user_agent: optional string or null`

      - `FederatedActor object`

        An external identity asserted by a trusted provider — a cloud-provider
        gateway or a customer-registered federation issuer — acting without an
        Anthropic-provisioned account or service account.

        - `type: optional "federated_actor"`

          default: federated_actor

        - `provider: Aws or Azure or Gcp or Oidc`

          - `Aws object`

            Asserting party: the AWS account the organization is bound to.

            - `type: optional "aws"`

              default: aws

            - `account_id: string`

            - `signed_principal: string`

              The AWS-signed ARN of the IAM principal that requested the token.

          - `Azure object`

            Asserting party: the Azure subscription the organization is bound to.

            - `type: optional "azure"`

              default: azure

            - `subscription_id: string`

          - `Gcp object`

            Asserting party: the GCP project the organization is bound to.

            - `type: optional "gcp"`

              default: gcp

            - `project_number: string`

          - `Oidc object`

            Asserting party: a customer-registered OIDC federation issuer.

            - `type: optional "oidc"`

              default: oidc

            - `issuer: optional string or null`

              The federation issuer's URL. Null when the presented credential failed verification.

        - `ip_address: optional string or null`

        - `subject: optional string or null`

          The provider's verified identifier for the caller; its form depends on the provider.

        - `user_agent: optional string or null`

      - `AttestedDeviceActor object`

        An attested mobile device authenticated via Apple App Attest.

        - `type: optional "attested_device_actor"`

          default: attested_device_actor

        - `external_client_id: string`

        - `kid_hash: string`

        - `ip_address: optional string or null`

        - `user_agent: optional string or null`

    - `scheduled_task_id: string`

      ID of the routine whose tags changed, e.g. "trig_01HX...".

    - `id: optional string`

      Unique identifier for the activity, e.g. "activity_abcd1234".

    - `created_at: optional string`

      When this activity occurred.

      format: date-time

    - `organization_id: optional string or null`

      ID of the organization this activity is associated with.

    - `organization_uuid: optional string or null`

      UUID of the organization where the activity occurred. Null when the activity is not tied to an organization (for example, login and logout events or calls to the Compliance API).

    - `removed_claude_project_tag_key_ids: optional array of string`

      Tagged IDs of the tag keys whose value was removed from the routine.

    - `set_claude_project_tag_key_ids: optional array of string`

      Tagged IDs of the tag keys whose value on the routine was set or changed.
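
    Each activity lists only the tag keys that changed, so replaying a routine's activities in time order suggests which keys currently hold a value (the schema does not include the values themselves). This minimal sketch assumes you have the routine's full tag history; the `tagKeysWithValues` helper and the sample IDs are hypothetical.

    ```typescript
    // Subset of the fields on this activity type.
    interface RoutineTagsUpdated {
      scheduled_task_id: string;
      created_at?: string;
      set_claude_project_tag_key_ids?: string[];
      removed_claude_project_tag_key_ids?: string[];
    }

    // Hypothetical helper. Assumes `activities` covers the routine's full history.
    function tagKeysWithValues(
      activities: RoutineTagsUpdated[],
      routineId: string
    ): string[] {
      // Keep this routine's timestamped activities and order them oldest first.
      const ordered = activities
        .filter((a) => a.scheduled_task_id === routineId && !!a.created_at)
        .sort(
          (a, b) =>
            Date.parse(a.created_at as string) - Date.parse(b.created_at as string)
        );

      const present: Record<string, boolean> = {};
      for (const a of ordered) {
        for (const key of a.set_claude_project_tag_key_ids ?? []) {
          present[key] = true;
        }
        for (const key of a.removed_claude_project_tag_key_ids ?? []) {
          delete present[key];
        }
      }
      return Object.keys(present).sort();
    }

    // Placeholder data, deliberately listed newest first.
    const currentKeys = tagKeysWithValues(
      [
        {
          scheduled_task_id: "trig_example",
          created_at: "2025-01-02T00:00:00Z",
          removed_claude_project_tag_key_ids: ["key_a"],
        },
        {
          scheduled_task_id: "trig_example",
          created_at: "2025-01-01T00:00:00Z",
          set_claude_project_tag_key_ids: ["key_a", "key_b"],
        },
      ],
      "trig_example"
    );
    console.log(currentKeys);
    ```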

  - `CcrSessionCreated object`

    A Claude Code session was created. A session is one coding interaction with Claude.

    - `type: optional "ccr_session_created"`

      default: ccr_session_created

    - `actor: APIActor or UserActor or UnauthenticatedUserActor or 9 more`

      - `APIActor object`

        - `type: optional "api_actor"`

          default: api_actor

        - `api_key_id: string`

        - `ip_address: string`

        - `user_agent: string`

      - `UserActor object`

        - `type: optional "user_actor"`

          default: user_actor

        - `email_address: string`

          format: email

        - `ip_address: string`

        - `user_agent: string`

        - `user_id: string`

      - `UnauthenticatedUserActor object`

        - `type: optional "unauthenticated_user_actor"`

          default: unauthenticated_user_actor

        - `ip_address: string`

        - `user_agent: string`

        - `unauthenticated_email_address: optional string or null`

          format: email

      - `AnthropicActor object`

        - `type: optional "anthropic_actor"`

          default: anthropic_actor

        - `email_address: optional string or null`

          format: email

      - `SystemActor object`

        Automated background processing performed by Anthropic systems, acting
        without a user or customer credential.

        - `type: optional "system_actor"`

          default: system_actor

        - `service: optional string or null`

          Name of the automated process that performed the action, when known.

      - `AgentActor object`

        An agent acting under its own identity rather than a user's.

        - `type: optional "agent_actor"`

          default: agent_actor

        - `agent_id: string`

          The agent's ID, such as "cagt_01HX...".

      - `AdminAPIKeyActor object`

        - `type: optional "admin_api_key_actor"`

          default: admin_api_key_actor

        - `admin_api_key_id: string`

        - `ip_address: string`

        - `user_agent: string`

      - `ServiceAccountActor object`

        - `type: optional "service_account_actor"`

          default: service_account_actor

        - `ip_address: string`

        - `service_account_id: string`

        - `user_agent: string`

      - `ScimDirectorySyncActor object`

        - `type: optional "scim_directory_sync_actor"`

          default: scim_directory_sync_actor

        - `directory_id: string`

        - `workos_event_id: string`

        - `idp_connection_type: optional string or null`

      - `FederatedIdentityActor object`

        A federated external workload authenticated via a verified OIDC token.

        Carries the verified issuer, subject, and audience claims from the
        presented JWT.

        - `type: optional "federated_identity_actor"`

          default: federated_identity_actor

        - `issuer: string`

        - `subject: string`

        - `audience: optional array of string`

        - `ip_address: optional string or null`

        - `user_agent: optional string or null`

      - `FederatedActor object`

        An external identity asserted by a trusted provider — a cloud-provider
        gateway or a customer-registered federation issuer — acting without an
        Anthropic-provisioned account or service account.

        - `type: optional "federated_actor"`

          default: federated_actor

        - `provider: Aws or Azure or Gcp or Oidc`

          - `Aws object`

            Asserting party: the AWS account the organization is bound to.

            - `type: optional "aws"`

              default: aws

            - `account_id: string`

            - `signed_principal: string`

              The AWS-signed ARN of the IAM principal that requested the token.

          - `Azure object`

            Asserting party: the Azure subscription the organization is bound to.

            - `type: optional "azure"`

              default: azure

            - `subscription_id: string`

          - `Gcp object`

            Asserting party: the GCP project the organization is bound to.

            - `type: optional "gcp"`

              default: gcp

            - `project_number: string`

          - `Oidc object`

            Asserting party: a customer-registered OIDC federation issuer.

            - `type: optional "oidc"`

              default: oidc

            - `issuer: optional string or null`

              The federation issuer's URL. Null when the presented credential failed verification.

        - `ip_address: optional string or null`

        - `subject: optional string or null`

          The provider's verified identifier for the caller; its form depends on the provider.

        - `user_agent: optional string or null`

      - `AttestedDeviceActor object`

        An attested mobile device authenticated via Apple App Attest.

        - `type: optional "attested_device_actor"`

          default: attested_device_actor

        - `external_client_id: string`

        - `kid_hash: string`

        - `ip_address: optional string or null`

        - `user_agent: optional string or null`

    - `session_id: string`

      The session that was created, e.g. "cse_01HX...".

    - `id: optional string`

      Unique identifier for the activity, e.g. "activity_abcd1234".

    - `agent_id: optional string or null`

      The Claude Code agent attached to the session, e.g. "cagt_01HX...". Omitted when the session was created without an agent.

    - `claude_project_id: optional string or null`

      The Claude project named when the session was created, e.g. "claude_proj_01HX...". Omitted when no project was named at creation.

    - `created_at: optional string`

      When this activity occurred.

      format: date-time

    - `organization_id: optional string or null`

      ID of the organization this activity is associated with.

    - `organization_uuid: optional string or null`

      UUID of the organization where the activity occurred. Null when the activity is not tied to an organization (for example, login and logout events or calls to the Compliance API).

    - `runner_pool_id: optional string or null`

      The self-hosted runner pool the session was created on, e.g. "ccpool_01HX...". Null when the session was not created on a self-hosted runner pool, when its pool is not known, or when the event was recorded before this field was introduced.
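
    A null `runner_pool_id` has three possible causes, so it does not prove that a session ran outside a self-hosted pool. The minimal sketch here reports it as "not recorded" instead of guessing; the `describeSession` helper, its labels, and the sample IDs are hypothetical.

    ```typescript
    // Subset of the fields on this activity type.
    interface SessionCreated {
      session_id: string;
      agent_id?: string | null;
      claude_project_id?: string | null;
      runner_pool_id?: string | null;
    }

    // Hypothetical helper: builds a one-line description of a new session.
    function describeSession(activity: SessionCreated): string {
      const agent = activity.agent_id ?? "no agent";
      const project = activity.claude_project_id ?? "no project named";
      // Null may mean "not self-hosted", "pool unknown", or "older event".
      const pool = activity.runner_pool_id ?? "runner pool not recorded";
      return `${activity.session_id}: ${agent}, ${project}, ${pool}`;
    }

    // Placeholder IDs.
    const sessionLine = describeSession({
      session_id: "cse_example",
      agent_id: "cagt_example",
      runner_pool_id: null,
    });
    console.log(sessionLine);
    ```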

  - `CcrSessionDeleted object`

    A Claude Code session was deleted.

    - `type: optional "ccr_session_deleted"`

      default: ccr_session_deleted

    - `actor: APIActor or UserActor or UnauthenticatedUserActor or 9 more`

      - `APIActor object`

        - `type: optional "api_actor"`

          default: api_actor

        - `api_key_id: string`

        - `ip_address: string`

        - `user_agent: string`

      - `UserActor object`

        - `type: optional "user_actor"`

          default: user_actor

        - `email_address: string`

          format: email

        - `ip_address: string`

        - `user_agent: string`

        - `user_id: string`

      - `UnauthenticatedUserActor object`

        - `type: optional "unauthenticated_user_actor"`

          default: unauthenticated_user_actor

        - `ip_address: string`

        - `user_agent: string`

        - `unauthenticated_email_address: optional string or null`

          format: email

      - `AnthropicActor object`

        - `type: optional "anthropic_actor"`

          default: anthropic_actor

        - `email_address: optional string or null`

          format: email

      - `SystemActor object`

        Automated background processing performed by Anthropic systems, acting
        without a user or customer credential.

        - `type: optional "system_actor"`

          default: system_actor

        - `service: optional string or null`

          Name of the automated process that performed the action, when known.

      - `AgentActor object`

        An agent acting under its own identity rather than a user's.

        - `type: optional "agent_actor"`

          default: agent_actor

        - `agent_id: string`

          The agent's ID, such as "cagt_01HX...".

      - `AdminAPIKeyActor object`

        - `type: optional "admin_api_key_actor"`

          default: admin_api_key_actor

        - `admin_api_key_id: string`

        - `ip_address: string`

        - `user_agent: string`

      - `ServiceAccountActor object`

        - `type: optional "service_account_actor"`

          default: service_account_actor

        - `ip_address: string`

        - `service_account_id: string`

        - `user_agent: string`

      - `ScimDirectorySyncActor object`

        - `type: optional "scim_directory_sync_actor"`

          default: scim_directory_sync_actor

        - `directory_id: string`

        - `workos_event_id: string`

        - `idp_connection_type: optional string or null`

      - `FederatedIdentityActor object`

        A federated external workload authenticated via a verified OIDC token.

        Carries the verified issuer, subject, and audience claims from the
        presented JWT.

        - `type: optional "federated_identity_actor"`

          default: federated_identity_actor

        - `issuer: string`

        - `subject: string`

        - `audience: optional array of string`

        - `ip_address: optional string or null`

        - `user_agent: optional string or null`

      - `FederatedActor object`

        An external identity asserted by a trusted provider — a cloud-provider
        gateway or a customer-registered federation issuer — acting without an
        Anthropic-provisioned account or service account.

        - `type: optional "federated_actor"`

          default: federated_actor

        - `provider: Aws or Azure or Gcp or Oidc`

          - `Aws object`

            Asserting party: the AWS account the organization is bound to.

            - `type: optional "aws"`

              default: aws

            - `account_id: string`

            - `signed_principal: string`

              The AWS-signed ARN of the IAM principal that requested the token.

          - `Azure object`

            Asserting party: the Azure subscription the organization is bound to.

            - `type: optional "azure"`

              default: azure

            - `subscription_id: string`

          - `Gcp object`

            Asserting party: the GCP project the organization is bound to.

            - `type: optional "gcp"`

              default: gcp

            - `project_number: string`

          - `Oidc object`

            Asserting party: a customer-registered OIDC federation issuer.

            - `type: optional "oidc"`

              default: oidc

            - `issuer: optional string or null`

              The federation issuer's URL. Null when the presented credential failed verification.

        - `ip_address: optional string or null`

        - `subject: optional string or null`

          The provider's verified identifier for the caller; its form depends on the provider.

        - `user_agent: optional string or null`

      - `AttestedDeviceActor object`

        An attested mobile device authenticated via Apple App Attest.

        - `type: optional "attested_device_actor"`

          default: attested_device_actor

        - `external_client_id: string`

        - `kid_hash: string`

        - `ip_address: optional string or null`

        - `user_agent: optional string or null`

    - `session_id: string`

      The session that was deleted, e.g. "cse_01HX...".

    - `id: optional string`

      Unique identifier for the activity, e.g. "activity_abcd1234".

    - `created_at: optional string`

      When this activity occurred.

      format: date-time

    - `organization_id: optional string or null`

      ID of the organization this activity is associated with.

    - `organization_uuid: optional string or null`

      UUID of the organization where the activity occurred. Null when the activity is not tied to an organization (for example, login and logout events or calls to the Compliance API).

    - `runner_pool_id: optional string or null`

      The self-hosted runner pool the session was on when it was deleted, e.g. "ccpool_01HX...". Null when the session was not on a self-hosted runner pool, when its pool is not known, or when the event was recorded before this field was introduced.
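
    Both `ccr_session_created` and `ccr_session_deleted` carry a `session_id`, so the two can be joined to estimate how long a session existed. This minimal sketch assumes `type` is present and that each session has at most one activity of each kind; the `sessionLifetimesMs` helper and the sample values are hypothetical.

    ```typescript
    // Fields shared by the session created and session deleted activities.
    interface SessionActivity {
      type?: string;
      session_id: string;
      created_at?: string;
    }

    // Hypothetical helper. Assumes at most one create and one delete per session.
    function sessionLifetimesMs(
      activities: SessionActivity[]
    ): Record<string, number> {
      const createdAt: Record<string, number> = {};
      const deletedAt: Record<string, number> = {};
      for (const a of activities) {
        if (!a.created_at) {
          continue; // No timestamp, so nothing to measure.
        }
        if (a.type === "ccr_session_created") {
          createdAt[a.session_id] = Date.parse(a.created_at);
        } else if (a.type === "ccr_session_deleted") {
          deletedAt[a.session_id] = Date.parse(a.created_at);
        }
      }

      // Report only sessions for which both activities were seen.
      const lifetimes: Record<string, number> = {};
      for (const sessionId of Object.keys(deletedAt)) {
        if (sessionId in createdAt) {
          lifetimes[sessionId] = deletedAt[sessionId] - createdAt[sessionId];
        }
      }
      return lifetimes;
    }

    // Placeholder data: one complete pair and one session never deleted.
    const lifetimesMs = sessionLifetimesMs([
      { type: "ccr_session_deleted", session_id: "cse_a", created_at: "2025-01-01T10:30:00Z" },
      { type: "ccr_session_created", session_id: "cse_a", created_at: "2025-01-01T10:00:00Z" },
      { type: "ccr_session_created", session_id: "cse_b", created_at: "2025-01-01T11:00:00Z" },
    ]);
    console.log(lifetimesMs);
    ```

    Collecting both timestamps before joining keeps the result independent of the order in which activities arrive.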

  - `CcrSessionFeedbackSubmitted object`

    A user sent Anthropic feedback on a Claude Code session that included part of the session's transcript or the ID of a model response in it. Not every such report produces this activity.

    - `type: optional "ccr_session_feedback_submitted"`

      default: ccr_session_feedback_submitted

    - `actor: APIActor or UserActor or UnauthenticatedUserActor or 9 more`

      - `APIActor object`

        - `type: optional "api_actor"`

          default: api_actor

        - `api_key_id: string`

        - `ip_address: string`

        - `user_agent: string`

      - `UserActor object`

        - `type: optional "user_actor"`

          default: user_actor

        - `email_address: string`

          format: email

        - `ip_address: string`

        - `user_agent: string`

        - `user_id: string`

      - `UnauthenticatedUserActor object`

        - `type: optional "unauthenticated_user_actor"`

          default: unauthenticated_user_actor

        - `ip_address: string`

        - `user_agent: string`

        - `unauthenticated_email_address: optional string or null`

          format: email

      - `AnthropicActor object`

        - `type: optional "anthropic_actor"`

          default: anthropic_actor

        - `email_address: optional string or null`

          format: email

      - `SystemActor object`

        Automated background processing performed by Anthropic systems, acting
        without a user or customer credential.

        - `type: optional "system_actor"`

          default: system_actor

        - `service: optional string or null`

          Name of the automated process that performed the action, when known.

      - `AgentActor object`

        An agent acting under its own identity rather than a user's.

        - `type: optional "agent_actor"`

          default: agent_actor

        - `agent_id: string`

          The agent's ID, such as "cagt_01HX...".

      - `AdminAPIKeyActor object`

        - `type: optional "admin_api_key_actor"`

          default: admin_api_key_actor

        - `admin_api_key_id: string`

        - `ip_address: string`

        - `user_agent: string`

      - `ServiceAccountActor object`

        - `type: optional "service_account_actor"`

          default: service_account_actor

        - `ip_address: string`

        - `service_account_id: string`

        - `user_agent: string`

      - `ScimDirectorySyncActor object`

        - `type: optional "scim_directory_sync_actor"`

          default: scim_directory_sync_actor

        - `directory_id: string`

        - `workos_event_id: string`

        - `idp_connection_type: optional string or null`

      - `FederatedIdentityActor object`

        A federated external workload authenticated via a verified OIDC token.

        Carries the verified issuer, subject, and audience claims from the
        presented JWT.

        - `type: optional "federated_identity_actor"`

          default: federated_identity_actor

        - `issuer: string`

        - `subject: string`

        - `audience: optional array of string`

        - `ip_address: optional string or null`

        - `user_agent: optional string or null`

      - `FederatedActor object`

        An external identity asserted by a trusted provider — a cloud-provider
        gateway or a customer-registered federation issuer — acting without an
        Anthropic-provisioned account or service account.

        - `type: optional "federated_actor"`

          default: federated_actor

        - `provider: Aws or Azure or Gcp or Oidc`

          - `Aws object`

            Asserting party: the AWS account the organization is bound to.

            - `type: optional "aws"`

              default: aws

            - `account_id: string`

            - `signed_principal: string`

              The AWS-signed ARN of the IAM principal that requested the token.

          - `Azure object`

            Asserting party: the Azure subscription the organization is bound to.

            - `type: optional "azure"`

              default: azure

            - `subscription_id: string`

          - `Gcp object`

            Asserting party: the GCP project the organization is bound to.

            - `type: optional "gcp"`

              default: gcp

            - `project_number: string`

          - `Oidc object`

            Asserting party: a customer-registered OIDC federation issuer.

            - `type: optional "oidc"`

              default: oidc

            - `issuer: optional string or null`

              The federation issuer's URL. Null when the presented credential failed verification.

        - `ip_address: optional string or null`

        - `subject: optional string or null`

          The provider's verified identifier for the caller; its form depends on the provider.

        - `user_agent: optional string or null`

      - `AttestedDeviceActor object`

        An attested mobile device authenticated via Apple App Attest.

        - `type: optional "attested_device_actor"`

          default: attested_device_actor

        - `external_client_id: string`

        - `kid_hash: string`

        - `ip_address: optional string or null`

        - `user_agent: optional string or null`

    - `session_id: string`

      The session that the feedback is about, e.g. "cse_01HX...".

    - `id: optional string`

      Unique identifier for the activity, e.g. "activity_abcd1234".

    - `created_at: optional string`

      When this activity occurred.

      format: date-time

    - `organization_id: optional string or null`

      ID of the organization this activity is associated with.

    - `organization_uuid: optional string or null`

      UUID of the organization where the activity occurred. Null when the activity is not tied to an organization (for example, login and logout events or calls to the Compliance API).
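
    The `actor` field takes one of twelve shapes, and a federated actor's `provider` takes one of four. Switching on `type` is one way to pick an identifying field for each. This minimal sketch declares `type` as optional, as the schema does; the helper names, label formats, and sample values are hypothetical.

    ```typescript
    // The schema marks `type` optional.
    type Provider =
      | { type?: "aws"; account_id: string }
      | { type?: "azure"; subscription_id: string }
      | { type?: "gcp"; project_number: string }
      | { type?: "oidc"; issuer?: string | null };

    // Only the fields read by `actorLabel` are declared.
    type Actor =
      | { type?: "api_actor"; api_key_id: string }
      | { type?: "user_actor"; email_address: string }
      | { type?: "unauthenticated_user_actor"; ip_address: string }
      | { type?: "anthropic_actor"; email_address?: string | null }
      | { type?: "system_actor"; service?: string | null }
      | { type?: "agent_actor"; agent_id: string }
      | { type?: "admin_api_key_actor"; admin_api_key_id: string }
      | { type?: "service_account_actor"; service_account_id: string }
      | { type?: "scim_directory_sync_actor"; directory_id: string }
      | { type?: "federated_identity_actor"; issuer: string; subject: string }
      | { type?: "federated_actor"; provider: Provider }
      | { type?: "attested_device_actor"; external_client_id: string };

    // Hypothetical helper: names the party that asserted a federated identity.
    function providerLabel(provider: Provider): string {
      switch (provider.type) {
        case "aws":
          return `aws ${provider.account_id}`;
        case "azure":
          return `azure ${provider.subscription_id}`;
        case "gcp":
          return `gcp ${provider.project_number}`;
        case "oidc":
          // A null issuer means the credential failed verification.
          return `oidc ${provider.issuer ?? "unverified"}`;
        default:
          return "unknown provider";
      }
    }

    // Hypothetical helper: picks one identifying value per actor type.
    function actorLabel(actor: Actor): string {
      switch (actor.type) {
        case "api_actor":
          return `api key ${actor.api_key_id}`;
        case "user_actor":
          return `user ${actor.email_address}`;
        case "unauthenticated_user_actor":
          return `unauthenticated user at ${actor.ip_address}`;
        case "anthropic_actor":
          return `anthropic ${actor.email_address ?? "(no email)"}`;
        case "system_actor":
          return `system ${actor.service ?? "(unknown process)"}`;
        case "agent_actor":
          return `agent ${actor.agent_id}`;
        case "admin_api_key_actor":
          return `admin key ${actor.admin_api_key_id}`;
        case "service_account_actor":
          return `service account ${actor.service_account_id}`;
        case "scim_directory_sync_actor":
          return `scim directory ${actor.directory_id}`;
        case "federated_identity_actor":
          return `${actor.subject} from ${actor.issuer}`;
        case "federated_actor":
          return `federated via ${providerLabel(actor.provider)}`;
        case "attested_device_actor":
          return `device client ${actor.external_client_id}`;
        default:
          // Covers a missing or unrecognized `type` at runtime.
          return "unknown actor";
      }
    }

    // Placeholder address.
    console.log(actorLabel({ type: "user_actor", email_address: "user@example.com" }));
    ```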

  - `CcrSessionFileAdded object`

    A user added a file to a Claude Code session. Not every file added to a session produces this activity.

    - `type: optional "ccr_session_file_added"`

      default: ccr_session_file_added

    - `actor: APIActor or UserActor or UnauthenticatedUserActor or 9 more`

      - `APIActor object`

        - `type: optional "api_actor"`

          default: api_actor

        - `api_key_id: string`

        - `ip_address: string`

        - `user_agent: string`

      - `UserActor object`

        - `type: optional "user_actor"`

          default: user_actor

        - `email_address: string`

          format: email

        - `ip_address: string`

        - `user_agent: string`

        - `user_id: string`

      - `UnauthenticatedUserActor object`

        - `type: optional "unauthenticated_user_actor"`

          default: unauthenticated_user_actor

        - `ip_address: string`

        - `user_agent: string`

        - `unauthenticated_email_address: optional string or null`

          format: email

      - `AnthropicActor object`

        - `type: optional "anthropic_actor"`

          default: anthropic_actor

        - `email_address: optional string or null`

          format: email

      - `SystemActor object`

        Automated background processing performed by Anthropic systems, acting
        without a user or customer credential.

        - `type: optional "system_actor"`

          default: system_actor

        - `service: optional string or null`

          Name of the automated process that performed the action, when known.

      - `AgentActor object`

        An agent acting under its own identity rather than a user's.

        - `type: optional "agent_actor"`

          default: agent_actor

        - `agent_id: string`

          The agent's ID, such as "cagt_01HX...".

      - `AdminAPIKeyActor object`

        - `type: optional "admin_api_key_actor"`

          default: admin_api_key_actor

        - `admin_api_key_id: string`

        - `ip_address: string`

        - `user_agent: string`

      - `ServiceAccountActor object`

        - `type: optional "service_account_actor"`

          default: service_account_actor

        - `ip_address: string`

        - `service_account_id: string`

        - `user_agent: string`

      - `ScimDirectorySyncActor object`

        - `type: optional "scim_directory_sync_actor"`

          default: scim_directory_sync_actor

        - `directory_id: string`

        - `workos_event_id: string`

        - `idp_connection_type: optional string or null`

      - `FederatedIdentityActor object`

        A federated external workload authenticated via a verified OIDC token.

        Carries the verified issuer, subject, and audience claims from the
        presented JWT.

        - `type: optional "federated_identity_actor"`

          default: federated_identity_actor

        - `issuer: string`

        - `subject: string`

        - `audience: optional array of string`

        - `ip_address: optional string or null`

        - `user_agent: optional string or null`

      - `FederatedActor object`

        An external identity asserted by a trusted provider (a cloud-provider
        gateway or a customer-registered federation issuer), acting without an
        Anthropic-provisioned account or service account.

        - `type: optional "federated_actor"`

          default: federated_actor

        - `provider: Aws or Azure or Gcp or Oidc`

          - `Aws object`

            Asserting party: the AWS account the organization is bound to.

            - `type: optional "aws"`

              default: aws

            - `account_id: string`

            - `signed_principal: string`

              The AWS-signed ARN of the IAM principal that requested the token.

          - `Azure object`

            Asserting party: the Azure subscription the organization is bound to.

            - `type: optional "azure"`

              default: azure

            - `subscription_id: string`

          - `Gcp object`

            Asserting party: the GCP project the organization is bound to.

            - `type: optional "gcp"`

              default: gcp

            - `project_number: string`

          - `Oidc object`

            Asserting party: a customer-registered OIDC federation issuer.

            - `type: optional "oidc"`

              default: oidc

            - `issuer: optional string or null`

              The federation issuer's URL. Null when the presented credential failed verification.

        - `ip_address: optional string or null`

        - `subject: optional string or null`

          The provider's verified identifier for the caller; its form depends on the provider.

        - `user_agent: optional string or null`

      - `AttestedDeviceActor object`

        An attested mobile device authenticated via Apple App Attest.

        - `type: optional "attested_device_actor"`

          default: attested_device_actor

        - `external_client_id: string`

        - `kid_hash: string`

        - `ip_address: optional string or null`

        - `user_agent: optional string or null`

    - `session_id: string`

      The session that the file was added to, e.g. "cse_01HX...".

    - `id: optional string`

      Unique identifier for the activity, e.g. "activity_abcd1234".

    - `created_at: optional string`

      When this activity occurred.

      format: date-time

    - `file_id: optional string or null`

      The Files API file that was added, e.g. "file_01HX...". The `platform_file_uploaded` activity for this file carries the same ID. Omitted when the file was not uploaded through the Files API.

    - `organization_id: optional string or null`

      ID of the organization this activity is associated with.

    - `organization_uuid: optional string or null`

      Organization UUID where the activity occurred. Null when the activity is not tied to an organization (for example, login and logout events or calls to the Compliance API).

    - `size_bytes: optional number or null`

      Size of the file in bytes. Omitted if it is not known.

  - `CcrSessionTagsUpdated object`

    The tags on a Claude Code session were changed: a value was set or changed for some tag keys, or removed for others.

    - `type: optional "ccr_session_tags_updated"`

      default: ccr_session_tags_updated

    - `actor: APIActor or UserActor or UnauthenticatedUserActor or 9 more`

      - `APIActor object`

        - `type: optional "api_actor"`

          default: api_actor

        - `api_key_id: string`

        - `ip_address: string`

        - `user_agent: string`

      - `UserActor object`

        - `type: optional "user_actor"`

          default: user_actor

        - `email_address: string`

          format: email

        - `ip_address: string`

        - `user_agent: string`

        - `user_id: string`

      - `UnauthenticatedUserActor object`

        - `type: optional "unauthenticated_user_actor"`

          default: unauthenticated_user_actor

        - `ip_address: string`

        - `user_agent: string`

        - `unauthenticated_email_address: optional string or null`

          format: email

      - `AnthropicActor object`

        - `type: optional "anthropic_actor"`

          default: anthropic_actor

        - `email_address: optional string or null`

          format: email

      - `SystemActor object`

        Automated background processing performed by Anthropic systems, acting
        without a user or customer credential.

        - `type: optional "system_actor"`

          default: system_actor

        - `service: optional string or null`

          Name of the automated process that performed the action, when known.

      - `AgentActor object`

        An agent acting under its own identity rather than a user's.

        - `type: optional "agent_actor"`

          default: agent_actor

        - `agent_id: string`

          The agent's ID, such as "cagt_01HX...".

      - `AdminAPIKeyActor object`

        - `type: optional "admin_api_key_actor"`

          default: admin_api_key_actor

        - `admin_api_key_id: string`

        - `ip_address: string`

        - `user_agent: string`

      - `ServiceAccountActor object`

        - `type: optional "service_account_actor"`

          default: service_account_actor

        - `ip_address: string`

        - `service_account_id: string`

        - `user_agent: string`

      - `ScimDirectorySyncActor object`

        - `type: optional "scim_directory_sync_actor"`

          default: scim_directory_sync_actor

        - `directory_id: string`

        - `workos_event_id: string`

        - `idp_connection_type: optional string or null`

      - `FederatedIdentityActor object`

        A federated external workload authenticated via a verified OIDC token.

        Carries the verified issuer, subject, and audience claims from the
        presented JWT.

        - `type: optional "federated_identity_actor"`

          default: federated_identity_actor

        - `issuer: string`

        - `subject: string`

        - `audience: optional array of string`

        - `ip_address: optional string or null`

        - `user_agent: optional string or null`

      - `FederatedActor object`

        An external identity asserted by a trusted provider (a cloud-provider
        gateway or a customer-registered federation issuer), acting without an
        Anthropic-provisioned account or service account.

        - `type: optional "federated_actor"`

          default: federated_actor

        - `provider: Aws or Azure or Gcp or Oidc`

          - `Aws object`

            Asserting party: the AWS account the organization is bound to.

            - `type: optional "aws"`

              default: aws

            - `account_id: string`

            - `signed_principal: string`

              The AWS-signed ARN of the IAM principal that requested the token.

          - `Azure object`

            Asserting party: the Azure subscription the organization is bound to.

            - `type: optional "azure"`

              default: azure

            - `subscription_id: string`

          - `Gcp object`

            Asserting party: the GCP project the organization is bound to.

            - `type: optional "gcp"`

              default: gcp

            - `project_number: string`

          - `Oidc object`

            Asserting party: a customer-registered OIDC federation issuer.

            - `type: optional "oidc"`

              default: oidc

            - `issuer: optional string or null`

              The federation issuer's URL. Null when the presented credential failed verification.

        - `ip_address: optional string or null`

        - `subject: optional string or null`

          The provider's verified identifier for the caller; its form depends on the provider.

        - `user_agent: optional string or null`

      - `AttestedDeviceActor object`

        An attested mobile device authenticated via Apple App Attest.

        - `type: optional "attested_device_actor"`

          default: attested_device_actor

        - `external_client_id: string`

        - `kid_hash: string`

        - `ip_address: optional string or null`

        - `user_agent: optional string or null`

    - `session_id: string`

      The session whose tags were changed, e.g. "cse_01HX...".

    - `id: optional string`

      Unique identifier for the activity, e.g. "activity_abcd1234".

    - `created_at: optional string`

      When this activity occurred.

      format: date-time

    - `organization_id: optional string or null`

      ID of the organization this activity is associated with.

    - `organization_uuid: optional string or null`

      Organization UUID where the activity occurred. Null when the activity is not tied to an organization (for example, login and logout events or calls to the Compliance API).

    - `removed_claude_project_tag_key_ids: optional array of string`

      Tagged IDs of the tag keys whose value was removed from the session.

    - `set_claude_project_tag_key_ids: optional array of string`

      Tagged IDs of the tag keys whose value on the session was set or changed.
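
    The two ID arrays can be replayed to estimate which tag keys currently have a value on each session. This is a sketch that assumes the activities are sorted oldest first, cover the session's full tag history, and never list a key in both arrays; `TagsUpdated` and `keysWithValues` are hypothetical names.

    ```typescript
    // Subset of the fields documented for `ccr_session_tags_updated`.
    interface TagsUpdated {
      session_id: string;
      set_claude_project_tag_key_ids?: string[];
      removed_claude_project_tag_key_ids?: string[];
    }

    // Hypothetical helper. Assumption: `activities` is sorted oldest first,
    // is complete, and never lists a key in both arrays of one activity.
    function keysWithValues(activities: TagsUpdated[]): Map<string, Set<string>> {
      const bySession = new Map<string, Set<string>>();
      for (const activity of activities) {
        const keys = bySession.get(activity.session_id) ?? new Set<string>();
        // Both arrays are optional, so fall back to an empty list.
        for (const id of activity.set_claude_project_tag_key_ids ?? []) keys.add(id);
        for (const id of activity.removed_claude_project_tag_key_ids ?? []) keys.delete(id);
        bySession.set(activity.session_id, keys);
      }
      return bySession;
    }
    ```

    The documented fields carry tag key IDs only, so the result shows which keys are set, not their values.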

  - `CcrSessionUpdated object`

    A Claude Code session's settings were updated.

    - `type: optional "ccr_session_updated"`

      default: ccr_session_updated

    - `actor: APIActor or UserActor or UnauthenticatedUserActor or 9 more`

      - `APIActor object`

        - `type: optional "api_actor"`

          default: api_actor

        - `api_key_id: string`

        - `ip_address: string`

        - `user_agent: string`

      - `UserActor object`

        - `type: optional "user_actor"`

          default: user_actor

        - `email_address: string`

          format: email

        - `ip_address: string`

        - `user_agent: string`

        - `user_id: string`

      - `UnauthenticatedUserActor object`

        - `type: optional "unauthenticated_user_actor"`

          default: unauthenticated_user_actor

        - `ip_address: string`

        - `user_agent: string`

        - `unauthenticated_email_address: optional string or null`

          format: email

      - `AnthropicActor object`

        - `type: optional "anthropic_actor"`

          default: anthropic_actor

        - `email_address: optional string or null`

          format: email

      - `SystemActor object`

        Automated background processing performed by Anthropic systems, acting
        without a user or customer credential.

        - `type: optional "system_actor"`

          default: system_actor

        - `service: optional string or null`

          Name of the automated process that performed the action, when known.

      - `AgentActor object`

        An agent acting under its own identity rather than a user's.

        - `type: optional "agent_actor"`

          default: agent_actor

        - `agent_id: string`

          The agent's ID, such as "cagt_01HX...".

      - `AdminAPIKeyActor object`

        - `type: optional "admin_api_key_actor"`

          default: admin_api_key_actor

        - `admin_api_key_id: string`

        - `ip_address: string`

        - `user_agent: string`

      - `ServiceAccountActor object`

        - `type: optional "service_account_actor"`

          default: service_account_actor

        - `ip_address: string`

        - `service_account_id: string`

        - `user_agent: string`

      - `ScimDirectorySyncActor object`

        - `type: optional "scim_directory_sync_actor"`

          default: scim_directory_sync_actor

        - `directory_id: string`

        - `workos_event_id: string`

        - `idp_connection_type: optional string or null`

      - `FederatedIdentityActor object`

        A federated external workload authenticated via a verified OIDC token.

        Carries the verified issuer, subject, and audience claims from the
        presented JWT.

        - `type: optional "federated_identity_actor"`

          default: federated_identity_actor

        - `issuer: string`

        - `subject: string`

        - `audience: optional array of string`

        - `ip_address: optional string or null`

        - `user_agent: optional string or null`

      - `FederatedActor object`

        An external identity asserted by a trusted provider (a cloud-provider
        gateway or a customer-registered federation issuer), acting without an
        Anthropic-provisioned account or service account.

        - `type: optional "federated_actor"`

          default: federated_actor

        - `provider: Aws or Azure or Gcp or Oidc`

          - `Aws object`

            Asserting party: the AWS account the organization is bound to.

            - `type: optional "aws"`

              default: aws

            - `account_id: string`

            - `signed_principal: string`

              The AWS-signed ARN of the IAM principal that requested the token.

          - `Azure object`

            Asserting party: the Azure subscription the organization is bound to.

            - `type: optional "azure"`

              default: azure

            - `subscription_id: string`

          - `Gcp object`

            Asserting party: the GCP project the organization is bound to.

            - `type: optional "gcp"`

              default: gcp

            - `project_number: string`

          - `Oidc object`

            Asserting party: a customer-registered OIDC federation issuer.

            - `type: optional "oidc"`

              default: oidc

            - `issuer: optional string or null`

              The federation issuer's URL. Null when the presented credential failed verification.

        - `ip_address: optional string or null`

        - `subject: optional string or null`

          The provider's verified identifier for the caller; its form depends on the provider.

        - `user_agent: optional string or null`

      - `AttestedDeviceActor object`

        An attested mobile device authenticated via Apple App Attest.

        - `type: optional "attested_device_actor"`

          default: attested_device_actor

        - `external_client_id: string`

        - `kid_hash: string`

        - `ip_address: optional string or null`

        - `user_agent: optional string or null`

    - `session_id: string`

      The session that was updated, e.g. "cse_01HX...".

    - `id: optional string`

      Unique identifier for the activity, e.g. "activity_abcd1234".

    - `created_at: optional string`

      When this activity occurred.

      format: date-time

    - `organization_id: optional string or null`

      ID of the organization this activity is associated with.

    - `organization_uuid: optional string or null`

      Organization UUID where the activity occurred. Null when the activity is not tied to an organization (for example, login and logout events or calls to the Compliance API).

    - `runner_pool_id: optional string or null`

      The self-hosted runner pool the session was on when it was updated, e.g. "ccpool_01HX...". Null when the session was not on a self-hosted runner pool, when its pool is not known, or when the event was recorded before this field was introduced.

    - `updated_fields: optional array of string`

      Names of the fields included in the update, e.g. "add_tags", "remove_tags".
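
    A null `runner_pool_id` has several possible causes, so it does not prove that the session was off a self-hosted pool. One way to summarize an update without over-reading that value is sketched here; `SessionUpdated`, `summarizeUpdate`, and the `"undetermined"` label are hypothetical, and the tag check looks for the two example field names above.

    ```typescript
    // Subset of the fields documented for `ccr_session_updated`.
    interface SessionUpdated {
      session_id: string;
      runner_pool_id?: string | null;
      updated_fields?: string[];
    }

    // The two example names given for `updated_fields`.
    const TAG_FIELDS = new Set(["add_tags", "remove_tags"]);

    // Hypothetical helper: condenses one activity for a report.
    function summarizeUpdate(activity: SessionUpdated): { pool: string; touchesTags: boolean } {
      return {
        // Null or omitted is ambiguous, so avoid labeling it "not self-hosted".
        pool: activity.runner_pool_id ?? "undetermined",
        touchesTags: (activity.updated_fields ?? []).some((field) => TAG_FIELDS.has(field)),
      };
    }
    ```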

  - `CcrSlackChannelJoined object`

    Claude's Slack app joined a public Slack channel at an organization administrator's request.

    - `type: optional "ccr_slack_channel_joined"`

      default: ccr_slack_channel_joined

    - `actor: APIActor or UserActor or UnauthenticatedUserActor or 9 more`

      - `APIActor object`

        - `type: optional "api_actor"`

          default: api_actor

        - `api_key_id: string`

        - `ip_address: string`

        - `user_agent: string`

      - `UserActor object`

        - `type: optional "user_actor"`

          default: user_actor

        - `email_address: string`

          format: email

        - `ip_address: string`

        - `user_agent: string`

        - `user_id: string`

      - `UnauthenticatedUserActor object`

        - `type: optional "unauthenticated_user_actor"`

          default: unauthenticated_user_actor

        - `ip_address: string`

        - `user_agent: string`

        - `unauthenticated_email_address: optional string or null`

          format: email

      - `AnthropicActor object`

        - `type: optional "anthropic_actor"`

          default: anthropic_actor

        - `email_address: optional string or null`

          format: email

      - `SystemActor object`

        Automated background processing performed by Anthropic systems, acting
        without a user or customer credential.

        - `type: optional "system_actor"`

          default: system_actor

        - `service: optional string or null`

          Name of the automated process that performed the action, when known.

      - `AgentActor object`

        An agent acting under its own identity rather than a user's.

        - `type: optional "agent_actor"`

          default: agent_actor

        - `agent_id: string`

          The agent's ID, such as "cagt_01HX...".

      - `AdminAPIKeyActor object`

        - `type: optional "admin_api_key_actor"`

          default: admin_api_key_actor

        - `admin_api_key_id: string`

        - `ip_address: string`

        - `user_agent: string`

      - `ServiceAccountActor object`

        - `type: optional "service_account_actor"`

          default: service_account_actor

        - `ip_address: string`

        - `service_account_id: string`

        - `user_agent: string`

      - `ScimDirectorySyncActor object`

        - `type: optional "scim_directory_sync_actor"`

          default: scim_directory_sync_actor

        - `directory_id: string`

        - `workos_event_id: string`

        - `idp_connection_type: optional string or null`

      - `FederatedIdentityActor object`

        A federated external workload authenticated via a verified OIDC token.

        Carries the verified issuer, subject, and audience claims from the
        presented JWT.

        - `type: optional "federated_identity_actor"`

          default: federated_identity_actor

        - `issuer: string`

        - `subject: string`

        - `audience: optional array of string`

        - `ip_address: optional string or null`

        - `user_agent: optional string or null`

      - `FederatedActor object`

        An external identity asserted by a trusted provider (a cloud-provider
        gateway or a customer-registered federation issuer), acting without an
        Anthropic-provisioned account or service account.

        - `type: optional "federated_actor"`

          default: federated_actor

        - `provider: Aws or Azure or Gcp or Oidc`

          - `Aws object`

            Asserting party: the AWS account the organization is bound to.

            - `type: optional "aws"`

              default: aws

            - `account_id: string`

            - `signed_principal: string`

              The AWS-signed ARN of the IAM principal that requested the token.

          - `Azure object`

            Asserting party: the Azure subscription the organization is bound to.

            - `type: optional "azure"`

              default: azure

            - `subscription_id: string`

          - `Gcp object`

            Asserting party: the GCP project the organization is bound to.

            - `type: optional "gcp"`

              default: gcp

            - `project_number: string`

          - `Oidc object`

            Asserting party: a customer-registered OIDC federation issuer.

            - `type: optional "oidc"`

              default: oidc

            - `issuer: optional string or null`

              The federation issuer's URL. Null when the presented credential failed verification.

        - `ip_address: optional string or null`

        - `subject: optional string or null`

          The provider's verified identifier for the caller; its form depends on the provider.

        - `user_agent: optional string or null`

      - `AttestedDeviceActor object`

        An attested mobile device authenticated via Apple App Attest.

        - `type: optional "attested_device_actor"`

          default: attested_device_actor

        - `external_client_id: string`

        - `kid_hash: string`

        - `ip_address: optional string or null`

        - `user_agent: optional string or null`

    - `slack_channel_id: string`

      The Slack channel the app joined, e.g. "C01ABC...".

    - `slack_team_id: string`

      The Slack workspace containing the channel, e.g. "T01ABC...".

    - `id: optional string`

      Unique identifier for the activity, e.g. "activity_abcd1234".

    - `created_at: optional string`

      When this activity occurred.

      format: date-time

    - `organization_id: optional string or null`

      ID of the organization this activity is associated with.

    - `organization_uuid: optional string or null`

      Organization UUID where the activity occurred. Null when the activity is not tied to an organization (for example, login and logout events or calls to the Compliance API).
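
    Both Slack IDs are required fields, so joins can be grouped by workspace for review. A minimal sketch, in which `SlackChannelJoined` and `channelsByWorkspace` are hypothetical names:

    ```typescript
    // Subset of the fields documented for `ccr_slack_channel_joined`.
    interface SlackChannelJoined {
      slack_channel_id: string;
      slack_team_id: string;
    }

    // Hypothetical helper: maps each workspace ID to the distinct channels joined.
    function channelsByWorkspace(joins: SlackChannelJoined[]): Map<string, Set<string>> {
      const byTeam = new Map<string, Set<string>>();
      for (const join of joins) {
        const channels = byTeam.get(join.slack_team_id) ?? new Set<string>();
        channels.add(join.slack_channel_id); // A Set ignores repeated joins.
        byTeam.set(join.slack_team_id, channels);
      }
      return byTeam;
    }
    ```

    The result lists channels the app joined at some point, which may differ from its current membership.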

  - `ClaudeChatSettingsUpdated object`

    A user updated the settings for a conversation.

    - `type: optional "claude_chat_settings_updated"`

      default: claude_chat_settings_updated

    - `actor: APIActor or UserActor or UnauthenticatedUserActor or 9 more`

      - `APIActor object`

        - `type: optional "api_actor"`

          default: api_actor

        - `api_key_id: string`

        - `ip_address: string`

        - `user_agent: string`

      - `UserActor object`

        - `type: optional "user_actor"`

          default: user_actor

        - `email_address: string`

          format: email

        - `ip_address: string`

        - `user_agent: string`

        - `user_id: string`

      - `UnauthenticatedUserActor object`

        - `type: optional "unauthenticated_user_actor"`

          default: unauthenticated_user_actor

        - `ip_address: string`

        - `user_agent: string`

        - `unauthenticated_email_address: optional string or null`

          format: email

      - `AnthropicActor object`

        - `type: optional "anthropic_actor"`

          default: anthropic_actor

        - `email_address: optional string or null`

          format: email

      - `SystemActor object`

        Automated background processing performed by Anthropic systems, acting
        without a user or customer credential.

        - `type: optional "system_actor"`

          default: system_actor

        - `service: optional string or null`

          Name of the automated process that performed the action, when known.

      - `AgentActor object`

        An agent acting under its own identity rather than a user's.

        - `type: optional "agent_actor"`

          default: agent_actor

        - `agent_id: string`

          The agent's ID, such as "cagt_01HX...".

      - `AdminAPIKeyActor object`

        - `type: optional "admin_api_key_actor"`

          default: admin_api_key_actor

        - `admin_api_key_id: string`

        - `ip_address: string`

        - `user_agent: string`

      - `ServiceAccountActor object`

        - `type: optional "service_account_actor"`

          default: service_account_actor

        - `ip_address: string`

        - `service_account_id: string`

        - `user_agent: string`

      - `ScimDirectorySyncActor object`

        - `type: optional "scim_directory_sync_actor"`

          default: scim_directory_sync_actor

        - `directory_id: string`

        - `workos_event_id: string`

        - `idp_connection_type: optional string or null`

      - `FederatedIdentityActor object`

        A federated external workload authenticated via a verified OIDC token.

        Carries the verified issuer, subject, and audience claims from the
        presented JWT.

        - `type: optional "federated_identity_actor"`

          default: federated_identity_actor

        - `issuer: string`

        - `subject: string`

        - `audience: optional array of string`

        - `ip_address: optional string or null`

        - `user_agent: optional string or null`

      - `FederatedActor object`

        An external identity asserted by a trusted provider (a cloud-provider
        gateway or a customer-registered federation issuer), acting without an
        Anthropic-provisioned account or service account.

        - `type: optional "federated_actor"`

          default: federated_actor

        - `provider: Aws or Azure or Gcp or Oidc`

          - `Aws object`

            Asserting party: the AWS account the organization is bound to.

            - `type: optional "aws"`

              default: aws

            - `account_id: string`

            - `signed_principal: string`

              The AWS-signed ARN of the IAM principal that requested the token.

          - `Azure object`

            Asserting party: the Azure subscription the organization is bound to.

            - `type: optional "azure"`

              default: azure

            - `subscription_id: string`

          - `Gcp object`

            Asserting party: the GCP project the organization is bound to.

            - `type: optional "gcp"`

              default: gcp

            - `project_number: string`

          - `Oidc object`

            Asserting party: a customer-registered OIDC federation issuer.

            - `type: optional "oidc"`

              default: oidc

            - `issuer: optional string or null`

              The federation issuer's URL. Null when the presented credential failed verification.

        - `ip_address: optional string or null`

        - `subject: optional string or null`

          The provider's verified identifier for the caller; its form depends on the provider.

        - `user_agent: optional string or null`

      - `AttestedDeviceActor object`

        An attested mobile device authenticated via Apple App Attest.

        - `type: optional "attested_device_actor"`

          default: attested_device_actor

        - `external_client_id: string`

        - `kid_hash: string`

        - `ip_address: optional string or null`

        - `user_agent: optional string or null`

    - `claude_chat_id: string`

      Tagged ID of the conversation whose settings were updated, e.g. "claude_chat_01HX...".

    - `id: optional string`

      Unique identifier for the activity, e.g. "activity_abcd1234".

    - `claude_project_id: optional string or null`

      ID of the project this chat belongs to, if any.

    - `created_at: optional string`

      When this activity occurred.

      format: date-time

    - `organization_id: optional string or null`

      ID of the organization this activity is associated with.

    - `organization_uuid: optional string or null`

      Organization UUID where the activity occurred. Null when the activity is not tied to an organization (for example, login and logout events or calls to the Compliance API).
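
    The `actor` field is a union of twelve shapes, each with different identifying fields. One way to reduce it to a single label is to switch on `type`. This sketch declares `type` as optional (as the schema does) and models only the fields it reads; the type names, helper names, and label formats are hypothetical.

    ```typescript
    // The schema marks `type` optional.
    type Provider =
      | { type?: "aws"; account_id: string }
      | { type?: "azure"; subscription_id: string }
      | { type?: "gcp"; project_number: string }
      | { type?: "oidc"; issuer?: string | null };

    type Actor =
      | { type?: "api_actor"; api_key_id: string }
      | { type?: "user_actor"; email_address: string }
      | { type?: "unauthenticated_user_actor"; ip_address: string }
      | { type?: "anthropic_actor"; email_address?: string | null }
      | { type?: "system_actor"; service?: string | null }
      | { type?: "agent_actor"; agent_id: string }
      | { type?: "admin_api_key_actor"; admin_api_key_id: string }
      | { type?: "service_account_actor"; service_account_id: string }
      | { type?: "scim_directory_sync_actor"; directory_id: string }
      | { type?: "federated_identity_actor"; issuer: string; subject: string }
      | { type?: "federated_actor"; provider: Provider }
      | { type?: "attested_device_actor"; external_client_id: string };

    // Hypothetical helper: names the party that asserted a federated identity.
    function providerLabel(provider: Provider): string {
      switch (provider.type) {
        case "aws": return `aws:${provider.account_id}`;
        case "azure": return `azure:${provider.subscription_id}`;
        case "gcp": return `gcp:${provider.project_number}`;
        // A null issuer means the credential failed verification.
        case "oidc": return `oidc:${provider.issuer ?? "unverified"}`;
        case undefined: return "unknown";
      }
    }

    // Hypothetical helper: picks one identifying value per actor type.
    function actorLabel(actor: Actor): string {
      switch (actor.type) {
        case "api_actor": return actor.api_key_id;
        case "user_actor": return actor.email_address;
        case "unauthenticated_user_actor": return actor.ip_address;
        case "anthropic_actor": return actor.email_address ?? "anthropic";
        case "system_actor": return actor.service ?? "system";
        case "agent_actor": return actor.agent_id;
        case "admin_api_key_actor": return actor.admin_api_key_id;
        case "service_account_actor": return actor.service_account_id;
        case "scim_directory_sync_actor": return actor.directory_id;
        case "federated_identity_actor": return `${actor.issuer}#${actor.subject}`;
        case "federated_actor": return providerLabel(actor.provider);
        case "attested_device_actor": return actor.external_client_id;
        case undefined: return "unknown";
      }
    }
    ```

    With `strict` enabled, the compiler reports an error if a variant is added to `Actor` without a matching `case`.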

  - `ClaudeChatSnapshotCreated object`

    A user created (shared) a chat snapshot.

    - `type: optional "claude_chat_snapshot_created"`

      default: claude_chat_snapshot_created

    - `actor: APIActor or UserActor or UnauthenticatedUserActor or 9 more`

      - `APIActor object`

        - `type: optional "api_actor"`

          default: api_actor

        - `api_key_id: string`

        - `ip_address: string`

        - `user_agent: string`

      - `UserActor object`

        - `type: optional "user_actor"`

          default: user_actor

        - `email_address: string`

          format: email

        - `ip_address: string`

        - `user_agent: string`

        - `user_id: string`

      - `UnauthenticatedUserActor object`

        - `type: optional "unauthenticated_user_actor"`

          default: unauthenticated_user_actor

        - `ip_address: string`

        - `user_agent: string`

        - `unauthenticated_email_address: optional string or null`

          format: email

      - `AnthropicActor object`

        - `type: optional "anthropic_actor"`

          default: anthropic_actor

        - `email_address: optional string or null`

          format: email

      - `SystemActor object`

        Automated background processing performed by Anthropic systems, acting
        without a user or customer credential.

        - `type: optional "system_actor"`

          default: system_actor

        - `service: optional string or null`

          Name of the automated process that performed the action, when known.

      - `AgentActor object`

        An agent acting under its own identity rather than a user's.

        - `type: optional "agent_actor"`

          default: agent_actor

        - `agent_id: string`

          The agent's ID, such as "cagt_01HX...".

      - `AdminAPIKeyActor object`

        - `type: optional "admin_api_key_actor"`

          default: admin_api_key_actor

        - `admin_api_key_id: string`

        - `ip_address: string`

        - `user_agent: string`

      - `ServiceAccountActor object`

        - `type: optional "service_account_actor"`

          default: service_account_actor

        - `ip_address: string`

        - `service_account_id: string`

        - `user_agent: string`

      - `ScimDirectorySyncActor object`

        - `type: optional "scim_directory_sync_actor"`

          default: scim_directory_sync_actor

        - `directory_id: string`

        - `workos_event_id: string`

        - `idp_connection_type: optional string or null`

      - `FederatedIdentityActor object`

        A federated external workload authenticated via a verified OIDC token.

        Carries the verified issuer, subject, and audience claims from the
        presented JWT.

        - `type: optional "federated_identity_actor"`

          default: federated_identity_actor

        - `issuer: string`

        - `subject: string`

        - `audience: optional array of string`

        - `ip_address: optional string or null`

        - `user_agent: optional string or null`

      - `FederatedActor object`

        An external identity asserted by a trusted provider (a cloud-provider
        gateway or a customer-registered federation issuer), acting without an
        Anthropic-provisioned account or service account.

        - `type: optional "federated_actor"`

          default: federated_actor

        - `provider: Aws or Azure or Gcp or Oidc`

          - `Aws object`

            Asserting party: the AWS account the organization is bound to.

            - `type: optional "aws"`

              default: aws

            - `account_id: string`

            - `signed_principal: string`

              The AWS-signed ARN of the IAM principal that requested the token.

          - `Azure object`

            Asserting party: the Azure subscription the organization is bound to.

            - `type: optional "azure"`

              default: azure

            - `subscription_id: string`

          - `Gcp object`

            Asserting party: the GCP project the organization is bound to.

            - `type: optional "gcp"`

              default: gcp

            - `project_number: string`

          - `Oidc object`

            Asserting party: a customer-registered OIDC federation issuer.

            - `type: optional "oidc"`

              default: oidc

            - `issuer: optional string or null`

              The federation issuer's URL. Null when the presented credential failed verification.

        - `ip_address: optional string or null`

        - `subject: optional string or null`

          The provider's verified identifier for the caller; its form depends on the provider.

        - `user_agent: optional string or null`

      - `AttestedDeviceActor object`

        An attested mobile device authenticated via Apple App Attest.

        - `type: optional "attested_device_actor"`

          default: attested_device_actor

        - `external_client_id: string`

        - `kid_hash: string`

        - `ip_address: optional string or null`

        - `user_agent: optional string or null`

    - `claude_chat_id: string`

    - `claude_chat_snapshot_id: string`

    - `id: optional string`

      Unique identifier for the activity, e.g. `activity_abcd1234`.

    - `created_at: optional string`

      When this activity occurred.

      format: date-time

    - `organization_id: optional string or null`

      ID of the organization this activity is associated with.

    - `organization_uuid: optional string or null`

      Organization UUID where the activity occurred. Null when the activity is not tied to an organization (for example, login and logout events or calls to the Compliance API).
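
A `federated_actor` carries different identifying fields depending on `provider.type`, so a consumer has to branch on that value. The following is a minimal sketch of one way to do so, assuming the actor has already been decoded from JSON into a dictionary. The helper `describe_federated_actor`, its label format, and the sample values are hypothetical; the field names come from the schema above.

```python
from typing import Any


def describe_federated_actor(actor: dict[str, Any]) -> str:
    """Build a one-line label for a `federated_actor` (hypothetical helper)."""
    provider = actor["provider"]
    kind = provider.get("type")

    if kind == "aws":
        party = f"aws:{provider['account_id']}"
    elif kind == "azure":
        party = f"azure:{provider['subscription_id']}"
    elif kind == "gcp":
        party = f"gcp:{provider['project_number']}"
    elif kind == "oidc":
        # `issuer` is optional, and null when the credential failed verification.
        party = f"oidc:{provider.get('issuer') or 'no-verified-issuer'}"
    else:
        # Assumption: a missing or unlisted provider type should not raise.
        party = "unknown-provider"

    # `subject` is optional and nullable; "-" is an arbitrary placeholder.
    return f"{party} {actor.get('subject') or '-'}"


# Hypothetical sample actor.
sample_actor = {
    "type": "federated_actor",
    "provider": {"type": "gcp", "project_number": "123456789012"},
    "subject": "example-subject",
}
print(describe_federated_actor(sample_actor))  # gcp:123456789012 example-subject
```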

  - `ClaudeChatSnapshotDeleted object`

    A user deleted or unshared a chat snapshot.

    - `type: optional "claude_chat_snapshot_deleted"`

      default: claude_chat_snapshot_deleted

    - `actor: APIActor or UserActor or UnauthenticatedUserActor or 9 more`

      - `APIActor object`

        - `type: optional "api_actor"`

          default: api_actor

        - `api_key_id: string`

        - `ip_address: string`

        - `user_agent: string`

      - `UserActor object`

        - `type: optional "user_actor"`

          default: user_actor

        - `email_address: string`

          format: email

        - `ip_address: string`

        - `user_agent: string`

        - `user_id: string`

      - `UnauthenticatedUserActor object`

        - `type: optional "unauthenticated_user_actor"`

          default: unauthenticated_user_actor

        - `ip_address: string`

        - `user_agent: string`

        - `unauthenticated_email_address: optional string or null`

          format: email

      - `AnthropicActor object`

        - `type: optional "anthropic_actor"`

          default: anthropic_actor

        - `email_address: optional string or null`

          format: email

      - `SystemActor object`

        Automated background processing performed by Anthropic systems, acting
        without a user or customer credential.

        - `type: optional "system_actor"`

          default: system_actor

        - `service: optional string or null`

          Name of the automated process that performed the action, when known.

      - `AgentActor object`

        An agent acting under its own identity rather than a user's.

        - `type: optional "agent_actor"`

          default: agent_actor

        - `agent_id: string`

          The agent's ID, such as "cagt_01HX...".

      - `AdminAPIKeyActor object`

        - `type: optional "admin_api_key_actor"`

          default: admin_api_key_actor

        - `admin_api_key_id: string`

        - `ip_address: string`

        - `user_agent: string`

      - `ServiceAccountActor object`

        - `type: optional "service_account_actor"`

          default: service_account_actor

        - `ip_address: string`

        - `service_account_id: string`

        - `user_agent: string`

      - `ScimDirectorySyncActor object`

        - `type: optional "scim_directory_sync_actor"`

          default: scim_directory_sync_actor

        - `directory_id: string`

        - `workos_event_id: string`

        - `idp_connection_type: optional string or null`

      - `FederatedIdentityActor object`

        A federated external workload authenticated via a verified OIDC token.

        Carries the verified issuer, subject, and audience claims from the
        presented JWT.

        - `type: optional "federated_identity_actor"`

          default: federated_identity_actor

        - `issuer: string`

        - `subject: string`

        - `audience: optional array of string`

        - `ip_address: optional string or null`

        - `user_agent: optional string or null`

      - `FederatedActor object`

        An external identity asserted by a trusted provider — a cloud-provider
        gateway or a customer-registered federation issuer — acting without an
        Anthropic-provisioned account or service account.

        - `type: optional "federated_actor"`

          default: federated_actor

        - `provider: Aws or Azure or Gcp or Oidc`

          - `Aws object`

            Asserting party: the AWS account the organization is bound to.

            - `type: optional "aws"`

              default: aws

            - `account_id: string`

            - `signed_principal: string`

              The AWS-signed ARN of the IAM principal that requested the token.

          - `Azure object`

            Asserting party: the Azure subscription the organization is bound to.

            - `type: optional "azure"`

              default: azure

            - `subscription_id: string`

          - `Gcp object`

            Asserting party: the GCP project the organization is bound to.

            - `type: optional "gcp"`

              default: gcp

            - `project_number: string`

          - `Oidc object`

            Asserting party: a customer-registered OIDC federation issuer.

            - `type: optional "oidc"`

              default: oidc

            - `issuer: optional string or null`

              The federation issuer's URL. Null when the presented credential failed verification.

        - `ip_address: optional string or null`

        - `subject: optional string or null`

          The provider's verified identifier for the caller; its form depends on the provider.

        - `user_agent: optional string or null`

      - `AttestedDeviceActor object`

        An attested mobile device authenticated via Apple App Attest.

        - `type: optional "attested_device_actor"`

          default: attested_device_actor

        - `external_client_id: string`

        - `kid_hash: string`

        - `ip_address: optional string or null`

        - `user_agent: optional string or null`

    - `claude_chat_snapshot_id: string`

    - `id: optional string`

      Unique identifier for the activity, e.g. `activity_abcd1234`.

    - `claude_chat_id: optional string or null`

    - `created_at: optional string`

      When this activity occurred.

      format: date-time

    - `organization_id: optional string or null`

      ID of the organization this activity is associated with.

    - `organization_uuid: optional string or null`

      Organization UUID where the activity occurred. Null when the activity is not tied to an organization (for example, login and logout events or calls to the Compliance API).
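
On `claude_chat_snapshot_deleted`, `claude_chat_snapshot_id` is required but `claude_chat_id` can be absent or null. This sketch groups deleted snapshots by chat while keeping the records that have no chat ID, assuming the activities are already decoded into dictionaries. The helper `deleted_snapshots_by_chat` and the sample IDs are hypothetical.

```python
from collections import defaultdict
from typing import Any, Iterable, Optional


def deleted_snapshots_by_chat(
    activities: Iterable[dict[str, Any]],
) -> dict[Optional[str], list[str]]:
    """Map chat ID to deleted snapshot IDs (hypothetical helper)."""
    grouped = defaultdict(list)
    for activity in activities:
        if activity.get("type") != "claude_chat_snapshot_deleted":
            continue
        # An absent or null `claude_chat_id` is collected under the key None.
        chat_id = activity.get("claude_chat_id")
        grouped[chat_id].append(activity["claude_chat_snapshot_id"])
    return dict(grouped)


# Hypothetical sample activities, trimmed to the fields used here.
sample_activities = [
    {
        "type": "claude_chat_snapshot_deleted",
        "claude_chat_snapshot_id": "snap_1",
        "claude_chat_id": "chat_a",
    },
    {
        "type": "claude_chat_snapshot_deleted",
        "claude_chat_snapshot_id": "snap_2",
        "claude_chat_id": None,
    },
]
print(deleted_snapshots_by_chat(sample_activities))
```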

  - `ClaudeChatSnapshotViewed object`

    A user viewed a chat snapshot, either while authenticated or publicly without authentication.

    - `type: optional "claude_chat_snapshot_viewed"`

      default: claude_chat_snapshot_viewed

    - `actor: APIActor or UserActor or UnauthenticatedUserActor or 9 more`

      - `APIActor object`

        - `type: optional "api_actor"`

          default: api_actor

        - `api_key_id: string`

        - `ip_address: string`

        - `user_agent: string`

      - `UserActor object`

        - `type: optional "user_actor"`

          default: user_actor

        - `email_address: string`

          format: email

        - `ip_address: string`

        - `user_agent: string`

        - `user_id: string`

      - `UnauthenticatedUserActor object`

        - `type: optional "unauthenticated_user_actor"`

          default: unauthenticated_user_actor

        - `ip_address: string`

        - `user_agent: string`

        - `unauthenticated_email_address: optional string or null`

          format: email

      - `AnthropicActor object`

        - `type: optional "anthropic_actor"`

          default: anthropic_actor

        - `email_address: optional string or null`

          format: email

      - `SystemActor object`

        Automated background processing performed by Anthropic systems, acting
        without a user or customer credential.

        - `type: optional "system_actor"`

          default: system_actor

        - `service: optional string or null`

          Name of the automated process that performed the action, when known.

      - `AgentActor object`

        An agent acting under its own identity rather than a user's.

        - `type: optional "agent_actor"`

          default: agent_actor

        - `agent_id: string`

          The agent's ID, such as "cagt_01HX...".

      - `AdminAPIKeyActor object`

        - `type: optional "admin_api_key_actor"`

          default: admin_api_key_actor

        - `admin_api_key_id: string`

        - `ip_address: string`

        - `user_agent: string`

      - `ServiceAccountActor object`

        - `type: optional "service_account_actor"`

          default: service_account_actor

        - `ip_address: string`

        - `service_account_id: string`

        - `user_agent: string`

      - `ScimDirectorySyncActor object`

        - `type: optional "scim_directory_sync_actor"`

          default: scim_directory_sync_actor

        - `directory_id: string`

        - `workos_event_id: string`

        - `idp_connection_type: optional string or null`

      - `FederatedIdentityActor object`

        A federated external workload authenticated via a verified OIDC token.

        Carries the verified issuer, subject, and audience claims from the
        presented JWT.

        - `type: optional "federated_identity_actor"`

          default: federated_identity_actor

        - `issuer: string`

        - `subject: string`

        - `audience: optional array of string`

        - `ip_address: optional string or null`

        - `user_agent: optional string or null`

      - `FederatedActor object`

        An external identity asserted by a trusted provider — a cloud-provider
        gateway or a customer-registered federation issuer — acting without an
        Anthropic-provisioned account or service account.

        - `type: optional "federated_actor"`

          default: federated_actor

        - `provider: Aws or Azure or Gcp or Oidc`

          - `Aws object`

            Asserting party: the AWS account the organization is bound to.

            - `type: optional "aws"`

              default: aws

            - `account_id: string`

            - `signed_principal: string`

              The AWS-signed ARN of the IAM principal that requested the token.

          - `Azure object`

            Asserting party: the Azure subscription the organization is bound to.

            - `type: optional "azure"`

              default: azure

            - `subscription_id: string`

          - `Gcp object`

            Asserting party: the GCP project the organization is bound to.

            - `type: optional "gcp"`

              default: gcp

            - `project_number: string`

          - `Oidc object`

            Asserting party: a customer-registered OIDC federation issuer.

            - `type: optional "oidc"`

              default: oidc

            - `issuer: optional string or null`

              The federation issuer's URL. Null when the presented credential failed verification.

        - `ip_address: optional string or null`

        - `subject: optional string or null`

          The provider's verified identifier for the caller; its form depends on the provider.

        - `user_agent: optional string or null`

      - `AttestedDeviceActor object`

        An attested mobile device authenticated via Apple App Attest.

        - `type: optional "attested_device_actor"`

          default: attested_device_actor

        - `external_client_id: string`

        - `kid_hash: string`

        - `ip_address: optional string or null`

        - `user_agent: optional string or null`

    - `claude_chat_snapshot_id: string`

    - `id: optional string`

      Unique identifier for the activity, e.g. `activity_abcd1234`.

    - `claude_chat_id: optional string or null`

    - `created_at: optional string`

      When this activity occurred.

      format: date-time

    - `organization_id: optional string or null`

      ID of the organization this activity is associated with.

    - `organization_uuid: optional string or null`

      Organization UUID where the activity occurred. Null when the activity is not tied to an organization (for example, login and logout events or calls to the Compliance API).
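
`claude_chat_snapshot_viewed` covers both authenticated and public/unauthenticated views. This sketch counts views per snapshot by whether the actor type is `unauthenticated_user_actor`. The helper `count_snapshot_views`, the `unauthenticated` and `other` labels, and the sample IDs are hypothetical.

```python
from collections import Counter, defaultdict
from typing import Any, Iterable


def count_snapshot_views(
    activities: Iterable[dict[str, Any]],
) -> dict[str, Counter]:
    """Count unauthenticated and other views per snapshot (hypothetical helper)."""
    counts = defaultdict(Counter)
    for activity in activities:
        if activity.get("type") != "claude_chat_snapshot_viewed":
            continue
        is_unauthenticated = activity["actor"].get("type") == "unauthenticated_user_actor"
        label = "unauthenticated" if is_unauthenticated else "other"
        counts[activity["claude_chat_snapshot_id"]][label] += 1
    return dict(counts)


# Hypothetical sample activities, trimmed to the fields used here.
sample_views = [
    {
        "type": "claude_chat_snapshot_viewed",
        "claude_chat_snapshot_id": "snap_1",
        "actor": {"type": actor_type},
    }
    for actor_type in (
        "user_actor",
        "unauthenticated_user_actor",
        "unauthenticated_user_actor",
    )
]
print(count_snapshot_views(sample_views))
```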

  - `ClaudeArtifactConnectorShareCreated object`

    A member turned on Live sharing for one of their connectors on an artifact. When other people view the artifact, the calls the member approved run with that member's access, as far as the organization's sharing settings allow. Results can be saved in the artifact.

    - `type: optional "claude_artifact_connector_share_created"`

      default: claude_artifact_connector_share_created

    - `action: "created" or "replaced" or "unspecified"`

      Whether this share is new (`created`) or replaces the member's earlier share of this connector on this artifact with a new set of approved calls (`replaced`). Values may be added over time; treat an unrecognized value as `created`. `unspecified` is never emitted.

      - `"created"`

      - `"replaced"`

      - `"unspecified"`

    - `actor: APIActor or UserActor or UnauthenticatedUserActor or 9 more`

      - `APIActor object`

        - `type: optional "api_actor"`

          default: api_actor

        - `api_key_id: string`

        - `ip_address: string`

        - `user_agent: string`

      - `UserActor object`

        - `type: optional "user_actor"`

          default: user_actor

        - `email_address: string`

          format: email

        - `ip_address: string`

        - `user_agent: string`

        - `user_id: string`

      - `UnauthenticatedUserActor object`

        - `type: optional "unauthenticated_user_actor"`

          default: unauthenticated_user_actor

        - `ip_address: string`

        - `user_agent: string`

        - `unauthenticated_email_address: optional string or null`

          format: email

      - `AnthropicActor object`

        - `type: optional "anthropic_actor"`

          default: anthropic_actor

        - `email_address: optional string or null`

          format: email

      - `SystemActor object`

        Automated background processing performed by Anthropic systems, acting
        without a user or customer credential.

        - `type: optional "system_actor"`

          default: system_actor

        - `service: optional string or null`

          Name of the automated process that performed the action, when known.

      - `AgentActor object`

        An agent acting under its own identity rather than a user's.

        - `type: optional "agent_actor"`

          default: agent_actor

        - `agent_id: string`

          The agent's ID, such as "cagt_01HX...".

      - `AdminAPIKeyActor object`

        - `type: optional "admin_api_key_actor"`

          default: admin_api_key_actor

        - `admin_api_key_id: string`

        - `ip_address: string`

        - `user_agent: string`

      - `ServiceAccountActor object`

        - `type: optional "service_account_actor"`

          default: service_account_actor

        - `ip_address: string`

        - `service_account_id: string`

        - `user_agent: string`

      - `ScimDirectorySyncActor object`

        - `type: optional "scim_directory_sync_actor"`

          default: scim_directory_sync_actor

        - `directory_id: string`

        - `workos_event_id: string`

        - `idp_connection_type: optional string or null`

      - `FederatedIdentityActor object`

        A federated external workload authenticated via a verified OIDC token.

        Carries the verified issuer, subject, and audience claims from the
        presented JWT.

        - `type: optional "federated_identity_actor"`

          default: federated_identity_actor

        - `issuer: string`

        - `subject: string`

        - `audience: optional array of string`

        - `ip_address: optional string or null`

        - `user_agent: optional string or null`

      - `FederatedActor object`

        An external identity asserted by a trusted provider — a cloud-provider
        gateway or a customer-registered federation issuer — acting without an
        Anthropic-provisioned account or service account.

        - `type: optional "federated_actor"`

          default: federated_actor

        - `provider: Aws or Azure or Gcp or Oidc`

          - `Aws object`

            Asserting party: the AWS account the organization is bound to.

            - `type: optional "aws"`

              default: aws

            - `account_id: string`

            - `signed_principal: string`

              The AWS-signed ARN of the IAM principal that requested the token.

          - `Azure object`

            Asserting party: the Azure subscription the organization is bound to.

            - `type: optional "azure"`

              default: azure

            - `subscription_id: string`

          - `Gcp object`

            Asserting party: the GCP project the organization is bound to.

            - `type: optional "gcp"`

              default: gcp

            - `project_number: string`

          - `Oidc object`

            Asserting party: a customer-registered OIDC federation issuer.

            - `type: optional "oidc"`

              default: oidc

            - `issuer: optional string or null`

              The federation issuer's URL. Null when the presented credential failed verification.

        - `ip_address: optional string or null`

        - `subject: optional string or null`

          The provider's verified identifier for the caller; its form depends on the provider.

        - `user_agent: optional string or null`

      - `AttestedDeviceActor object`

        An attested mobile device authenticated via Apple App Attest.

        - `type: optional "attested_device_actor"`

          default: attested_device_actor

        - `external_client_id: string`

        - `kid_hash: string`

        - `ip_address: optional string or null`

        - `user_agent: optional string or null`

    - `approved_call_count: number`

      The number of distinct connector calls the member approved in this share; the calls themselves are not part of this record.

    - `claude_artifact_id: string`

      Tagged ID of the artifact the connector was shared on.

    - `mcp_server_id: string`

      Tagged ID of the member's connector (MCP server) that was shared.

    - `id: optional string`

      Unique identifier for the activity, e.g. `activity_abcd1234`.

    - `created_at: optional string`

      When this activity occurred.

      format: date-time

    - `organization_id: optional string or null`

      ID of the organization this activity is associated with.

    - `organization_uuid: optional string or null`

      Organization UUID where the activity occurred. Null when the activity is not tied to an organization (for example, login and logout events or calls to the Compliance API).
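
The `action` field may gain values over time, and unrecognized values should be treated as `created`. A minimal sketch of that rule follows, assuming the activity is already decoded into a dictionary. The helpers `normalize_action` and `summarize_share`, the summary format, and the sample values are hypothetical.

```python
from typing import Any


def normalize_action(action: str) -> str:
    """Collapse `action` to `created` or `replaced` (hypothetical helper)."""
    # Anything other than `replaced`, including future values, maps to `created`.
    return "replaced" if action == "replaced" else "created"


def summarize_share(activity: dict[str, Any]) -> str:
    """Summarize a share-created activity in one line (hypothetical helper)."""
    return (
        f"{normalize_action(activity['action'])}: "
        f"{activity['mcp_server_id']} on {activity['claude_artifact_id']} "
        f"({activity['approved_call_count']} approved calls)"
    )


# Hypothetical sample whose `action` value is not in the schema.
sample_share = {
    "type": "claude_artifact_connector_share_created",
    "action": "some_future_value",
    "approved_call_count": 3,
    "claude_artifact_id": "artifact_1",
    "mcp_server_id": "mcp_1",
}
print(summarize_share(sample_share))  # created: mcp_1 on artifact_1 (3 approved calls)
```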

  - `ClaudeArtifactConnectorShareRevoked object`

    A member's share of a connector (MCP server) on an artifact was revoked, so the artifact no longer runs that connector's calls with the member's access. The actor is whoever revoked the share, or the system when the sharing member was found to have only view access.

    A share can also stop working, temporarily or permanently, without this activity being recorded. This happens, for example, when the artifact is deleted (see `claude_published_artifact_deleted`), when the member removes the connector or their account is removed, when the sharing member has not opened the artifact for a long time, when the sharing member no longer has direct access to the artifact, or when an administrator turns Live sharing off.

    - `type: optional "claude_artifact_connector_share_revoked"`

      default: claude_artifact_connector_share_revoked

    - `actor: APIActor or UserActor or UnauthenticatedUserActor or 9 more`

      - `APIActor object`

        - `type: optional "api_actor"`

          default: api_actor

        - `api_key_id: string`

        - `ip_address: string`

        - `user_agent: string`

      - `UserActor object`

        - `type: optional "user_actor"`

          default: user_actor

        - `email_address: string`

          format: email

        - `ip_address: string`

        - `user_agent: string`

        - `user_id: string`

      - `UnauthenticatedUserActor object`

        - `type: optional "unauthenticated_user_actor"`

          default: unauthenticated_user_actor

        - `ip_address: string`

        - `user_agent: string`

        - `unauthenticated_email_address: optional string or null`

          format: email

      - `AnthropicActor object`

        - `type: optional "anthropic_actor"`

          default: anthropic_actor

        - `email_address: optional string or null`

          format: email

      - `SystemActor object`

        Automated background processing performed by Anthropic systems, acting
        without a user or customer credential.

        - `type: optional "system_actor"`

          default: system_actor

        - `service: optional string or null`

          Name of the automated process that performed the action, when known.

      - `AgentActor object`

        An agent acting under its own identity rather than a user's.

        - `type: optional "agent_actor"`

          default: agent_actor

        - `agent_id: string`

          The agent's ID, such as "cagt_01HX...".

      - `AdminAPIKeyActor object`

        - `type: optional "admin_api_key_actor"`

          default: admin_api_key_actor

        - `admin_api_key_id: string`

        - `ip_address: string`

        - `user_agent: string`

      - `ServiceAccountActor object`

        - `type: optional "service_account_actor"`

          default: service_account_actor

        - `ip_address: string`

        - `service_account_id: string`

        - `user_agent: string`

      - `ScimDirectorySyncActor object`

        - `type: optional "scim_directory_sync_actor"`

          default: scim_directory_sync_actor

        - `directory_id: string`

        - `workos_event_id: string`

        - `idp_connection_type: optional string or null`

      - `FederatedIdentityActor object`

        A federated external workload authenticated via a verified OIDC token.

        Carries the verified issuer, subject, and audience claims from the
        presented JWT.

        - `type: optional "federated_identity_actor"`

          default: federated_identity_actor

        - `issuer: string`

        - `subject: string`

        - `audience: optional array of string`

        - `ip_address: optional string or null`

        - `user_agent: optional string or null`

      - `FederatedActor object`

        An external identity asserted by a trusted provider — a cloud-provider
        gateway or a customer-registered federation issuer — acting without an
        Anthropic-provisioned account or service account.

        - `type: optional "federated_actor"`

          default: federated_actor

        - `provider: Aws or Azure or Gcp or Oidc`

          - `Aws object`

            Asserting party: the AWS account the organization is bound to.

            - `type: optional "aws"`

              default: aws

            - `account_id: string`

            - `signed_principal: string`

              The AWS-signed ARN of the IAM principal that requested the token.

          - `Azure object`

            Asserting party: the Azure subscription the organization is bound to.

            - `type: optional "azure"`

              default: azure

            - `subscription_id: string`

          - `Gcp object`

            Asserting party: the GCP project the organization is bound to.

            - `type: optional "gcp"`

              default: gcp

            - `project_number: string`

          - `Oidc object`

            Asserting party: a customer-registered OIDC federation issuer.

            - `type: optional "oidc"`

              default: oidc

            - `issuer: optional string or null`

              The federation issuer's URL. Null when the presented credential failed verification.

        - `ip_address: optional string or null`

        - `subject: optional string or null`

          The provider's verified identifier for the caller; its form depends on the provider.

        - `user_agent: optional string or null`

      - `AttestedDeviceActor object`

        An attested mobile device authenticated via Apple App Attest.

        - `type: optional "attested_device_actor"`

          default: attested_device_actor

        - `external_client_id: string`

        - `kid_hash: string`

        - `ip_address: optional string or null`

        - `user_agent: optional string or null`

    - `claude_artifact_id: string`

      Tagged ID of the artifact the connector had been shared on.

    - `mcp_server_id: string`

      Tagged ID of the connector (MCP server) whose share was revoked.

    - `reason: "replaced" or "sharer_lost_edit_access" or "unspecified" or "withdrawn"`

      Why the share was revoked. `withdrawn`: the sharing member, or someone who could edit the artifact, withdrew it. `replaced`: a newer share of a connector with the same name on this artifact took its place, either from another member or from the same member after reconnecting the connector. `sharer_lost_edit_access`: the sharing member could still view the artifact but could no longer edit it; this is recorded when the artifact is next opened, which can be later than the change itself.

      Values may be added over time; treat an unrecognized value as `withdrawn`. `unspecified` is never emitted.

      - `"replaced"`

      - `"sharer_lost_edit_access"`

      - `"unspecified"`

      - `"withdrawn"`

    - `shared_by_user_id: string`

      Tagged ID of the member whose share it was; the actor is who or what revoked it.

    - `id: optional string`

      Unique identifier for the activity, e.g. `activity_abcd1234`.

    - `created_at: optional string`

      When this activity occurred.

      format: date-time

    - `organization_id: optional string or null`

      ID of the organization this activity is associated with.

    - `organization_uuid: optional string or null`

      Organization UUID where the activity occurred. Null when the activity is not tied to an organization (for example, login and logout events or calls to the Compliance API).
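
Replaying share-created and share-revoked activities in time order gives the shares that have no recorded revocation. This sketch assumes that the input covers the full history, that `created_at` is present, and that the actor of a share-created activity is a `user_actor` whose `user_id` matches `shared_by_user_id` on the revocation. The helpers `unrevoked_shares` and `normalize_reason` and the sample values are hypothetical.

```python
from datetime import datetime
from typing import Any, Iterable

CREATED = "claude_artifact_connector_share_created"
REVOKED = "claude_artifact_connector_share_revoked"
KNOWN_REASONS = {"withdrawn", "replaced", "sharer_lost_edit_access"}


def normalize_reason(reason: str) -> str:
    """Treat an unrecognized `reason` as `withdrawn` (hypothetical helper)."""
    return reason if reason in KNOWN_REASONS else "withdrawn"


def unrevoked_shares(
    activities: Iterable[dict[str, Any]],
) -> set[tuple[str, str, str]]:
    """Return (artifact, connector, sharer) keys with no later revocation."""

    def order(activity: dict[str, Any]) -> tuple[datetime, bool]:
        # Assumption: `created_at` is present. On a tie, revocations sort first.
        when = datetime.fromisoformat(activity["created_at"].replace("Z", "+00:00"))
        return when, activity["type"] == CREATED

    relevant = [a for a in activities if a.get("type") in (CREATED, REVOKED)]
    shares = set()
    for activity in sorted(relevant, key=order):
        base = (activity["claude_artifact_id"], activity["mcp_server_id"])
        if activity["type"] == CREATED:
            # Assumption: the creating actor is the sharing member.
            shares.add(base + (activity["actor"]["user_id"],))
        else:
            shares.discard(base + (activity["shared_by_user_id"],))
    return shares


# Hypothetical sample history, deliberately out of order.
sample_history = [
    {"type": REVOKED, "created_at": "2025-01-02T00:00:00Z",
     "claude_artifact_id": "artifact_1", "mcp_server_id": "mcp_1",
     "shared_by_user_id": "user_1", "reason": "withdrawn"},
    {"type": CREATED, "created_at": "2025-01-01T00:00:00Z",
     "claude_artifact_id": "artifact_1", "mcp_server_id": "mcp_1",
     "actor": {"type": "user_actor", "user_id": "user_1"}},
    {"type": CREATED, "created_at": "2025-01-03T00:00:00Z",
     "claude_artifact_id": "artifact_1", "mcp_server_id": "mcp_2",
     "actor": {"type": "user_actor", "user_id": "user_2"}},
]
print(unrevoked_shares(sample_history))  # {('artifact_1', 'mcp_2', 'user_2')}
```

Since a share can stop working without a revocation record, the result is best read as an upper bound on the shares that still work.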

  - `ClaudeArtifactDuplicated object`

    A user duplicated an artifact they could view into a new artifact that they own. The actor is the user who created the copy; the source artifact is not modified.

    - `type: optional "claude_artifact_duplicated"`

      default: claude_artifact_duplicated

    - `actor: APIActor or UserActor or UnauthenticatedUserActor or 9 more`

      - `APIActor object`

        - `type: optional "api_actor"`

          default: api_actor

        - `api_key_id: string`

        - `ip_address: string`

        - `user_agent: string`

      - `UserActor object`

        - `type: optional "user_actor"`

          default: user_actor

        - `email_address: string`

          format: email

        - `ip_address: string`

        - `user_agent: string`

        - `user_id: string`

      - `UnauthenticatedUserActor object`

        - `type: optional "unauthenticated_user_actor"`

          default: unauthenticated_user_actor

        - `ip_address: string`

        - `user_agent: string`

        - `unauthenticated_email_address: optional string or null`

          format: email

      - `AnthropicActor object`

        - `type: optional "anthropic_actor"`

          default: anthropic_actor

        - `email_address: optional string or null`

          format: email

      - `SystemActor object`

        Automated background processing performed by Anthropic systems, acting
        without a user or customer credential.

        - `type: optional "system_actor"`

          default: system_actor

        - `service: optional string or null`

          Name of the automated process that performed the action, when known.

      - `AgentActor object`

        An agent acting under its own identity rather than a user's.

        - `type: optional "agent_actor"`

          default: agent_actor

        - `agent_id: string`

          The agent's ID, such as "cagt_01HX...".

      - `AdminAPIKeyActor object`

        - `type: optional "admin_api_key_actor"`

          default: admin_api_key_actor

        - `admin_api_key_id: string`

        - `ip_address: string`

        - `user_agent: string`

      - `ServiceAccountActor object`

        - `type: optional "service_account_actor"`

          default: service_account_actor

        - `ip_address: string`

        - `service_account_id: string`

        - `user_agent: string`

      - `ScimDirectorySyncActor object`

        - `type: optional "scim_directory_sync_actor"`

          default: scim_directory_sync_actor

        - `directory_id: string`

        - `workos_event_id: string`

        - `idp_connection_type: optional string or null`

      - `FederatedIdentityActor object`

        A federated external workload authenticated via a verified OIDC token.

        Carries the verified issuer, subject, and audience claims from the
        presented JWT.

        - `type: optional "federated_identity_actor"`

          default: federated_identity_actor

        - `issuer: string`

        - `subject: string`

        - `audience: optional array of string`

        - `ip_address: optional string or null`

        - `user_agent: optional string or null`

      - `FederatedActor object`

        An external identity asserted by a trusted provider — a cloud-provider
        gateway or a customer-registered federation issuer — acting without an
        Anthropic-provisioned account or service account.

        - `type: optional "federated_actor"`

          default: federated_actor

        - `provider: Aws or Azure or Gcp or Oidc`

          - `Aws object`

            Asserting party: the AWS account the organization is bound to.

            - `type: optional "aws"`

              default: aws

            - `account_id: string`

            - `signed_principal: string`

              The AWS-signed ARN of the IAM principal that requested the token.

          - `Azure object`

            Asserting party: the Azure subscription the organization is bound to.

            - `type: optional "azure"`

              default: azure

            - `subscription_id: string`

          - `Gcp object`

            Asserting party: the GCP project the organization is bound to.

            - `type: optional "gcp"`

              default: gcp

            - `project_number: string`

          - `Oidc object`

            Asserting party: a customer-registered OIDC federation issuer.

            - `type: optional "oidc"`

              default: oidc

            - `issuer: optional string or null`

              The federation issuer's URL. Null when the presented credential failed verification.

        - `ip_address: optional string or null`

        - `subject: optional string or null`

          The provider's verified identifier for the caller; its form depends on the provider.

        - `user_agent: optional string or null`

      - `AttestedDeviceActor object`

        An attested mobile device authenticated via Apple App Attest.

        - `type: optional "attested_device_actor"`

          default: attested_device_actor

        - `external_client_id: string`

        - `kid_hash: string`

        - `ip_address: optional string or null`

        - `user_agent: optional string or null`

    - `claude_artifact_id: string`

      Tagged ID of the new artifact created by the duplication. It is owned by the actor and is independent of the source artifact.

    - `source_claude_artifact_id: string`

      Tagged ID of the artifact that was copied.

    - `id: optional string`

      Unique identifier for the activity, e.g. `activity_abcd1234`.

    - `created_at: optional string`

      When this activity occurred.

      format: date-time

    - `organization_id: optional string or null`

      ID of the organization this activity is associated with.

    - `organization_uuid: optional string or null`

      Organization UUID where the activity occurred. Null when the activity is not tied to an organization (for example, login and logout events or calls to the Compliance API).

    - `source_claude_artifact_version_id: optional string or null`

      The version of the source artifact that was copied into the new artifact.
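
The `actor` field is a union discriminated by `type`, and `FederatedActor` nests a second union in `provider`. A minimal sketch of labeling an actor from a decoded JSON record might look like this. It assumes `type` is present, although the schema marks it optional. The helper names, label format, and sample values are hypothetical.

```python
from typing import Any

# Field this sketch treats as the main identifier for each flat actor type
# (the choice of field is an assumption).
ID_FIELD = {
    "api_actor": "api_key_id",
    "user_actor": "user_id",
    "unauthenticated_user_actor": "unauthenticated_email_address",
    "anthropic_actor": "email_address",
    "system_actor": "service",
    "agent_actor": "agent_id",
    "admin_api_key_actor": "admin_api_key_id",
    "service_account_actor": "service_account_id",
    "scim_directory_sync_actor": "directory_id",
    "attested_device_actor": "external_client_id",
}


def describe_provider(provider: dict[str, Any]) -> str:
    """Hypothetical helper: label the asserting party of a federated_actor."""
    kind = provider.get("type")
    if kind == "aws":
        return f"aws:{provider['account_id']}"
    if kind == "azure":
        return f"azure:{provider['subscription_id']}"
    if kind == "gcp":
        return f"gcp:{provider['project_number']}"
    if kind == "oidc":
        # issuer is null when the presented credential failed verification.
        return f"oidc:{provider.get('issuer') or 'no-verified-issuer'}"
    return "unknown-provider"


def describe_actor(actor: dict[str, Any]) -> str:
    """Hypothetical helper: return a short label; assumes `type` is present."""
    kind = actor.get("type")
    if kind == "federated_actor":
        subject = actor.get("subject") or "unknown"
        return f"{kind}({describe_provider(actor['provider'])}, {subject})"
    if kind == "federated_identity_actor":
        # Keep the issuer next to the subject it vouches for.
        return f"{kind}({actor['issuer']}, {actor['subject']})"
    if kind in ID_FIELD:
        # Some of these fields are nullable, so fall back to a placeholder.
        return f"{kind}({actor.get(ID_FIELD[kind]) or 'unknown'})"
    return f"unrecognized({kind})"


# Hypothetical sample value.
sample = {
    "type": "federated_actor",
    "provider": {"type": "gcp", "project_number": "123"},
    "subject": "workload-a",
}
print(describe_actor(sample))  # federated_actor(gcp:123, workload-a)
```

Returning a fallback label instead of raising keeps a consumer running if it meets an actor or provider type it does not handle.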

  - `ClaudeArtifactExported object`

    Recorded when a person exports a Claude Docs document from its page on claude.ai, saves a file from an artifact's page, or sends a Claude Docs, Sheets or Slides file to Google Drive. Also recorded when Claude or an artifact's code exports a document through the Claude Docs connector. One export can record more than one activity, and some exports by an artifact's code are not recorded.

    - `type: optional "claude_artifact_exported"`

      default: claude_artifact_exported

    - `actor: APIActor or UserActor or UnauthenticatedUserActor or 9 more`

      - `APIActor object`

        - `type: optional "api_actor"`

          default: api_actor

        - `api_key_id: string`

        - `ip_address: string`

        - `user_agent: string`

      - `UserActor object`

        - `type: optional "user_actor"`

          default: user_actor

        - `email_address: string`

          format: email

        - `ip_address: string`

        - `user_agent: string`

        - `user_id: string`

      - `UnauthenticatedUserActor object`

        - `type: optional "unauthenticated_user_actor"`

          default: unauthenticated_user_actor

        - `ip_address: string`

        - `user_agent: string`

        - `unauthenticated_email_address: optional string or null`

          format: email

      - `AnthropicActor object`

        - `type: optional "anthropic_actor"`

          default: anthropic_actor

        - `email_address: optional string or null`

          format: email

      - `SystemActor object`

        Automated background processing performed by Anthropic systems, acting
        without a user or customer credential.

        - `type: optional "system_actor"`

          default: system_actor

        - `service: optional string or null`

          Name of the automated process that performed the action, when known.

      - `AgentActor object`

        An agent acting under its own identity rather than a user's.

        - `type: optional "agent_actor"`

          default: agent_actor

        - `agent_id: string`

          The agent's ID, such as "cagt_01HX...".

      - `AdminAPIKeyActor object`

        - `type: optional "admin_api_key_actor"`

          default: admin_api_key_actor

        - `admin_api_key_id: string`

        - `ip_address: string`

        - `user_agent: string`

      - `ServiceAccountActor object`

        - `type: optional "service_account_actor"`

          default: service_account_actor

        - `ip_address: string`

        - `service_account_id: string`

        - `user_agent: string`

      - `ScimDirectorySyncActor object`

        - `type: optional "scim_directory_sync_actor"`

          default: scim_directory_sync_actor

        - `directory_id: string`

        - `workos_event_id: string`

        - `idp_connection_type: optional string or null`

      - `FederatedIdentityActor object`

        A federated external workload authenticated via a verified OIDC token.

        Carries the verified issuer, subject, and audience claims from the
        presented JWT.

        - `type: optional "federated_identity_actor"`

          default: federated_identity_actor

        - `issuer: string`

        - `subject: string`

        - `audience: optional array of string`

        - `ip_address: optional string or null`

        - `user_agent: optional string or null`

      - `FederatedActor object`

        An external identity asserted by a trusted provider — a cloud-provider
        gateway or a customer-registered federation issuer — acting without an
        Anthropic-provisioned account or service account.

        - `type: optional "federated_actor"`

          default: federated_actor

        - `provider: Aws or Azure or Gcp or Oidc`

          - `Aws object`

            Asserting party: the AWS account the organization is bound to.

            - `type: optional "aws"`

              default: aws

            - `account_id: string`

            - `signed_principal: string`

              The AWS-signed ARN of the IAM principal that requested the token.

          - `Azure object`

            Asserting party: the Azure subscription the organization is bound to.

            - `type: optional "azure"`

              default: azure

            - `subscription_id: string`

          - `Gcp object`

            Asserting party: the GCP project the organization is bound to.

            - `type: optional "gcp"`

              default: gcp

            - `project_number: string`

          - `Oidc object`

            Asserting party: a customer-registered OIDC federation issuer.

            - `type: optional "oidc"`

              default: oidc

            - `issuer: optional string or null`

              The federation issuer's URL. Null when the presented credential failed verification.

        - `ip_address: optional string or null`

        - `subject: optional string or null`

          The provider's verified identifier for the caller; its form depends on the provider.

        - `user_agent: optional string or null`

      - `AttestedDeviceActor object`

        An attested mobile device authenticated via Apple App Attest.

        - `type: optional "attested_device_actor"`

          default: attested_device_actor

        - `external_client_id: string`

        - `kid_hash: string`

        - `ip_address: optional string or null`

        - `user_agent: optional string or null`

    - `claude_artifact_id: string`

      Tagged ID of the artifact. The title, the file name and the contents are not recorded.

    - `export_format: "csv" or "docx" or "html" or 9 more`

      The format of the export. `unspecified` covers any other format. Values may be added over time.

      - `"csv"`

      - `"docx"`

      - `"html"`

      - `"image"`

      - `"markdown"`

      - `"pdf"`

      - `"pptx"`

      - `"text"`

      - `"unspecified"`

      - `"video"`

      - `"xlsx"`

      - `"zip"`

    - `id: optional string`

      Unique identifier for the activity, e.g. `activity_abcd1234`.

    - `acted_through: optional "claude_tool" or "unspecified" or null`

      The value is `claude_tool` if Claude made the export. In that case, `actor` identifies the person Claude acted for or the agent Claude acted as. The value is null if the export came from an artifact's page or code. This field is always present. Values may be added over time.

      - `"claude_tool"`

      - `"unspecified"`

    - `actor_outside_organization: optional boolean or null`

      True when the person, such as someone invited to the artifact by email, belongs to an organization other than the artifact owner's. The activity is recorded in the artifact owner's organization. Always present.

    - `created_at: optional string`

      When this activity occurred.

      format: date-time

    - `export_destination: optional "device" or "google_drive" or "notion" or "unspecified" or null`

      Where the export went. `unspecified` means a Claude Docs document was served as a file or as Markdown to copy, and may never have been saved. Always present. Values may be added over time.

      - `"device"`

      - `"google_drive"`

      - `"notion"`

      - `"unspecified"`

    - `organization_id: optional string or null`

      ID of the organization this activity is associated with.

    - `organization_uuid: optional string or null`

      Organization UUID where the activity occurred. Null when the activity is not tied to an organization (for example, login and logout events or calls to the Compliance API).

    - `size_bytes: optional number or null`

      The size of the exported file in bytes, or null when it is not known.
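
Several `ClaudeArtifactExported` fields are nullable or may gain values over time, so a consumer has to handle both cases. A minimal sketch of flagging export activities for review follows. The function name, flag names, size threshold, and sample values are hypothetical and reflect one possible review policy.

```python
from typing import Any

# Destinations documented for export_destination; more may be added over time.
KNOWN_DESTINATIONS = {"device", "google_drive", "notion", "unspecified"}


def review_flags(activity: dict[str, Any], large_bytes: int = 10_000_000) -> list[str]:
    """Hypothetical helper: list reasons to review one export activity.

    `large_bytes` is an assumed threshold, not an API value.
    """
    flags = []
    if activity.get("actor_outside_organization") is True:
        flags.append("external_actor")
    if activity.get("acted_through") == "claude_tool":
        flags.append("exported_by_claude")

    destination = activity.get("export_destination")
    if destination in ("google_drive", "notion"):
        flags.append("third_party_destination")
    elif destination is not None and destination not in KNOWN_DESTINATIONS:
        # Surface a newly added value instead of ignoring it.
        flags.append("unrecognized_destination")

    size = activity.get("size_bytes")
    if size is None:
        # Null means the size is unknown, which differs from zero bytes.
        flags.append("size_unknown")
    elif size > large_bytes:
        flags.append("large_file")
    return flags


# Hypothetical sample record, reduced to the fields used above.
export = {
    "acted_through": None,
    "actor_outside_organization": True,
    "export_destination": "google_drive",
    "size_bytes": None,
}
print(review_flags(export))
# ['external_actor', 'third_party_destination', 'size_unknown']
```

The flags apply per activity. Because one export can record more than one activity, a count of flagged activities may exceed the number of exports.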

  - `ClaudeArtifactExternalSharingPermissionUpdated object`

    An organization admin allowed one artifact to be shared outside the organization by link while the organization-wide external sharing setting was off, or revoked that permission.

    - `type: optional "claude_artifact_external_sharing_permission_updated"`

      default: claude_artifact_external_sharing_permission_updated

    - `action: "allowed" or "revoked" or "unspecified"`

      Whether the permission was granted (`allowed`) or revoked (`revoked`).

      - `"allowed"`

      - `"revoked"`

      - `"unspecified"`

    - `actor: APIActor or UserActor or UnauthenticatedUserActor or 9 more`

      - `APIActor object`

        - `type: optional "api_actor"`

          default: api_actor

        - `api_key_id: string`

        - `ip_address: string`

        - `user_agent: string`

      - `UserActor object`

        - `type: optional "user_actor"`

          default: user_actor

        - `email_address: string`

          format: email

        - `ip_address: string`

        - `user_agent: string`

        - `user_id: string`

      - `UnauthenticatedUserActor object`

        - `type: optional "unauthenticated_user_actor"`

          default: unauthenticated_user_actor

        - `ip_address: string`

        - `user_agent: string`

        - `unauthenticated_email_address: optional string or null`

          format: email

      - `AnthropicActor object`

        - `type: optional "anthropic_actor"`

          default: anthropic_actor

        - `email_address: optional string or null`

          format: email

      - `SystemActor object`

        Automated background processing performed by Anthropic systems, acting
        without a user or customer credential.

        - `type: optional "system_actor"`

          default: system_actor

        - `service: optional string or null`

          Name of the automated process that performed the action, when known.

      - `AgentActor object`

        An agent acting under its own identity rather than a user's.

        - `type: optional "agent_actor"`

          default: agent_actor

        - `agent_id: string`

          The agent's ID, such as "cagt_01HX...".

      - `AdminAPIKeyActor object`

        - `type: optional "admin_api_key_actor"`

          default: admin_api_key_actor

        - `admin_api_key_id: string`

        - `ip_address: string`

        - `user_agent: string`

      - `ServiceAccountActor object`

        - `type: optional "service_account_actor"`

          default: service_account_actor

        - `ip_address: string`

        - `service_account_id: string`

        - `user_agent: string`

      - `ScimDirectorySyncActor object`

        - `type: optional "scim_directory_sync_actor"`

          default: scim_directory_sync_actor

        - `directory_id: string`

        - `workos_event_id: string`

        - `idp_connection_type: optional string or null`

      - `FederatedIdentityActor object`

        A federated external workload authenticated via a verified OIDC token.

        Carries the verified issuer, subject, and audience claims from the
        presented JWT.

        - `type: optional "federated_identity_actor"`

          default: federated_identity_actor

        - `issuer: string`

        - `subject: string`

        - `audience: optional array of string`

        - `ip_address: optional string or null`

        - `user_agent: optional string or null`

      - `FederatedActor object`

        An external identity asserted by a trusted provider — a cloud-provider
        gateway or a customer-registered federation issuer — acting without an
        Anthropic-provisioned account or service account.

        - `type: optional "federated_actor"`

          default: federated_actor

        - `provider: Aws or Azure or Gcp or Oidc`

          - `Aws object`

            Asserting party: the AWS account the organization is bound to.

            - `type: optional "aws"`

              default: aws

            - `account_id: string`

            - `signed_principal: string`

              The AWS-signed ARN of the IAM principal that requested the token.

          - `Azure object`

            Asserting party: the Azure subscription the organization is bound to.

            - `type: optional "azure"`

              default: azure

            - `subscription_id: string`

          - `Gcp object`

            Asserting party: the GCP project the organization is bound to.

            - `type: optional "gcp"`

              default: gcp

            - `project_number: string`

          - `Oidc object`

            Asserting party: a customer-registered OIDC federation issuer.

            - `type: optional "oidc"`

              default: oidc

            - `issuer: optional string or null`

              The federation issuer's URL. Null when the presented credential failed verification.

        - `ip_address: optional string or null`

        - `subject: optional string or null`

          The provider's verified identifier for the caller; its form depends on the provider.

        - `user_agent: optional string or null`

      - `AttestedDeviceActor object`

        An attested mobile device authenticated via Apple App Attest.

        - `type: optional "attested_device_actor"`

          default: attested_device_actor

        - `external_client_id: string`

        - `kid_hash: string`

        - `ip_address: optional string or null`

        - `user_agent: optional string or null`

    - `claude_artifact_id: string`

      Tagged ID of the artifact.

    - `id: optional string`

      Unique identifier for the activity, e.g. `activity_abcd1234`.

    - `created_at: optional string`

      When this activity occurred.

      format: date-time

    - `organization_id: optional string or null`

      ID of the organization this activity is associated with.

    - `organization_uuid: optional string or null`

      Organization UUID where the activity occurred. Null when the activity is not tied to an organization (for example, login and logout events or calls to the Compliance API).
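
Each `ClaudeArtifactExternalSharingPermissionUpdated` activity records one change, so the last recorded permission per artifact can be estimated by replaying activities in time order. A minimal sketch, assuming `created_at` is an ISO 8601 timestamp with an offset or a trailing `Z`, and that records without it can be skipped. The function name and sample values are hypothetical.

```python
from datetime import datetime
from typing import Any, Optional

EVENT_TYPE = "claude_artifact_external_sharing_permission_updated"


def parse_time(value: str) -> datetime:
    # Python versions before 3.11 reject a trailing "Z", so normalize it.
    return datetime.fromisoformat(value.replace("Z", "+00:00"))


def last_permission(activities: list[dict[str, Any]]) -> dict[str, Optional[bool]]:
    """Hypothetical helper: map artifact ID to True (allowed), False (revoked),
    or None (latest action was neither)."""
    # Assumption: records without created_at cannot be ordered and are skipped.
    events = [
        a for a in activities if a.get("type") == EVENT_TYPE and a.get("created_at")
    ]
    events.sort(key=lambda a: parse_time(a["created_at"]))

    state: dict[str, Optional[bool]] = {}
    for event in events:
        # Later events overwrite earlier ones for the same artifact.
        outcome = {"allowed": True, "revoked": False}.get(event["action"])
        state[event["claude_artifact_id"]] = outcome
    return state


# Hypothetical sample records, deliberately out of order.
history = [
    {"type": EVENT_TYPE, "action": "revoked", "claude_artifact_id": "art_1",
     "created_at": "2025-01-02T00:00:00Z"},
    {"type": EVENT_TYPE, "action": "allowed", "claude_artifact_id": "art_1",
     "created_at": "2025-01-01T00:00:00Z"},
    {"type": EVENT_TYPE, "action": "allowed", "claude_artifact_id": "art_2",
     "created_at": "2025-01-03T00:00:00Z"},
]
print(last_permission(history))  # {'art_1': False, 'art_2': True}
```

The result reflects only the activities passed in, so an artifact whose permission last changed outside the fetched range does not appear.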

  - `ClaudeArtifactFolderCreated object`

    A folder for artifacts was created, either inside another folder or outside any folder.

    - `type: optional "claude_artifact_folder_created"`

      default: claude_artifact_folder_created

    - `actor: APIActor or UserActor or UnauthenticatedUserActor or 9 more`

      - `APIActor object`

        - `type: optional "api_actor"`

          default: api_actor

        - `api_key_id: string`

        - `ip_address: string`

        - `user_agent: string`

      - `UserActor object`

        - `type: optional "user_actor"`

          default: user_actor

        - `email_address: string`

          format: email

        - `ip_address: string`

        - `user_agent: string`

        - `user_id: string`

      - `UnauthenticatedUserActor object`

        - `type: optional "unauthenticated_user_actor"`

          default: unauthenticated_user_actor

        - `ip_address: string`

        - `user_agent: string`

        - `unauthenticated_email_address: optional string or null`

          format: email

      - `AnthropicActor object`

        - `type: optional "anthropic_actor"`

          default: anthropic_actor

        - `email_address: optional string or null`

          format: email

      - `SystemActor object`

        Automated background processing performed by Anthropic systems, acting
        without a user or customer credential.

        - `type: optional "system_actor"`

          default: system_actor

        - `service: optional string or null`

          Name of the automated process that performed the action, when known.

      - `AgentActor object`

        An agent acting under its own identity rather than a user's.

        - `type: optional "agent_actor"`

          default: agent_actor

        - `agent_id: string`

          The agent's ID, such as "cagt_01HX...".

      - `AdminAPIKeyActor object`

        - `type: optional "admin_api_key_actor"`

          default: admin_api_key_actor

        - `admin_api_key_id: string`

        - `ip_address: string`

        - `user_agent: string`

      - `ServiceAccountActor object`

        - `type: optional "service_account_actor"`

          default: service_account_actor

        - `ip_address: string`

        - `service_account_id: string`

        - `user_agent: string`

      - `ScimDirectorySyncActor object`

        - `type: optional "scim_directory_sync_actor"`

          default: scim_directory_sync_actor

        - `directory_id: string`

        - `workos_event_id: string`

        - `idp_connection_type: optional string or null`

      - `FederatedIdentityActor object`

        A federated external workload authenticated via a verified OIDC token.

        Carries the verified issuer, subject, and audience claims from the
        presented JWT.

        - `type: optional "federated_identity_actor"`

          default: federated_identity_actor

        - `issuer: string`

        - `subject: string`

        - `audience: optional array of string`

        - `ip_address: optional string or null`

        - `user_agent: optional string or null`

      - `FederatedActor object`

        An external identity asserted by a trusted provider — a cloud-provider
        gateway or a customer-registered federation issuer — acting without an
        Anthropic-provisioned account or service account.

        - `type: optional "federated_actor"`

          default: federated_actor

        - `provider: Aws or Azure or Gcp or Oidc`

          - `Aws object`

            Asserting party: the AWS account the organization is bound to.

            - `type: optional "aws"`

              default: aws

            - `account_id: string`

            - `signed_principal: string`

              The AWS-signed ARN of the IAM principal that requested the token.

          - `Azure object`

            Asserting party: the Azure subscription the organization is bound to.

            - `type: optional "azure"`

              default: azure

            - `subscription_id: string`

          - `Gcp object`

            Asserting party: the GCP project the organization is bound to.

            - `type: optional "gcp"`

              default: gcp

            - `project_number: string`

          - `Oidc object`

            Asserting party: a customer-registered OIDC federation issuer.

            - `type: optional "oidc"`

              default: oidc

            - `issuer: optional string or null`

              The federation issuer's URL. Null when the presented credential failed verification.

        - `ip_address: optional string or null`

        - `subject: optional string or null`

          The provider's verified identifier for the caller; its form depends on the provider.

        - `user_agent: optional string or null`

      - `AttestedDeviceActor object`

        An attested mobile device authenticated via Apple App Attest.

        - `type: optional "attested_device_actor"`

          default: attested_device_actor

        - `external_client_id: string`

        - `kid_hash: string`

        - `ip_address: optional string or null`

        - `user_agent: optional string or null`

    - `claude_artifact_folder_id: string`

      Tagged ID ("cfld_...") of the folder that was created.

    - `id: optional string`

      Unique identifier for the activity, e.g. `activity_abcd1234`.

    - `created_at: optional string`

      When this activity occurred.

      format: date-time

    - `organization_id: optional string or null`

      ID of the organization this activity is associated with.

    - `organization_uuid: optional string or null`

      Organization UUID where the activity occurred. Null when the activity is not tied to an organization (for example, login and logout events or calls to the Compliance API).

    - `parent_claude_artifact_folder_id: optional string or null`

      Tagged ID ("cfld_...") of the folder that directly contains the new folder at creation. Absent when the new folder was created outside any folder.
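
Both `claude_artifact_folder_created` and `claude_artifact_folder_moved` report a folder's direct parent in `parent_claude_artifact_folder_id`, so a folder's chain of containing folders can be approximated from those activities. A minimal sketch, assuming the activities are already sorted oldest first. The function names and folder IDs are hypothetical.

```python
from typing import Any, Optional

FOLDER_EVENTS = {"claude_artifact_folder_created", "claude_artifact_folder_moved"}


def parent_map(activities: list[dict[str, Any]]) -> dict[str, Optional[str]]:
    """Hypothetical helper: latest known parent per folder (input is oldest first)."""
    parents: dict[str, Optional[str]] = {}
    for activity in activities:
        if activity.get("type") in FOLDER_EVENTS:
            # An absent or null parent means the folder is in no other folder.
            parent = activity.get("parent_claude_artifact_folder_id")
            parents[activity["claude_artifact_folder_id"]] = parent
    return parents


def ancestors(folder_id: str, parents: dict[str, Optional[str]]) -> list[str]:
    """Hypothetical helper: containing folders, nearest first."""
    chain: list[str] = []
    current = parents.get(folder_id)
    # The membership checks stop the walk if incomplete data forms a cycle.
    while current is not None and current != folder_id and current not in chain:
        chain.append(current)
        current = parents.get(current)
    return chain


# Hypothetical history: b is created inside a, then a is moved inside c.
events = [
    {"type": "claude_artifact_folder_created", "claude_artifact_folder_id": "cfld_a"},
    {"type": "claude_artifact_folder_created", "claude_artifact_folder_id": "cfld_b",
     "parent_claude_artifact_folder_id": "cfld_a"},
    {"type": "claude_artifact_folder_created", "claude_artifact_folder_id": "cfld_c"},
    {"type": "claude_artifact_folder_moved", "claude_artifact_folder_id": "cfld_a",
     "parent_claude_artifact_folder_id": "cfld_c"},
]
print(ancestors("cfld_b", parent_map(events)))  # ['cfld_a', 'cfld_c']
```

Storing only the direct parent means `cfld_b` picks up `cfld_c` as an ancestor without a move record of its own, which matches how nested folders move with their parent.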

  - `ClaudeArtifactFolderMoved object`

    A folder for artifacts was moved into, out of, or between other folders. Recorded whether the owner or someone else moved it, and whether or not a folder is shared. The artifacts and folders inside it move with it and are not recorded as separate moves.

    - `type: optional "claude_artifact_folder_moved"`

      default: claude_artifact_folder_moved

    - `actor: APIActor or UserActor or UnauthenticatedUserActor or 9 more`

      - `APIActor object`

        - `type: optional "api_actor"`

          default: api_actor

        - `api_key_id: string`

        - `ip_address: string`

        - `user_agent: string`

      - `UserActor object`

        - `type: optional "user_actor"`

          default: user_actor

        - `email_address: string`

          format: email

        - `ip_address: string`

        - `user_agent: string`

        - `user_id: string`

      - `UnauthenticatedUserActor object`

        - `type: optional "unauthenticated_user_actor"`

          default: unauthenticated_user_actor

        - `ip_address: string`

        - `user_agent: string`

        - `unauthenticated_email_address: optional string or null`

          format: email

      - `AnthropicActor object`

        - `type: optional "anthropic_actor"`

          default: anthropic_actor

        - `email_address: optional string or null`

          format: email

      - `SystemActor object`

        Automated background processing performed by Anthropic systems, acting
        without a user or customer credential.

        - `type: optional "system_actor"`

          default: system_actor

        - `service: optional string or null`

          Name of the automated process that performed the action, when known.

      - `AgentActor object`

        An agent acting under its own identity rather than a user's.

        - `type: optional "agent_actor"`

          default: agent_actor

        - `agent_id: string`

          The agent's ID, such as "cagt_01HX...".

      - `AdminAPIKeyActor object`

        - `type: optional "admin_api_key_actor"`

          default: admin_api_key_actor

        - `admin_api_key_id: string`

        - `ip_address: string`

        - `user_agent: string`

      - `ServiceAccountActor object`

        - `type: optional "service_account_actor"`

          default: service_account_actor

        - `ip_address: string`

        - `service_account_id: string`

        - `user_agent: string`

      - `ScimDirectorySyncActor object`

        - `type: optional "scim_directory_sync_actor"`

          default: scim_directory_sync_actor

        - `directory_id: string`

        - `workos_event_id: string`

        - `idp_connection_type: optional string or null`

      - `FederatedIdentityActor object`

        A federated external workload authenticated via a verified OIDC token.

        Carries the verified issuer, subject, and audience claims from the
        presented JWT.

        - `type: optional "federated_identity_actor"`

          default: federated_identity_actor

        - `issuer: string`

        - `subject: string`

        - `audience: optional array of string`

        - `ip_address: optional string or null`

        - `user_agent: optional string or null`

      - `FederatedActor object`

        An external identity asserted by a trusted provider — a cloud-provider
        gateway or a customer-registered federation issuer — acting without an
        Anthropic-provisioned account or service account.

        - `type: optional "federated_actor"`

          default: federated_actor

        - `provider: Aws or Azure or Gcp or Oidc`

          - `Aws object`

            Asserting party: the AWS account the organization is bound to.

            - `type: optional "aws"`

              default: aws

            - `account_id: string`

            - `signed_principal: string`

              The AWS-signed ARN of the IAM principal that requested the token.

          - `Azure object`

            Asserting party: the Azure subscription the organization is bound to.

            - `type: optional "azure"`

              default: azure

            - `subscription_id: string`

          - `Gcp object`

            Asserting party: the GCP project the organization is bound to.

            - `type: optional "gcp"`

              default: gcp

            - `project_number: string`

          - `Oidc object`

            Asserting party: a customer-registered OIDC federation issuer.

            - `type: optional "oidc"`

              default: oidc

            - `issuer: optional string or null`

              The federation issuer's URL. Null when the presented credential failed verification.

        - `ip_address: optional string or null`

        - `subject: optional string or null`

          The provider's verified identifier for the caller; its form depends on the provider.

        - `user_agent: optional string or null`

      - `AttestedDeviceActor object`

        An attested mobile device authenticated via Apple App Attest.

        - `type: optional "attested_device_actor"`

          default: attested_device_actor

        - `external_client_id: string`

        - `kid_hash: string`

        - `ip_address: optional string or null`

        - `user_agent: optional string or null`

    - `claude_artifact_folder_id: string`

      Tagged ID ("cfld_...") of the folder that was moved.

    - `id: optional string`

      Unique identifier for the activity, e.g. `activity_abcd1234`.

    - `created_at: optional string`

      When this activity occurred.

      format: date-time

    - `member_gained_count: optional number or null`

      The number of people who, after the move, had an individual share on at least one folder containing the moved folder (directly or through other folders) and had none before. People who gained access only another way, such as through a group or organization-wide sharing, are not counted, so zero does not mean that nobody gained access. People who are counted may already have had access another way, for example through the moved folder's own sharing. Absent when it could not be determined.

    - `member_lost_count: optional number or null`

      The number of people who, before the move, had an individual share on at least one folder containing the moved folder (directly or through other folders) and had none after. People who had access only another way, such as through a group or organization-wide sharing, are not counted, so zero does not mean that nobody lost access. People who are counted may still have access another way, for example through the moved folder's own sharing. Absent when it could not be determined.

    - `member_lowered_count: optional number or null`

      The number of people who had an individual share on a folder containing the moved folder (directly or through other folders) both before and after the move, at a lower access level after than before. A person's level is the highest that any of those folders gave them. The moved folder's own sharing is not compared. Absent when it could not be determined.

    - `member_raised_count: optional number or null`

      The number of people who had an individual share on a folder containing the moved folder (directly or through other folders) both before and after the move, at a higher access level after than before. A person's level is the highest that any of those folders gave them. The moved folder's own sharing is not compared. Absent when it could not be determined.

    - `moved_by_owner: optional boolean or null`

      True when the person who moved the folder was its owner, false when it was someone else.

    - `organization_id: optional string or null`

      ID of the organization this activity is associated with.

    - `organization_sharing_change: optional "gained" or "lost" or "lowered" or 3 more or null`

      How the move changed organization-wide sharing of the folders containing the moved folder (directly or through other folders). The value compares the highest access level that any of those folders gave the whole organization before and after the move. It follows the sharing saved on those folders, which can differ from who can open them, for example while sharing with the whole organization is turned off. The moved folder's own sharing is not compared. Absent when it could not be determined.

      - `"gained"`

        No containing folder gave the whole organization access before the move, and one did after.

      - `"lost"`

        A containing folder gave the whole organization access before the move, and none did after.

      - `"lowered"`

        The highest access level was lower after the move.

      - `"raised"`

        The highest access level was higher after the move.

      - `"unchanged"`

        The highest access level was the same, or no containing folder gave the whole organization access before or after the move.

      - `"unspecified"`

    - `organization_uuid: optional string or null`

      Organization UUID where the activity occurred. Null when the activity is not tied to an organization (for example, login and logout events or calls to the Compliance API).

    - `parent_claude_artifact_folder_id: optional string or null`

      Tagged ID ("cfld_...") of the folder that directly contained the moved folder after the move. Absent when the move left the folder outside any other folder.

    - `previous_parent_claude_artifact_folder_id: optional string or null`

      Tagged ID ("cfld_...") of the folder that directly contained the moved folder before the move. Absent when the moved folder was outside any other folder, or when the previous parent could not be determined.
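
The `member_*_count` fields and `organization_sharing_change` all compare the highest access level given by the containing folders before and after the move. The sketch below models those definitions to show how the values relate; it is not how the service computes them. Integer access levels (higher means more access), the input shapes, the function names, and the sample data are assumptions.

```python
# Assumed shape: one dict per containing folder, mapping person -> access level.
Shares = list[dict[str, int]]


def highest_levels(folders: Shares) -> dict[str, int]:
    """Hypothetical helper: each person's highest level across the folders."""
    best: dict[str, int] = {}
    for shares in folders:
        for person, level in shares.items():
            best[person] = max(level, best.get(person, level))
    return best


def member_counts(before: Shares, after: Shares) -> dict[str, int]:
    """Model of the four counts; pass only individual shares on containing folders."""
    old, new = highest_levels(before), highest_levels(after)
    both = old.keys() & new.keys()
    return {
        "member_gained_count": len(new.keys() - old.keys()),
        "member_lost_count": len(old.keys() - new.keys()),
        "member_lowered_count": sum(new[p] < old[p] for p in both),
        "member_raised_count": sum(new[p] > old[p] for p in both),
    }


def sharing_change(before: list[int], after: list[int]) -> str:
    """Model of organization_sharing_change from organization-wide levels."""
    # None means no containing folder shared with the whole organization.
    old, new = max(before, default=None), max(after, default=None)
    if old == new:
        return "unchanged"
    if old is None:
        return "gained"
    if new is None:
        return "lost"
    return "raised" if new > old else "lowered"


# Hypothetical move: d gains, c loses, b drops from 2 to 1, a rises from 1 to 2.
before = [{"a": 1, "b": 2}, {"b": 1, "c": 1}]
after = [{"a": 2, "b": 1, "d": 1}]
print(member_counts(before, after))
print(sharing_change([], [1]))  # gained
```

Person `b` counts as lowered because the comparison uses the highest level before the move (2), even though one containing folder already gave level 1.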

  - `ClaudeArtifactInviteAccepted object`

    Someone outside the organization signed in with a verified account, accepted an invitation to an artifact, and can now open it. The activity is recorded in the artifact owner's organization. The person who accepted is identified by `invitee_user_id`.

    - `type: optional "claude_artifact_invite_accepted"`

      default: claude_artifact_invite_accepted

    - `actor: APIActor or UserActor or UnauthenticatedUserActor or 9 more`

      - `APIActor object`

        - `type: optional "api_actor"`

          default: api_actor

        - `api_key_id: string`

        - `ip_address: string`

        - `user_agent: string`

      - `UserActor object`

        - `type: optional "user_actor"`

          default: user_actor

        - `email_address: string`

          format: email

        - `ip_address: string`

        - `user_agent: string`

        - `user_id: string`

      - `UnauthenticatedUserActor object`

        - `type: optional "unauthenticated_user_actor"`

          default: unauthenticated_user_actor

        - `ip_address: string`

        - `user_agent: string`

        - `unauthenticated_email_address: optional string or null`

          format: email

      - `AnthropicActor object`

        - `type: optional "anthropic_actor"`

          default: anthropic_actor

        - `email_address: optional string or null`

          format: email

      - `SystemActor object`

        Automated background processing performed by Anthropic systems, acting
        without a user or customer credential.

        - `type: optional "system_actor"`

          default: system_actor

        - `service: optional string or null`

          Name of the automated process that performed the action, when known.

      - `AgentActor object`

        An agent acting under its own identity rather than a user's.

        - `type: optional "agent_actor"`

          default: agent_actor

        - `agent_id: string`

          The agent's ID, such as "cagt_01HX...".

      - `AdminAPIKeyActor object`

        - `type: optional "admin_api_key_actor"`

          default: admin_api_key_actor

        - `admin_api_key_id: string`

        - `ip_address: string`

        - `user_agent: string`

      - `ServiceAccountActor object`

        - `type: optional "service_account_actor"`

          default: service_account_actor

        - `ip_address: string`

        - `service_account_id: string`

        - `user_agent: string`

      - `ScimDirectorySyncActor object`

        - `type: optional "scim_directory_sync_actor"`

          default: scim_directory_sync_actor

        - `directory_id: string`

        - `workos_event_id: string`

        - `idp_connection_type: optional string or null`

      - `FederatedIdentityActor object`

        A federated external workload authenticated via a verified OIDC token.

        Carries the verified issuer, subject, and audience claims from the
        presented JWT.

        - `type: optional "federated_identity_actor"`

          default: federated_identity_actor

        - `issuer: string`

        - `subject: string`

        - `audience: optional array of string`

        - `ip_address: optional string or null`

        - `user_agent: optional string or null`

      - `FederatedActor object`

        An external identity asserted by a trusted provider (a cloud-provider
        gateway or a customer-registered federation issuer), acting without an
        Anthropic-provisioned account or service account.

        - `type: optional "federated_actor"`

          default: federated_actor

        - `provider: Aws or Azure or Gcp or Oidc`

          - `Aws object`

            Asserting party: the AWS account the organization is bound to.

            - `type: optional "aws"`

              default: aws

            - `account_id: string`

            - `signed_principal: string`

              The AWS-signed ARN of the IAM principal that requested the token.

          - `Azure object`

            Asserting party: the Azure subscription the organization is bound to.

            - `type: optional "azure"`

              default: azure

            - `subscription_id: string`

          - `Gcp object`

            Asserting party: the GCP project the organization is bound to.

            - `type: optional "gcp"`

              default: gcp

            - `project_number: string`

          - `Oidc object`

            Asserting party: a customer-registered OIDC federation issuer.

            - `type: optional "oidc"`

              default: oidc

            - `issuer: optional string or null`

              The federation issuer's URL. Null when the presented credential failed verification.

        - `ip_address: optional string or null`

        - `subject: optional string or null`

          The provider's verified identifier for the caller; its form depends on the provider.

        - `user_agent: optional string or null`

      - `AttestedDeviceActor object`

        An attested mobile device authenticated via Apple App Attest.

        - `type: optional "attested_device_actor"`

          default: attested_device_actor

        - `external_client_id: string`

        - `kid_hash: string`

        - `ip_address: optional string or null`

        - `user_agent: optional string or null`
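
      The actor variants above carry different fields, so a consumer usually branches on `type`. A minimal sketch that produces one label per actor; the choice of which field best identifies each variant is an assumption, and `ACTOR_ID_FIELD`, `actorLabel`, and the sample values are hypothetical.

      ```typescript
      // Assumption: the field picked for each variant is the most useful label.
      const ACTOR_ID_FIELD: Record<string, string | undefined> = {
        api_actor: "api_key_id",
        user_actor: "user_id",
        unauthenticated_user_actor: "unauthenticated_email_address",
        anthropic_actor: undefined, // `email_address` is always null for this type
        system_actor: "service",
        agent_actor: "agent_id",
        admin_api_key_actor: "admin_api_key_id",
        service_account_actor: "service_account_id",
        scim_directory_sync_actor: "directory_id",
        federated_identity_actor: "subject",
        federated_actor: "subject",
        attested_device_actor: "external_client_id",
      };

      // Hypothetical helper: returns "<type>:<id>", or just the type when the
      // identifying field is absent or null.
      function actorLabel(actor: Record<string, unknown>): string {
        // `type` is optional in the schema, so fall back to a local placeholder.
        const kind = typeof actor.type === "string" ? actor.type : "unknown_actor";
        const field = ACTOR_ID_FIELD[kind];
        const value = field === undefined ? undefined : actor[field];
        return typeof value === "string" ? `${kind}:${value}` : kind;
      }

      // Made-up value, for illustration only.
      console.log(actorLabel({ type: "user_actor", user_id: "user_example" }));
      ```

      A lookup table with a fallback also keeps the code working if it meets an actor type it does not list.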

    - `claude_artifact_id: string`

      Tagged ID of the artifact the invitation is for.

    - `claude_artifact_invite_id: string`

      Tagged ID of the invitation that was accepted.

    - `invitee_email: string`

      Email address the invitation was sent to. If the invitation was accepted with an account that has a different address, this is a placeholder ending in `@accepted-by-link.invalid`; the `claude_artifact_invite_created` activity with the same invitation ID holds the original address.

    - `invitee_user_id: string`

      Tagged user ID of the account outside the organization that accepted the invitation.

    - `role: string`

      The access level the invitation grants, for example `reader`.

    - `id: optional string`

      Unique identifier for the activity, for example `activity_abcd1234`.

    - `created_at: optional string`

      When this activity occurred.

      format: date-time

    - `organization_id: optional string or null`

      ID of the organization this activity is associated with.

    - `organization_uuid: optional string or null`

      Organization UUID where the activity occurred. Null when the activity is not tied to an organization (for example, login and logout events or calls to the Compliance API).
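
    Because `invitee_email` can be a placeholder, recovering the invited address means joining on `claude_artifact_invite_id`. A minimal sketch, assuming the relevant activities are already fetched into an array; `InviteActivity`, `invitedAddress`, and the sample values are hypothetical.

    ```typescript
    // Hypothetical type covering only the fields this lookup needs.
    interface InviteActivity {
      type?: string;
      claude_artifact_invite_id: string;
      invitee_email: string;
    }

    const PLACEHOLDER_SUFFIX = "@accepted-by-link.invalid";

    // Hypothetical helper: returns the address the invitation was sent to, or
    // undefined when the matching created activity is not in `feed`.
    function invitedAddress(
      activity: InviteActivity,
      feed: InviteActivity[],
    ): string | undefined {
      if (!activity.invitee_email.endsWith(PLACEHOLDER_SUFFIX)) {
        return activity.invitee_email;
      }
      // The created activity with the same invitation ID has the real address.
      const created = feed.find(
        (a) =>
          a.type === "claude_artifact_invite_created" &&
          a.claude_artifact_invite_id === activity.claude_artifact_invite_id,
      );
      return created?.invitee_email;
    }

    // Made-up values, for illustration only.
    const sampleFeed: InviteActivity[] = [
      {
        type: "claude_artifact_invite_created",
        claude_artifact_invite_id: "invite_example",
        invitee_email: "guest@example.com",
      },
      {
        type: "claude_artifact_invite_accepted",
        claude_artifact_invite_id: "invite_example",
        invitee_email: "placeholder@accepted-by-link.invalid",
      },
    ];
    console.log(invitedAddress(sampleFeed[1], sampleFeed));
    ```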

  - `ClaudeArtifactInviteCreated object`

    A member invited (or re-invited) an email address outside the organization to an artifact. Recorded in the artifact owner's organization, with the inviting member as the actor.

    - `type: optional "claude_artifact_invite_created"`

      default: claude_artifact_invite_created

    - `actor: APIActor or UserActor or UnauthenticatedUserActor or 9 more`

      - `APIActor object`

        - `type: optional "api_actor"`

          default: api_actor

        - `api_key_id: string`

        - `ip_address: string`

        - `user_agent: string`

      - `UserActor object`

        - `type: optional "user_actor"`

          default: user_actor

        - `email_address: string`

          format: email

        - `ip_address: string`

        - `user_agent: string`

        - `user_id: string`

      - `UnauthenticatedUserActor object`

        - `type: optional "unauthenticated_user_actor"`

          default: unauthenticated_user_actor

        - `ip_address: string`

        - `user_agent: string`

        - `unauthenticated_email_address: optional string or null`

          format: email

      - `AnthropicActor object`

        - `type: optional "anthropic_actor"`

          default: anthropic_actor

        - `email_address: optional string or null`

          format: email

      - `SystemActor object`

        Automated background processing performed by Anthropic systems, acting
        without a user or customer credential.

        - `type: optional "system_actor"`

          default: system_actor

        - `service: optional string or null`

          Name of the automated process that performed the action, when known.

      - `AgentActor object`

        An agent acting under its own identity rather than a user's.

        - `type: optional "agent_actor"`

          default: agent_actor

        - `agent_id: string`

          The agent's ID, such as "cagt_01HX...".

      - `AdminAPIKeyActor object`

        - `type: optional "admin_api_key_actor"`

          default: admin_api_key_actor

        - `admin_api_key_id: string`

        - `ip_address: string`

        - `user_agent: string`

      - `ServiceAccountActor object`

        - `type: optional "service_account_actor"`

          default: service_account_actor

        - `ip_address: string`

        - `service_account_id: string`

        - `user_agent: string`

      - `ScimDirectorySyncActor object`

        - `type: optional "scim_directory_sync_actor"`

          default: scim_directory_sync_actor

        - `directory_id: string`

        - `workos_event_id: string`

        - `idp_connection_type: optional string or null`

      - `FederatedIdentityActor object`

        A federated external workload authenticated via a verified OIDC token.

        Carries the verified issuer, subject, and audience claims from the
        presented JWT.

        - `type: optional "federated_identity_actor"`

          default: federated_identity_actor

        - `issuer: string`

        - `subject: string`

        - `audience: optional array of string`

        - `ip_address: optional string or null`

        - `user_agent: optional string or null`

      - `FederatedActor object`

        An external identity asserted by a trusted provider (a cloud-provider
        gateway or a customer-registered federation issuer), acting without an
        Anthropic-provisioned account or service account.

        - `type: optional "federated_actor"`

          default: federated_actor

        - `provider: Aws or Azure or Gcp or Oidc`

          - `Aws object`

            Asserting party: the AWS account the organization is bound to.

            - `type: optional "aws"`

              default: aws

            - `account_id: string`

            - `signed_principal: string`

              The AWS-signed ARN of the IAM principal that requested the token.

          - `Azure object`

            Asserting party: the Azure subscription the organization is bound to.

            - `type: optional "azure"`

              default: azure

            - `subscription_id: string`

          - `Gcp object`

            Asserting party: the GCP project the organization is bound to.

            - `type: optional "gcp"`

              default: gcp

            - `project_number: string`

          - `Oidc object`

            Asserting party: a customer-registered OIDC federation issuer.

            - `type: optional "oidc"`

              default: oidc

            - `issuer: optional string or null`

              The federation issuer's URL. Null when the presented credential failed verification.

        - `ip_address: optional string or null`

        - `subject: optional string or null`

          The provider's verified identifier for the caller; its form depends on the provider.

        - `user_agent: optional string or null`

      - `AttestedDeviceActor object`

        An attested mobile device authenticated via Apple App Attest.

        - `type: optional "attested_device_actor"`

          default: attested_device_actor

        - `external_client_id: string`

        - `kid_hash: string`

        - `ip_address: optional string or null`

        - `user_agent: optional string or null`

    - `claude_artifact_id: string`

      Tagged ID of the artifact the invitation is for.

    - `claude_artifact_invite_id: string`

      Tagged ID of the invitation. The same ID appears on the accepted, role-updated, and revoked activities for this invitation. A later re-invitation of the same address also keeps this ID, unless the invitation was accepted with an account that has a different address.

    - `invitee_email: string`

      Email address the invitation was sent to.

    - `role: string`

      The access level the invitation grants, for example `reader`.

    - `id: optional string`

      Unique identifier for the activity, for example `activity_abcd1234`.

    - `created_at: optional string`

      When this activity occurred.

      format: date-time

    - `organization_id: optional string or null`

      ID of the organization this activity is associated with.

    - `organization_uuid: optional string or null`

      Organization UUID where the activity occurred. Null when the activity is not tied to an organization (for example, login and logout events or calls to the Compliance API).
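
    Since related activities share `claude_artifact_invite_id`, grouping on it gives a per-invitation history. A minimal sketch, assuming the invite activities are already fetched and that events without `created_at` should sort last; `InviteEvent`, `inviteTimelines`, and the sample values are hypothetical.

    ```typescript
    // Hypothetical type covering only the fields needed for grouping.
    interface InviteEvent {
      type?: string;
      claude_artifact_invite_id: string;
      created_at?: string;
    }

    // Hypothetical helper: maps each invitation ID to its events, oldest first.
    function inviteTimelines(feed: InviteEvent[]): Map<string, InviteEvent[]> {
      const byInvite = new Map<string, InviteEvent[]>();
      for (const item of feed) {
        const events = byInvite.get(item.claude_artifact_invite_id) ?? [];
        events.push(item);
        byInvite.set(item.claude_artifact_invite_id, events);
      }
      // Assumption: events with no timestamp go at the end of the timeline.
      const timeOf = (e: InviteEvent): number =>
        e.created_at ? Date.parse(e.created_at) : Number.MAX_SAFE_INTEGER;
      byInvite.forEach((events) => events.sort((a, b) => timeOf(a) - timeOf(b)));
      return byInvite;
    }

    // Made-up values, for illustration only.
    const timelines = inviteTimelines([
      {
        type: "claude_artifact_invite_accepted",
        claude_artifact_invite_id: "invite_example",
        created_at: "2025-01-02T00:00:00Z",
      },
      {
        type: "claude_artifact_invite_created",
        claude_artifact_invite_id: "invite_example",
        created_at: "2025-01-01T00:00:00Z",
      },
    ]);
    console.log(timelines.get("invite_example")?.map((e) => e.type));
    ```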

  - `ClaudeArtifactInviteRevoked object`

    A member withdrew an artifact invitation sent to someone outside the organization, removing any access that invitation had granted. Recorded in the artifact owner's organization, with that member as the actor.

    - `type: optional "claude_artifact_invite_revoked"`

      default: claude_artifact_invite_revoked

    - `actor: APIActor or UserActor or UnauthenticatedUserActor or 9 more`

      - `APIActor object`

        - `type: optional "api_actor"`

          default: api_actor

        - `api_key_id: string`

        - `ip_address: string`

        - `user_agent: string`

      - `UserActor object`

        - `type: optional "user_actor"`

          default: user_actor

        - `email_address: string`

          format: email

        - `ip_address: string`

        - `user_agent: string`

        - `user_id: string`

      - `UnauthenticatedUserActor object`

        - `type: optional "unauthenticated_user_actor"`

          default: unauthenticated_user_actor

        - `ip_address: string`

        - `user_agent: string`

        - `unauthenticated_email_address: optional string or null`

          format: email

      - `AnthropicActor object`

        - `type: optional "anthropic_actor"`

          default: anthropic_actor

        - `email_address: optional string or null`

          format: email

      - `SystemActor object`

        Automated background processing performed by Anthropic systems, acting
        without a user or customer credential.

        - `type: optional "system_actor"`

          default: system_actor

        - `service: optional string or null`

          Name of the automated process that performed the action, when known.

      - `AgentActor object`

        An agent acting under its own identity rather than a user's.

        - `type: optional "agent_actor"`

          default: agent_actor

        - `agent_id: string`

          The agent's ID, such as "cagt_01HX...".

      - `AdminAPIKeyActor object`

        - `type: optional "admin_api_key_actor"`

          default: admin_api_key_actor

        - `admin_api_key_id: string`

        - `ip_address: string`

        - `user_agent: string`

      - `ServiceAccountActor object`

        - `type: optional "service_account_actor"`

          default: service_account_actor

        - `ip_address: string`

        - `service_account_id: string`

        - `user_agent: string`

      - `ScimDirectorySyncActor object`

        - `type: optional "scim_directory_sync_actor"`

          default: scim_directory_sync_actor

        - `directory_id: string`

        - `workos_event_id: string`

        - `idp_connection_type: optional string or null`

      - `FederatedIdentityActor object`

        A federated external workload authenticated via a verified OIDC token.

        Carries the verified issuer, subject, and audience claims from the
        presented JWT.

        - `type: optional "federated_identity_actor"`

          default: federated_identity_actor

        - `issuer: string`

        - `subject: string`

        - `audience: optional array of string`

        - `ip_address: optional string or null`

        - `user_agent: optional string or null`

      - `FederatedActor object`

        An external identity asserted by a trusted provider (a cloud-provider
        gateway or a customer-registered federation issuer), acting without an
        Anthropic-provisioned account or service account.

        - `type: optional "federated_actor"`

          default: federated_actor

        - `provider: Aws or Azure or Gcp or Oidc`

          - `Aws object`

            Asserting party: the AWS account the organization is bound to.

            - `type: optional "aws"`

              default: aws

            - `account_id: string`

            - `signed_principal: string`

              The AWS-signed ARN of the IAM principal that requested the token.

          - `Azure object`

            Asserting party: the Azure subscription the organization is bound to.

            - `type: optional "azure"`

              default: azure

            - `subscription_id: string`

          - `Gcp object`

            Asserting party: the GCP project the organization is bound to.

            - `type: optional "gcp"`

              default: gcp

            - `project_number: string`

          - `Oidc object`

            Asserting party: a customer-registered OIDC federation issuer.

            - `type: optional "oidc"`

              default: oidc

            - `issuer: optional string or null`

              The federation issuer's URL. Null when the presented credential failed verification.

        - `ip_address: optional string or null`

        - `subject: optional string or null`

          The provider's verified identifier for the caller; its form depends on the provider.

        - `user_agent: optional string or null`

      - `AttestedDeviceActor object`

        An attested mobile device authenticated via Apple App Attest.

        - `type: optional "attested_device_actor"`

          default: attested_device_actor

        - `external_client_id: string`

        - `kid_hash: string`

        - `ip_address: optional string or null`

        - `user_agent: optional string or null`

    - `claude_artifact_id: string`

      Tagged ID of the artifact the invitation was for.

    - `claude_artifact_invite_id: string`

      Tagged ID of the invitation that was withdrawn.

    - `invitee_email: string`

      Email address the invitation was sent to. If the invitation was accepted with an account that has a different address, this is a placeholder ending in `@accepted-by-link.invalid`; the `claude_artifact_invite_created` activity with the same invitation ID holds the original address.

    - `role: string`

      The access level the invitation granted, for example `reader`.

    - `id: optional string`

      Unique identifier for the activity, for example `activity_abcd1234`.

    - `created_at: optional string`

      When this activity occurred.

      format: date-time

    - `invitee_user_id: optional string or null`

      Tagged user ID of the account outside the organization that had accepted the invitation. Absent when the invitation was withdrawn before anyone accepted it.

    - `organization_id: optional string or null`

      ID of the organization this activity is associated with.

    - `organization_uuid: optional string or null`

      Organization UUID where the activity occurred. Null when the activity is not tied to an organization (for example, login and logout events or calls to the Compliance API).
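
    The presence of `invitee_user_id` separates revocations of accepted invitations from withdrawals of pending ones. A minimal sketch of that split, assuming the revoked activities are already parsed; `RevokedInvite`, `revokedAfterAcceptance`, and the sample values are hypothetical.

    ```typescript
    // Hypothetical type covering only the fields this check needs.
    interface RevokedInvite {
      claude_artifact_id: string;
      invitee_user_id?: string | null;
    }

    // Hypothetical helper: keeps revocations where an account had accepted.
    function revokedAfterAcceptance(feed: RevokedInvite[]): RevokedInvite[] {
      // `!= null` treats an omitted field and an explicit null the same way.
      return feed.filter((item) => item.invitee_user_id != null);
    }

    // Made-up values, for illustration only.
    const acceptedThenRevoked = revokedAfterAcceptance([
      { claude_artifact_id: "artifact_a", invitee_user_id: "user_example" },
      { claude_artifact_id: "artifact_b", invitee_user_id: null },
      { claude_artifact_id: "artifact_c" },
    ]);
    console.log(acceptedThenRevoked.map((item) => item.claude_artifact_id));
    ```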

  - `ClaudeArtifactInviteRoleUpdated object`

    A member changed the access level of an artifact invitation emailed to someone outside the organization, whether the invitation was still pending or already accepted. Recorded in the artifact owner's organization, with that member as the actor.

    - `type: optional "claude_artifact_invite_role_updated"`

      default: claude_artifact_invite_role_updated

    - `actor: APIActor or UserActor or UnauthenticatedUserActor or 9 more`

      - `APIActor object`

        - `type: optional "api_actor"`

          default: api_actor

        - `api_key_id: string`

        - `ip_address: string`

        - `user_agent: string`

      - `UserActor object`

        - `type: optional "user_actor"`

          default: user_actor

        - `email_address: string`

          format: email

        - `ip_address: string`

        - `user_agent: string`

        - `user_id: string`

      - `UnauthenticatedUserActor object`

        - `type: optional "unauthenticated_user_actor"`

          default: unauthenticated_user_actor

        - `ip_address: string`

        - `user_agent: string`

        - `unauthenticated_email_address: optional string or null`

          format: email

      - `AnthropicActor object`

        - `type: optional "anthropic_actor"`

          default: anthropic_actor

        - `email_address: optional string or null`

          format: email

      - `SystemActor object`

        Automated background processing performed by Anthropic systems, acting
        without a user or customer credential.

        - `type: optional "system_actor"`

          default: system_actor

        - `service: optional string or null`

          Name of the automated process that performed the action, when known.

      - `AgentActor object`

        An agent acting under its own identity rather than a user's.

        - `type: optional "agent_actor"`

          default: agent_actor

        - `agent_id: string`

          The agent's ID, such as "cagt_01HX...".

      - `AdminAPIKeyActor object`

        - `type: optional "admin_api_key_actor"`

          default: admin_api_key_actor

        - `admin_api_key_id: string`

        - `ip_address: string`

        - `user_agent: string`

      - `ServiceAccountActor object`

        - `type: optional "service_account_actor"`

          default: service_account_actor

        - `ip_address: string`

        - `service_account_id: string`

        - `user_agent: string`

      - `ScimDirectorySyncActor object`

        - `type: optional "scim_directory_sync_actor"`

          default: scim_directory_sync_actor

        - `directory_id: string`

        - `workos_event_id: string`

        - `idp_connection_type: optional string or null`

      - `FederatedIdentityActor object`

        A federated external workload authenticated via a verified OIDC token.

        Carries the verified issuer, subject, and audience claims from the
        presented JWT.

        - `type: optional "federated_identity_actor"`

          default: federated_identity_actor

        - `issuer: string`

        - `subject: string`

        - `audience: optional array of string`

        - `ip_address: optional string or null`

        - `user_agent: optional string or null`

      - `FederatedActor object`

        An external identity asserted by a trusted provider (a cloud-provider
        gateway or a customer-registered federation issuer), acting without an
        Anthropic-provisioned account or service account.

        - `type: optional "federated_actor"`

          default: federated_actor

        - `provider: Aws or Azure or Gcp or Oidc`

          - `Aws object`

            Asserting party: the AWS account the organization is bound to.

            - `type: optional "aws"`

              default: aws

            - `account_id: string`

            - `signed_principal: string`

              The AWS-signed ARN of the IAM principal that requested the token.

          - `Azure object`

            Asserting party: the Azure subscription the organization is bound to.

            - `type: optional "azure"`

              default: azure

            - `subscription_id: string`

          - `Gcp object`

            Asserting party: the GCP project the organization is bound to.

            - `type: optional "gcp"`

              default: gcp

            - `project_number: string`

          - `Oidc object`

            Asserting party: a customer-registered OIDC federation issuer.

            - `type: optional "oidc"`

              default: oidc

            - `issuer: optional string or null`

              The federation issuer's URL. Null when the presented credential failed verification.

        - `ip_address: optional string or null`

        - `subject: optional string or null`

          The provider's verified identifier for the caller; its form depends on the provider.

        - `user_agent: optional string or null`

      - `AttestedDeviceActor object`

        An attested mobile device authenticated via Apple App Attest.

        - `type: optional "attested_device_actor"`

          default: attested_device_actor

        - `external_client_id: string`

        - `kid_hash: string`

        - `ip_address: optional string or null`

        - `user_agent: optional string or null`

    - `claude_artifact_id: string`

      Tagged ID of the artifact the invitation is for.

    - `claude_artifact_invite_id: string`

      Tagged ID of the invitation whose access level was changed.

    - `invitee_email: string`

      Email address the invitation was sent to. If the invitation was accepted with an account that has a different address, this is a placeholder ending in `@accepted-by-link.invalid`; the `claude_artifact_invite_created` activity with the same invitation ID holds the original address.

    - `role: string`

      The access level the invitation grants after the change, for example `reader`.

    - `id: optional string`

      Unique identifier for the activity, for example `activity_abcd1234`.

    - `created_at: optional string`

      When this activity occurred.

      format: date-time

    - `invitee_user_id: optional string or null`

      Tagged user ID of the account outside the organization that accepted the invitation. Absent while the invitation is pending.

    - `organization_id: optional string or null`

      ID of the organization this activity is associated with.

    - `organization_uuid: optional string or null`

      Organization UUID where the activity occurred. Null when the activity is not tied to an organization (for example, login and logout events or calls to the Compliance API).

    - `previous_role: optional string or null`

      The access level the invitation granted before the change, for example `commenter`.
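
    Reading `previous_role`, `role`, and `invitee_user_id` together describes both the change and whether it affected a pending or an accepted invitation. A minimal sketch, assuming the activity is already parsed; `RoleUpdate`, `describeRoleUpdate`, and the `unknown` fallback label are hypothetical.

    ```typescript
    // Hypothetical type covering only the fields used in the summary.
    interface RoleUpdate {
      role: string;
      previous_role?: string | null;
      invitee_user_id?: string | null;
    }

    // Hypothetical helper: formats "<before> -> <after> (<invitation state>)".
    function describeRoleUpdate(update: RoleUpdate): string {
      // Assumption: a missing previous role is reported as "unknown".
      const before = update.previous_role ?? "unknown";
      // invitee_user_id is absent while the invitation is pending.
      const state = update.invitee_user_id == null ? "pending" : "accepted";
      return `${before} -> ${update.role} (${state})`;
    }

    console.log(describeRoleUpdate({ previous_role: "commenter", role: "reader" }));
    ```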

  - `ClaudeArtifactListingLockUpdated object`

    An organization admin locked an artifact as unlisted, so that its owner cannot list it again, or removed the lock. A lock does not change who can open the artifact.

    - `type: optional "claude_artifact_listing_lock_updated"`

      default: claude_artifact_listing_lock_updated

    - `action: "locked" or "unlocked" or "unspecified"`

      Whether the artifact was locked or unlocked.

      - `"locked"`

      - `"unlocked"`

      - `"unspecified"`

    - `actor: APIActor or UserActor or UnauthenticatedUserActor or 9 more`

      - `APIActor object`

        - `type: optional "api_actor"`

          default: api_actor

        - `api_key_id: string`

        - `ip_address: string`

        - `user_agent: string`

      - `UserActor object`

        - `type: optional "user_actor"`

          default: user_actor

        - `email_address: string`

          format: email

        - `ip_address: string`

        - `user_agent: string`

        - `user_id: string`

      - `UnauthenticatedUserActor object`

        - `type: optional "unauthenticated_user_actor"`

          default: unauthenticated_user_actor

        - `ip_address: string`

        - `user_agent: string`

        - `unauthenticated_email_address: optional string or null`

          format: email

      - `AnthropicActor object`

        - `type: optional "anthropic_actor"`

          default: anthropic_actor

        - `email_address: optional string or null`

          format: email

      - `SystemActor object`

        Automated background processing performed by Anthropic systems, acting
        without a user or customer credential.

        - `type: optional "system_actor"`

          default: system_actor

        - `service: optional string or null`

          Name of the automated process that performed the action, when known.

      - `AgentActor object`

        An agent acting under its own identity rather than a user's.

        - `type: optional "agent_actor"`

          default: agent_actor

        - `agent_id: string`

          The agent's ID, such as "cagt_01HX...".

      - `AdminAPIKeyActor object`

        - `type: optional "admin_api_key_actor"`

          default: admin_api_key_actor

        - `admin_api_key_id: string`

        - `ip_address: string`

        - `user_agent: string`

      - `ServiceAccountActor object`

        - `type: optional "service_account_actor"`

          default: service_account_actor

        - `ip_address: string`

        - `service_account_id: string`

        - `user_agent: string`

      - `ScimDirectorySyncActor object`

        - `type: optional "scim_directory_sync_actor"`

          default: scim_directory_sync_actor

        - `directory_id: string`

        - `workos_event_id: string`

        - `idp_connection_type: optional string or null`

      - `FederatedIdentityActor object`

        A federated external workload authenticated via a verified OIDC token.

        Carries the verified issuer, subject, and audience claims from the
        presented JWT.

        - `type: optional "federated_identity_actor"`

          default: federated_identity_actor

        - `issuer: string`

        - `subject: string`

        - `audience: optional array of string`

        - `ip_address: optional string or null`

        - `user_agent: optional string or null`

      - `FederatedActor object`

        An external identity asserted by a trusted provider (a cloud-provider
        gateway or a customer-registered federation issuer), acting without an
        Anthropic-provisioned account or service account.

        - `type: optional "federated_actor"`

          default: federated_actor

        - `provider: Aws or Azure or Gcp or Oidc`

          - `Aws object`

            Asserting party: the AWS account the organization is bound to.

            - `type: optional "aws"`

              default: aws

            - `account_id: string`

            - `signed_principal: string`

              The AWS-signed ARN of the IAM principal that requested the token.

          - `Azure object`

            Asserting party: the Azure subscription the organization is bound to.

            - `type: optional "azure"`

              default: azure

            - `subscription_id: string`

          - `Gcp object`

            Asserting party: the GCP project the organization is bound to.

            - `type: optional "gcp"`

              default: gcp

            - `project_number: string`

          - `Oidc object`

            Asserting party: a customer-registered OIDC federation issuer.

            - `type: optional "oidc"`

              default: oidc

            - `issuer: optional string or null`

              The federation issuer's URL. Null when the presented credential failed verification.

        - `ip_address: optional string or null`

        - `subject: optional string or null`

          The provider's verified identifier for the caller; its form depends on the provider.

        - `user_agent: optional string or null`

      - `AttestedDeviceActor object`

        An attested mobile device authenticated via Apple App Attest.

        - `type: optional "attested_device_actor"`

          default: attested_device_actor

        - `external_client_id: string`

        - `kid_hash: string`

        - `ip_address: optional string or null`

        - `user_agent: optional string or null`

    - `claude_artifact_id: string`

      Tagged ID of the artifact that was locked or unlocked.

    - `id: optional string`

      Unique identifier for the activity, for example `activity_abcd1234`.

    - `created_at: optional string`

      When this activity occurred.

      format: date-time

    - `organization_id: optional string or null`

      ID of the organization this activity is associated with.

    - `organization_uuid: optional string or null`

      Organization UUID where the activity occurred. Null when the activity is not tied to an organization (for example, login and logout events or calls to the Compliance API).
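
    Each activity records one lock change, so the most recent one suggests an artifact's last known lock state. A minimal sketch, assuming the array holds every lock activity of interest and that events without `created_at` can be skipped; `ListingLockEvent`, `latestLockAction`, and the sample values are hypothetical.

    ```typescript
    type ListingLockAction = "locked" | "unlocked" | "unspecified";

    // Hypothetical type covering only the fields this lookup needs.
    interface ListingLockEvent {
      claude_artifact_id: string;
      action: ListingLockAction;
      created_at?: string;
    }

    // Hypothetical helper: returns the newest action for one artifact, or
    // undefined when no timestamped event for it is present.
    function latestLockAction(
      feed: ListingLockEvent[],
      artifactId: string,
    ): ListingLockAction | undefined {
      let latestTime = -Infinity;
      let latestAction: ListingLockAction | undefined;
      for (const item of feed) {
        // Assumption: events that cannot be ordered are ignored.
        if (item.claude_artifact_id !== artifactId || !item.created_at) continue;
        const time = Date.parse(item.created_at);
        if (time > latestTime) {
          latestTime = time;
          latestAction = item.action;
        }
      }
      return latestAction;
    }

    // Made-up values, for illustration only.
    const lockFeed: ListingLockEvent[] = [
      { claude_artifact_id: "artifact_a", action: "unlocked", created_at: "2025-01-03T00:00:00Z" },
      { claude_artifact_id: "artifact_a", action: "locked", created_at: "2025-01-01T00:00:00Z" },
    ];
    console.log(latestLockAction(lockFeed, "artifact_a"));
    ```

    The sketch returns `unspecified` unchanged rather than guessing whether it means locked or unlocked.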

  - `ClaudeArtifactMoved object`

    An artifact was moved into, out of, or between folders, by its owner or by someone else, whether or not a folder is shared. An artifact that leaves its folder as part of another event, such as its own deletion or the erasure of an account, might not be recorded as a move.

    - `type: optional "claude_artifact_moved"`

      default: claude_artifact_moved

    - `actor: APIActor or UserActor or UnauthenticatedUserActor or 9 more`

      - `APIActor object`

        - `type: optional "api_actor"`

          default: api_actor

        - `api_key_id: string`

        - `ip_address: string`

        - `user_agent: string`

      - `UserActor object`

        - `type: optional "user_actor"`

          default: user_actor

        - `email_address: string`

          format: email

        - `ip_address: string`

        - `user_agent: string`

        - `user_id: string`

      - `UnauthenticatedUserActor object`

        - `type: optional "unauthenticated_user_actor"`

          default: unauthenticated_user_actor

        - `ip_address: string`

        - `user_agent: string`

        - `unauthenticated_email_address: optional string or null`

          format: email

      - `AnthropicActor object`

        - `type: optional "anthropic_actor"`

          default: anthropic_actor

        - `email_address: optional string or null`

          format: email

      - `SystemActor object`

        Automated background processing performed by Anthropic systems, acting
        without a user or customer credential.

        - `type: optional "system_actor"`

          default: system_actor

        - `service: optional string or null`

          Name of the automated process that performed the action, when known.

      - `AgentActor object`

        An agent acting under its own identity rather than a user's.

        - `type: optional "agent_actor"`

          default: agent_actor

        - `agent_id: string`

          The agent's ID, such as "cagt_01HX...".

      - `AdminAPIKeyActor object`

        - `type: optional "admin_api_key_actor"`

          default: admin_api_key_actor

        - `admin_api_key_id: string`

        - `ip_address: string`

        - `user_agent: string`

      - `ServiceAccountActor object`

        - `type: optional "service_account_actor"`

          default: service_account_actor

        - `ip_address: string`

        - `service_account_id: string`

        - `user_agent: string`

      - `ScimDirectorySyncActor object`

        - `type: optional "scim_directory_sync_actor"`

          default: scim_directory_sync_actor

        - `directory_id: string`

        - `workos_event_id: string`

        - `idp_connection_type: optional string or null`

      - `FederatedIdentityActor object`

        A federated external workload authenticated via a verified OIDC token.

        Carries the verified issuer, subject, and audience claims from the
        presented JWT.

        - `type: optional "federated_identity_actor"`

          default: federated_identity_actor

        - `issuer: string`

        - `subject: string`

        - `audience: optional array of string`

        - `ip_address: optional string or null`

        - `user_agent: optional string or null`

      - `FederatedActor object`

        An external identity asserted by a trusted provider — a cloud-provider
        gateway or a customer-registered federation issuer — acting without an
        Anthropic-provisioned account or service account.

        - `type: optional "federated_actor"`

          default: federated_actor

        - `provider: Aws or Azure or Gcp or Oidc`

          - `Aws object`

            Asserting party: the AWS account the organization is bound to.

            - `type: optional "aws"`

              default: aws

            - `account_id: string`

            - `signed_principal: string`

              The AWS-signed ARN of the IAM principal that requested the token.

          - `Azure object`

            Asserting party: the Azure subscription the organization is bound to.

            - `type: optional "azure"`

              default: azure

            - `subscription_id: string`

          - `Gcp object`

            Asserting party: the GCP project the organization is bound to.

            - `type: optional "gcp"`

              default: gcp

            - `project_number: string`

          - `Oidc object`

            Asserting party: a customer-registered OIDC federation issuer.

            - `type: optional "oidc"`

              default: oidc

            - `issuer: optional string or null`

              The federation issuer's URL. Null when the presented credential failed verification.

        - `ip_address: optional string or null`

        - `subject: optional string or null`

          The provider's verified identifier for the caller; its form depends on the provider.

        - `user_agent: optional string or null`

      - `AttestedDeviceActor object`

        An attested mobile device authenticated via Apple App Attest.

        - `type: optional "attested_device_actor"`

          default: attested_device_actor

        - `external_client_id: string`

        - `kid_hash: string`

        - `ip_address: optional string or null`

        - `user_agent: optional string or null`

    - `claude_artifact_id: string`

      Tagged ID of the artifact that was moved.

    - `id: optional string`

      Unique identifier for the activity, for example `activity_abcd1234`.

    - `created_at: optional string`

      When this activity occurred.

      format: date-time

    - `member_gained_count: optional number or null`

      The number of people who, after the move, had an individual share on the folder holding the artifact or on a folder containing that folder, and who had no such share before the move. People reached only through a group or organization-wide sharing are not counted, so zero does not mean that nobody gained access. All four `member_*_count` fields are absent when they could not be determined.

    - `member_lost_count: optional number or null`

      The number of people who, before the move, had an individual share on the folder holding the artifact or on a folder containing that folder, and who had no such share after the move. People who had access only through a group or organization-wide sharing are not counted, so zero does not mean that nobody lost access. Those counted may still have access to the artifact another way.

    - `member_lowered_count: optional number or null`

      The number of people whose individually shared access level, through the folder holding the artifact and the folders containing that folder, was lower after the move than before.

    - `member_raised_count: optional number or null`

      The number of people whose individually shared access level, through the folder holding the artifact and the folders containing that folder, was higher after the move than before.

    - `moved_by_owner: optional boolean or null`

      True when the person who moved the artifact was its owner, false when it was someone else.

    - `organization_id: optional string or null`

      ID of the organization this activity is associated with.

    - `organization_uuid: optional string or null`

      Organization UUID where the activity occurred. Null when the activity is not tied to an organization (for example, login and logout events or calls to the Compliance API).

    - `parent_claude_artifact_folder_id: optional string or null`

      Tagged ID ("cfld_...") of the folder the artifact was in after the move; absent when the move left it outside any folder.

    - `previous_parent_claude_artifact_folder_id: optional string or null`

      Tagged ID ("cfld_...") of the folder the artifact was in before the move; absent when it was in no folder, or when that could not be determined.
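
    The four member counts are easy to misread if an absent value is treated as zero. The sketch below shows one way to classify a move while keeping "could not be determined" separate from "no change to individual shares". The `ArtifactMoved` type, the `classifyMove` helper and its result labels are hypothetical, not part of the API.

    ```typescript
    // Hypothetical type: only the fields this sketch reads.
    interface ArtifactMoved {
      claude_artifact_id: string;
      member_gained_count?: number | null;
      member_lost_count?: number | null;
      member_lowered_count?: number | null;
      member_raised_count?: number | null;
    }

    // Hypothetical labels; they describe individual folder shares only.
    type ShareChange =
      | "widened"
      | "narrowed"
      | "mixed"
      | "no_individual_change"
      | "undetermined";

    // Hypothetical helper: summarizes how individual shares changed.
    function classifyMove(move: ArtifactMoved): ShareChange {
      const gained = move.member_gained_count;
      const lost = move.member_lost_count;
      const lowered = move.member_lowered_count;
      const raised = move.member_raised_count;

      // `== null` matches both null and an omitted field.
      if (gained == null || lost == null || lowered == null || raised == null) {
        return "undetermined";
      }

      const widened = gained + raised > 0;
      const narrowed = lost + lowered > 0;
      if (widened && narrowed) return "mixed";
      if (widened) return "widened";
      if (narrowed) return "narrowed";
      return "no_individual_change";
    }
    ```

    A result of `no_individual_change` says nothing about group or organization-wide sharing, which the counts exclude.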

  - `ClaudeArtifactOrganizationPinUpdated object`

    An artifact was pinned so that members see it first among the organization's shared artifacts, or the pin was removed. Pinning does not change who can open the artifact.

    - `type: optional "claude_artifact_organization_pin_updated"`

      default: claude_artifact_organization_pin_updated

    - `action: "pinned" or "unpinned" or "unspecified"`

      Whether the artifact was pinned or unpinned.

      - `"pinned"`

      - `"unpinned"`

      - `"unspecified"`

    - `actor: APIActor or UserActor or UnauthenticatedUserActor or 9 more`

      - `APIActor object`

        - `type: optional "api_actor"`

          default: api_actor

        - `api_key_id: string`

        - `ip_address: string`

        - `user_agent: string`

      - `UserActor object`

        - `type: optional "user_actor"`

          default: user_actor

        - `email_address: string`

          format: email

        - `ip_address: string`

        - `user_agent: string`

        - `user_id: string`

      - `UnauthenticatedUserActor object`

        - `type: optional "unauthenticated_user_actor"`

          default: unauthenticated_user_actor

        - `ip_address: string`

        - `user_agent: string`

        - `unauthenticated_email_address: optional string or null`

          format: email

      - `AnthropicActor object`

        - `type: optional "anthropic_actor"`

          default: anthropic_actor

        - `email_address: optional string or null`

          format: email

      - `SystemActor object`

        Automated background processing performed by Anthropic systems, acting
        without a user or customer credential.

        - `type: optional "system_actor"`

          default: system_actor

        - `service: optional string or null`

          Name of the automated process that performed the action, when known.

      - `AgentActor object`

        An agent acting under its own identity rather than a user's.

        - `type: optional "agent_actor"`

          default: agent_actor

        - `agent_id: string`

          The agent's ID, such as "cagt_01HX...".

      - `AdminAPIKeyActor object`

        - `type: optional "admin_api_key_actor"`

          default: admin_api_key_actor

        - `admin_api_key_id: string`

        - `ip_address: string`

        - `user_agent: string`

      - `ServiceAccountActor object`

        - `type: optional "service_account_actor"`

          default: service_account_actor

        - `ip_address: string`

        - `service_account_id: string`

        - `user_agent: string`

      - `ScimDirectorySyncActor object`

        - `type: optional "scim_directory_sync_actor"`

          default: scim_directory_sync_actor

        - `directory_id: string`

        - `workos_event_id: string`

        - `idp_connection_type: optional string or null`

      - `FederatedIdentityActor object`

        A federated external workload authenticated via a verified OIDC token.

        Carries the verified issuer, subject, and audience claims from the
        presented JWT.

        - `type: optional "federated_identity_actor"`

          default: federated_identity_actor

        - `issuer: string`

        - `subject: string`

        - `audience: optional array of string`

        - `ip_address: optional string or null`

        - `user_agent: optional string or null`

      - `FederatedActor object`

        An external identity asserted by a trusted provider — a cloud-provider
        gateway or a customer-registered federation issuer — acting without an
        Anthropic-provisioned account or service account.

        - `type: optional "federated_actor"`

          default: federated_actor

        - `provider: Aws or Azure or Gcp or Oidc`

          - `Aws object`

            Asserting party: the AWS account the organization is bound to.

            - `type: optional "aws"`

              default: aws

            - `account_id: string`

            - `signed_principal: string`

              The AWS-signed ARN of the IAM principal that requested the token.

          - `Azure object`

            Asserting party: the Azure subscription the organization is bound to.

            - `type: optional "azure"`

              default: azure

            - `subscription_id: string`

          - `Gcp object`

            Asserting party: the GCP project the organization is bound to.

            - `type: optional "gcp"`

              default: gcp

            - `project_number: string`

          - `Oidc object`

            Asserting party: a customer-registered OIDC federation issuer.

            - `type: optional "oidc"`

              default: oidc

            - `issuer: optional string or null`

              The federation issuer's URL. Null when the presented credential failed verification.

        - `ip_address: optional string or null`

        - `subject: optional string or null`

          The provider's verified identifier for the caller; its form depends on the provider.

        - `user_agent: optional string or null`

      - `AttestedDeviceActor object`

        An attested mobile device authenticated via Apple App Attest.

        - `type: optional "attested_device_actor"`

          default: attested_device_actor

        - `external_client_id: string`

        - `kid_hash: string`

        - `ip_address: optional string or null`

        - `user_agent: optional string or null`

    - `claude_artifact_id: string`

      Tagged ID of the artifact that was pinned or unpinned.

    - `id: optional string`

      Unique identifier for the activity, for example `activity_abcd1234`.

    - `created_at: optional string`

      When this activity occurred.

      format: date-time

    - `group_id: optional string or null`

      Tagged ID of the group the pin is for; absent when it is for the whole organization.

    - `organization_id: optional string or null`

      ID of the organization this activity is associated with.

    - `organization_uuid: optional string or null`

      Organization UUID where the activity occurred. Null when the activity is not tied to an organization (for example, login and logout events or calls to the Compliance API).

  - `ClaudeArtifactPartnerSendRequested object`

    A member used "Send to" on an artifact to ask Claude to make a copy in a partner application, whether or not Claude made it; the member's Claude app reports these requests, and some may not be recorded.

    - `type: optional "claude_artifact_partner_send_requested"`

      default: claude_artifact_partner_send_requested

    - `actor: APIActor or UserActor or UnauthenticatedUserActor or 9 more`

      - `APIActor object`

        - `type: optional "api_actor"`

          default: api_actor

        - `api_key_id: string`

        - `ip_address: string`

        - `user_agent: string`

      - `UserActor object`

        - `type: optional "user_actor"`

          default: user_actor

        - `email_address: string`

          format: email

        - `ip_address: string`

        - `user_agent: string`

        - `user_id: string`

      - `UnauthenticatedUserActor object`

        - `type: optional "unauthenticated_user_actor"`

          default: unauthenticated_user_actor

        - `ip_address: string`

        - `user_agent: string`

        - `unauthenticated_email_address: optional string or null`

          format: email

      - `AnthropicActor object`

        - `type: optional "anthropic_actor"`

          default: anthropic_actor

        - `email_address: optional string or null`

          format: email

      - `SystemActor object`

        Automated background processing performed by Anthropic systems, acting
        without a user or customer credential.

        - `type: optional "system_actor"`

          default: system_actor

        - `service: optional string or null`

          Name of the automated process that performed the action, when known.

      - `AgentActor object`

        An agent acting under its own identity rather than a user's.

        - `type: optional "agent_actor"`

          default: agent_actor

        - `agent_id: string`

          The agent's ID, such as "cagt_01HX...".

      - `AdminAPIKeyActor object`

        - `type: optional "admin_api_key_actor"`

          default: admin_api_key_actor

        - `admin_api_key_id: string`

        - `ip_address: string`

        - `user_agent: string`

      - `ServiceAccountActor object`

        - `type: optional "service_account_actor"`

          default: service_account_actor

        - `ip_address: string`

        - `service_account_id: string`

        - `user_agent: string`

      - `ScimDirectorySyncActor object`

        - `type: optional "scim_directory_sync_actor"`

          default: scim_directory_sync_actor

        - `directory_id: string`

        - `workos_event_id: string`

        - `idp_connection_type: optional string or null`

      - `FederatedIdentityActor object`

        A federated external workload authenticated via a verified OIDC token.

        Carries the verified issuer, subject, and audience claims from the
        presented JWT.

        - `type: optional "federated_identity_actor"`

          default: federated_identity_actor

        - `issuer: string`

        - `subject: string`

        - `audience: optional array of string`

        - `ip_address: optional string or null`

        - `user_agent: optional string or null`

      - `FederatedActor object`

        An external identity asserted by a trusted provider — a cloud-provider
        gateway or a customer-registered federation issuer — acting without an
        Anthropic-provisioned account or service account.

        - `type: optional "federated_actor"`

          default: federated_actor

        - `provider: Aws or Azure or Gcp or Oidc`

          - `Aws object`

            Asserting party: the AWS account the organization is bound to.

            - `type: optional "aws"`

              default: aws

            - `account_id: string`

            - `signed_principal: string`

              The AWS-signed ARN of the IAM principal that requested the token.

          - `Azure object`

            Asserting party: the Azure subscription the organization is bound to.

            - `type: optional "azure"`

              default: azure

            - `subscription_id: string`

          - `Gcp object`

            Asserting party: the GCP project the organization is bound to.

            - `type: optional "gcp"`

              default: gcp

            - `project_number: string`

          - `Oidc object`

            Asserting party: a customer-registered OIDC federation issuer.

            - `type: optional "oidc"`

              default: oidc

            - `issuer: optional string or null`

              The federation issuer's URL. Null when the presented credential failed verification.

        - `ip_address: optional string or null`

        - `subject: optional string or null`

          The provider's verified identifier for the caller; its form depends on the provider.

        - `user_agent: optional string or null`

      - `AttestedDeviceActor object`

        An attested mobile device authenticated via Apple App Attest.

        - `type: optional "attested_device_actor"`

          default: attested_device_actor

        - `external_client_id: string`

        - `kid_hash: string`

        - `ip_address: optional string or null`

        - `user_agent: optional string or null`

    - `claude_artifact_id: string`

      Tagged ID of the artifact.

    - `partner_mcp_directory_server_id: string`

      Tagged ID of the partner's MCP directory listing (the listing's public ID), as reported by the member's Claude app. It is not independently verified.

    - `id: optional string`

      Unique identifier for the activity, for example `activity_abcd1234`.

    - `created_at: optional string`

      When this activity occurred.

      format: date-time

    - `organization_id: optional string or null`

      ID of the organization this activity is associated with.

    - `organization_uuid: optional string or null`

      Organization UUID where the activity occurred. Null when the activity is not tied to an organization (for example, login and logout events or calls to the Compliance API).
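
    Since some requests may go unrecorded and the partner ID is unverified, a per-partner tally is best read as a lower bound keyed on a client-reported value. One possible sketch is below; the `PartnerSendRequested` and `RequestTally` types and the `tallyRequests` helper are hypothetical, and the actor is reduced to the fields the sketch needs.

    ```typescript
    // Hypothetical type: only the fields this sketch reads.
    // Of the actor variants listed, only `UserActor` carries `user_id`.
    interface PartnerSendRequested {
      actor: { type?: string; user_id?: string };
      partner_mcp_directory_server_id: string;
    }

    // Hypothetical result type.
    interface RequestTally {
      recordedRequests: number; // lower bound: some requests may be missing
      userIds: string[]; // distinct members seen for this partner
    }

    // Hypothetical helper: tallies requests per reported partner listing ID.
    function tallyRequests(
      activities: PartnerSendRequested[],
    ): Record<string, RequestTally> {
      const tallies: Record<string, RequestTally> = {};
      for (const a of activities) {
        const partner = a.partner_mcp_directory_server_id; // not verified
        if (tallies[partner] === undefined) {
          tallies[partner] = { recordedRequests: 0, userIds: [] };
        }
        const tally = tallies[partner];
        tally.recordedRequests += 1;
        const userId = a.actor.user_id;
        if (userId !== undefined && tally.userIds.indexOf(userId) === -1) {
          tally.userIds.push(userId);
        }
      }
      return tallies;
    }
    ```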

  - `ClaudeArtifactSentToPartner object`

    A member sent an export of an artifact to a partner application ("Send to …" on the artifact). A partner is a third-party application listed in Claude's connector directory. A file exported from the artifact was made available over a temporary link for the chosen partner to fetch. One activity is recorded per send, in the artifact owner's organization with the sending member as actor, whether or not the partner then retrieved the file. The partner's own import of the file is not part of this record, and the file's name and contents are not recorded.

    - `type: optional "claude_artifact_sent_to_partner"`

      default: claude_artifact_sent_to_partner

    - `actor: APIActor or UserActor or UnauthenticatedUserActor or 9 more`

      - `APIActor object`

        - `type: optional "api_actor"`

          default: api_actor

        - `api_key_id: string`

        - `ip_address: string`

        - `user_agent: string`

      - `UserActor object`

        - `type: optional "user_actor"`

          default: user_actor

        - `email_address: string`

          format: email

        - `ip_address: string`

        - `user_agent: string`

        - `user_id: string`

      - `UnauthenticatedUserActor object`

        - `type: optional "unauthenticated_user_actor"`

          default: unauthenticated_user_actor

        - `ip_address: string`

        - `user_agent: string`

        - `unauthenticated_email_address: optional string or null`

          format: email

      - `AnthropicActor object`

        - `type: optional "anthropic_actor"`

          default: anthropic_actor

        - `email_address: optional string or null`

          format: email

      - `SystemActor object`

        Automated background processing performed by Anthropic systems, acting
        without a user or customer credential.

        - `type: optional "system_actor"`

          default: system_actor

        - `service: optional string or null`

          Name of the automated process that performed the action, when known.

      - `AgentActor object`

        An agent acting under its own identity rather than a user's.

        - `type: optional "agent_actor"`

          default: agent_actor

        - `agent_id: string`

          The agent's ID, such as "cagt_01HX...".

      - `AdminAPIKeyActor object`

        - `type: optional "admin_api_key_actor"`

          default: admin_api_key_actor

        - `admin_api_key_id: string`

        - `ip_address: string`

        - `user_agent: string`

      - `ServiceAccountActor object`

        - `type: optional "service_account_actor"`

          default: service_account_actor

        - `ip_address: string`

        - `service_account_id: string`

        - `user_agent: string`

      - `ScimDirectorySyncActor object`

        - `type: optional "scim_directory_sync_actor"`

          default: scim_directory_sync_actor

        - `directory_id: string`

        - `workos_event_id: string`

        - `idp_connection_type: optional string or null`

      - `FederatedIdentityActor object`

        A federated external workload authenticated via a verified OIDC token.

        Carries the verified issuer, subject, and audience claims from the
        presented JWT.

        - `type: optional "federated_identity_actor"`

          default: federated_identity_actor

        - `issuer: string`

        - `subject: string`

        - `audience: optional array of string`

        - `ip_address: optional string or null`

        - `user_agent: optional string or null`

      - `FederatedActor object`

        An external identity asserted by a trusted provider — a cloud-provider
        gateway or a customer-registered federation issuer — acting without an
        Anthropic-provisioned account or service account.

        - `type: optional "federated_actor"`

          default: federated_actor

        - `provider: Aws or Azure or Gcp or Oidc`

          - `Aws object`

            Asserting party: the AWS account the organization is bound to.

            - `type: optional "aws"`

              default: aws

            - `account_id: string`

            - `signed_principal: string`

              The AWS-signed ARN of the IAM principal that requested the token.

          - `Azure object`

            Asserting party: the Azure subscription the organization is bound to.

            - `type: optional "azure"`

              default: azure

            - `subscription_id: string`

          - `Gcp object`

            Asserting party: the GCP project the organization is bound to.

            - `type: optional "gcp"`

              default: gcp

            - `project_number: string`

          - `Oidc object`

            Asserting party: a customer-registered OIDC federation issuer.

            - `type: optional "oidc"`

              default: oidc

            - `issuer: optional string or null`

              The federation issuer's URL. Null when the presented credential failed verification.

        - `ip_address: optional string or null`

        - `subject: optional string or null`

          The provider's verified identifier for the caller; its form depends on the provider.

        - `user_agent: optional string or null`

      - `AttestedDeviceActor object`

        An attested mobile device authenticated via Apple App Attest.

        - `type: optional "attested_device_actor"`

          default: attested_device_actor

        - `external_client_id: string`

        - `kid_hash: string`

        - `ip_address: optional string or null`

        - `user_agent: optional string or null`

    - `claude_artifact_id: string`

      Tagged ID of the artifact the file was exported from.

    - `claude_artifact_send_id: string`

      Tagged ID of this send. A new ID is issued for every link created, so two sends of the same artifact to the same partner are distinct.

    - `claude_artifact_version_id: string`

      The version of the artifact served to the member when they sent it.

    - `mime_type: string`

      MIME type of the exported file, for example `text/html`.

    - `size_bytes: number`

      Size of the exported file in bytes.

    - `id: optional string`

      Unique identifier for the activity, for example `activity_abcd1234`.

    - `created_at: optional string`

      When this activity occurred.

      format: date-time

    - `organization_id: optional string or null`

      ID of the organization this activity is associated with.

    - `organization_uuid: optional string or null`

      Organization UUID where the activity occurred. Null when the activity is not tied to an organization (for example, login and logout events or calls to the Compliance API).

    - `partner_mcp_directory_server_id: optional string or null`

      Tagged ID of the partner's MCP directory listing (the listing's public ID), as reported by the member's Claude app when it sent the file. It is not independently verified, and is absent when the app did not report a valid listing ID.
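
    As a rough illustration, `claude_artifact_send_id` and `size_bytes` can be combined to report how much data was offered to each partner. The sketch assumes the input may contain the same send twice (for example, from overlapping queries). The `SentToPartner` type, the `exportsByPartner` helper and the `UNKNOWN_PARTNER` label are hypothetical.

    ```typescript
    // Hypothetical type: only the fields this sketch reads.
    interface SentToPartner {
      claude_artifact_send_id: string;
      size_bytes: number;
      partner_mcp_directory_server_id?: string | null;
    }

    // Hypothetical label for sends with no valid listing ID.
    const UNKNOWN_PARTNER = "(unknown partner)";

    // Hypothetical helper: counts sends and sums file sizes per partner.
    function exportsByPartner(
      activities: SentToPartner[],
    ): Record<string, { sends: number; bytes: number }> {
      const seen: Record<string, boolean> = {};
      const totals: Record<string, { sends: number; bytes: number }> = {};
      for (const a of activities) {
        // Assumption: duplicates can appear, so count each send ID once.
        if (seen[a.claude_artifact_send_id]) continue;
        seen[a.claude_artifact_send_id] = true;

        const partner = a.partner_mcp_directory_server_id ?? UNKNOWN_PARTNER;
        const current = totals[partner] ?? { sends: 0, bytes: 0 };
        totals[partner] = {
          sends: current.sends + 1,
          bytes: current.bytes + a.size_bytes,
        };
      }
      return totals;
    }
    ```

    The totals describe files made available, not files retrieved, because a send is recorded whether or not the partner fetched the file.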

  - `ClaudeArtifactTypeDefaultUpdated object`

    An organization's default artifact for an artifact type (for example, its default design system) was set or cleared. Neither the default artifact nor the artifact that defines the type is modified.

    - `type: optional "claude_artifact_type_default_updated"`

      default: claude_artifact_type_default_updated

    - `action: "cleared" or "set" or "unspecified"`

      Whether the default was set or cleared.

      - `"cleared"`

      - `"set"`

      - `"unspecified"`

    - `actor: APIActor or UserActor or UnauthenticatedUserActor or 9 more`

      - `APIActor object`

        - `type: optional "api_actor"`

          default: api_actor

        - `api_key_id: string`

        - `ip_address: string`

        - `user_agent: string`

      - `UserActor object`

        - `type: optional "user_actor"`

          default: user_actor

        - `email_address: string`

          format: email

        - `ip_address: string`

        - `user_agent: string`

        - `user_id: string`

      - `UnauthenticatedUserActor object`

        - `type: optional "unauthenticated_user_actor"`

          default: unauthenticated_user_actor

        - `ip_address: string`

        - `user_agent: string`

        - `unauthenticated_email_address: optional string or null`

          format: email

      - `AnthropicActor object`

        - `type: optional "anthropic_actor"`

          default: anthropic_actor

        - `email_address: optional string or null`

          format: email

      - `SystemActor object`

        Automated background processing performed by Anthropic systems, acting
        without a user or customer credential.

        - `type: optional "system_actor"`

          default: system_actor

        - `service: optional string or null`

          Name of the automated process that performed the action, when known.

      - `AgentActor object`

        An agent acting under its own identity rather than a user's.

        - `type: optional "agent_actor"`

          default: agent_actor

        - `agent_id: string`

          The agent's ID, such as "cagt_01HX...".

      - `AdminAPIKeyActor object`

        - `type: optional "admin_api_key_actor"`

          default: admin_api_key_actor

        - `admin_api_key_id: string`

        - `ip_address: string`

        - `user_agent: string`

      - `ServiceAccountActor object`

        - `type: optional "service_account_actor"`

          default: service_account_actor

        - `ip_address: string`

        - `service_account_id: string`

        - `user_agent: string`

      - `ScimDirectorySyncActor object`

        - `type: optional "scim_directory_sync_actor"`

          default: scim_directory_sync_actor

        - `directory_id: string`

        - `workos_event_id: string`

        - `idp_connection_type: optional string or null`

      - `FederatedIdentityActor object`

        A federated external workload authenticated via a verified OIDC token.

        Carries the verified issuer, subject, and audience claims from the
        presented JWT.

        - `type: optional "federated_identity_actor"`

          default: federated_identity_actor

        - `issuer: string`

        - `subject: string`

        - `audience: optional array of string`

        - `ip_address: optional string or null`

        - `user_agent: optional string or null`

      - `FederatedActor object`

        An external identity asserted by a trusted provider — a cloud-provider
        gateway or a customer-registered federation issuer — acting without an
        Anthropic-provisioned account or service account.

        - `type: optional "federated_actor"`

          default: federated_actor

        - `provider: Aws or Azure or Gcp or Oidc`

          - `Aws object`

            Asserting party: the AWS account the organization is bound to.

            - `type: optional "aws"`

              default: aws

            - `account_id: string`

            - `signed_principal: string`

              The AWS-signed ARN of the IAM principal that requested the token.

          - `Azure object`

            Asserting party: the Azure subscription the organization is bound to.

            - `type: optional "azure"`

              default: azure

            - `subscription_id: string`

          - `Gcp object`

            Asserting party: the GCP project the organization is bound to.

            - `type: optional "gcp"`

              default: gcp

            - `project_number: string`

          - `Oidc object`

            Asserting party: a customer-registered OIDC federation issuer.

            - `type: optional "oidc"`

              default: oidc

            - `issuer: optional string or null`

              The federation issuer's URL. Null when the presented credential failed verification.

        - `ip_address: optional string or null`

        - `subject: optional string or null`

          The provider's verified identifier for the caller; its form depends on the provider.

        - `user_agent: optional string or null`

      - `AttestedDeviceActor object`

        An attested mobile device authenticated via Apple App Attest.

        - `type: optional "attested_device_actor"`

          default: attested_device_actor

        - `external_client_id: string`

        - `kid_hash: string`

        - `ip_address: optional string or null`

        - `user_agent: optional string or null`

    - `claude_artifact_id: string`

      Tagged ID of the artifact that was made the default, or of the artifact that was the default until it was cleared.

    - `scope: "org" or "unspecified"`

      The scope whose default changed.

      - `"org"`

      - `"unspecified"`

    - `type_claude_artifact_id: string`

      Tagged ID of the published artifact that defines the template (for example, the design-system template) whose default changed.

    - `id: optional string`

      Unique identifier for the activity, e.g. "activity_abcd1234".

    - `created_at: optional string`

      When this activity occurred.

      format: date-time

    - `organization_id: optional string or null`

      ID of the organization this activity is associated with.

    - `organization_uuid: optional string or null`

      Organization UUID where the activity occurred. Null when the activity is not tied to an organization (for example, login and logout events or calls to the Compliance API).
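
    The `provider` of a `FederatedActor` is one of four shapes, and `type` is optional on each. The following is a minimal sketch of one way to tell them apart by their required fields instead. The field names come from this schema; the `FederatedProvider` type, the `describeAssertingParty` helper, and its output strings are hypothetical.

    ```typescript
    // Hypothetical type that mirrors the four provider variants in the schema.
    type FederatedProvider =
      | { type?: "aws"; account_id: string; signed_principal: string }
      | { type?: "azure"; subscription_id: string }
      | { type?: "gcp"; project_number: string }
      | { type?: "oidc"; issuer?: string | null };

    // Hypothetical helper: returns a short label for the asserting party.
    function describeAssertingParty(provider: FederatedProvider): string {
      // Each cloud variant has a required field that no other variant has.
      if ("account_id" in provider) {
        return `aws:${provider.account_id} (${provider.signed_principal})`;
      }
      if ("subscription_id" in provider) {
        return `azure:${provider.subscription_id}`;
      }
      if ("project_number" in provider) {
        return `gcp:${provider.project_number}`;
      }
      // Only the OIDC variant remains. Null means the credential failed verification.
      if (provider.issuer === null) {
        return "oidc:verification-failed";
      }
      // Assumption: an omitted issuer is reported separately from a null one.
      return provider.issuer === undefined
        ? "oidc:issuer-absent"
        : `oidc:${provider.issuer}`;
    }
    ```

    The OIDC variant is checked last because it has no required field to test for.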

  - `ClaudeArtifactTypePinUpdated object`

    An artifact was pinned or unpinned for an artifact type (for example, a design system was pinned so every member sees it in their picker). Neither of the two artifacts this activity names is modified, and pinning does not change who can open the pinned artifact.

    - `type: optional "claude_artifact_type_pin_updated"`

      default: claude_artifact_type_pin_updated

    - `action: "pinned" or "unpinned" or "unspecified"`

      Whether the artifact was pinned or unpinned.

      - `"pinned"`

      - `"unpinned"`

      - `"unspecified"`

    - `actor: APIActor or UserActor or UnauthenticatedUserActor or 9 more`

      - `APIActor object`

        - `type: optional "api_actor"`

          default: api_actor

        - `api_key_id: string`

        - `ip_address: string`

        - `user_agent: string`

      - `UserActor object`

        - `type: optional "user_actor"`

          default: user_actor

        - `email_address: string`

          format: email

        - `ip_address: string`

        - `user_agent: string`

        - `user_id: string`

      - `UnauthenticatedUserActor object`

        - `type: optional "unauthenticated_user_actor"`

          default: unauthenticated_user_actor

        - `ip_address: string`

        - `user_agent: string`

        - `unauthenticated_email_address: optional string or null`

          format: email

      - `AnthropicActor object`

        - `type: optional "anthropic_actor"`

          default: anthropic_actor

        - `email_address: optional string or null`

          format: email

      - `SystemActor object`

        Automated background processing performed by Anthropic systems, acting
        without a user or customer credential.

        - `type: optional "system_actor"`

          default: system_actor

        - `service: optional string or null`

          Name of the automated process that performed the action, when known.

      - `AgentActor object`

        An agent acting under its own identity rather than a user's.

        - `type: optional "agent_actor"`

          default: agent_actor

        - `agent_id: string`

          The agent's ID, such as "cagt_01HX...".

      - `AdminAPIKeyActor object`

        - `type: optional "admin_api_key_actor"`

          default: admin_api_key_actor

        - `admin_api_key_id: string`

        - `ip_address: string`

        - `user_agent: string`

      - `ServiceAccountActor object`

        - `type: optional "service_account_actor"`

          default: service_account_actor

        - `ip_address: string`

        - `service_account_id: string`

        - `user_agent: string`

      - `ScimDirectorySyncActor object`

        - `type: optional "scim_directory_sync_actor"`

          default: scim_directory_sync_actor

        - `directory_id: string`

        - `workos_event_id: string`

        - `idp_connection_type: optional string or null`

      - `FederatedIdentityActor object`

        A federated external workload authenticated via a verified OIDC token.

        Carries the verified issuer, subject, and audience claims from the
        presented JWT.

        - `type: optional "federated_identity_actor"`

          default: federated_identity_actor

        - `issuer: string`

        - `subject: string`

        - `audience: optional array of string`

        - `ip_address: optional string or null`

        - `user_agent: optional string or null`

      - `FederatedActor object`

        An external identity asserted by a trusted provider — a cloud-provider
        gateway or a customer-registered federation issuer — acting without an
        Anthropic-provisioned account or service account.

        - `type: optional "federated_actor"`

          default: federated_actor

        - `provider: Aws or Azure or Gcp or Oidc`

          - `Aws object`

            Asserting party: the AWS account the organization is bound to.

            - `type: optional "aws"`

              default: aws

            - `account_id: string`

            - `signed_principal: string`

              The AWS-signed ARN of the IAM principal that requested the token.

          - `Azure object`

            Asserting party: the Azure subscription the organization is bound to.

            - `type: optional "azure"`

              default: azure

            - `subscription_id: string`

          - `Gcp object`

            Asserting party: the GCP project the organization is bound to.

            - `type: optional "gcp"`

              default: gcp

            - `project_number: string`

          - `Oidc object`

            Asserting party: a customer-registered OIDC federation issuer.

            - `type: optional "oidc"`

              default: oidc

            - `issuer: optional string or null`

              The federation issuer's URL. Null when the presented credential failed verification.

        - `ip_address: optional string or null`

        - `subject: optional string or null`

          The provider's verified identifier for the caller; its form depends on the provider.

        - `user_agent: optional string or null`

      - `AttestedDeviceActor object`

        An attested mobile device authenticated via Apple App Attest.

        - `type: optional "attested_device_actor"`

          default: attested_device_actor

        - `external_client_id: string`

        - `kid_hash: string`

        - `ip_address: optional string or null`

        - `user_agent: optional string or null`

    - `claude_artifact_id: string`

      Tagged ID of the artifact that was pinned or unpinned.

    - `type_claude_artifact_id: string`

      Tagged ID of the published artifact that defines the template (for example, the design-system template) the pin belongs to.

    - `id: optional string`

      Unique identifier for the activity, e.g. "activity_abcd1234".

    - `created_at: optional string`

      When this activity occurred.

      format: date-time

    - `organization_id: optional string or null`

      ID of the organization this activity is associated with.

    - `organization_uuid: optional string or null`

      Organization UUID where the activity occurred. Null when the activity is not tied to an organization (for example, login and logout events or calls to the Compliance API).
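
    Each `claude_artifact_type_pin_updated` activity records a single change, so the set of pinned artifacts can be rebuilt by replaying the activities in time order. This is a minimal sketch, assuming the input covers one organization; it skips `"unspecified"` actions and activities without `created_at`. The `PinUpdated` type and `replayPins` helper are hypothetical.

    ```typescript
    // Hypothetical type holding the subset of schema fields used here.
    interface PinUpdated {
      action: "pinned" | "unpinned" | "unspecified";
      claude_artifact_id: string;
      type_claude_artifact_id: string;
      created_at?: string;
    }

    // Hypothetical helper: maps each template ID to its pinned artifact IDs.
    function replayPins(activities: PinUpdated[]): Record<string, string[]> {
      // Activities without a timestamp cannot be ordered, so drop them.
      // filter() returns a copy, so sort() does not reorder the caller's array.
      const ordered = activities
        .filter((a) => a.created_at !== undefined)
        .sort(
          (a, b) =>
            Date.parse(a.created_at as string) - Date.parse(b.created_at as string),
        );

      const pins: Record<string, string[]> = {};
      for (const a of ordered) {
        // This helper skips unspecified actions.
        if (a.action === "unspecified") continue;
        // Remove the artifact first so a repeated pin is not listed twice.
        const others = (pins[a.type_claude_artifact_id] || []).filter(
          (id) => id !== a.claude_artifact_id,
        );
        pins[a.type_claude_artifact_id] =
          a.action === "pinned" ? others.concat(a.claude_artifact_id) : others;
      }
      return pins;
    }
    ```

    The result reflects only the activities passed in, so a pin made before the queried range does not appear.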

  - `ClaudeChatAccessFailed object`

    A user was denied access to a Claude.ai chat conversation.

    - `type: optional "claude_chat_access_failed"`

      default: claude_chat_access_failed

    - `actor: APIActor or UserActor or UnauthenticatedUserActor or 9 more`

      - `APIActor object`

        - `type: optional "api_actor"`

          default: api_actor

        - `api_key_id: string`

        - `ip_address: string`

        - `user_agent: string`

      - `UserActor object`

        - `type: optional "user_actor"`

          default: user_actor

        - `email_address: string`

          format: email

        - `ip_address: string`

        - `user_agent: string`

        - `user_id: string`

      - `UnauthenticatedUserActor object`

        - `type: optional "unauthenticated_user_actor"`

          default: unauthenticated_user_actor

        - `ip_address: string`

        - `user_agent: string`

        - `unauthenticated_email_address: optional string or null`

          format: email

      - `AnthropicActor object`

        - `type: optional "anthropic_actor"`

          default: anthropic_actor

        - `email_address: optional string or null`

          format: email

      - `SystemActor object`

        Automated background processing performed by Anthropic systems, acting
        without a user or customer credential.

        - `type: optional "system_actor"`

          default: system_actor

        - `service: optional string or null`

          Name of the automated process that performed the action, when known.

      - `AgentActor object`

        An agent acting under its own identity rather than a user's.

        - `type: optional "agent_actor"`

          default: agent_actor

        - `agent_id: string`

          The agent's ID, such as "cagt_01HX...".

      - `AdminAPIKeyActor object`

        - `type: optional "admin_api_key_actor"`

          default: admin_api_key_actor

        - `admin_api_key_id: string`

        - `ip_address: string`

        - `user_agent: string`

      - `ServiceAccountActor object`

        - `type: optional "service_account_actor"`

          default: service_account_actor

        - `ip_address: string`

        - `service_account_id: string`

        - `user_agent: string`

      - `ScimDirectorySyncActor object`

        - `type: optional "scim_directory_sync_actor"`

          default: scim_directory_sync_actor

        - `directory_id: string`

        - `workos_event_id: string`

        - `idp_connection_type: optional string or null`

      - `FederatedIdentityActor object`

        A federated external workload authenticated via a verified OIDC token.

        Carries the verified issuer, subject, and audience claims from the
        presented JWT.

        - `type: optional "federated_identity_actor"`

          default: federated_identity_actor

        - `issuer: string`

        - `subject: string`

        - `audience: optional array of string`

        - `ip_address: optional string or null`

        - `user_agent: optional string or null`

      - `FederatedActor object`

        An external identity asserted by a trusted provider — a cloud-provider
        gateway or a customer-registered federation issuer — acting without an
        Anthropic-provisioned account or service account.

        - `type: optional "federated_actor"`

          default: federated_actor

        - `provider: Aws or Azure or Gcp or Oidc`

          - `Aws object`

            Asserting party: the AWS account the organization is bound to.

            - `type: optional "aws"`

              default: aws

            - `account_id: string`

            - `signed_principal: string`

              The AWS-signed ARN of the IAM principal that requested the token.

          - `Azure object`

            Asserting party: the Azure subscription the organization is bound to.

            - `type: optional "azure"`

              default: azure

            - `subscription_id: string`

          - `Gcp object`

            Asserting party: the GCP project the organization is bound to.

            - `type: optional "gcp"`

              default: gcp

            - `project_number: string`

          - `Oidc object`

            Asserting party: a customer-registered OIDC federation issuer.

            - `type: optional "oidc"`

              default: oidc

            - `issuer: optional string or null`

              The federation issuer's URL. Null when the presented credential failed verification.

        - `ip_address: optional string or null`

        - `subject: optional string or null`

          The provider's verified identifier for the caller; its form depends on the provider.

        - `user_agent: optional string or null`

      - `AttestedDeviceActor object`

        An attested mobile device authenticated via Apple App Attest.

        - `type: optional "attested_device_actor"`

          default: attested_device_actor

        - `external_client_id: string`

        - `kid_hash: string`

        - `ip_address: optional string or null`

        - `user_agent: optional string or null`

    - `claude_chat_id: string`

      Tagged ID of the chat conversation the user was denied access to, e.g. "claude_chat_01Ab...".

    - `id: optional string`

      Unique identifier for the activity, e.g. "activity_abcd1234".

    - `created_at: optional string`

      When this activity occurred.

      format: date-time

    - `organization_id: optional string or null`

      ID of the organization this activity is associated with.

    - `organization_uuid: optional string or null`

      Organization UUID where the activity occurred. Null when the activity is not tied to an organization (for example, login and logout events or calls to the Compliance API).
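
    The 12 `actor` variants each carry a different identifying field, so counting denials per actor needs one key per variant. The sketch below assumes `type` is present on the actor (the schema marks it optional) and models only the fields it reads. The `ActivityActor` type, the `actorKey` and `countDenialsByActor` helpers, the key format, and the choice of field for each variant are assumptions.

    ```typescript
    // Hypothetical type. Assumption: `type` is always present on the actor.
    type ActivityActor =
      | { type: "api_actor"; api_key_id: string }
      | { type: "user_actor"; user_id: string }
      | { type: "unauthenticated_user_actor"; ip_address: string }
      | { type: "anthropic_actor"; email_address?: string | null }
      | { type: "system_actor"; service?: string | null }
      | { type: "agent_actor"; agent_id: string }
      | { type: "admin_api_key_actor"; admin_api_key_id: string }
      | { type: "service_account_actor"; service_account_id: string }
      | { type: "scim_directory_sync_actor"; directory_id: string }
      | { type: "federated_identity_actor"; issuer: string; subject: string }
      | { type: "federated_actor"; subject?: string | null }
      | { type: "attested_device_actor"; kid_hash: string };

    // Hypothetical helper: picks one identifying value per variant.
    function actorId(actor: ActivityActor): string {
      switch (actor.type) {
        case "api_actor": return actor.api_key_id;
        case "user_actor": return actor.user_id;
        case "unauthenticated_user_actor": return actor.ip_address;
        case "anthropic_actor": return actor.email_address || "unknown";
        case "system_actor": return actor.service || "unknown";
        case "agent_actor": return actor.agent_id;
        case "admin_api_key_actor": return actor.admin_api_key_id;
        case "service_account_actor": return actor.service_account_id;
        case "scim_directory_sync_actor": return actor.directory_id;
        // An OIDC subject is unique only within its issuer, so combine the two.
        case "federated_identity_actor": return `${actor.issuer}|${actor.subject}`;
        case "federated_actor": return actor.subject || "unknown";
        case "attested_device_actor": return actor.kid_hash;
      }
    }

    // Hypothetical helper: prefixes the type so IDs of different kinds stay distinct.
    function actorKey(actor: ActivityActor): string {
      return `${actor.type}:${actorId(actor)}`;
    }

    // Hypothetical helper: counts claude_chat_access_failed activities per actor.
    function countDenialsByActor(
      denials: { actor: ActivityActor; claude_chat_id: string }[],
    ): Record<string, number> {
      const counts: Record<string, number> = {};
      for (const denial of denials) {
        const key = actorKey(denial.actor);
        counts[key] = (counts[key] || 0) + 1;
      }
      return counts;
    }
    ```

    Actors whose identifying field is null or omitted share one `unknown` bucket per type.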

  - `ClaudeChatCreated object`

    A user created a chat.

    - `type: optional "claude_chat_created"`

      default: claude_chat_created

    - `actor: APIActor or UserActor or UnauthenticatedUserActor or 9 more`

      - `APIActor object`

        - `type: optional "api_actor"`

          default: api_actor

        - `api_key_id: string`

        - `ip_address: string`

        - `user_agent: string`

      - `UserActor object`

        - `type: optional "user_actor"`

          default: user_actor

        - `email_address: string`

          format: email

        - `ip_address: string`

        - `user_agent: string`

        - `user_id: string`

      - `UnauthenticatedUserActor object`

        - `type: optional "unauthenticated_user_actor"`

          default: unauthenticated_user_actor

        - `ip_address: string`

        - `user_agent: string`

        - `unauthenticated_email_address: optional string or null`

          format: email

      - `AnthropicActor object`

        - `type: optional "anthropic_actor"`

          default: anthropic_actor

        - `email_address: optional string or null`

          format: email

      - `SystemActor object`

        Automated background processing performed by Anthropic systems, acting
        without a user or customer credential.

        - `type: optional "system_actor"`

          default: system_actor

        - `service: optional string or null`

          Name of the automated process that performed the action, when known.

      - `AgentActor object`

        An agent acting under its own identity rather than a user's.

        - `type: optional "agent_actor"`

          default: agent_actor

        - `agent_id: string`

          The agent's ID, such as "cagt_01HX...".

      - `AdminAPIKeyActor object`

        - `type: optional "admin_api_key_actor"`

          default: admin_api_key_actor

        - `admin_api_key_id: string`

        - `ip_address: string`

        - `user_agent: string`

      - `ServiceAccountActor object`

        - `type: optional "service_account_actor"`

          default: service_account_actor

        - `ip_address: string`

        - `service_account_id: string`

        - `user_agent: string`

      - `ScimDirectorySyncActor object`

        - `type: optional "scim_directory_sync_actor"`

          default: scim_directory_sync_actor

        - `directory_id: string`

        - `workos_event_id: string`

        - `idp_connection_type: optional string or null`

      - `FederatedIdentityActor object`

        A federated external workload authenticated via a verified OIDC token.

        Carries the verified issuer, subject, and audience claims from the
        presented JWT.

        - `type: optional "federated_identity_actor"`

          default: federated_identity_actor

        - `issuer: string`

        - `subject: string`

        - `audience: optional array of string`

        - `ip_address: optional string or null`

        - `user_agent: optional string or null`

      - `FederatedActor object`

        An external identity asserted by a trusted provider — a cloud-provider
        gateway or a customer-registered federation issuer — acting without an
        Anthropic-provisioned account or service account.

        - `type: optional "federated_actor"`

          default: federated_actor

        - `provider: Aws or Azure or Gcp or Oidc`

          - `Aws object`

            Asserting party: the AWS account the organization is bound to.

            - `type: optional "aws"`

              default: aws

            - `account_id: string`

            - `signed_principal: string`

              The AWS-signed ARN of the IAM principal that requested the token.

          - `Azure object`

            Asserting party: the Azure subscription the organization is bound to.

            - `type: optional "azure"`

              default: azure

            - `subscription_id: string`

          - `Gcp object`

            Asserting party: the GCP project the organization is bound to.

            - `type: optional "gcp"`

              default: gcp

            - `project_number: string`

          - `Oidc object`

            Asserting party: a customer-registered OIDC federation issuer.

            - `type: optional "oidc"`

              default: oidc

            - `issuer: optional string or null`

              The federation issuer's URL. Null when the presented credential failed verification.

        - `ip_address: optional string or null`

        - `subject: optional string or null`

          The provider's verified identifier for the caller; its form depends on the provider.

        - `user_agent: optional string or null`

      - `AttestedDeviceActor object`

        An attested mobile device authenticated via Apple App Attest.

        - `type: optional "attested_device_actor"`

          default: attested_device_actor

        - `external_client_id: string`

        - `kid_hash: string`

        - `ip_address: optional string or null`

        - `user_agent: optional string or null`

    - `claude_chat_id: string`

      Tagged ID of the created conversation, e.g. "claude_chat_01HX...".

    - `id: optional string`

      Unique identifier for the activity, e.g. "activity_abcd1234".

    - `claude_project_id: optional string or null`

      Tagged ID of the project the chat was created in, if any, e.g. "claude_proj_01HX...".

    - `created_at: optional string`

      When this activity occurred.

      format: date-time

    - `organization_id: optional string or null`

      ID of the organization this activity is associated with.

    - `organization_uuid: optional string or null`

      Organization UUID where the activity occurred. Null when the activity is not tied to an organization (for example, login and logout events or calls to the Compliance API).
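
    Because `claude_project_id` can be omitted or null, code that groups chats by project has to handle both cases. A minimal sketch, assuming an omitted value and a null value both mean the chat was created outside a project; the `ChatCreated` type, the `groupChatsByProject` helper, and the `no_project` key are hypothetical.

    ```typescript
    // Hypothetical type holding the subset of schema fields used here.
    interface ChatCreated {
      claude_chat_id: string;
      claude_project_id?: string | null;
    }

    // Hypothetical bucket name for chats created outside a project.
    const NO_PROJECT = "no_project";

    // Hypothetical helper: maps each project ID to the chats created in it.
    function groupChatsByProject(created: ChatCreated[]): Record<string, string[]> {
      const groups: Record<string, string[]> = {};
      for (const activity of created) {
        // Assumption: null and omitted both mean "not in a project".
        const key = activity.claude_project_id || NO_PROJECT;
        groups[key] = (groups[key] || []).concat(activity.claude_chat_id);
      }
      return groups;
    }
    ```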

  - `ClaudeChatDeleted object`

    A Claude.ai chat conversation was deleted.

    - `type: optional "claude_chat_deleted"`

      default: claude_chat_deleted

    - `actor: APIActor or UserActor or UnauthenticatedUserActor or 9 more`

      - `APIActor object`

        - `type: optional "api_actor"`

          default: api_actor

        - `api_key_id: string`

        - `ip_address: string`

        - `user_agent: string`

      - `UserActor object`

        - `type: optional "user_actor"`

          default: user_actor

        - `email_address: string`

          format: email

        - `ip_address: string`

        - `user_agent: string`

        - `user_id: string`

      - `UnauthenticatedUserActor object`

        - `type: optional "unauthenticated_user_actor"`

          default: unauthenticated_user_actor

        - `ip_address: string`

        - `user_agent: string`

        - `unauthenticated_email_address: optional string or null`

          format: email

      - `AnthropicActor object`

        - `type: optional "anthropic_actor"`

          default: anthropic_actor

        - `email_address: optional string or null`

          format: email

      - `SystemActor object`

        Automated background processing performed by Anthropic systems, acting
        without a user or customer credential.

        - `type: optional "system_actor"`

          default: system_actor

        - `service: optional string or null`

          Name of the automated process that performed the action, when known.

      - `AgentActor object`

        An agent acting under its own identity rather than a user's.

        - `type: optional "agent_actor"`

          default: agent_actor

        - `agent_id: string`

          The agent's ID, such as "cagt_01HX...".

      - `AdminAPIKeyActor object`

        - `type: optional "admin_api_key_actor"`

          default: admin_api_key_actor

        - `admin_api_key_id: string`

        - `ip_address: string`

        - `user_agent: string`

      - `ServiceAccountActor object`

        - `type: optional "service_account_actor"`

          default: service_account_actor

        - `ip_address: string`

        - `service_account_id: string`

        - `user_agent: string`

      - `ScimDirectorySyncActor object`

        - `type: optional "scim_directory_sync_actor"`

          default: scim_directory_sync_actor

        - `directory_id: string`

        - `workos_event_id: string`

        - `idp_connection_type: optional string or null`

      - `FederatedIdentityActor object`

        A federated external workload authenticated via a verified OIDC token.

        Carries the verified issuer, subject, and audience claims from the
        presented JWT.

        - `type: optional "federated_identity_actor"`

          default: federated_identity_actor

        - `issuer: string`

        - `subject: string`

        - `audience: optional array of string`

        - `ip_address: optional string or null`

        - `user_agent: optional string or null`

      - `FederatedActor object`

        An external identity asserted by a trusted provider — a cloud-provider
        gateway or a customer-registered federation issuer — acting without an
        Anthropic-provisioned account or service account.

        - `type: optional "federated_actor"`

          default: federated_actor

        - `provider: Aws or Azure or Gcp or Oidc`

          - `Aws object`

            Asserting party: the AWS account the organization is bound to.

            - `type: optional "aws"`

              default: aws

            - `account_id: string`

            - `signed_principal: string`

              The AWS-signed ARN of the IAM principal that requested the token.

          - `Azure object`

            Asserting party: the Azure subscription the organization is bound to.

            - `type: optional "azure"`

              default: azure

            - `subscription_id: string`

          - `Gcp object`

            Asserting party: the GCP project the organization is bound to.

            - `type: optional "gcp"`

              default: gcp

            - `project_number: string`

          - `Oidc object`

            Asserting party: a customer-registered OIDC federation issuer.

            - `type: optional "oidc"`

              default: oidc

            - `issuer: optional string or null`

              The federation issuer's URL. Null when the presented credential failed verification.

        - `ip_address: optional string or null`

        - `subject: optional string or null`

          The provider's verified identifier for the caller; its form depends on the provider.

        - `user_agent: optional string or null`

      - `AttestedDeviceActor object`

        An attested mobile device authenticated via Apple App Attest.

        - `type: optional "attested_device_actor"`

          default: attested_device_actor

        - `external_client_id: string`

        - `kid_hash: string`

        - `ip_address: optional string or null`

        - `user_agent: optional string or null`

    - `claude_chat_id: string`

      Tagged ID of the chat conversation that was deleted, e.g. "claude_chat_01HX...".

    - `id: optional string`

      Unique identifier for the activity, e.g. "activity_abcd1234".

    - `claude_project_id: optional string or null`

      Tagged ID of the project the chat belonged to, if any, e.g. "claude_proj_01HX...".

    - `created_at: optional string`

      When this activity occurred.

      format: date-time

    - `organization_id: optional string or null`

      ID of the organization this activity is associated with.

    - `organization_uuid: optional string or null`

      Organization UUID where the activity occurred. Null when the activity is not tied to an organization (for example, login and logout events or calls to the Compliance API).
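
    `claude_chat_created` and `claude_chat_deleted` both carry `claude_chat_id`, so the two can be joined on it. A minimal sketch that lists chats with a creation record but no deletion record, assuming that a chat keeps the same ID in both; the `ChatLifecycle` type and `chatsWithoutDeletion` helper are hypothetical.

    ```typescript
    // Hypothetical type. `type` is optional in the schema.
    interface ChatLifecycle {
      type?: "claude_chat_created" | "claude_chat_deleted";
      claude_chat_id: string;
    }

    // Hypothetical helper: returns IDs that were created and never marked deleted.
    function chatsWithoutDeletion(activities: ChatLifecycle[]): string[] {
      // First pass: record every deleted ID, so input order does not matter.
      const deleted: Record<string, boolean> = {};
      for (const a of activities) {
        if (a.type === "claude_chat_deleted") deleted[a.claude_chat_id] = true;
      }
      // Second pass: keep the created IDs that have no matching deletion.
      return activities
        .filter((a) => a.type === "claude_chat_created" && !deleted[a.claude_chat_id])
        .map((a) => a.claude_chat_id);
    }
    ```

    Collect every page first (until `has_more` is `false`); otherwise a deletion on an unread page is missed.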

  - `ClaudeChatDeletionFailed object`

    A request to delete a Claude.ai chat conversation failed.

    - `type: optional "claude_chat_deletion_failed"`

      default: claude_chat_deletion_failed

    - `actor: APIActor or UserActor or UnauthenticatedUserActor or 9 more`

      - `APIActor object`

        - `type: optional "api_actor"`

          default: api_actor

        - `api_key_id: string`

        - `ip_address: string`

        - `user_agent: string`

      - `UserActor object`

        - `type: optional "user_actor"`

          default: user_actor

        - `email_address: string`

          format: email

        - `ip_address: string`

        - `user_agent: string`

        - `user_id: string`

      - `UnauthenticatedUserActor object`

        - `type: optional "unauthenticated_user_actor"`

          default: unauthenticated_user_actor

        - `ip_address: string`

        - `user_agent: string`

        - `unauthenticated_email_address: optional string or null`

          format: email

      - `AnthropicActor object`

        - `type: optional "anthropic_actor"`

          default: anthropic_actor

        - `email_address: optional string or null`

          format: email

      - `SystemActor object`

        Automated background processing performed by Anthropic systems, acting
        without a user or customer credential.

        - `type: optional "system_actor"`

          default: system_actor

        - `service: optional string or null`

          Name of the automated process that performed the action, when known.

      - `AgentActor object`

        An agent acting under its own identity rather than a user's.

        - `type: optional "agent_actor"`

          default: agent_actor

        - `agent_id: string`

          The agent's ID, such as "cagt_01HX...".

      - `AdminAPIKeyActor object`

        - `type: optional "admin_api_key_actor"`

          default: admin_api_key_actor

        - `admin_api_key_id: string`

        - `ip_address: string`

        - `user_agent: string`

      - `ServiceAccountActor object`

        - `type: optional "service_account_actor"`

          default: service_account_actor

        - `ip_address: string`

        - `service_account_id: string`

        - `user_agent: string`

      - `ScimDirectorySyncActor object`

        - `type: optional "scim_directory_sync_actor"`

          default: scim_directory_sync_actor

        - `directory_id: string`

        - `workos_event_id: string`

        - `idp_connection_type: optional string or null`

      - `FederatedIdentityActor object`

        A federated external workload authenticated via a verified OIDC token.

        Carries the verified issuer, subject, and audience claims from the
        presented JWT.

        - `type: optional "federated_identity_actor"`

          default: federated_identity_actor

        - `issuer: string`

        - `subject: string`

        - `audience: optional array of string`

        - `ip_address: optional string or null`

        - `user_agent: optional string or null`

      - `FederatedActor object`

        An external identity asserted by a trusted provider — a cloud-provider
        gateway or a customer-registered federation issuer — acting without an
        Anthropic-provisioned account or service account.

        - `type: optional "federated_actor"`

          default: federated_actor

        - `provider: Aws or Azure or Gcp or Oidc`

          - `Aws object`

            Asserting party: the AWS account the organization is bound to.

            - `type: optional "aws"`

              default: aws

            - `account_id: string`

            - `signed_principal: string`

              The AWS-signed ARN of the IAM principal that requested the token.

          - `Azure object`

            Asserting party: the Azure subscription the organization is bound to.

            - `type: optional "azure"`

              default: azure

            - `subscription_id: string`

          - `Gcp object`

            Asserting party: the GCP project the organization is bound to.

            - `type: optional "gcp"`

              default: gcp

            - `project_number: string`

          - `Oidc object`

            Asserting party: a customer-registered OIDC federation issuer.

            - `type: optional "oidc"`

              default: oidc

            - `issuer: optional string or null`

              The federation issuer's URL. Null when the presented credential failed verification.

        - `ip_address: optional string or null`

        - `subject: optional string or null`

          The provider's verified identifier for the caller; its form depends on the provider.

        - `user_agent: optional string or null`

      - `AttestedDeviceActor object`

        An attested mobile device authenticated via Apple App Attest.

        - `type: optional "attested_device_actor"`

          default: attested_device_actor

        - `external_client_id: string`

        - `kid_hash: string`

        - `ip_address: optional string or null`

        - `user_agent: optional string or null`

    - `claude_chat_id: string`

      Tagged ID of the chat conversation the deletion targeted, e.g. "claude_chat_01HX...".

    - `id: optional string`

      Unique identifier for the activity, e.g. "activity_abcd1234".

    - `created_at: optional string`

      When this activity occurred.

      format: date-time

    - `organization_id: optional string or null`

      ID of the organization this activity is associated with.

    - `organization_uuid: optional string or null`

      Organization UUID where the activity occurred. Null when the activity is not tied to an organization (for example, login and logout events or calls to the Compliance API).
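
    A failed deletion request does not by itself show whether the chat was deleted by another request. One way to check is to compare `claude_chat_deletion_failed` activities with `claude_chat_deleted` activities for the same `claude_chat_id`. This sketch assumes that any successful deletion of a chat resolves its failures; the `DeletionOutcome` type and `unresolvedDeletionFailures` helper are hypothetical.

    ```typescript
    // Hypothetical type. `type` is optional in the schema.
    interface DeletionOutcome {
      type?: "claude_chat_deleted" | "claude_chat_deletion_failed";
      claude_chat_id: string;
    }

    // Hypothetical helper: returns each chat ID that has a failure but no deletion.
    function unresolvedDeletionFailures(activities: DeletionOutcome[]): string[] {
      // Assumption: one successful deletion resolves all failures for that chat.
      const deleted: Record<string, boolean> = {};
      for (const a of activities) {
        if (a.type === "claude_chat_deleted") deleted[a.claude_chat_id] = true;
      }

      const unresolved: string[] = [];
      for (const a of activities) {
        if (a.type !== "claude_chat_deletion_failed") continue;
        if (deleted[a.claude_chat_id]) continue;
        // A chat can fail more than once; report it a single time.
        if (unresolved.indexOf(a.claude_chat_id) === -1) {
          unresolved.push(a.claude_chat_id);
        }
      }
      return unresolved;
    }
    ```

    Passing both type names in `activity_types[]` limits the query to the activities this check reads.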

  - `ClaudeChatSyncSourceCreated object`

    A sync source was connected to sync external content into Claude chats.

    - `type: optional "claude_chat_sync_source_created"`

      default: claude_chat_sync_source_created

    - `actor: APIActor or UserActor or UnauthenticatedUserActor or 9 more`

      - `APIActor object`

        - `type: optional "api_actor"`

          default: api_actor

        - `api_key_id: string`

        - `ip_address: string`

        - `user_agent: string`

      - `UserActor object`

        - `type: optional "user_actor"`

          default: user_actor

        - `email_address: string`

          format: email

        - `ip_address: string`

        - `user_agent: string`

        - `user_id: string`

      - `UnauthenticatedUserActor object`

        - `type: optional "unauthenticated_user_actor"`

          default: unauthenticated_user_actor

        - `ip_address: string`

        - `user_agent: string`

        - `unauthenticated_email_address: optional string or null`

          format: email

      - `AnthropicActor object`

        - `type: optional "anthropic_actor"`

          default: anthropic_actor

        - `email_address: optional string or null`

          format: email

      - `SystemActor object`

        Automated background processing performed by Anthropic systems, acting
        without a user or customer credential.

        - `type: optional "system_actor"`

          default: system_actor

        - `service: optional string or null`

          Name of the automated process that performed the action, when known.

      - `AgentActor object`

        An agent acting under its own identity rather than a user's.

        - `type: optional "agent_actor"`

          default: agent_actor

        - `agent_id: string`

          The agent's ID, such as "cagt_01HX...".

      - `AdminAPIKeyActor object`

        - `type: optional "admin_api_key_actor"`

          default: admin_api_key_actor

        - `admin_api_key_id: string`

        - `ip_address: string`

        - `user_agent: string`

      - `ServiceAccountActor object`

        - `type: optional "service_account_actor"`

          default: service_account_actor

        - `ip_address: string`

        - `service_account_id: string`

        - `user_agent: string`

      - `ScimDirectorySyncActor object`

        - `type: optional "scim_directory_sync_actor"`

          default: scim_directory_sync_actor

        - `directory_id: string`

        - `workos_event_id: string`

        - `idp_connection_type: optional string or null`

      - `FederatedIdentityActor object`

        A federated external workload authenticated via a verified OIDC token.

        Carries the verified issuer, subject, and audience claims from the
        presented JWT.

        - `type: optional "federated_identity_actor"`

          default: federated_identity_actor

        - `issuer: string`

        - `subject: string`

        - `audience: optional array of string`

        - `ip_address: optional string or null`

        - `user_agent: optional string or null`

      - `FederatedActor object`

        An external identity asserted by a trusted provider — a cloud-provider
        gateway or a customer-registered federation issuer — acting without an
        Anthropic-provisioned account or service account.

        - `type: optional "federated_actor"`

          default: federated_actor

        - `provider: Aws or Azure or Gcp or Oidc`

          - `Aws object`

            Asserting party: the AWS account the organization is bound to.

            - `type: optional "aws"`

              default: aws

            - `account_id: string`

            - `signed_principal: string`

              The AWS-signed ARN of the IAM principal that requested the token.

          - `Azure object`

            Asserting party: the Azure subscription the organization is bound to.

            - `type: optional "azure"`

              default: azure

            - `subscription_id: string`

          - `Gcp object`

            Asserting party: the GCP project the organization is bound to.

            - `type: optional "gcp"`

              default: gcp

            - `project_number: string`

          - `Oidc object`

            Asserting party: a customer-registered OIDC federation issuer.

            - `type: optional "oidc"`

              default: oidc

            - `issuer: optional string or null`

              The federation issuer's URL. Null when the presented credential failed verification.

        - `ip_address: optional string or null`

        - `subject: optional string or null`

          The provider's verified identifier for the caller; its form depends on the provider.

        - `user_agent: optional string or null`

      - `AttestedDeviceActor object`

        An attested mobile device authenticated via Apple App Attest.

        - `type: optional "attested_device_actor"`

          default: attested_device_actor

        - `external_client_id: string`

        - `kid_hash: string`

        - `ip_address: optional string or null`

        - `user_agent: optional string or null`

    - `claude_chat_sync_source_id: string`

      Tagged ID of the chat-scoped sync source that was created.

    - `provider: string`

      The external provider backing the sync source, e.g. `github`, `google_drive`, `outline`, `slack`, `salesforce`, `google_calendar`, `gmail`, `asana`, or `mcp_resources`.

    - `id: optional string`

      Unique identifier for the activity, e.g. "activity_abcd1234".

    - `created_at: optional string`

      When this activity occurred.

      format: date-time

    - `organization_id: optional string or null`

      ID of the organization this activity is associated with.

    - `organization_uuid: optional string or null`

      Organization UUID where the activity occurred. Null when the activity is not tied to an organization (for example, login and logout events or calls to the Compliance API).

    - `resource_descriptor: optional string or null`

      A short provider-specific identifier for the external resource that was connected, e.g. `owner/repo` for GitHub or a file ID for Google Drive.
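
    The `actor` variants are distinguished by their `type` field, so a client can switch on it to pick the identifying field for each variant. A minimal sketch that covers only some variants and fields from the schema above; the trimmed types, the helper names, and the output wording are assumptions for illustration.

    ```typescript
    // Assumption: hypothetical, trimmed types covering a subset of the schema.
    type FederationProvider =
      | { type?: "aws"; account_id: string; signed_principal: string }
      | { type?: "azure"; subscription_id: string }
      | { type?: "gcp"; project_number: string }
      | { type?: "oidc"; issuer?: string | null };

    type Actor =
      | { type?: "api_actor"; api_key_id: string }
      | { type?: "user_actor"; email_address: string; user_id: string }
      | { type?: "system_actor"; service?: string | null }
      | { type?: "agent_actor"; agent_id: string }
      | { type?: "federated_actor"; provider: FederationProvider; subject?: string | null };

    interface SyncSourceCreated {
      actor: Actor;
      provider: string;
      resource_descriptor?: string | null;
    }

    // Hypothetical helper: returns a short label for the actor.
    function describeActor(actor: Actor): string {
      const kind: string | undefined = actor.type;
      switch (actor.type) {
        case "api_actor":
          return `API key ${actor.api_key_id}`;
        case "user_actor":
          return actor.email_address;
        case "system_actor":
          return `system (${actor.service ?? "unknown service"})`;
        case "agent_actor":
          return `agent ${actor.agent_id}`;
        case "federated_actor":
          return `${actor.provider.type ?? "federated"}:${actor.subject ?? "unknown subject"}`;
        default:
          // Variants not modeled above, or an absent type, fall back to the raw tag.
          return kind ?? "unknown actor";
      }
    }

    // Hypothetical helper: one log line per created sync source.
    function describeSyncSourceCreated(activity: SyncSourceCreated): string {
      const resource = activity.resource_descriptor
        ? ` (${activity.resource_descriptor})`
        : "";
      return `${describeActor(activity.actor)} connected ${activity.provider}${resource}`;
    }
    ```

    The activity's `provider` is a string naming the sync source's provider, while the `provider` on a `FederatedActor` is an object describing the party that asserted the identity.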

  - `ClaudeChatSyncSourceDeleted object`

    A sync source was disconnected from Claude chats.

    - `type: optional "claude_chat_sync_source_deleted"`

      default: claude_chat_sync_source_deleted

    - `actor: APIActor or UserActor or UnauthenticatedUserActor or 9 more`

      - `APIActor object`

        - `type: optional "api_actor"`

          default: api_actor

        - `api_key_id: string`

        - `ip_address: string`

        - `user_agent: string`

      - `UserActor object`

        - `type: optional "user_actor"`

          default: user_actor

        - `email_address: string`

          format: email

        - `ip_address: string`

        - `user_agent: string`

        - `user_id: string`

      - `UnauthenticatedUserActor object`

        - `type: optional "unauthenticated_user_actor"`

          default: unauthenticated_user_actor

        - `ip_address: string`

        - `user_agent: string`

        - `unauthenticated_email_address: optional string or null`

          format: email

      - `AnthropicActor object`

        - `type: optional "anthropic_actor"`

          default: anthropic_actor

        - `email_address: optional string or null`

          format: email

      - `SystemActor object`

        Automated background processing performed by Anthropic systems, acting
        without a user or customer credential.

        - `type: optional "system_actor"`

          default: system_actor

        - `service: optional string or null`

          Name of the automated process that performed the action, when known.

      - `AgentActor object`

        An agent acting under its own identity rather than a user's.

        - `type: optional "agent_actor"`

          default: agent_actor

        - `agent_id: string`

          The agent's ID, such as "cagt_01HX...".

      - `AdminAPIKeyActor object`

        - `type: optional "admin_api_key_actor"`

          default: admin_api_key_actor

        - `admin_api_key_id: string`

        - `ip_address: string`

        - `user_agent: string`

      - `ServiceAccountActor object`

        - `type: optional "service_account_actor"`

          default: service_account_actor

        - `ip_address: string`

        - `service_account_id: string`

        - `user_agent: string`

      - `ScimDirectorySyncActor object`

        - `type: optional "scim_directory_sync_actor"`

          default: scim_directory_sync_actor

        - `directory_id: string`

        - `workos_event_id: string`

        - `idp_connection_type: optional string or null`

      - `FederatedIdentityActor object`

        A federated external workload authenticated via a verified OIDC token.

        Carries the verified issuer, subject, and audience claims from the
        presented JWT.

        - `type: optional "federated_identity_actor"`

          default: federated_identity_actor

        - `issuer: string`

        - `subject: string`

        - `audience: optional array of string`

        - `ip_address: optional string or null`

        - `user_agent: optional string or null`

      - `FederatedActor object`

        An external identity asserted by a trusted provider — a cloud-provider
        gateway or a customer-registered federation issuer — acting without an
        Anthropic-provisioned account or service account.

        - `type: optional "federated_actor"`

          default: federated_actor

        - `provider: Aws or Azure or Gcp or Oidc`

          - `Aws object`

            Asserting party: the AWS account the organization is bound to.

            - `type: optional "aws"`

              default: aws

            - `account_id: string`

            - `signed_principal: string`

              The AWS-signed ARN of the IAM principal that requested the token.

          - `Azure object`

            Asserting party: the Azure subscription the organization is bound to.

            - `type: optional "azure"`

              default: azure

            - `subscription_id: string`

          - `Gcp object`

            Asserting party: the GCP project the organization is bound to.

            - `type: optional "gcp"`

              default: gcp

            - `project_number: string`

          - `Oidc object`

            Asserting party: a customer-registered OIDC federation issuer.

            - `type: optional "oidc"`

              default: oidc

            - `issuer: optional string or null`

              The federation issuer's URL. Null when the presented credential failed verification.

        - `ip_address: optional string or null`

        - `subject: optional string or null`

          The provider's verified identifier for the caller; its form depends on the provider.

        - `user_agent: optional string or null`

      - `AttestedDeviceActor object`

        An attested mobile device authenticated via Apple App Attest.

        - `type: optional "attested_device_actor"`

          default: attested_device_actor

        - `external_client_id: string`

        - `kid_hash: string`

        - `ip_address: optional string or null`

        - `user_agent: optional string or null`

    - `claude_chat_sync_source_id: string`

      Tagged ID of the chat-scoped sync source that was deleted.

    - `provider: string`

      The external provider backing the sync source. Always `unspecified` for deletion events.

    - `id: optional string`

      Unique identifier for the activity, e.g. "activity_abcd1234".

    - `created_at: optional string`

      When this activity occurred.

      format: date-time

    - `organization_id: optional string or null`

      ID of the organization this activity is associated with.

    - `organization_uuid: optional string or null`

      Organization UUID where the activity occurred. Null when the activity is not tied to an organization (for example, login and logout events or calls to the Compliance API).
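
    Since `provider` is always `unspecified` on deletion events, one way to recover it is to look it up from another activity for the same sync source. A minimal sketch, assuming `claude_chat_sync_source_id` stays the same across a source's created, updated, and deleted activities; the type and helper names are hypothetical.

    ```typescript
    // Assumption: a hypothetical, trimmed type shared by the sync source activities.
    interface SyncSourceActivity {
      type?: string;
      claude_chat_sync_source_id: string;
      provider: string;
    }

    // Hypothetical helper: maps each deleted source ID to its provider.
    // Assumption: the source ID is stable across the source's activities.
    function resolveDeletedProviders(
      activities: SyncSourceActivity[],
    ): Map<string, string> {
      // First pass: remember every provider value that is actually specified.
      const known = new Map<string, string>();
      for (const activity of activities) {
        if (activity.provider !== "unspecified") {
          known.set(activity.claude_chat_sync_source_id, activity.provider);
        }
      }

      // Second pass: look up the provider for each deletion event.
      const resolved = new Map<string, string>();
      for (const activity of activities) {
        if (activity.type === "claude_chat_sync_source_deleted") {
          const id = activity.claude_chat_sync_source_id;
          resolved.set(id, known.get(id) ?? activity.provider);
        }
      }
      return resolved;
    }
    ```

    Two passes make the result independent of input order. A source with no created or updated activity in the input stays `unspecified`.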

  - `ClaudeChatSyncSourceUpdated object`

    A Claude chat sync source's configuration was updated.

    - `type: optional "claude_chat_sync_source_updated"`

      default: claude_chat_sync_source_updated

    - `actor: APIActor or UserActor or UnauthenticatedUserActor or 9 more`

      - `APIActor object`

        - `type: optional "api_actor"`

          default: api_actor

        - `api_key_id: string`

        - `ip_address: string`

        - `user_agent: string`

      - `UserActor object`

        - `type: optional "user_actor"`

          default: user_actor

        - `email_address: string`

          format: email

        - `ip_address: string`

        - `user_agent: string`

        - `user_id: string`

      - `UnauthenticatedUserActor object`

        - `type: optional "unauthenticated_user_actor"`

          default: unauthenticated_user_actor

        - `ip_address: string`

        - `user_agent: string`

        - `unauthenticated_email_address: optional string or null`

          format: email

      - `AnthropicActor object`

        - `type: optional "anthropic_actor"`

          default: anthropic_actor

        - `email_address: optional string or null`

          format: email

      - `SystemActor object`

        Automated background processing performed by Anthropic systems, acting
        without a user or customer credential.

        - `type: optional "system_actor"`

          default: system_actor

        - `service: optional string or null`

          Name of the automated process that performed the action, when known.

      - `AgentActor object`

        An agent acting under its own identity rather than a user's.

        - `type: optional "agent_actor"`

          default: agent_actor

        - `agent_id: string`

          The agent's ID, such as "cagt_01HX...".

      - `AdminAPIKeyActor object`

        - `type: optional "admin_api_key_actor"`

          default: admin_api_key_actor

        - `admin_api_key_id: string`

        - `ip_address: string`

        - `user_agent: string`

      - `ServiceAccountActor object`

        - `type: optional "service_account_actor"`

          default: service_account_actor

        - `ip_address: string`

        - `service_account_id: string`

        - `user_agent: string`

      - `ScimDirectorySyncActor object`

        - `type: optional "scim_directory_sync_actor"`

          default: scim_directory_sync_actor

        - `directory_id: string`

        - `workos_event_id: string`

        - `idp_connection_type: optional string or null`

      - `FederatedIdentityActor object`

        A federated external workload authenticated via a verified OIDC token.

        Carries the verified issuer, subject, and audience claims from the
        presented JWT.

        - `type: optional "federated_identity_actor"`

          default: federated_identity_actor

        - `issuer: string`

        - `subject: string`

        - `audience: optional array of string`

        - `ip_address: optional string or null`

        - `user_agent: optional string or null`

      - `FederatedActor object`

        An external identity asserted by a trusted provider — a cloud-provider
        gateway or a customer-registered federation issuer — acting without an
        Anthropic-provisioned account or service account.

        - `type: optional "federated_actor"`

          default: federated_actor

        - `provider: Aws or Azure or Gcp or Oidc`

          - `Aws object`

            Asserting party: the AWS account the organization is bound to.

            - `type: optional "aws"`

              default: aws

            - `account_id: string`

            - `signed_principal: string`

              The AWS-signed ARN of the IAM principal that requested the token.

          - `Azure object`

            Asserting party: the Azure subscription the organization is bound to.

            - `type: optional "azure"`

              default: azure

            - `subscription_id: string`

          - `Gcp object`

            Asserting party: the GCP project the organization is bound to.

            - `type: optional "gcp"`

              default: gcp

            - `project_number: string`

          - `Oidc object`

            Asserting party: a customer-registered OIDC federation issuer.

            - `type: optional "oidc"`

              default: oidc

            - `issuer: optional string or null`

              The federation issuer's URL. Null when the presented credential failed verification.

        - `ip_address: optional string or null`

        - `subject: optional string or null`

          The provider's verified identifier for the caller; its form depends on the provider.

        - `user_agent: optional string or null`

      - `AttestedDeviceActor object`

        An attested mobile device authenticated via Apple App Attest.

        - `type: optional "attested_device_actor"`

          default: attested_device_actor

        - `external_client_id: string`

        - `kid_hash: string`

        - `ip_address: optional string or null`

        - `user_agent: optional string or null`

    - `claude_chat_sync_source_id: string`

      Tagged ID of the chat-scoped sync source that was updated.

    - `provider: string`

      The external provider backing the sync source, e.g. `github`, `google_drive`, `outline`, `slack`, `salesforce`, `google_calendar`, `gmail`, `asana`, or `mcp_resources`.

    - `id: optional string`

      Unique identifier for the activity, e.g. "activity_abcd1234".

    - `config_changed: optional boolean or null`

      Whether the update changed the stored sync-source configuration, including sync settings such as path filters. False for a re-sync or a metadata-only refresh of the same resource.

    - `created_at: optional string`

      When this activity occurred.

      format: date-time

    - `organization_id: optional string or null`

      ID of the organization this activity is associated with.

    - `organization_uuid: optional string or null`

      Organization UUID where the activity occurred. Null when the activity is not tied to an organization (for example, login and logout events or calls to the Compliance API).

    - `resource_descriptor: optional string or null`

      A short provider-specific identifier for the external resource after the update, e.g. `owner/repo` for GitHub or a file ID for Google Drive.
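
    `config_changed` can be `true`, `false`, null, or absent, so a plain truthiness check would treat a missing value like a re-sync. A minimal sketch that keeps the cases apart, assuming a null or absent value carries no information; the type, helper, and labels are hypothetical.

    ```typescript
    // Assumption: a hypothetical, trimmed type with only the field used here.
    interface SyncSourceUpdated {
      config_changed?: boolean | null;
    }

    // Hypothetical labels for the three outcomes.
    type UpdateKind = "configuration_change" | "refresh" | "unknown";

    function classifyUpdate(activity: SyncSourceUpdated): UpdateKind {
      if (activity.config_changed === true) {
        return "configuration_change"; // e.g. path filters were edited
      }
      if (activity.config_changed === false) {
        return "refresh"; // re-sync or metadata-only refresh
      }
      // Assumption: null or absent means the kind of update is not known.
      return "unknown";
    }
    ```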

  - `ClaudeChatTagsUpdated object`

    The tags on a chat were changed: values were set, changed, or removed for one or more tag keys.

    - `type: optional "claude_chat_tags_updated"`

      default: claude_chat_tags_updated

    - `actor: APIActor or UserActor or UnauthenticatedUserActor or 9 more`

      - `APIActor object`

        - `type: optional "api_actor"`

          default: api_actor

        - `api_key_id: string`

        - `ip_address: string`

        - `user_agent: string`

      - `UserActor object`

        - `type: optional "user_actor"`

          default: user_actor

        - `email_address: string`

          format: email

        - `ip_address: string`

        - `user_agent: string`

        - `user_id: string`

      - `UnauthenticatedUserActor object`

        - `type: optional "unauthenticated_user_actor"`

          default: unauthenticated_user_actor

        - `ip_address: string`

        - `user_agent: string`

        - `unauthenticated_email_address: optional string or null`

          format: email

      - `AnthropicActor object`

        - `type: optional "anthropic_actor"`

          default: anthropic_actor

        - `email_address: optional string or null`

          format: email

      - `SystemActor object`

        Automated background processing performed by Anthropic systems, acting
        without a user or customer credential.

        - `type: optional "system_actor"`

          default: system_actor

        - `service: optional string or null`

          Name of the automated process that performed the action, when known.

      - `AgentActor object`

        An agent acting under its own identity rather than a user's.

        - `type: optional "agent_actor"`

          default: agent_actor

        - `agent_id: string`

          The agent's ID, such as "cagt_01HX...".

      - `AdminAPIKeyActor object`

        - `type: optional "admin_api_key_actor"`

          default: admin_api_key_actor

        - `admin_api_key_id: string`

        - `ip_address: string`

        - `user_agent: string`

      - `ServiceAccountActor object`

        - `type: optional "service_account_actor"`

          default: service_account_actor

        - `ip_address: string`

        - `service_account_id: string`

        - `user_agent: string`

      - `ScimDirectorySyncActor object`

        - `type: optional "scim_directory_sync_actor"`

          default: scim_directory_sync_actor

        - `directory_id: string`

        - `workos_event_id: string`

        - `idp_connection_type: optional string or null`

      - `FederatedIdentityActor object`

        A federated external workload authenticated via a verified OIDC token.

        Carries the verified issuer, subject, and audience claims from the
        presented JWT.

        - `type: optional "federated_identity_actor"`

          default: federated_identity_actor

        - `issuer: string`

        - `subject: string`

        - `audience: optional array of string`

        - `ip_address: optional string or null`

        - `user_agent: optional string or null`

      - `FederatedActor object`

        An external identity asserted by a trusted provider — a cloud-provider
        gateway or a customer-registered federation issuer — acting without an
        Anthropic-provisioned account or service account.

        - `type: optional "federated_actor"`

          default: federated_actor

        - `provider: Aws or Azure or Gcp or Oidc`

          - `Aws object`

            Asserting party: the AWS account the organization is bound to.

            - `type: optional "aws"`

              default: aws

            - `account_id: string`

            - `signed_principal: string`

              The AWS-signed ARN of the IAM principal that requested the token.

          - `Azure object`

            Asserting party: the Azure subscription the organization is bound to.

            - `type: optional "azure"`

              default: azure

            - `subscription_id: string`

          - `Gcp object`

            Asserting party: the GCP project the organization is bound to.

            - `type: optional "gcp"`

              default: gcp

            - `project_number: string`

          - `Oidc object`

            Asserting party: a customer-registered OIDC federation issuer.

            - `type: optional "oidc"`

              default: oidc

            - `issuer: optional string or null`

              The federation issuer's URL. Null when the presented credential failed verification.

        - `ip_address: optional string or null`

        - `subject: optional string or null`

          The provider's verified identifier for the caller; its form depends on the provider.

        - `user_agent: optional string or null`

      - `AttestedDeviceActor object`

        An attested mobile device authenticated via Apple App Attest.

        - `type: optional "attested_device_actor"`

          default: attested_device_actor

        - `external_client_id: string`

        - `kid_hash: string`

        - `ip_address: optional string or null`

        - `user_agent: optional string or null`

    - `claude_chat_id: string`

      Tagged ID of the chat, e.g. "claude_chat_01HX...".

    - `id: optional string`

      Unique identifier for the activity, e.g. "activity_abcd1234".

    - `created_at: optional string`

      When this activity occurred.

      format: date-time

    - `organization_id: optional string or null`

      ID of the organization this activity is associated with.

    - `organization_uuid: optional string or null`

      Organization UUID where the activity occurred. Null when the activity is not tied to an organization (for example, login and logout events or calls to the Compliance API).

    - `removed_claude_project_tag_key_ids: optional array of string`

      Tagged IDs of the tag keys whose value was removed from the chat.

    - `set_claude_project_tag_key_ids: optional array of string`

      Tagged IDs of the tag keys whose value on the chat was set or changed.
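
    The two arrays describe a change rather than a full tag list, so replaying them in order gives the tag keys that end up with a value on each chat. A minimal sketch, assuming the caller passes activities oldest first; the type and helper names are hypothetical.

    ```typescript
    // Assumption: a hypothetical, trimmed type with only the fields used here.
    interface ChatTagsUpdated {
      claude_chat_id: string;
      removed_claude_project_tag_key_ids?: string[];
      set_claude_project_tag_key_ids?: string[];
    }

    // Hypothetical helper: maps each chat ID to the tag keys left with a value.
    // Assumption: activities are sorted oldest first.
    function replayTagKeys(activities: ChatTagsUpdated[]): Map<string, Set<string>> {
      const keysByChat = new Map<string, Set<string>>();
      for (const activity of activities) {
        const keys = keysByChat.get(activity.claude_chat_id) ?? new Set<string>();
        for (const id of activity.removed_claude_project_tag_key_ids ?? []) {
          keys.delete(id);
        }
        for (const id of activity.set_claude_project_tag_key_ids ?? []) {
          keys.add(id);
        }
        keysByChat.set(activity.claude_chat_id, keys);
      }
      return keysByChat;
    }
    ```

    The activity lists key IDs, not tag values, and the result only reflects keys touched by the activities passed in.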

  - `ClaudeChatUpdated object`

    A chat's metadata, such as its name or model, was updated.

    - `type: optional "claude_chat_updated"`

      default: claude_chat_updated

    - `actor: APIActor or UserActor or UnauthenticatedUserActor or 9 more`

      - `APIActor object`

        - `type: optional "api_actor"`

          default: api_actor

        - `api_key_id: string`

        - `ip_address: string`

        - `user_agent: string`

      - `UserActor object`

        - `type: optional "user_actor"`

          default: user_actor

        - `email_address: string`

          format: email

        - `ip_address: string`

        - `user_agent: string`

        - `user_id: string`

      - `UnauthenticatedUserActor object`

        - `type: optional "unauthenticated_user_actor"`

          default: unauthenticated_user_actor

        - `ip_address: string`

        - `user_agent: string`

        - `unauthenticated_email_address: optional string or null`

          format: email

      - `AnthropicActor object`

        - `type: optional "anthropic_actor"`

          default: anthropic_actor

        - `email_address: optional string or null`

          format: email

      - `SystemActor object`

        Automated background processing performed by Anthropic systems, acting
        without a user or customer credential.

        - `type: optional "system_actor"`

          default: system_actor

        - `service: optional string or null`

          Name of the automated process that performed the action, when known.

      - `AgentActor object`

        An agent acting under its own identity rather than a user's.

        - `type: optional "agent_actor"`

          default: agent_actor

        - `agent_id: string`

          The agent's ID, such as "cagt_01HX...".

      - `AdminAPIKeyActor object`

        - `type: optional "admin_api_key_actor"`

          default: admin_api_key_actor

        - `admin_api_key_id: string`

        - `ip_address: string`

        - `user_agent: string`

      - `ServiceAccountActor object`

        - `type: optional "service_account_actor"`

          default: service_account_actor

        - `ip_address: string`

        - `service_account_id: string`

        - `user_agent: string`

      - `ScimDirectorySyncActor object`

        - `type: optional "scim_directory_sync_actor"`

          default: scim_directory_sync_actor

        - `directory_id: string`

        - `workos_event_id: string`

        - `idp_connection_type: optional string or null`

      - `FederatedIdentityActor object`

        A federated external workload authenticated via a verified OIDC token.

        Carries the verified issuer, subject, and audience claims from the
        presented JWT.

        - `type: optional "federated_identity_actor"`

          default: federated_identity_actor

        - `issuer: string`

        - `subject: string`

        - `audience: optional array of string`

        - `ip_address: optional string or null`

        - `user_agent: optional string or null`

      - `FederatedActor object`

        An external identity asserted by a trusted provider — a cloud-provider
        gateway or a customer-registered federation issuer — acting without an
        Anthropic-provisioned account or service account.

        - `type: optional "federated_actor"`

          default: federated_actor

        - `provider: Aws or Azure or Gcp or Oidc`

          - `Aws object`

            Asserting party: the AWS account the organization is bound to.

            - `type: optional "aws"`

              default: aws

            - `account_id: string`

            - `signed_principal: string`

              The AWS-signed ARN of the IAM principal that requested the token.

          - `Azure object`

            Asserting party: the Azure subscription the organization is bound to.

            - `type: optional "azure"`

              default: azure

            - `subscription_id: string`

          - `Gcp object`

            Asserting party: the GCP project the organization is bound to.

            - `type: optional "gcp"`

              default: gcp

            - `project_number: string`

          - `Oidc object`

            Asserting party: a customer-registered OIDC federation issuer.

            - `type: optional "oidc"`

              default: oidc

            - `issuer: optional string or null`

              The federation issuer's URL. Null when the presented credential failed verification.

        - `ip_address: optional string or null`

        - `subject: optional string or null`

          The provider's verified identifier for the caller; its form depends on the provider.

        - `user_agent: optional string or null`

      - `AttestedDeviceActor object`

        An attested mobile device authenticated via Apple App Attest.

        - `type: optional "attested_device_actor"`

          default: attested_device_actor

        - `external_client_id: string`

        - `kid_hash: string`

        - `ip_address: optional string or null`

        - `user_agent: optional string or null`

    - `claude_chat_id: string`

      Tagged ID of the updated conversation, e.g. "claude_chat_01HX...".

    - `id: optional string`

      Unique identifier for the activity, e.g. "activity_abcd1234".

    - `acted_through: optional "claude_tool" or "unspecified" or null`

      The software known to have made the update on the actor's behalf. Values may be added over time.

      `claude_tool` means the chat was renamed through Claude's built-in tool for renaming chats. The actor is then the chat's owner, and the IP address and user agent are placeholders (`0.0.0.0` and `UNKNOWN`). The value does not show whether the owner asked for or approved the new name.

      The field is omitted otherwise; its absence does not show that a person made the update.

      - `"claude_tool"`

      - `"unspecified"`

    - `claude_project_id: optional string or null`

      Tagged ID of the project the chat belongs to, if any, e.g. "claude_proj_01HX...".

    - `created_at: optional string`

      When this activity occurred.

      format: date-time

    - `organization_id: optional string or null`

      ID of the organization this activity is associated with.

    - `organization_uuid: optional string or null`

      Organization UUID where the activity occurred. Null when the activity is not tied to an organization (for example, login and logout events or calls to the Compliance API).
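
    When `acted_through` is `claude_tool`, the actor's IP address and user agent are placeholders, so a report may want to drop them. A minimal sketch in which any other value, including unrecognized future values, passes through unchanged; the types, helper, and the `unknown` label are hypothetical.

    ```typescript
    // Assumption: hypothetical, trimmed types with only the fields used here.
    interface ChatUpdated {
      // Typed as an open string because values may be added over time.
      acted_through?: string | null;
      actor: { ip_address?: string | null; user_agent?: string | null };
    }

    interface UpdateOrigin {
      via: string;
      ipAddress: string | null;
      userAgent: string | null;
    }

    // Hypothetical helper: summarizes how and from where an update was made.
    function updateOrigin(activity: ChatUpdated): UpdateOrigin {
      const through = activity.acted_through;
      if (through === "claude_tool") {
        // Drop the placeholder IP address and user agent.
        return { via: through, ipAddress: null, userAgent: null };
      }
      return {
        // A null or absent value is labeled "unknown", not as a human edit.
        via: through ?? "unknown",
        ipAddress: activity.actor.ip_address ?? null,
        userAgent: activity.actor.user_agent ?? null,
      };
    }
    ```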

  - `ClaudeChatViewed object`

    A user viewed a Claude.ai chat conversation.

    - `type: optional "claude_chat_viewed"`

      default: claude_chat_viewed

    - `actor: APIActor or UserActor or UnauthenticatedUserActor or 9 more`

      - `APIActor object`

        - `type: optional "api_actor"`

          default: api_actor

        - `api_key_id: string`

        - `ip_address: string`

        - `user_agent: string`

      - `UserActor object`

        - `type: optional "user_actor"`

          default: user_actor

        - `email_address: string`

          format: email

        - `ip_address: string`

        - `user_agent: string`

        - `user_id: string`

      - `UnauthenticatedUserActor object`

        - `type: optional "unauthenticated_user_actor"`

          default: unauthenticated_user_actor

        - `ip_address: string`

        - `user_agent: string`

        - `unauthenticated_email_address: optional string or null`

          format: email

      - `AnthropicActor object`

        - `type: optional "anthropic_actor"`

          default: anthropic_actor

        - `email_address: optional string or null`

          format: email

      - `SystemActor object`

        Automated background processing performed by Anthropic systems, acting
        without a user or customer credential.

        - `type: optional "system_actor"`

          default: system_actor

        - `service: optional string or null`

          Name of the automated process that performed the action, when known.

      - `AgentActor object`

        An agent acting under its own identity rather than a user's.

        - `type: optional "agent_actor"`

          default: agent_actor

        - `agent_id: string`

          The agent's ID, such as "cagt_01HX...".

      - `AdminAPIKeyActor object`

        - `type: optional "admin_api_key_actor"`

          default: admin_api_key_actor

        - `admin_api_key_id: string`

        - `ip_address: string`

        - `user_agent: string`

      - `ServiceAccountActor object`

        - `type: optional "service_account_actor"`

          default: service_account_actor

        - `ip_address: string`

        - `service_account_id: string`

        - `user_agent: string`

      - `ScimDirectorySyncActor object`

        - `type: optional "scim_directory_sync_actor"`

          default: scim_directory_sync_actor

        - `directory_id: string`

        - `workos_event_id: string`

        - `idp_connection_type: optional string or null`

      - `FederatedIdentityActor object`

        A federated external workload authenticated via a verified OIDC token.

        Carries the verified issuer, subject, and audience claims from the
        presented JWT.

        - `type: optional "federated_identity_actor"`

          default: federated_identity_actor

        - `issuer: string`

        - `subject: string`

        - `audience: optional array of string`

        - `ip_address: optional string or null`

        - `user_agent: optional string or null`

      - `FederatedActor object`

        An external identity asserted by a trusted provider — a cloud-provider
        gateway or a customer-registered federation issuer — acting without an
        Anthropic-provisioned account or service account.

        - `type: optional "federated_actor"`

          default: federated_actor

        - `provider: Aws or Azure or Gcp or Oidc`

          - `Aws object`

            Asserting party: the AWS account the organization is bound to.

            - `type: optional "aws"`

              default: aws

            - `account_id: string`

            - `signed_principal: string`

              The AWS-signed ARN of the IAM principal that requested the token.

          - `Azure object`

            Asserting party: the Azure subscription the organization is bound to.

            - `type: optional "azure"`

              default: azure

            - `subscription_id: string`

          - `Gcp object`

            Asserting party: the GCP project the organization is bound to.

            - `type: optional "gcp"`

              default: gcp

            - `project_number: string`

          - `Oidc object`

            Asserting party: a customer-registered OIDC federation issuer.

            - `type: optional "oidc"`

              default: oidc

            - `issuer: optional string or null`

              The federation issuer's URL. Null when the presented credential failed verification.

        - `ip_address: optional string or null`

        - `subject: optional string or null`

          The provider's verified identifier for the caller; its form depends on the provider.

        - `user_agent: optional string or null`

      - `AttestedDeviceActor object`

        An attested mobile device authenticated via Apple App Attest.

        - `type: optional "attested_device_actor"`

          default: attested_device_actor

        - `external_client_id: string`

        - `kid_hash: string`

        - `ip_address: optional string or null`

        - `user_agent: optional string or null`

    - `claude_chat_id: string`

      ID of the chat conversation that was viewed, e.g. "claude_chat_01Ab...".

    - `id: optional string`

      Unique identifier for the activity, e.g. "activity_abcd1234".

    - `claude_project_id: optional string or null`

      ID of the project the chat belongs to, if any, e.g. "claude_proj_01Ab...".

    - `created_at: optional string`

      When this activity occurred.

      format: date-time

    - `organization_id: optional string or null`

      ID of the organization this activity is associated with.

    - `organization_uuid: optional string or null`

      Organization UUID where the activity occurred. Null when the activity is not tied to an organization (for example, login and logout events or calls to the Compliance API).
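
    The `actor` field is a union of twelve object shapes, each with its own `type` value and identifying fields. The following is a minimal sketch of reducing any actor to a short label for a report. The type values and field names come from the actor schemas; the `describeActor` helper, the choice of one identifying field per actor type, and the sample values are assumptions for illustration.

    ```typescript
    // Loose model of an actor: an optional `type` plus variant-specific fields.
    type Actor = { type?: string; [field: string]: unknown };

    // Assumption: one field per actor type is picked as its display identifier.
    const ID_FIELD: Record<string, string | undefined> = {
      api_actor: "api_key_id",
      user_actor: "user_id",
      unauthenticated_user_actor: "unauthenticated_email_address",
      anthropic_actor: "email_address",
      system_actor: "service",
      agent_actor: "agent_id",
      admin_api_key_actor: "admin_api_key_id",
      service_account_actor: "service_account_id",
      scim_directory_sync_actor: "directory_id",
      federated_identity_actor: "subject",
      federated_actor: "subject",
      attested_device_actor: "external_client_id",
    };

    // Hypothetical helper: returns "type:identifier", or only the type when the
    // identifier is null, absent, or the actor type is not in the table.
    function describeActor(actor: Actor): string {
      const kind = actor.type ?? "unknown";
      const field = ID_FIELD[kind];
      const value = field === undefined ? undefined : actor[field];
      return typeof value === "string" ? `${kind}:${value}` : kind;
    }

    // Made-up sample values.
    console.log(describeActor({ type: "user_actor", user_id: "user_example" }));
    // prints "user_actor:user_example"
    console.log(describeActor({ type: "system_actor", service: null }));
    // prints "system_actor"
    ```

    An OIDC subject is unique only within its issuer, so use `issuer` together with `subject` if the label needs to serve as a key for federated actors.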

  - `ClaudeCodeApprovalsOrgPolicyUpdated object`

    An admin changed the Claude Approvals organization policy setting for one GitHub organization: whether its policy applies, or which repository holds it.

    - `type: optional "claude_code_approvals_org_policy_updated"`

      default: claude_code_approvals_org_policy_updated

    - `actor: APIActor or UserActor or UnauthenticatedUserActor or 9 more`

      - `APIActor object`

        - `type: optional "api_actor"`

          default: api_actor

        - `api_key_id: string`

        - `ip_address: string`

        - `user_agent: string`

      - `UserActor object`

        - `type: optional "user_actor"`

          default: user_actor

        - `email_address: string`

          format: email

        - `ip_address: string`

        - `user_agent: string`

        - `user_id: string`

      - `UnauthenticatedUserActor object`

        - `type: optional "unauthenticated_user_actor"`

          default: unauthenticated_user_actor

        - `ip_address: string`

        - `user_agent: string`

        - `unauthenticated_email_address: optional string or null`

          format: email

      - `AnthropicActor object`

        - `type: optional "anthropic_actor"`

          default: anthropic_actor

        - `email_address: optional string or null`

          format: email

      - `SystemActor object`

        Automated background processing performed by Anthropic systems, acting
        without a user or customer credential.

        - `type: optional "system_actor"`

          default: system_actor

        - `service: optional string or null`

          Name of the automated process that performed the action, when known.

      - `AgentActor object`

        An agent acting under its own identity rather than a user's.

        - `type: optional "agent_actor"`

          default: agent_actor

        - `agent_id: string`

          The agent's ID, such as "cagt_01HX...".

      - `AdminAPIKeyActor object`

        - `type: optional "admin_api_key_actor"`

          default: admin_api_key_actor

        - `admin_api_key_id: string`

        - `ip_address: string`

        - `user_agent: string`

      - `ServiceAccountActor object`

        - `type: optional "service_account_actor"`

          default: service_account_actor

        - `ip_address: string`

        - `service_account_id: string`

        - `user_agent: string`

      - `ScimDirectorySyncActor object`

        - `type: optional "scim_directory_sync_actor"`

          default: scim_directory_sync_actor

        - `directory_id: string`

        - `workos_event_id: string`

        - `idp_connection_type: optional string or null`

      - `FederatedIdentityActor object`

        A federated external workload authenticated via a verified OIDC token.

        Carries the verified issuer, subject, and audience claims from the
        presented JWT.

        - `type: optional "federated_identity_actor"`

          default: federated_identity_actor

        - `issuer: string`

        - `subject: string`

        - `audience: optional array of string`

        - `ip_address: optional string or null`

        - `user_agent: optional string or null`

      - `FederatedActor object`

        An external identity asserted by a trusted provider — a cloud-provider
        gateway or a customer-registered federation issuer — acting without an
        Anthropic-provisioned account or service account.

        - `type: optional "federated_actor"`

          default: federated_actor

        - `provider: Aws or Azure or Gcp or Oidc`

          - `Aws object`

            Asserting party: the AWS account the organization is bound to.

            - `type: optional "aws"`

              default: aws

            - `account_id: string`

            - `signed_principal: string`

              The AWS-signed ARN of the IAM principal that requested the token.

          - `Azure object`

            Asserting party: the Azure subscription the organization is bound to.

            - `type: optional "azure"`

              default: azure

            - `subscription_id: string`

          - `Gcp object`

            Asserting party: the GCP project the organization is bound to.

            - `type: optional "gcp"`

              default: gcp

            - `project_number: string`

          - `Oidc object`

            Asserting party: a customer-registered OIDC federation issuer.

            - `type: optional "oidc"`

              default: oidc

            - `issuer: optional string or null`

              The federation issuer's URL. Null when the presented credential failed verification.

        - `ip_address: optional string or null`

        - `subject: optional string or null`

          The provider's verified identifier for the caller; its form depends on the provider.

        - `user_agent: optional string or null`

      - `AttestedDeviceActor object`

        An attested mobile device authenticated via Apple App Attest.

        - `type: optional "attested_device_actor"`

          default: attested_device_actor

        - `external_client_id: string`

        - `kid_hash: string`

        - `ip_address: optional string or null`

        - `user_agent: optional string or null`

    - `enabled: boolean`

      Whether the policy applies after the update.

    - `github_account_id: number`

      Numeric GitHub ID of the GitHub organization that the policy applies to.

    - `id: optional string`

      Unique identifier for the activity, e.g. "activity_abcd1234".

    - `created_at: optional string`

      When this activity occurred.

      format: date-time

    - `ghe_configuration_id: optional number or null`

      ID of the GitHub Enterprise Server configuration that the GitHub organization is on. Null for github.com.

    - `github_repository_id: optional number or null`

      Numeric GitHub ID of the repository that holds the policy after the update. Null for the GitHub organization's own `claude-config`.

    - `organization_id: optional string or null`

      ID of the organization this activity is associated with.

    - `organization_uuid: optional string or null`

      Organization UUID where the activity occurred. Null when the activity is not tied to an organization (for example, login and logout events or calls to the Compliance API).

    - `repository_ghe_configuration_id: optional number or null`

      ID of the GitHub Enterprise Server configuration that the repository is on. Null for github.com, and null when `github_repository_id` is null.
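
    A null `repository_ghe_configuration_id` has two possible meanings, so it helps to check `github_repository_id` first. The sketch below shows one way to work out where the policy lives after the update. The helper names and sample IDs are hypothetical.

    ```typescript
    // Only the fields needed to locate the policy are modeled here.
    interface OrgPolicyUpdated {
      github_account_id: number;
      ghe_configuration_id?: number | null;
      github_repository_id?: number | null;
      repository_ghe_configuration_id?: number | null;
    }

    // Hypothetical helper.
    function hostLabel(configurationId?: number | null): string {
      if (configurationId === undefined) return "an unknown host";
      return configurationId === null
        ? "github.com"
        : `GHES configuration ${configurationId}`;
    }

    // Hypothetical helper: describes where the policy is held after the update.
    function policyLocation(a: OrgPolicyUpdated): string {
      if (a.github_repository_id === undefined) return "unknown location";
      if (a.github_repository_id === null) {
        // No repository ID: the GitHub organization's own claude-config holds it.
        const host = hostLabel(a.ghe_configuration_id);
        return `claude-config of GitHub organization ${a.github_account_id} on ${host}`;
      }
      // A repository ID is set, so a null configuration ID means github.com.
      const host = hostLabel(a.repository_ghe_configuration_id);
      return `repository ${a.github_repository_id} on ${host}`;
    }

    // Made-up sample IDs.
    console.log(policyLocation({ github_account_id: 1, ghe_configuration_id: null, github_repository_id: null }));
    // prints "claude-config of GitHub organization 1 on github.com"
    ```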

  - `ClaudeCodeApprovalsOrgSettingsUpdated object`

    Claude Approvals was turned on or off for the whole Claude organization. When the actor is a person, that person changed it in the organization's settings. When the actor is a `system_actor`, a policy file in one of the organization's repositories turned it on. When the actor is an `anthropic_actor`, Anthropic staff turned it off. The last two cases occur only when the organization had no saved value.

    - `type: optional "claude_code_approvals_org_settings_updated"`

      default: claude_code_approvals_org_settings_updated

    - `actor: APIActor or UserActor or UnauthenticatedUserActor or 9 more`

      - `APIActor object`

        - `type: optional "api_actor"`

          default: api_actor

        - `api_key_id: string`

        - `ip_address: string`

        - `user_agent: string`

      - `UserActor object`

        - `type: optional "user_actor"`

          default: user_actor

        - `email_address: string`

          format: email

        - `ip_address: string`

        - `user_agent: string`

        - `user_id: string`

      - `UnauthenticatedUserActor object`

        - `type: optional "unauthenticated_user_actor"`

          default: unauthenticated_user_actor

        - `ip_address: string`

        - `user_agent: string`

        - `unauthenticated_email_address: optional string or null`

          format: email

      - `AnthropicActor object`

        - `type: optional "anthropic_actor"`

          default: anthropic_actor

        - `email_address: optional string or null`

          format: email

      - `SystemActor object`

        Automated background processing performed by Anthropic systems, acting
        without a user or customer credential.

        - `type: optional "system_actor"`

          default: system_actor

        - `service: optional string or null`

          Name of the automated process that performed the action, when known.

      - `AgentActor object`

        An agent acting under its own identity rather than a user's.

        - `type: optional "agent_actor"`

          default: agent_actor

        - `agent_id: string`

          The agent's ID, such as "cagt_01HX...".

      - `AdminAPIKeyActor object`

        - `type: optional "admin_api_key_actor"`

          default: admin_api_key_actor

        - `admin_api_key_id: string`

        - `ip_address: string`

        - `user_agent: string`

      - `ServiceAccountActor object`

        - `type: optional "service_account_actor"`

          default: service_account_actor

        - `ip_address: string`

        - `service_account_id: string`

        - `user_agent: string`

      - `ScimDirectorySyncActor object`

        - `type: optional "scim_directory_sync_actor"`

          default: scim_directory_sync_actor

        - `directory_id: string`

        - `workos_event_id: string`

        - `idp_connection_type: optional string or null`

      - `FederatedIdentityActor object`

        A federated external workload authenticated via a verified OIDC token.

        Carries the verified issuer, subject, and audience claims from the
        presented JWT.

        - `type: optional "federated_identity_actor"`

          default: federated_identity_actor

        - `issuer: string`

        - `subject: string`

        - `audience: optional array of string`

        - `ip_address: optional string or null`

        - `user_agent: optional string or null`

      - `FederatedActor object`

        An external identity asserted by a trusted provider — a cloud-provider
        gateway or a customer-registered federation issuer — acting without an
        Anthropic-provisioned account or service account.

        - `type: optional "federated_actor"`

          default: federated_actor

        - `provider: Aws or Azure or Gcp or Oidc`

          - `Aws object`

            Asserting party: the AWS account the organization is bound to.

            - `type: optional "aws"`

              default: aws

            - `account_id: string`

            - `signed_principal: string`

              The AWS-signed ARN of the IAM principal that requested the token.

          - `Azure object`

            Asserting party: the Azure subscription the organization is bound to.

            - `type: optional "azure"`

              default: azure

            - `subscription_id: string`

          - `Gcp object`

            Asserting party: the GCP project the organization is bound to.

            - `type: optional "gcp"`

              default: gcp

            - `project_number: string`

          - `Oidc object`

            Asserting party: a customer-registered OIDC federation issuer.

            - `type: optional "oidc"`

              default: oidc

            - `issuer: optional string or null`

              The federation issuer's URL. Null when the presented credential failed verification.

        - `ip_address: optional string or null`

        - `subject: optional string or null`

          The provider's verified identifier for the caller; its form depends on the provider.

        - `user_agent: optional string or null`

      - `AttestedDeviceActor object`

        An attested mobile device authenticated via Apple App Attest.

        - `type: optional "attested_device_actor"`

          default: attested_device_actor

        - `external_client_id: string`

        - `kid_hash: string`

        - `ip_address: optional string or null`

        - `user_agent: optional string or null`

    - `enabled: boolean`

      True when the organization allows Claude Approvals: it can run in repositories that have a policy file, unless it is turned off for the repository or its GitHub organization. False when Claude Approvals is blocked for the whole Claude organization; in that case, a policy file merged later doesn't turn it on.

    - `id: optional string`

      Unique identifier for the activity, e.g. "activity_abcd1234".

    - `created_at: optional string`

      When this activity occurred.

      format: date-time

    - `organization_id: optional string or null`

      ID of the organization this activity is associated with.

    - `organization_uuid: optional string or null`

      Organization UUID where the activity occurred. Null when the activity is not tied to an organization (for example, login and logout events or calls to the Compliance API).
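
    For this activity, the actor type indicates what caused the change. A minimal sketch of summarizing it; the `summarizeSettingChange` helper and its wording are hypothetical.

    ```typescript
    // Only the fields used for the summary are modeled here.
    interface OrgSettingsUpdated {
      enabled: boolean;
      actor: { type?: string };
    }

    // Hypothetical helper: pairs the new state with the cause of the change.
    function summarizeSettingChange(a: OrgSettingsUpdated): string {
      const state = a.enabled ? "on" : "off";
      switch (a.actor.type) {
        case "system_actor":
          return `turned ${state} by a repository policy file`;
        case "anthropic_actor":
          return `turned ${state} by Anthropic staff`;
        default:
          // The description does not name other actor types.
          return `turned ${state} by ${a.actor.type ?? "an unknown actor"}`;
      }
    }

    console.log(summarizeSettingChange({ enabled: true, actor: { type: "system_actor" } }));
    // prints "turned on by a repository policy file"
    ```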

  - `ClaudeCodeCredentialRevoked object`

    A Claude Code credential (runner pool key, agent proxy key, runner token, or session token) was revoked. The credential itself is never recorded.

    - `type: optional "claude_code_credential_revoked"`

      default: claude_code_credential_revoked

    - `actor: APIActor or UserActor or UnauthenticatedUserActor or 9 more`

      - `APIActor object`

        - `type: optional "api_actor"`

          default: api_actor

        - `api_key_id: string`

        - `ip_address: string`

        - `user_agent: string`

      - `UserActor object`

        - `type: optional "user_actor"`

          default: user_actor

        - `email_address: string`

          format: email

        - `ip_address: string`

        - `user_agent: string`

        - `user_id: string`

      - `UnauthenticatedUserActor object`

        - `type: optional "unauthenticated_user_actor"`

          default: unauthenticated_user_actor

        - `ip_address: string`

        - `user_agent: string`

        - `unauthenticated_email_address: optional string or null`

          format: email

      - `AnthropicActor object`

        - `type: optional "anthropic_actor"`

          default: anthropic_actor

        - `email_address: optional string or null`

          format: email

      - `SystemActor object`

        Automated background processing performed by Anthropic systems, acting
        without a user or customer credential.

        - `type: optional "system_actor"`

          default: system_actor

        - `service: optional string or null`

          Name of the automated process that performed the action, when known.

      - `AgentActor object`

        An agent acting under its own identity rather than a user's.

        - `type: optional "agent_actor"`

          default: agent_actor

        - `agent_id: string`

          The agent's ID, such as "cagt_01HX...".

      - `AdminAPIKeyActor object`

        - `type: optional "admin_api_key_actor"`

          default: admin_api_key_actor

        - `admin_api_key_id: string`

        - `ip_address: string`

        - `user_agent: string`

      - `ServiceAccountActor object`

        - `type: optional "service_account_actor"`

          default: service_account_actor

        - `ip_address: string`

        - `service_account_id: string`

        - `user_agent: string`

      - `ScimDirectorySyncActor object`

        - `type: optional "scim_directory_sync_actor"`

          default: scim_directory_sync_actor

        - `directory_id: string`

        - `workos_event_id: string`

        - `idp_connection_type: optional string or null`

      - `FederatedIdentityActor object`

        A federated external workload authenticated via a verified OIDC token.

        Carries the verified issuer, subject, and audience claims from the
        presented JWT.

        - `type: optional "federated_identity_actor"`

          default: federated_identity_actor

        - `issuer: string`

        - `subject: string`

        - `audience: optional array of string`

        - `ip_address: optional string or null`

        - `user_agent: optional string or null`

      - `FederatedActor object`

        An external identity asserted by a trusted provider — a cloud-provider
        gateway or a customer-registered federation issuer — acting without an
        Anthropic-provisioned account or service account.

        - `type: optional "federated_actor"`

          default: federated_actor

        - `provider: Aws or Azure or Gcp or Oidc`

          - `Aws object`

            Asserting party: the AWS account the organization is bound to.

            - `type: optional "aws"`

              default: aws

            - `account_id: string`

            - `signed_principal: string`

              The AWS-signed ARN of the IAM principal that requested the token.

          - `Azure object`

            Asserting party: the Azure subscription the organization is bound to.

            - `type: optional "azure"`

              default: azure

            - `subscription_id: string`

          - `Gcp object`

            Asserting party: the GCP project the organization is bound to.

            - `type: optional "gcp"`

              default: gcp

            - `project_number: string`

          - `Oidc object`

            Asserting party: a customer-registered OIDC federation issuer.

            - `type: optional "oidc"`

              default: oidc

            - `issuer: optional string or null`

              The federation issuer's URL. Null when the presented credential failed verification.

        - `ip_address: optional string or null`

        - `subject: optional string or null`

          The provider's verified identifier for the caller; its form depends on the provider.

        - `user_agent: optional string or null`

      - `AttestedDeviceActor object`

        An attested mobile device authenticated via Apple App Attest.

        - `type: optional "attested_device_actor"`

          default: attested_device_actor

        - `external_client_id: string`

        - `kid_hash: string`

        - `ip_address: optional string or null`

        - `user_agent: optional string or null`

    - `credential_type: "agent_proxy_key" or "runner_pool_key" or "runner_token" or 2 more`

      The kind of credential the revoked target identifies, when known. Subject-targeted revocations cascade to every credential delegated from the target, regardless of kind; this field describes the target itself, not the full set of credentials the cascade reached. For a revocation submitted as a pasted credential, the kind is best-effort and may be inaccurate; the recorded `jti` and the revocation itself are unaffected.

      - `"agent_proxy_key"`

      - `"runner_pool_key"`

      - `"runner_token"`

      - `"session_token"`

      - `"unspecified"`

    - `id: optional string`

      Unique identifier for the activity, e.g. "activity_abcd1234".

    - `agent_id: optional string or null`

      The agent identity whose Claude Code credentials were revoked, when revocation targeted every session created by an agent identity, e.g. "cagt_01HX...".

    - `created_at: optional string`

      When this activity occurred.

      format: date-time

    - `delegating_jti: optional string or null`

      The identifier of the credential whose delegated credentials were revoked (a chain revoke): every credential delegated from this one was revoked, but the credential itself was not. Distinct from `jti`, which records a revocation of the credential itself and its delegates.

    - `jti: optional string or null`

      The unique identifier of the revoked credential, recorded in its canonical form. Revoking a runner pool key also revokes every runner and session token delegated from it. A revocation submitted as a pasted credential is recorded by that credential's identifier.

    - `organization_id: optional string or null`

      ID of the organization this activity is associated with.

    - `organization_uuid: optional string or null`

      Organization UUID where the activity occurred. Null when the activity is not tied to an organization (for example, login and logout events or calls to the Compliance API).

    - `runner_id: optional string or null`

      The runner whose credentials were revoked, when revocation targeted every credential delegated from the runner, e.g. "ccrunner_01HX...".

    - `runner_pool_id: optional string or null`

      The runner pool whose credentials were revoked, when revocation targeted every credential delegated from the pool, e.g. "ccpool_01HX...".

    - `session_id: optional string or null`

      The session whose credentials were revoked, when revocation targeted every credential delegated from the session, e.g. "cse_01HX...".

    - `user_id: optional string or null`

      The user whose Claude Code credentials were revoked, when revocation targeted every credential minted for a user. Carries the user's tagged account ID, e.g. "user_01HX...". This is the only form the revocation API accepts, so the field can be joined against other activities' account identifiers and never carries an email address.
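
    The target fields (`jti`, `delegating_jti`, `agent_id`, `runner_id`, `runner_pool_id`, `session_id`, and `user_id`) describe the scope of a revocation. The sketch below turns whichever fields are set into readable scopes. The `revocationScopes` helper, its wording, and the sample value are hypothetical, and it returns a list because the schema doesn't state that only one target field is set per activity.

    ```typescript
    // Only the target fields of the activity are modeled here.
    interface RevocationTargets {
      jti?: string | null;
      delegating_jti?: string | null;
      agent_id?: string | null;
      runner_id?: string | null;
      runner_pool_id?: string | null;
      session_id?: string | null;
      user_id?: string | null;
    }

    // Scope wording paraphrased from each field's description.
    const SCOPES: Array<[keyof RevocationTargets, string]> = [
      ["jti", "credential and its delegates"],
      ["delegating_jti", "delegates only, not the credential itself"],
      ["agent_id", "every session created by the agent"],
      ["runner_id", "every credential delegated from the runner"],
      ["runner_pool_id", "every credential delegated from the pool"],
      ["session_id", "every credential delegated from the session"],
      ["user_id", "every credential minted for the user"],
    ];

    // Hypothetical helper: one entry per target field that is set.
    function revocationScopes(a: RevocationTargets): string[] {
      const scopes: string[] = [];
      for (const [field, scope] of SCOPES) {
        const id = a[field];
        if (id != null) scopes.push(`${id}: ${scope}`);
      }
      return scopes;
    }

    // Made-up sample identifier.
    console.log(revocationScopes({ delegating_jti: "example-jti" }).join("\n"));
    // prints "example-jti: delegates only, not the credential itself"
    ```

    The sketch ignores `credential_type` on purpose: it describes only the target, and it can be inaccurate for pasted credentials.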

  - `ClaudeCodeReviewConfigUpdated object`

    Claude Code Review configuration was enabled/disabled for an org.

    - `type: optional "claude_code_review_config_updated"`

      default: claude_code_review_config_updated

    - `actor: APIActor or UserActor or UnauthenticatedUserActor or 9 more`

      - `APIActor object`

        - `type: optional "api_actor"`

          default: api_actor

        - `api_key_id: string`

        - `ip_address: string`

        - `user_agent: string`

      - `UserActor object`

        - `type: optional "user_actor"`

          default: user_actor

        - `email_address: string`

          format: email

        - `ip_address: string`

        - `user_agent: string`

        - `user_id: string`

      - `UnauthenticatedUserActor object`

        - `type: optional "unauthenticated_user_actor"`

          default: unauthenticated_user_actor

        - `ip_address: string`

        - `user_agent: string`

        - `unauthenticated_email_address: optional string or null`

          format: email

      - `AnthropicActor object`

        - `type: optional "anthropic_actor"`

          default: anthropic_actor

        - `email_address: optional string or null`

          format: email

      - `SystemActor object`

        Automated background processing performed by Anthropic systems, acting
        without a user or customer credential.

        - `type: optional "system_actor"`

          default: system_actor

        - `service: optional string or null`

          Name of the automated process that performed the action, when known.

      - `AgentActor object`

        An agent acting under its own identity rather than a user's.

        - `type: optional "agent_actor"`

          default: agent_actor

        - `agent_id: string`

          The agent's ID, such as "cagt_01HX...".

      - `AdminAPIKeyActor object`

        - `type: optional "admin_api_key_actor"`

          default: admin_api_key_actor

        - `admin_api_key_id: string`

        - `ip_address: string`

        - `user_agent: string`

      - `ServiceAccountActor object`

        - `type: optional "service_account_actor"`

          default: service_account_actor

        - `ip_address: string`

        - `service_account_id: string`

        - `user_agent: string`

      - `ScimDirectorySyncActor object`

        - `type: optional "scim_directory_sync_actor"`

          default: scim_directory_sync_actor

        - `directory_id: string`

        - `workos_event_id: string`

        - `idp_connection_type: optional string or null`

      - `FederatedIdentityActor object`

        A federated external workload authenticated via a verified OIDC token.

        Carries the verified issuer, subject, and audience claims from the
        presented JWT.

        - `type: optional "federated_identity_actor"`

          default: federated_identity_actor

        - `issuer: string`

        - `subject: string`

        - `audience: optional array of string`

        - `ip_address: optional string or null`

        - `user_agent: optional string or null`

      - `FederatedActor object`

        An external identity asserted by a trusted provider — a cloud-provider
        gateway or a customer-registered federation issuer — acting without an
        Anthropic-provisioned account or service account.

        - `type: optional "federated_actor"`

          default: federated_actor

        - `provider: Aws or Azure or Gcp or Oidc`

          - `Aws object`

            Asserting party: the AWS account the organization is bound to.

            - `type: optional "aws"`

              default: aws

            - `account_id: string`

            - `signed_principal: string`

              The AWS-signed ARN of the IAM principal that requested the token.

          - `Azure object`

            Asserting party: the Azure subscription the organization is bound to.

            - `type: optional "azure"`

              default: azure

            - `subscription_id: string`

          - `Gcp object`

            Asserting party: the GCP project the organization is bound to.

            - `type: optional "gcp"`

              default: gcp

            - `project_number: string`

          - `Oidc object`

            Asserting party: a customer-registered OIDC federation issuer.

            - `type: optional "oidc"`

              default: oidc

            - `issuer: optional string or null`

              The federation issuer's URL. Null when the presented credential failed verification.

        - `ip_address: optional string or null`

        - `subject: optional string or null`

          The provider's verified identifier for the caller; its form depends on the provider.

        - `user_agent: optional string or null`

      - `AttestedDeviceActor object`

        An attested mobile device authenticated via Apple App Attest.

        - `type: optional "attested_device_actor"`

          default: attested_device_actor

        - `external_client_id: string`

        - `kid_hash: string`

        - `ip_address: optional string or null`

        - `user_agent: optional string or null`

    - `enabled: boolean`

      Whether code review is now enabled.

    - `id: optional string`

      Unique identifier for the activity, e.g. "activity_abcd1234".

    - `created_at: optional string`

      When this activity occurred.

      format: date-time

    - `environment_id: optional string or null`

      Environment used for code review.

    - `model: optional string or null`

      Model configured for code review.

    - `organization_id: optional string or null`

      ID of the organization this activity is associated with.

    - `organization_uuid: optional string or null`

      Organization UUID where the activity occurred. Null when the activity is not tied to an organization (for example, login and logout events or calls to the Compliance API).

    - `per_review_limit_usd: optional string or null`

      Per-review spend limit in USD.

    - `previous_enabled: optional boolean or null`

      Whether code review was enabled before the change. Absent when no configuration existed before this update.

    - `previous_environment_id: optional string or null`

      Environment used for code review before the change. Absent when no configuration existed before this update or no environment was set.

    - `previous_model: optional string or null`

      Model configured for code review before the change. Absent when no configuration existed before this update or no model was set.

    - `previous_per_review_limit_usd: optional string or null`

      Per-review spend limit in USD before the change. Absent when no configuration existed before this update or no limit was set.

    - `previous_repo_monthly_limit_usd_cents: optional number or null`

      Default monthly Code Review spend limit before the change, in US cents. It applied to each repository that didn't have its own limit. Absent when a default wasn't set.

    - `previous_review_level: optional string or null`

      Review level set for the organization's code reviews before the change: "low" (Quick), "medium" (Standard), or "high" (Deep). Absent when no configuration existed before this update or no level was set.

    - `previous_show_tips: optional boolean or null`

      Whether tip-style pull-request comments were enabled before the change. Absent when no configuration existed before this update.

    - `previous_verification_enabled: optional boolean or null`

      Whether the verification stage of code review was enabled for the organization before the change. Absent when no configuration existed before this update or no preference was set.

    - `repo_monthly_limit_usd_cents: optional number or null`

      Default monthly Code Review spend limit after the change, in US cents. It applies to each repository that doesn't have its own limit. Absent when no default is set.

    - `review_level: optional string or null`

      Review level now set for the organization's code reviews: "low" (Quick), "medium" (Standard) or "high" (Deep). Repositories without their own level use this one. Absent when no level is set; the default level, Standard, then applies.

    - `show_tips: optional boolean or null`

      Whether tip-style pull-request comments are now enabled.

    - `verification_enabled: optional boolean or null`

      Whether the verification stage of code review is now enabled for the organization. Absent when the organization has not set a preference and the default applies.
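
    The current and `previous_*` fields can be compared to report what an update changed. The following is a minimal sketch covering two of the pairs. The type and function names are hypothetical, and it assumes that a `null` value can be treated the same as an absent one.

    ```typescript
    // Hypothetical type: a subset of the documented fields, not the full schema.
    interface ReviewConfigChange {
      review_level?: string | null;
      previous_review_level?: string | null;
      repo_monthly_limit_usd_cents?: number | null;
      previous_repo_monthly_limit_usd_cents?: number | null;
    }

    const LEVEL_NAMES: Record<string, string> = {
      low: "Quick",
      medium: "Standard",
      high: "Deep",
    };

    // Assumption: null and absent both mean "not set".
    function formatLevel(level?: string | null): string {
      if (level == null) return "not set";
      return LEVEL_NAMES[level] ?? level; // pass unrecognized levels through
    }

    // The monthly limit is reported in US cents.
    function formatCents(cents?: number | null): string {
      return cents == null ? "not set" : `$${(cents / 100).toFixed(2)}`;
    }

    // Returns one line per setting whose value differs before and after.
    function describeConfigChange(a: ReviewConfigChange): string[] {
      const pairs: [string, string, string][] = [
        [
          "Review level",
          formatLevel(a.previous_review_level),
          formatLevel(a.review_level),
        ],
        [
          "Default monthly limit",
          formatCents(a.previous_repo_monthly_limit_usd_cents),
          formatCents(a.repo_monthly_limit_usd_cents),
        ],
      ];
      return pairs
        .filter(([, before, after]) => before !== after)
        .map(([label, before, after]) => `${label}: ${before} -> ${after}`);
    }
    ```

    Keeping "not set" distinct from an explicit value preserves the difference between choosing Standard and falling back to it.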

  - `ClaudeCodeReviewPromoEnrolled object`

    An organization admin enrolled the organization in a Claude Code Review promotion, for example by claiming promotional credits.

    - `type: optional "claude_code_review_promo_enrolled"`

      default: claude_code_review_promo_enrolled

    - `actor: APIActor or UserActor or UnauthenticatedUserActor or 9 more`

      - `APIActor object`

        - `type: optional "api_actor"`

          default: api_actor

        - `api_key_id: string`

        - `ip_address: string`

        - `user_agent: string`

      - `UserActor object`

        - `type: optional "user_actor"`

          default: user_actor

        - `email_address: string`

          format: email

        - `ip_address: string`

        - `user_agent: string`

        - `user_id: string`

      - `UnauthenticatedUserActor object`

        - `type: optional "unauthenticated_user_actor"`

          default: unauthenticated_user_actor

        - `ip_address: string`

        - `user_agent: string`

        - `unauthenticated_email_address: optional string or null`

          format: email

      - `AnthropicActor object`

        - `type: optional "anthropic_actor"`

          default: anthropic_actor

        - `email_address: optional string or null`

          format: email

      - `SystemActor object`

        Automated background processing performed by Anthropic systems, acting
        without a user or customer credential.

        - `type: optional "system_actor"`

          default: system_actor

        - `service: optional string or null`

          Name of the automated process that performed the action, when known.

      - `AgentActor object`

        An agent acting under its own identity rather than a user's.

        - `type: optional "agent_actor"`

          default: agent_actor

        - `agent_id: string`

          The agent's ID, such as "cagt_01HX...".

      - `AdminAPIKeyActor object`

        - `type: optional "admin_api_key_actor"`

          default: admin_api_key_actor

        - `admin_api_key_id: string`

        - `ip_address: string`

        - `user_agent: string`

      - `ServiceAccountActor object`

        - `type: optional "service_account_actor"`

          default: service_account_actor

        - `ip_address: string`

        - `service_account_id: string`

        - `user_agent: string`

      - `ScimDirectorySyncActor object`

        - `type: optional "scim_directory_sync_actor"`

          default: scim_directory_sync_actor

        - `directory_id: string`

        - `workos_event_id: string`

        - `idp_connection_type: optional string or null`

      - `FederatedIdentityActor object`

        A federated external workload authenticated via a verified OIDC token.

        Carries the verified issuer, subject, and audience claims from the
        presented JWT.

        - `type: optional "federated_identity_actor"`

          default: federated_identity_actor

        - `issuer: string`

        - `subject: string`

        - `audience: optional array of string`

        - `ip_address: optional string or null`

        - `user_agent: optional string or null`

      - `FederatedActor object`

        An external identity asserted by a trusted provider — a cloud-provider
        gateway or a customer-registered federation issuer — acting without an
        Anthropic-provisioned account or service account.

        - `type: optional "federated_actor"`

          default: federated_actor

        - `provider: Aws or Azure or Gcp or Oidc`

          - `Aws object`

            Asserting party: the AWS account the organization is bound to.

            - `type: optional "aws"`

              default: aws

            - `account_id: string`

            - `signed_principal: string`

              The AWS-signed ARN of the IAM principal that requested the token.

          - `Azure object`

            Asserting party: the Azure subscription the organization is bound to.

            - `type: optional "azure"`

              default: azure

            - `subscription_id: string`

          - `Gcp object`

            Asserting party: the GCP project the organization is bound to.

            - `type: optional "gcp"`

              default: gcp

            - `project_number: string`

          - `Oidc object`

            Asserting party: a customer-registered OIDC federation issuer.

            - `type: optional "oidc"`

              default: oidc

            - `issuer: optional string or null`

              The federation issuer's URL. Null when the presented credential failed verification.

        - `ip_address: optional string or null`

        - `subject: optional string or null`

          The provider's verified identifier for the caller; its form depends on the provider.

        - `user_agent: optional string or null`

      - `AttestedDeviceActor object`

        An attested mobile device authenticated via Apple App Attest.

        - `type: optional "attested_device_actor"`

          default: attested_device_actor

        - `external_client_id: string`

        - `kid_hash: string`

        - `ip_address: optional string or null`

        - `user_agent: optional string or null`

    - `promo_id: string`

      Identifier of the promotion the organization enrolled in.

    - `id: optional string`

      Unique identifier for the activity, e.g. "activity_abcd1234".

    - `created_at: optional string`

      When this activity occurred.

      format: date-time

    - `expires_at: optional string or null`

      When the organization's promotional access or credits expire.

      format: date-time

    - `organization_id: optional string or null`

      ID of the organization this activity is associated with.

    - `organization_uuid: optional string or null`

      Organization UUID where the activity occurred. Null when the activity is not tied to an organization (for example, login and logout events or calls to the Compliance API).
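
    One way to use `expires_at` is to check whether an enrollment is still current at a given time. This is a sketch with hypothetical type and function names. Because the meaning of a missing `expires_at` isn't specified here, it assumes the safest reading is "unknown" rather than "never expires".

    ```typescript
    // Hypothetical type: a subset of the documented fields.
    interface PromoEnrollment {
      promo_id: string;
      expires_at?: string | null; // date-time string
    }

    type PromoStatus = "active" | "expired" | "unknown";

    function promoStatus(a: PromoEnrollment, now: Date): PromoStatus {
      // Assumption: a missing or unparsable expiry is reported as unknown.
      if (a.expires_at == null) return "unknown";
      const expiresMs = Date.parse(a.expires_at);
      if (isNaN(expiresMs)) return "unknown";
      return now.getTime() < expiresMs ? "active" : "expired";
    }
    ```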

  - `ClaudeCodeReviewRepositoryAdded object`

    A repository was added to the organization-level Claude Code Review configuration.

    - `type: optional "claude_code_review_repository_added"`

      default: claude_code_review_repository_added

    - `actor: APIActor or UserActor or UnauthenticatedUserActor or 9 more`

      - `APIActor object`

        - `type: optional "api_actor"`

          default: api_actor

        - `api_key_id: string`

        - `ip_address: string`

        - `user_agent: string`

      - `UserActor object`

        - `type: optional "user_actor"`

          default: user_actor

        - `email_address: string`

          format: email

        - `ip_address: string`

        - `user_agent: string`

        - `user_id: string`

      - `UnauthenticatedUserActor object`

        - `type: optional "unauthenticated_user_actor"`

          default: unauthenticated_user_actor

        - `ip_address: string`

        - `user_agent: string`

        - `unauthenticated_email_address: optional string or null`

          format: email

      - `AnthropicActor object`

        - `type: optional "anthropic_actor"`

          default: anthropic_actor

        - `email_address: optional string or null`

          format: email

      - `SystemActor object`

        Automated background processing performed by Anthropic systems, acting
        without a user or customer credential.

        - `type: optional "system_actor"`

          default: system_actor

        - `service: optional string or null`

          Name of the automated process that performed the action, when known.

      - `AgentActor object`

        An agent acting under its own identity rather than a user's.

        - `type: optional "agent_actor"`

          default: agent_actor

        - `agent_id: string`

          The agent's ID, such as "cagt_01HX...".

      - `AdminAPIKeyActor object`

        - `type: optional "admin_api_key_actor"`

          default: admin_api_key_actor

        - `admin_api_key_id: string`

        - `ip_address: string`

        - `user_agent: string`

      - `ServiceAccountActor object`

        - `type: optional "service_account_actor"`

          default: service_account_actor

        - `ip_address: string`

        - `service_account_id: string`

        - `user_agent: string`

      - `ScimDirectorySyncActor object`

        - `type: optional "scim_directory_sync_actor"`

          default: scim_directory_sync_actor

        - `directory_id: string`

        - `workos_event_id: string`

        - `idp_connection_type: optional string or null`

      - `FederatedIdentityActor object`

        A federated external workload authenticated via a verified OIDC token.

        Carries the verified issuer, subject, and audience claims from the
        presented JWT.

        - `type: optional "federated_identity_actor"`

          default: federated_identity_actor

        - `issuer: string`

        - `subject: string`

        - `audience: optional array of string`

        - `ip_address: optional string or null`

        - `user_agent: optional string or null`

      - `FederatedActor object`

        An external identity asserted by a trusted provider — a cloud-provider
        gateway or a customer-registered federation issuer — acting without an
        Anthropic-provisioned account or service account.

        - `type: optional "federated_actor"`

          default: federated_actor

        - `provider: Aws or Azure or Gcp or Oidc`

          - `Aws object`

            Asserting party: the AWS account the organization is bound to.

            - `type: optional "aws"`

              default: aws

            - `account_id: string`

            - `signed_principal: string`

              The AWS-signed ARN of the IAM principal that requested the token.

          - `Azure object`

            Asserting party: the Azure subscription the organization is bound to.

            - `type: optional "azure"`

              default: azure

            - `subscription_id: string`

          - `Gcp object`

            Asserting party: the GCP project the organization is bound to.

            - `type: optional "gcp"`

              default: gcp

            - `project_number: string`

          - `Oidc object`

            Asserting party: a customer-registered OIDC federation issuer.

            - `type: optional "oidc"`

              default: oidc

            - `issuer: optional string or null`

              The federation issuer's URL. Null when the presented credential failed verification.

        - `ip_address: optional string or null`

        - `subject: optional string or null`

          The provider's verified identifier for the caller; its form depends on the provider.

        - `user_agent: optional string or null`

      - `AttestedDeviceActor object`

        An attested mobile device authenticated via Apple App Attest.

        - `type: optional "attested_device_actor"`

          default: attested_device_actor

        - `external_client_id: string`

        - `kid_hash: string`

        - `ip_address: optional string or null`

        - `user_agent: optional string or null`

    - `config_id: string`

      ID of the repository configuration.

    - `repo_name: string`

      Repository name.

    - `repo_owner: string`

      Repository owner (a GitHub organization or user).

    - `trigger_mode: string`

      Trigger mode that determines when code review runs for the repository.

    - `id: optional string`

      Unique identifier for the activity, e.g. "activity_abcd1234".

    - `created_at: optional string`

      When this activity occurred.

      format: date-time

    - `organization_id: optional string or null`

      ID of the organization this activity is associated with.

    - `organization_uuid: optional string or null`

      Organization UUID where the activity occurred. Null when the activity is not tied to an organization (for example, login and logout events or calls to the Compliance API).
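
    Each `actor` variant carries different identifying fields, so a client typically branches on the actor's `type`. The sketch below builds a one-line audit entry for this activity. The type and function names are hypothetical, and the choice of which field best identifies each actor is an assumption made for illustration.

    ```typescript
    // Hypothetical types: a loose view of the documented fields.
    interface ActivityActor {
      type?: string;
      [field: string]: unknown;
    }

    interface RepositoryAdded {
      actor: ActivityActor;
      repo_owner: string;
      repo_name: string;
      trigger_mode: string;
    }

    // Assumption: the field chosen to identify each actor type.
    const ACTOR_ID_FIELDS: Record<string, string> = {
      api_actor: "api_key_id",
      user_actor: "email_address",
      unauthenticated_user_actor: "unauthenticated_email_address",
      anthropic_actor: "email_address",
      system_actor: "service",
      agent_actor: "agent_id",
      admin_api_key_actor: "admin_api_key_id",
      service_account_actor: "service_account_id",
      scim_directory_sync_actor: "directory_id",
      federated_identity_actor: "subject",
      federated_actor: "subject",
      attested_device_actor: "external_client_id",
    };

    // Falls back to the actor type when the chosen field is null or absent.
    function actorLabel(actor: ActivityActor): string {
      const field = actor.type ? ACTOR_ID_FIELDS[actor.type] : undefined;
      const value = field ? actor[field] : undefined;
      if (typeof value === "string") return value;
      return actor.type ?? "unknown actor";
    }

    function auditLine(a: RepositoryAdded): string {
      const repo = `${a.repo_owner}/${a.repo_name}`;
      return `${actorLabel(a.actor)} added ${repo} (trigger: ${a.trigger_mode})`;
    }
    ```

    The fallback matters because several of these fields, such as `service` on `SystemActor`, are optional or nullable.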

  - `ClaudeCodeReviewRepositoryRemoved object`

    A repository was removed from the organization-level Claude Code Review configuration.

    - `type: optional "claude_code_review_repository_removed"`

      default: claude_code_review_repository_removed

    - `actor: APIActor or UserActor or UnauthenticatedUserActor or 9 more`

      - `APIActor object`

        - `type: optional "api_actor"`

          default: api_actor

        - `api_key_id: string`

        - `ip_address: string`

        - `user_agent: string`

      - `UserActor object`

        - `type: optional "user_actor"`

          default: user_actor

        - `email_address: string`

          format: email

        - `ip_address: string`

        - `user_agent: string`

        - `user_id: string`

      - `UnauthenticatedUserActor object`

        - `type: optional "unauthenticated_user_actor"`

          default: unauthenticated_user_actor

        - `ip_address: string`

        - `user_agent: string`

        - `unauthenticated_email_address: optional string or null`

          format: email

      - `AnthropicActor object`

        - `type: optional "anthropic_actor"`

          default: anthropic_actor

        - `email_address: optional string or null`

          format: email

      - `SystemActor object`

        Automated background processing performed by Anthropic systems, acting
        without a user or customer credential.

        - `type: optional "system_actor"`

          default: system_actor

        - `service: optional string or null`

          Name of the automated process that performed the action, when known.

      - `AgentActor object`

        An agent acting under its own identity rather than a user's.

        - `type: optional "agent_actor"`

          default: agent_actor

        - `agent_id: string`

          The agent's ID, such as "cagt_01HX...".

      - `AdminAPIKeyActor object`

        - `type: optional "admin_api_key_actor"`

          default: admin_api_key_actor

        - `admin_api_key_id: string`

        - `ip_address: string`

        - `user_agent: string`

      - `ServiceAccountActor object`

        - `type: optional "service_account_actor"`

          default: service_account_actor

        - `ip_address: string`

        - `service_account_id: string`

        - `user_agent: string`

      - `ScimDirectorySyncActor object`

        - `type: optional "scim_directory_sync_actor"`

          default: scim_directory_sync_actor

        - `directory_id: string`

        - `workos_event_id: string`

        - `idp_connection_type: optional string or null`

      - `FederatedIdentityActor object`

        A federated external workload authenticated via a verified OIDC token.

        Carries the verified issuer, subject, and audience claims from the
        presented JWT.

        - `type: optional "federated_identity_actor"`

          default: federated_identity_actor

        - `issuer: string`

        - `subject: string`

        - `audience: optional array of string`

        - `ip_address: optional string or null`

        - `user_agent: optional string or null`

      - `FederatedActor object`

        An external identity asserted by a trusted provider — a cloud-provider
        gateway or a customer-registered federation issuer — acting without an
        Anthropic-provisioned account or service account.

        - `type: optional "federated_actor"`

          default: federated_actor

        - `provider: Aws or Azure or Gcp or Oidc`

          - `Aws object`

            Asserting party: the AWS account the organization is bound to.

            - `type: optional "aws"`

              default: aws

            - `account_id: string`

            - `signed_principal: string`

              The AWS-signed ARN of the IAM principal that requested the token.

          - `Azure object`

            Asserting party: the Azure subscription the organization is bound to.

            - `type: optional "azure"`

              default: azure

            - `subscription_id: string`

          - `Gcp object`

            Asserting party: the GCP project the organization is bound to.

            - `type: optional "gcp"`

              default: gcp

            - `project_number: string`

          - `Oidc object`

            Asserting party: a customer-registered OIDC federation issuer.

            - `type: optional "oidc"`

              default: oidc

            - `issuer: optional string or null`

              The federation issuer's URL. Null when the presented credential failed verification.

        - `ip_address: optional string or null`

        - `subject: optional string or null`

          The provider's verified identifier for the caller; its form depends on the provider.

        - `user_agent: optional string or null`

      - `AttestedDeviceActor object`

        An attested mobile device authenticated via Apple App Attest.

        - `type: optional "attested_device_actor"`

          default: attested_device_actor

        - `external_client_id: string`

        - `kid_hash: string`

        - `ip_address: optional string or null`

        - `user_agent: optional string or null`

    - `config_id: string`

      ID of the deleted repository configuration.

    - `repo_name: string`

      Repository name at the time of deletion.

    - `repo_owner: string`

      Repository owner at the time of deletion.

    - `id: optional string`

      Unique identifier for the activity, e.g. "activity_abcd1234".

    - `created_at: optional string`

      When this activity occurred.

      format: date-time

    - `organization_id: optional string or null`

      ID of the organization this activity is associated with.

    - `organization_uuid: optional string or null`

      Organization UUID where the activity occurred. Null when the activity is not tied to an organization (for example, login and logout events or calls to the Compliance API).
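
    Added and removed activities both carry `config_id`, so replaying them in time order can approximate which repositories are configured. This is a minimal sketch with hypothetical names. It expects the input in the feed's order (newest first), reaching back to when each repository was added.

    ```typescript
    // Hypothetical type. The type field is optional in the schema.
    interface RepoMembershipActivity {
      type?:
        | "claude_code_review_repository_added"
        | "claude_code_review_repository_removed";
      config_id: string;
      repo_owner: string;
      repo_name: string;
    }

    // Returns a map of config_id to "owner/name" for repositories still configured.
    function configuredRepos(
      activities: RepoMembershipActivity[],
    ): Record<string, string> {
      // The feed returns activities newest first, so reverse a copy to get oldest first.
      const ordered = activities.slice().reverse();

      const repos: Record<string, string> = {};
      for (const a of ordered) {
        if (a.type === "claude_code_review_repository_added") {
          repos[a.config_id] = `${a.repo_owner}/${a.repo_name}`;
        } else if (a.type === "claude_code_review_repository_removed") {
          // config_id is the ID of the deleted repository configuration.
          delete repos[a.config_id];
        }
      }
      return repos;
    }
    ```

    Keying on `config_id` rather than the repository name avoids a mismatch if the name recorded at deletion differs from the name recorded when the repository was added.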

  - `ClaudeCodeReviewRepositoryUpdated object`

    A Claude Code Review repository configuration was updated.

    - `type: optional "claude_code_review_repository_updated"`

      default: claude_code_review_repository_updated

    - `actor: APIActor or UserActor or UnauthenticatedUserActor or 9 more`

      - `APIActor object`

        - `type: optional "api_actor"`

          default: api_actor

        - `api_key_id: string`

        - `ip_address: string`

        - `user_agent: string`

      - `UserActor object`

        - `type: optional "user_actor"`

          default: user_actor

        - `email_address: string`

          format: email

        - `ip_address: string`

        - `user_agent: string`

        - `user_id: string`

      - `UnauthenticatedUserActor object`

        - `type: optional "unauthenticated_user_actor"`

          default: unauthenticated_user_actor

        - `ip_address: string`

        - `user_agent: string`

        - `unauthenticated_email_address: optional string or null`

          format: email

      - `AnthropicActor object`

        - `type: optional "anthropic_actor"`

          default: anthropic_actor

        - `email_address: optional string or null`

          format: email

      - `SystemActor object`

        Automated background processing performed by Anthropic systems, acting
        without a user or customer credential.

        - `type: optional "system_actor"`

          default: system_actor

        - `service: optional string or null`

          Name of the automated process that performed the action, when known.

      - `AgentActor object`

        An agent acting under its own identity rather than a user's.

        - `type: optional "agent_actor"`

          default: agent_actor

        - `agent_id: string`

          The agent's ID, such as "cagt_01HX...".

      - `AdminAPIKeyActor object`

        - `type: optional "admin_api_key_actor"`

          default: admin_api_key_actor

        - `admin_api_key_id: string`

        - `ip_address: string`

        - `user_agent: string`

      - `ServiceAccountActor object`

        - `type: optional "service_account_actor"`

          default: service_account_actor

        - `ip_address: string`

        - `service_account_id: string`

        - `user_agent: string`

      - `ScimDirectorySyncActor object`

        - `type: optional "scim_directory_sync_actor"`

          default: scim_directory_sync_actor

        - `directory_id: string`

        - `workos_event_id: string`

        - `idp_connection_type: optional string or null`

      - `FederatedIdentityActor object`

        A federated external workload authenticated via a verified OIDC token.

        Carries the verified issuer, subject, and audience claims from the
        presented JWT.

        - `type: optional "federated_identity_actor"`

          default: federated_identity_actor

        - `issuer: string`

        - `subject: string`

        - `audience: optional array of string`

        - `ip_address: optional string or null`

        - `user_agent: optional string or null`

      - `FederatedActor object`

        An external identity asserted by a trusted provider — a cloud-provider
        gateway or a customer-registered federation issuer — acting without an
        Anthropic-provisioned account or service account.

        - `type: optional "federated_actor"`

          default: federated_actor

        - `provider: Aws or Azure or Gcp or Oidc`

          - `Aws object`

            Asserting party: the AWS account the organization is bound to.

            - `type: optional "aws"`

              default: aws

            - `account_id: string`

            - `signed_principal: string`

              The AWS-signed ARN of the IAM principal that requested the token.

          - `Azure object`

            Asserting party: the Azure subscription the organization is bound to.

            - `type: optional "azure"`

              default: azure

            - `subscription_id: string`

          - `Gcp object`

            Asserting party: the GCP project the organization is bound to.

            - `type: optional "gcp"`

              default: gcp

            - `project_number: string`

          - `Oidc object`

            Asserting party: a customer-registered OIDC federation issuer.

            - `type: optional "oidc"`

              default: oidc

            - `issuer: optional string or null`

              The federation issuer's URL. Null when the presented credential failed verification.

        - `ip_address: optional string or null`

        - `subject: optional string or null`

          The provider's verified identifier for the caller; its form depends on the provider.

        - `user_agent: optional string or null`

      - `AttestedDeviceActor object`

        An attested mobile device authenticated via Apple App Attest.

        - `type: optional "attested_device_actor"`

          default: attested_device_actor

        - `external_client_id: string`

        - `kid_hash: string`

        - `ip_address: optional string or null`

        - `user_agent: optional string or null`

    - `config_id: string`

      ID of the repository configuration.

    - `repo_name: string`

      Repository name.

    - `repo_owner: string`

      Repository owner.

    - `id: optional string`

      Unique identifier for the activity, e.g. "activity_abcd1234".

    - `approvals_enabled: optional boolean or null`

      Whether Claude Approvals is turned on after the change, either for this repository or, when `repo_name` is "*", for all repositories in the GitHub organization. A value of `true` doesn't override an off setting saved at another level (the repository, its GitHub organization, or the whole Claude organization). Absent in two cases: when no value is saved, which isn't the same as off (a repository then follows its GitHub organization's value), or when it was off both before and after the change.

    - `created_at: optional string`

      When this activity occurred.

      format: date-time

    - `monthly_limit_usd_cents: optional number or null`

      This repository's monthly Code Review spend limit after the change, in US cents. Absent when the repository doesn't have its own limit. In that case, the organization's default (`repo_monthly_limit_usd_cents` on `claude_code_review_config_updated`) applies if one is set.

    - `organization_id: optional string or null`

      ID of the organization this activity is associated with.

    - `organization_uuid: optional string or null`

      Organization UUID where the activity occurred. Null when the activity is not tied to an organization (for example, login and logout events or calls to the Compliance API).

    - `previous_approvals_enabled: optional boolean or null`

      Whether Claude Approvals was turned on before the change. Absent when no value was saved (a repository then followed its GitHub organization's value), or when it was off both before and after the change.

    - `previous_monthly_limit_usd_cents: optional number or null`

      Monthly Code Review spend limit, in US cents, set for this repository before the change. Absent when none was set.

    - `previous_review_level: optional string or null`

      Review level set for this repository's code reviews before the change: "low" (Quick), "medium" (Standard) or "high" (Deep). Absent when no level was set.

    - `review_level: optional string or null`

      Review level now set for this repository's code reviews: "low" (Quick), "medium" (Standard) or "high" (Deep). Absent when no level is set; the repository then uses the organization-wide level (`review_level` on `claude_code_review_config_updated`), or Standard if none is set.

    - `status: optional string or null`

      Status of the repository configuration after the change: "active" or "disabled". Absent when the change did not set a status.

    - `trigger_mode: optional string or null`

      Trigger mode after the change.
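
    The fallback rules for `review_level`, `monthly_limit_usd_cents`, and `approvals_enabled` can be sketched as follows. The type and function names are hypothetical. The sketch assumes the organization values come from the most recent `claude_code_review_config_updated` activity, and that the saved approvals value at each level is tracked separately, since an absent `approvals_enabled` on one activity can mean either "no value saved" or "off before and after".

    ```typescript
    // Hypothetical types: subsets of the documented fields.
    interface RepoSettings {
      review_level?: string | null;
      monthly_limit_usd_cents?: number | null;
    }

    interface OrgSettings {
      review_level?: string | null;
      repo_monthly_limit_usd_cents?: number | null;
    }

    // Repository level, then organization level, then "medium" (Standard).
    function effectiveLevel(repo: RepoSettings, org: OrgSettings): string {
      return repo.review_level ?? org.review_level ?? "medium";
    }

    // Repository limit, then organization default; null when neither is set.
    // `??` keeps a limit of 0 instead of treating it as missing.
    function effectiveLimitCents(
      repo: RepoSettings,
      org: OrgSettings,
    ): number | null {
      return (
        repo.monthly_limit_usd_cents ?? org.repo_monthly_limit_usd_cents ?? null
      );
    }

    type SavedValue = boolean | null | undefined;

    function approvalsState(
      repo: SavedValue,
      githubOrg: SavedValue,
      claudeOrg: SavedValue,
    ): "on" | "off" | "unknown" {
      // An off saved at any level wins over true at another level.
      if (repo === false || githubOrg === false || claudeOrg === false) {
        return "off";
      }
      // A repository with no saved value follows its GitHub organization.
      if ((repo ?? githubOrg) === true) return "on";
      // Assumption: the remaining cases aren't specified, so report unknown.
      return "unknown";
    }
    ```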

  - `ClaudeCodeRunnerDeleted object`

    A self-hosted runner was forcibly removed from its pool. Sessions assigned to the runner were returned to the pool queue, except that any session that had already been requeued repeatedly was marked stuck instead.

    - `type: optional "claude_code_runner_deleted"`

      default: claude_code_runner_deleted

    - `actor: APIActor or UserActor or UnauthenticatedUserActor or 9 more`

      - `APIActor object`

        - `type: optional "api_actor"`

          default: api_actor

        - `api_key_id: string`

        - `ip_address: string`

        - `user_agent: string`

      - `UserActor object`

        - `type: optional "user_actor"`

          default: user_actor

        - `email_address: string`

          format: email

        - `ip_address: string`

        - `user_agent: string`

        - `user_id: string`

      - `UnauthenticatedUserActor object`

        - `type: optional "unauthenticated_user_actor"`

          default: unauthenticated_user_actor

        - `ip_address: string`

        - `user_agent: string`

        - `unauthenticated_email_address: optional string or null`

          format: email

      - `AnthropicActor object`

        - `type: optional "anthropic_actor"`

          default: anthropic_actor

        - `email_address: optional string or null`

          format: email

      - `SystemActor object`

        Automated background processing performed by Anthropic systems, acting
        without a user or customer credential.

        - `type: optional "system_actor"`

          default: system_actor

        - `service: optional string or null`

          Name of the automated process that performed the action, when known.

      - `AgentActor object`

        An agent acting under its own identity rather than a user's.

        - `type: optional "agent_actor"`

          default: agent_actor

        - `agent_id: string`

          The agent's ID, such as "cagt_01HX...".

      - `AdminAPIKeyActor object`

        - `type: optional "admin_api_key_actor"`

          default: admin_api_key_actor

        - `admin_api_key_id: string`

        - `ip_address: string`

        - `user_agent: string`

      - `ServiceAccountActor object`

        - `type: optional "service_account_actor"`

          default: service_account_actor

        - `ip_address: string`

        - `service_account_id: string`

        - `user_agent: string`

      - `ScimDirectorySyncActor object`

        - `type: optional "scim_directory_sync_actor"`

          default: scim_directory_sync_actor

        - `directory_id: string`

        - `workos_event_id: string`

        - `idp_connection_type: optional string or null`

      - `FederatedIdentityActor object`

        A federated external workload authenticated via a verified OIDC token.

        Carries the verified issuer, subject, and audience claims from the
        presented JWT.

        - `type: optional "federated_identity_actor"`

          default: federated_identity_actor

        - `issuer: string`

        - `subject: string`

        - `audience: optional array of string`

        - `ip_address: optional string or null`

        - `user_agent: optional string or null`

      - `FederatedActor object`

        An external identity asserted by a trusted provider — a cloud-provider
        gateway or a customer-registered federation issuer — acting without an
        Anthropic-provisioned account or service account.

        - `type: optional "federated_actor"`

          default: federated_actor

        - `provider: Aws or Azure or Gcp or Oidc`

          - `Aws object`

            Asserting party: the AWS account the organization is bound to.

            - `type: optional "aws"`

              default: aws

            - `account_id: string`

            - `signed_principal: string`

              The AWS-signed ARN of the IAM principal that requested the token.

          - `Azure object`

            Asserting party: the Azure subscription the organization is bound to.

            - `type: optional "azure"`

              default: azure

            - `subscription_id: string`

          - `Gcp object`

            Asserting party: the GCP project the organization is bound to.

            - `type: optional "gcp"`

              default: gcp

            - `project_number: string`

          - `Oidc object`

            Asserting party: a customer-registered OIDC federation issuer.

            - `type: optional "oidc"`

              default: oidc

            - `issuer: optional string or null`

              The federation issuer's URL. Null when the presented credential failed verification.

        - `ip_address: optional string or null`

        - `subject: optional string or null`

          The provider's verified identifier for the caller; its form depends on the provider.

        - `user_agent: optional string or null`

      - `AttestedDeviceActor object`

        An attested mobile device authenticated via Apple App Attest.

        - `type: optional "attested_device_actor"`

          default: attested_device_actor

        - `external_client_id: string`

        - `kid_hash: string`

        - `ip_address: optional string or null`

        - `user_agent: optional string or null`

    - `runner_id: string`

      The runner that was removed, e.g. "ccrunner_01HX...".

    - `id: optional string`

      Unique identifier for the activity, e.g. "activity_abcd1234".

    - `created_at: optional string`

      When this activity occurred.

      format: date-time

    - `organization_id: optional string or null`

      ID of the organization this activity is associated with.

    - `organization_uuid: optional string or null`

      Organization UUID where the activity occurred. Null when the activity is not tied to an organization (for example, login and logout events or calls to the Compliance API).

    - `runner_pool_id: optional string or null`

      The pool the runner was removed from, e.g. "ccpool_01HX...".
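
    A `FederatedActor` carries one of four `provider` shapes, and `type` is optional on each. The minimal sketch below tells them apart by their required fields instead. The field names come from the schema above; the `describeProvider` helper and its output strings are hypothetical.

    ```typescript
    // Shapes transcribed from the `provider` schema.
    type Aws = { type?: "aws"; account_id: string; signed_principal: string };
    type Azure = { type?: "azure"; subscription_id: string };
    type Gcp = { type?: "gcp"; project_number: string };
    type Oidc = { type?: "oidc"; issuer?: string | null };
    type Provider = Aws | Azure | Gcp | Oidc;

    // Hypothetical helper; the label format is an assumption.
    function describeProvider(p: Provider): string {
      // Each cloud provider has a required field that no other variant declares.
      if ("account_id" in p) return `aws:${p.account_id} (${p.signed_principal})`;
      if ("subscription_id" in p) return `azure:${p.subscription_id}`;
      if ("project_number" in p) return `gcp:${p.project_number}`;
      // Only OIDC remains. A null issuer means the credential failed verification.
      if (p.issuer === null) return "oidc:unverified";
      // The schema does not define an absent issuer, so make no claim about it.
      return p.issuer === undefined ? "oidc:unknown" : `oidc:${p.issuer}`;
    }
    ```

    OIDC is the fallback case because it is the only variant with no required field.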

  - `ClaudeCodeRunnerPoolCreated object`

    A self-hosted runner pool for Claude Code was created.

    - `type: optional "claude_code_runner_pool_created"`

      default: claude_code_runner_pool_created

    - `actor: APIActor or UserActor or UnauthenticatedUserActor or 9 more`

      - `APIActor object`

        - `type: optional "api_actor"`

          default: api_actor

        - `api_key_id: string`

        - `ip_address: string`

        - `user_agent: string`

      - `UserActor object`

        - `type: optional "user_actor"`

          default: user_actor

        - `email_address: string`

          format: email

        - `ip_address: string`

        - `user_agent: string`

        - `user_id: string`

      - `UnauthenticatedUserActor object`

        - `type: optional "unauthenticated_user_actor"`

          default: unauthenticated_user_actor

        - `ip_address: string`

        - `user_agent: string`

        - `unauthenticated_email_address: optional string or null`

          format: email

      - `AnthropicActor object`

        - `type: optional "anthropic_actor"`

          default: anthropic_actor

        - `email_address: optional string or null`

          format: email

      - `SystemActor object`

        Automated background processing performed by Anthropic systems, acting
        without a user or customer credential.

        - `type: optional "system_actor"`

          default: system_actor

        - `service: optional string or null`

          Name of the automated process that performed the action, when known.

      - `AgentActor object`

        An agent acting under its own identity rather than a user's.

        - `type: optional "agent_actor"`

          default: agent_actor

        - `agent_id: string`

          The agent's ID, such as "cagt_01HX...".

      - `AdminAPIKeyActor object`

        - `type: optional "admin_api_key_actor"`

          default: admin_api_key_actor

        - `admin_api_key_id: string`

        - `ip_address: string`

        - `user_agent: string`

      - `ServiceAccountActor object`

        - `type: optional "service_account_actor"`

          default: service_account_actor

        - `ip_address: string`

        - `service_account_id: string`

        - `user_agent: string`

      - `ScimDirectorySyncActor object`

        - `type: optional "scim_directory_sync_actor"`

          default: scim_directory_sync_actor

        - `directory_id: string`

        - `workos_event_id: string`

        - `idp_connection_type: optional string or null`

      - `FederatedIdentityActor object`

        A federated external workload authenticated via a verified OIDC token.

        Carries the verified issuer, subject, and audience claims from the
        presented JWT.

        - `type: optional "federated_identity_actor"`

          default: federated_identity_actor

        - `issuer: string`

        - `subject: string`

        - `audience: optional array of string`

        - `ip_address: optional string or null`

        - `user_agent: optional string or null`

      - `FederatedActor object`

        An external identity asserted by a trusted provider — a cloud-provider
        gateway or a customer-registered federation issuer — acting without an
        Anthropic-provisioned account or service account.

        - `type: optional "federated_actor"`

          default: federated_actor

        - `provider: Aws or Azure or Gcp or Oidc`

          - `Aws object`

            Asserting party: the AWS account the organization is bound to.

            - `type: optional "aws"`

              default: aws

            - `account_id: string`

            - `signed_principal: string`

              The AWS-signed ARN of the IAM principal that requested the token.

          - `Azure object`

            Asserting party: the Azure subscription the organization is bound to.

            - `type: optional "azure"`

              default: azure

            - `subscription_id: string`

          - `Gcp object`

            Asserting party: the GCP project the organization is bound to.

            - `type: optional "gcp"`

              default: gcp

            - `project_number: string`

          - `Oidc object`

            Asserting party: a customer-registered OIDC federation issuer.

            - `type: optional "oidc"`

              default: oidc

            - `issuer: optional string or null`

              The federation issuer's URL. Null when the presented credential failed verification.

        - `ip_address: optional string or null`

        - `subject: optional string or null`

          The provider's verified identifier for the caller; its form depends on the provider.

        - `user_agent: optional string or null`

      - `AttestedDeviceActor object`

        An attested mobile device authenticated via Apple App Attest.

        - `type: optional "attested_device_actor"`

          default: attested_device_actor

        - `external_client_id: string`

        - `kid_hash: string`

        - `ip_address: optional string or null`

        - `user_agent: optional string or null`

    - `display_name: string`

      The display name the pool was created with.

    - `runner_pool_id: string`

      The runner pool that was created, e.g. "ccpool_01HX...".

    - `id: optional string`

      Unique identifier for the activity, e.g. "activity_abcd1234".

    - `created_at: optional string`

      When this activity occurred.

      format: date-time

    - `organization_id: optional string or null`

      ID of the organization this activity is associated with.

    - `organization_uuid: optional string or null`

      Organization UUID where the activity occurred. Null when the activity is not tied to an organization (for example, login and logout events or calls to the Compliance API).
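
    The twelve `actor` variants each carry a different set of fields. One way to report who created a pool is sketched below. The type values and field names come from the schema above; the choice of one field per variant and the helpers `actorLabel` and `summarizePoolCreated` are assumptions for illustration.

    ```typescript
    type Actor = { type?: string; [field: string]: unknown };
    type PoolCreated = { actor: Actor; display_name: string; runner_pool_id: string };

    // Assumption: one representative identifying field per actor type.
    const ID_FIELD: Record<string, string | undefined> = {
      api_actor: "api_key_id",
      user_actor: "user_id",
      unauthenticated_user_actor: "unauthenticated_email_address",
      anthropic_actor: "email_address",
      system_actor: "service",
      agent_actor: "agent_id",
      admin_api_key_actor: "admin_api_key_id",
      service_account_actor: "service_account_id",
      scim_directory_sync_actor: "directory_id",
      federated_identity_actor: "subject",
      federated_actor: "subject",
      attested_device_actor: "external_client_id",
    };

    // Hypothetical helper: "type:id", or only the type when the field is null or absent.
    function actorLabel(actor: Actor): string {
      const kind = actor.type ?? "unknown_actor"; // placeholder, not an API value
      const field = ID_FIELD[kind];
      const value = field === undefined ? undefined : actor[field];
      return typeof value === "string" ? `${kind}:${value}` : kind;
    }

    // Hypothetical helper: one audit line per pool creation.
    function summarizePoolCreated(a: PoolCreated): string {
      return `${actorLabel(a.actor)} created ${a.display_name} (${a.runner_pool_id})`;
    }
    ```

    Several of these fields are nullable (`service`, for example), so the label falls back to the actor type alone.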

  - `ClaudeCodeRunnerPoolDeleted object`

    A self-hosted runner pool was deleted.

    - `type: optional "claude_code_runner_pool_deleted"`

      default: claude_code_runner_pool_deleted

    - `actor: APIActor or UserActor or UnauthenticatedUserActor or 9 more`

      - `APIActor object`

        - `type: optional "api_actor"`

          default: api_actor

        - `api_key_id: string`

        - `ip_address: string`

        - `user_agent: string`

      - `UserActor object`

        - `type: optional "user_actor"`

          default: user_actor

        - `email_address: string`

          format: email

        - `ip_address: string`

        - `user_agent: string`

        - `user_id: string`

      - `UnauthenticatedUserActor object`

        - `type: optional "unauthenticated_user_actor"`

          default: unauthenticated_user_actor

        - `ip_address: string`

        - `user_agent: string`

        - `unauthenticated_email_address: optional string or null`

          format: email

      - `AnthropicActor object`

        - `type: optional "anthropic_actor"`

          default: anthropic_actor

        - `email_address: optional string or null`

          format: email

      - `SystemActor object`

        Automated background processing performed by Anthropic systems, acting
        without a user or customer credential.

        - `type: optional "system_actor"`

          default: system_actor

        - `service: optional string or null`

          Name of the automated process that performed the action, when known.

      - `AgentActor object`

        An agent acting under its own identity rather than a user's.

        - `type: optional "agent_actor"`

          default: agent_actor

        - `agent_id: string`

          The agent's ID, such as "cagt_01HX...".

      - `AdminAPIKeyActor object`

        - `type: optional "admin_api_key_actor"`

          default: admin_api_key_actor

        - `admin_api_key_id: string`

        - `ip_address: string`

        - `user_agent: string`

      - `ServiceAccountActor object`

        - `type: optional "service_account_actor"`

          default: service_account_actor

        - `ip_address: string`

        - `service_account_id: string`

        - `user_agent: string`

      - `ScimDirectorySyncActor object`

        - `type: optional "scim_directory_sync_actor"`

          default: scim_directory_sync_actor

        - `directory_id: string`

        - `workos_event_id: string`

        - `idp_connection_type: optional string or null`

      - `FederatedIdentityActor object`

        A federated external workload authenticated via a verified OIDC token.

        Carries the verified issuer, subject, and audience claims from the
        presented JWT.

        - `type: optional "federated_identity_actor"`

          default: federated_identity_actor

        - `issuer: string`

        - `subject: string`

        - `audience: optional array of string`

        - `ip_address: optional string or null`

        - `user_agent: optional string or null`

      - `FederatedActor object`

        An external identity asserted by a trusted provider — a cloud-provider
        gateway or a customer-registered federation issuer — acting without an
        Anthropic-provisioned account or service account.

        - `type: optional "federated_actor"`

          default: federated_actor

        - `provider: Aws or Azure or Gcp or Oidc`

          - `Aws object`

            Asserting party: the AWS account the organization is bound to.

            - `type: optional "aws"`

              default: aws

            - `account_id: string`

            - `signed_principal: string`

              The AWS-signed ARN of the IAM principal that requested the token.

          - `Azure object`

            Asserting party: the Azure subscription the organization is bound to.

            - `type: optional "azure"`

              default: azure

            - `subscription_id: string`

          - `Gcp object`

            Asserting party: the GCP project the organization is bound to.

            - `type: optional "gcp"`

              default: gcp

            - `project_number: string`

          - `Oidc object`

            Asserting party: a customer-registered OIDC federation issuer.

            - `type: optional "oidc"`

              default: oidc

            - `issuer: optional string or null`

              The federation issuer's URL. Null when the presented credential failed verification.

        - `ip_address: optional string or null`

        - `subject: optional string or null`

          The provider's verified identifier for the caller; its form depends on the provider.

        - `user_agent: optional string or null`

      - `AttestedDeviceActor object`

        An attested mobile device authenticated via Apple App Attest.

        - `type: optional "attested_device_actor"`

          default: attested_device_actor

        - `external_client_id: string`

        - `kid_hash: string`

        - `ip_address: optional string or null`

        - `user_agent: optional string or null`

    - `runner_pool_id: string`

      The runner pool that was deleted, e.g. "ccpool_01HX...".

    - `id: optional string`

      Unique identifier for the activity, e.g. "activity_abcd1234".

    - `created_at: optional string`

      When this activity occurred.

      format: date-time

    - `display_name: optional string or null`

      The pool's display name at deletion time.

    - `organization_id: optional string or null`

      ID of the organization this activity is associated with.

    - `organization_uuid: optional string or null`

      Organization UUID where the activity occurred. Null when the activity is not tied to an organization (for example, login and logout events or calls to the Compliance API).
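
    `display_name` is optional on a deletion but required on a creation, and both activities carry `runner_pool_id`. This sketch uses that shared ID to recover a name, assuming the creation activities have already been fetched. The `deletedPoolName` helper and its fallback order are hypothetical.

    ```typescript
    // Only the fields this sketch reads.
    type PoolCreated = { runner_pool_id: string; display_name: string };
    type PoolDeleted = { runner_pool_id: string; display_name?: string | null };

    // Hypothetical helper; the fallback order is an assumption.
    function deletedPoolName(deleted: PoolDeleted, created: PoolCreated[]): string {
      // Prefer the name recorded at deletion time.
      if (deleted.display_name != null) return deleted.display_name;
      // Otherwise use the name the same pool was created with.
      const match = created.find((c) => c.runner_pool_id === deleted.runner_pool_id);
      // With no matching creation activity, the pool ID is the only label left.
      return match ? match.display_name : deleted.runner_pool_id;
    }
    ```

    The creation-time name is only a fallback, since it may differ from the name at deletion time.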

  - `ClaudeCodeRunnerPoolProxyKeyMinted object`

    An administrator minted an agent proxy key for a self-hosted runner pool. A customer-run agent proxy exchanges this key for short-lived proxy tokens; the key cannot register runners. The key itself is never recorded.

    - `type: optional "claude_code_runner_pool_proxy_key_minted"`

      default: claude_code_runner_pool_proxy_key_minted

    - `actor: APIActor or UserActor or UnauthenticatedUserActor or 9 more`

      - `APIActor object`

        - `type: optional "api_actor"`

          default: api_actor

        - `api_key_id: string`

        - `ip_address: string`

        - `user_agent: string`

      - `UserActor object`

        - `type: optional "user_actor"`

          default: user_actor

        - `email_address: string`

          format: email

        - `ip_address: string`

        - `user_agent: string`

        - `user_id: string`

      - `UnauthenticatedUserActor object`

        - `type: optional "unauthenticated_user_actor"`

          default: unauthenticated_user_actor

        - `ip_address: string`

        - `user_agent: string`

        - `unauthenticated_email_address: optional string or null`

          format: email

      - `AnthropicActor object`

        - `type: optional "anthropic_actor"`

          default: anthropic_actor

        - `email_address: optional string or null`

          format: email

      - `SystemActor object`

        Automated background processing performed by Anthropic systems, acting
        without a user or customer credential.

        - `type: optional "system_actor"`

          default: system_actor

        - `service: optional string or null`

          Name of the automated process that performed the action, when known.

      - `AgentActor object`

        An agent acting under its own identity rather than a user's.

        - `type: optional "agent_actor"`

          default: agent_actor

        - `agent_id: string`

          The agent's ID, such as "cagt_01HX...".

      - `AdminAPIKeyActor object`

        - `type: optional "admin_api_key_actor"`

          default: admin_api_key_actor

        - `admin_api_key_id: string`

        - `ip_address: string`

        - `user_agent: string`

      - `ServiceAccountActor object`

        - `type: optional "service_account_actor"`

          default: service_account_actor

        - `ip_address: string`

        - `service_account_id: string`

        - `user_agent: string`

      - `ScimDirectorySyncActor object`

        - `type: optional "scim_directory_sync_actor"`

          default: scim_directory_sync_actor

        - `directory_id: string`

        - `workos_event_id: string`

        - `idp_connection_type: optional string or null`

      - `FederatedIdentityActor object`

        A federated external workload authenticated via a verified OIDC token.

        Carries the verified issuer, subject, and audience claims from the
        presented JWT.

        - `type: optional "federated_identity_actor"`

          default: federated_identity_actor

        - `issuer: string`

        - `subject: string`

        - `audience: optional array of string`

        - `ip_address: optional string or null`

        - `user_agent: optional string or null`

      - `FederatedActor object`

        An external identity asserted by a trusted provider — a cloud-provider
        gateway or a customer-registered federation issuer — acting without an
        Anthropic-provisioned account or service account.

        - `type: optional "federated_actor"`

          default: federated_actor

        - `provider: Aws or Azure or Gcp or Oidc`

          - `Aws object`

            Asserting party: the AWS account the organization is bound to.

            - `type: optional "aws"`

              default: aws

            - `account_id: string`

            - `signed_principal: string`

              The AWS-signed ARN of the IAM principal that requested the token.

          - `Azure object`

            Asserting party: the Azure subscription the organization is bound to.

            - `type: optional "azure"`

              default: azure

            - `subscription_id: string`

          - `Gcp object`

            Asserting party: the GCP project the organization is bound to.

            - `type: optional "gcp"`

              default: gcp

            - `project_number: string`

          - `Oidc object`

            Asserting party: a customer-registered OIDC federation issuer.

            - `type: optional "oidc"`

              default: oidc

            - `issuer: optional string or null`

              The federation issuer's URL. Null when the presented credential failed verification.

        - `ip_address: optional string or null`

        - `subject: optional string or null`

          The provider's verified identifier for the caller; its form depends on the provider.

        - `user_agent: optional string or null`

      - `AttestedDeviceActor object`

        An attested mobile device authenticated via Apple App Attest.

        - `type: optional "attested_device_actor"`

          default: attested_device_actor

        - `external_client_id: string`

        - `kid_hash: string`

        - `ip_address: optional string or null`

        - `user_agent: optional string or null`

    - `jti: string`

      The minted key's unique identifier (its JWT `jti` claim), which can be used to revoke the key later.

    - `runner_pool_id: string`

      The runner pool the key was minted for, e.g. "ccpool_01HX...".

    - `id: optional string`

      Unique identifier for the activity, e.g. "activity_abcd1234".

    - `created_at: optional string`

      When this activity occurred.

      format: date-time

    - `expires_at: optional string or null`

      When the minted key expires.

      format: date-time

    - `organization_id: optional string or null`

      ID of the organization this activity is associated with.

    - `organization_uuid: optional string or null`

      Organization UUID where the activity occurred. Null when the activity is not tied to an organization (for example, login and logout events or calls to the Compliance API).
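
    Because the key is never recorded, `jti` and `expires_at` are the fields available for tracking it. A minimal sketch of an expiry check follows. The schema does not say what a null or absent `expires_at` means, so the sketch assumes nothing and reports it as unknown; `proxyKeyState` and its return values are hypothetical.

    ```typescript
    // Only the fields this sketch needs.
    type ProxyKeyMinted = { jti: string; expires_at?: string | null };
    type KeyState = "expired" | "unexpired" | "unknown"; // hypothetical labels

    // Hypothetical helper: compare the recorded expiry with a reference time.
    function proxyKeyState(a: ProxyKeyMinted, now: Date): KeyState {
      // Assumption: a missing expiry is not evidence that the key never expires.
      if (a.expires_at == null) return "unknown";
      const expiresMs = Date.parse(a.expires_at); // NaN when the string is unparseable
      if (Number.isNaN(expiresMs)) return "unknown";
      return expiresMs <= now.getTime() ? "expired" : "unexpired";
    }
    ```

    An `unexpired` result does not show that the key still works, because the key may have been revoked after it was minted.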

  - `ClaudeCodeRunnerPoolSecretMinted object`

    A registration key for a self-hosted runner pool was minted. Runners present this key to join the pool. The key itself is never recorded.

    - `type: optional "claude_code_runner_pool_secret_minted"`

      default: claude_code_runner_pool_secret_minted

    - `actor: APIActor or UserActor or UnauthenticatedUserActor or 9 more`

      - `APIActor object`

        - `type: optional "api_actor"`

          default: api_actor

        - `api_key_id: string`

        - `ip_address: string`

        - `user_agent: string`

      - `UserActor object`

        - `type: optional "user_actor"`

          default: user_actor

        - `email_address: string`

          format: email

        - `ip_address: string`

        - `user_agent: string`

        - `user_id: string`

      - `UnauthenticatedUserActor object`

        - `type: optional "unauthenticated_user_actor"`

          default: unauthenticated_user_actor

        - `ip_address: string`

        - `user_agent: string`

        - `unauthenticated_email_address: optional string or null`

          format: email

      - `AnthropicActor object`

        - `type: optional "anthropic_actor"`

          default: anthropic_actor

        - `email_address: optional string or null`

          format: email

      - `SystemActor object`

        Automated background processing performed by Anthropic systems, acting
        without a user or customer credential.

        - `type: optional "system_actor"`

          default: system_actor

        - `service: optional string or null`

          Name of the automated process that performed the action, when known.

      - `AgentActor object`

        An agent acting under its own identity rather than a user's.

        - `type: optional "agent_actor"`

          default: agent_actor

        - `agent_id: string`

          The agent's ID, such as "cagt_01HX...".

      - `AdminAPIKeyActor object`

        - `type: optional "admin_api_key_actor"`

          default: admin_api_key_actor

        - `admin_api_key_id: string`

        - `ip_address: string`

        - `user_agent: string`

      - `ServiceAccountActor object`

        - `type: optional "service_account_actor"`

          default: service_account_actor

        - `ip_address: string`

        - `service_account_id: string`

        - `user_agent: string`

      - `ScimDirectorySyncActor object`

        - `type: optional "scim_directory_sync_actor"`

          default: scim_directory_sync_actor

        - `directory_id: string`

        - `workos_event_id: string`

        - `idp_connection_type: optional string or null`

      - `FederatedIdentityActor object`

        A federated external workload authenticated via a verified OIDC token.

        Carries the verified issuer, subject, and audience claims from the
        presented JWT.

        - `type: optional "federated_identity_actor"`

          default: federated_identity_actor

        - `issuer: string`

        - `subject: string`

        - `audience: optional array of string`

        - `ip_address: optional string or null`

        - `user_agent: optional string or null`

      - `FederatedActor object`

        An external identity asserted by a trusted provider — a cloud-provider
        gateway or a customer-registered federation issuer — acting without an
        Anthropic-provisioned account or service account.

        - `type: optional "federated_actor"`

          default: federated_actor

        - `provider: Aws or Azure or Gcp or Oidc`

          - `Aws object`

            Asserting party: the AWS account the organization is bound to.

            - `type: optional "aws"`

              default: aws

            - `account_id: string`

            - `signed_principal: string`

              The AWS-signed ARN of the IAM principal that requested the token.

          - `Azure object`

            Asserting party: the Azure subscription the organization is bound to.

            - `type: optional "azure"`

              default: azure

            - `subscription_id: string`

          - `Gcp object`

            Asserting party: the GCP project the organization is bound to.

            - `type: optional "gcp"`

              default: gcp

            - `project_number: string`

          - `Oidc object`

            Asserting party: a customer-registered OIDC federation issuer.

            - `type: optional "oidc"`

              default: oidc

            - `issuer: optional string or null`

              The federation issuer's URL. Null when the presented credential failed verification.

        - `ip_address: optional string or null`

        - `subject: optional string or null`

          The provider's verified identifier for the caller; its form depends on the provider.

        - `user_agent: optional string or null`

      - `AttestedDeviceActor object`

        An attested mobile device authenticated via Apple App Attest.

        - `type: optional "attested_device_actor"`

          default: attested_device_actor

        - `external_client_id: string`

        - `kid_hash: string`

        - `ip_address: optional string or null`

        - `user_agent: optional string or null`

    - `jti: string`

      The minted key's unique identifier (its JWT `jti` claim), which can be used to revoke the key later.

    - `runner_pool_id: string`

      The runner pool the key was minted for, e.g. "ccpool_01HX...".

    - `id: optional string`

      Unique identifier for the activity, e.g. "activity_abcd1234".

    - `created_at: optional string`

      When this activity occurred.

      format: date-time

    - `expires_at: optional string or null`

      When the minted key expires.

      format: date-time

    - `label: optional string or null`

      The label the key was minted with. The key minted automatically when a pool is created carries the label "Initial key".

    - `organization_id: optional string or null`

      ID of the organization this activity is associated with.

    - `organization_uuid: optional string or null`

      Organization UUID where the activity occurred. Null when the activity is not tied to an organization (for example, login and logout events or calls to the Compliance API).
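
    The key minted automatically when a pool is created carries the label "Initial key". The sketch below skips keys with that label and groups the remaining `jti` values by pool. The `additionalKeysByPool` helper is hypothetical.

    ```typescript
    // Only the fields this sketch reads.
    type SecretMinted = { jti: string; runner_pool_id: string; label?: string | null };

    // Hypothetical helper: map each pool ID to the jti values of its keys not labeled "Initial key".
    function additionalKeysByPool(activities: SecretMinted[]): Record<string, string[]> {
      const byPool: Record<string, string[]> = {};
      for (const a of activities) {
        // The automatically minted key carries this label.
        if (a.label === "Initial key") continue;
        if (byPool[a.runner_pool_id] === undefined) byPool[a.runner_pool_id] = [];
        byPool[a.runner_pool_id].push(a.jti);
      }
      return byPool;
    }
    ```

    Keys with a null or absent `label` are kept, since only an exact match is skipped.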

  - `ClaudeCodeRunnerPoolSessionQueueUpdated object`

    An administrator changed a session's state in its self-hosted runner pool's queue by requeuing it onto a different runner, dismissing it from the queue, or re-admitting it for another runner provisioning attempt.

    - `type: optional "claude_code_runner_pool_session_queue_updated"`

      default: claude_code_runner_pool_session_queue_updated

    - `action: "dismissed" or "provisioning_retried" or "requeued" or "unspecified"`

      What changed about the session's queue state.

      - `"dismissed"`

      - `"provisioning_retried"`

      - `"requeued"`

      - `"unspecified"`

    - `actor: APIActor or UserActor or UnauthenticatedUserActor or 9 more`

      - `APIActor object`

        - `type: optional "api_actor"`

          default: api_actor

        - `api_key_id: string`

        - `ip_address: string`

        - `user_agent: string`

      - `UserActor object`

        - `type: optional "user_actor"`

          default: user_actor

        - `email_address: string`

          format: email

        - `ip_address: string`

        - `user_agent: string`

        - `user_id: string`

      - `UnauthenticatedUserActor object`

        - `type: optional "unauthenticated_user_actor"`

          default: unauthenticated_user_actor

        - `ip_address: string`

        - `user_agent: string`

        - `unauthenticated_email_address: optional string or null`

          format: email

      - `AnthropicActor object`

        - `type: optional "anthropic_actor"`

          default: anthropic_actor

        - `email_address: optional string or null`

          format: email

      - `SystemActor object`

        Automated background processing performed by Anthropic systems, acting
        without a user or customer credential.

        - `type: optional "system_actor"`

          default: system_actor

        - `service: optional string or null`

          Name of the automated process that performed the action, when known.

      - `AgentActor object`

        An agent acting under its own identity rather than a user's.

        - `type: optional "agent_actor"`

          default: agent_actor

        - `agent_id: string`

          The agent's ID, such as "cagt_01HX...".

      - `AdminAPIKeyActor object`

        - `type: optional "admin_api_key_actor"`

          default: admin_api_key_actor

        - `admin_api_key_id: string`

        - `ip_address: string`

        - `user_agent: string`

      - `ServiceAccountActor object`

        - `type: optional "service_account_actor"`

          default: service_account_actor

        - `ip_address: string`

        - `service_account_id: string`

        - `user_agent: string`

      - `ScimDirectorySyncActor object`

        - `type: optional "scim_directory_sync_actor"`

          default: scim_directory_sync_actor

        - `directory_id: string`

        - `workos_event_id: string`

        - `idp_connection_type: optional string or null`

      - `FederatedIdentityActor object`

        A federated external workload authenticated via a verified OIDC token.

        Carries the verified issuer, subject, and audience claims from the
        presented JWT.

        - `type: optional "federated_identity_actor"`

          default: federated_identity_actor

        - `issuer: string`

        - `subject: string`

        - `audience: optional array of string`

        - `ip_address: optional string or null`

        - `user_agent: optional string or null`

      - `FederatedActor object`

        An external identity asserted by a trusted provider — a cloud-provider
        gateway or a customer-registered federation issuer — acting without an
        Anthropic-provisioned account or service account.

        - `type: optional "federated_actor"`

          default: federated_actor

        - `provider: Aws or Azure or Gcp or Oidc`

          - `Aws object`

            Asserting party: the AWS account the organization is bound to.

            - `type: optional "aws"`

              default: aws

            - `account_id: string`

            - `signed_principal: string`

              The AWS-signed ARN of the IAM principal that requested the token.

          - `Azure object`

            Asserting party: the Azure subscription the organization is bound to.

            - `type: optional "azure"`

              default: azure

            - `subscription_id: string`

          - `Gcp object`

            Asserting party: the GCP project the organization is bound to.

            - `type: optional "gcp"`

              default: gcp

            - `project_number: string`

          - `Oidc object`

            Asserting party: a customer-registered OIDC federation issuer.

            - `type: optional "oidc"`

              default: oidc

            - `issuer: optional string or null`

              The federation issuer's URL. Null when the presented credential failed verification.

        - `ip_address: optional string or null`

        - `subject: optional string or null`

          The provider's verified identifier for the caller; its form depends on the provider.

        - `user_agent: optional string or null`

      - `AttestedDeviceActor object`

        An attested mobile device authenticated via Apple App Attest.

        - `type: optional "attested_device_actor"`

          default: attested_device_actor

        - `external_client_id: string`

        - `kid_hash: string`

        - `ip_address: optional string or null`

        - `user_agent: optional string or null`

    - `session_id: string`

      The session whose queue state changed, e.g. "cse_01HX...".

    - `id: optional string`

      Unique identifier for the activity, e.g. "activity_abcd1234".

    - `created_at: optional string`

      When this activity occurred.

      format: date-time

    - `excluded_runner_id: optional string or null`

      When `action` is "requeued", the runner the session was moved off, e.g. "ccrunner_01HX...".

    - `organization_id: optional string or null`

      ID of the organization this activity is associated with.

    - `organization_uuid: optional string or null`

      Organization UUID where the activity occurred. Null when the activity is not tied to an organization (for example, login and logout events or calls to the Compliance API).

    - `runner_pool_id: optional string or null`

      The runner pool whose queue the session is in, when known, e.g. "ccpool_01HX...".
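
    `action` determines which other fields are meaningful: `excluded_runner_id` applies to "requeued". The sketch below handles all four values. It assumes "provisioning_retried" corresponds to re-admitting a session for another provisioning attempt; the `describeQueueChange` helper and its wording are hypothetical.

    ```typescript
    // Only the fields this sketch reads.
    type SessionQueueUpdated = {
      action: "dismissed" | "provisioning_retried" | "requeued" | "unspecified";
      session_id: string;
      excluded_runner_id?: string | null;
    };

    // Hypothetical helper: one audit line per queue change.
    function describeQueueChange(a: SessionQueueUpdated): string {
      switch (a.action) {
        case "requeued":
          // The field is optional and nullable, so check it before use.
          return a.excluded_runner_id != null
            ? `${a.session_id} requeued off ${a.excluded_runner_id}`
            : `${a.session_id} requeued`;
        case "dismissed":
          return `${a.session_id} dismissed from the queue`;
        case "provisioning_retried":
          // Assumption: this value marks a re-admission for provisioning.
          return `${a.session_id} re-admitted for provisioning`;
        default:
          // Covers "unspecified" and any value this sketch does not recognize.
          return `${a.session_id} queue state changed`;
      }
    }
    ```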

  - `ClaudeCodeRunnerPoolUpdated object`

    A self-hosted runner pool's settings were updated.

    - `type: optional "claude_code_runner_pool_updated"`

      default: claude_code_runner_pool_updated

    - `actor: APIActor or UserActor or UnauthenticatedUserActor or 9 more`

      - `APIActor object`

        - `type: optional "api_actor"`

          default: api_actor

        - `api_key_id: string`

        - `ip_address: string`

        - `user_agent: string`

      - `UserActor object`

        - `type: optional "user_actor"`

          default: user_actor

        - `email_address: string`

          format: email

        - `ip_address: string`

        - `user_agent: string`

        - `user_id: string`

      - `UnauthenticatedUserActor object`

        - `type: optional "unauthenticated_user_actor"`

          default: unauthenticated_user_actor

        - `ip_address: string`

        - `user_agent: string`

        - `unauthenticated_email_address: optional string or null`

          format: email

      - `AnthropicActor object`

        - `type: optional "anthropic_actor"`

          default: anthropic_actor

        - `email_address: optional string or null`

          format: email

      - `SystemActor object`

        Automated background processing performed by Anthropic systems, acting
        without a user or customer credential.

        - `type: optional "system_actor"`

          default: system_actor

        - `service: optional string or null`

          Name of the automated process that performed the action, when known.

      - `AgentActor object`

        An agent acting under its own identity rather than a user's.

        - `type: optional "agent_actor"`

          default: agent_actor

        - `agent_id: string`

          The agent's ID, such as "cagt_01HX...".

      - `AdminAPIKeyActor object`

        - `type: optional "admin_api_key_actor"`

          default: admin_api_key_actor

        - `admin_api_key_id: string`

        - `ip_address: string`

        - `user_agent: string`

      - `ServiceAccountActor object`

        - `type: optional "service_account_actor"`

          default: service_account_actor

        - `ip_address: string`

        - `service_account_id: string`

        - `user_agent: string`

      - `ScimDirectorySyncActor object`

        - `type: optional "scim_directory_sync_actor"`

          default: scim_directory_sync_actor

        - `directory_id: string`

        - `workos_event_id: string`

        - `idp_connection_type: optional string or null`

      - `FederatedIdentityActor object`

        A federated external workload authenticated via a verified OIDC token.

        Carries the verified issuer, subject, and audience claims from the
        presented JWT.

        - `type: optional "federated_identity_actor"`

          default: federated_identity_actor

        - `issuer: string`

        - `subject: string`

        - `audience: optional array of string`

        - `ip_address: optional string or null`

        - `user_agent: optional string or null`

      - `FederatedActor object`

        An external identity asserted by a trusted provider — a cloud-provider
        gateway or a customer-registered federation issuer — acting without an
        Anthropic-provisioned account or service account.

        - `type: optional "federated_actor"`

          default: federated_actor

        - `provider: Aws or Azure or Gcp or Oidc`

          - `Aws object`

            Asserting party: the AWS account the organization is bound to.

            - `type: optional "aws"`

              default: aws

            - `account_id: string`

            - `signed_principal: string`

              The AWS-signed ARN of the IAM principal that requested the token.

          - `Azure object`

            Asserting party: the Azure subscription the organization is bound to.

            - `type: optional "azure"`

              default: azure

            - `subscription_id: string`

          - `Gcp object`

            Asserting party: the GCP project the organization is bound to.

            - `type: optional "gcp"`

              default: gcp

            - `project_number: string`

          - `Oidc object`

            Asserting party: a customer-registered OIDC federation issuer.

            - `type: optional "oidc"`

              default: oidc

            - `issuer: optional string or null`

              The federation issuer's URL. Null when the presented credential failed verification.

        - `ip_address: optional string or null`

        - `subject: optional string or null`

          The provider's verified identifier for the caller; its form depends on the provider.

        - `user_agent: optional string or null`

      - `AttestedDeviceActor object`

        An attested mobile device authenticated via Apple App Attest.

        - `type: optional "attested_device_actor"`

          default: attested_device_actor

        - `external_client_id: string`

        - `kid_hash: string`

        - `ip_address: optional string or null`

        - `user_agent: optional string or null`

    - `display_name: string`

      The pool's display name after the update.

    - `runner_pool_id: string`

      The runner pool that was updated, e.g. "ccpool_01HX...".

    - `id: optional string`

      Unique identifier for the activity, e.g. "activity_abcd1234".

    - `created_at: optional string`

      When this activity occurred.

      format: date-time

    - `organization_id: optional string or null`

      ID of the organization this activity is associated with.

    - `organization_uuid: optional string or null`

      Organization UUID where the activity occurred. Null when the activity is not tied to an organization (for example, login and logout events or calls to the Compliance API).

    - `previous_display_name: optional string or null`

      The pool's display name before the update. Absent when the name was unchanged or the previous value was unavailable.
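
    Because a missing `previous_display_name` can mean either "name unchanged" or "previous value unavailable", it does not prove the pool kept its name. A minimal sketch of handling both cases; the trimmed-down interface, the `describePoolUpdate` helper, its wording, and the sample values are hypothetical.

    ```typescript
    // Assumption: only the fields this sketch reads are modeled.
    interface RunnerPoolUpdated {
      runner_pool_id: string;
      display_name: string;
      previous_display_name?: string | null;
    }

    // Hypothetical helper: reports a rename only when the old name is known.
    function describePoolUpdate(activity: RunnerPoolUpdated): string {
      const before = activity.previous_display_name;
      if (before == null) {
        // Ambiguous case: avoid claiming that the name was unchanged.
        return `${activity.runner_pool_id} updated (name: ${activity.display_name})`;
      }
      return `${activity.runner_pool_id} renamed from ${before} to ${activity.display_name}`;
    }

    // Hypothetical sample values.
    console.log(
      describePoolUpdate({
        runner_pool_id: "ccpool_x",
        display_name: "build",
        previous_display_name: "ci",
      }),
    ); // ccpool_x renamed from ci to build
    ```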

  - `ClaudeCodeSecurityCenterConfigUpdated object`

    Claude Code Security Center scanning was enabled or disabled for an organization.

    - `type: optional "claude_code_security_center_config_updated"`

      default: claude_code_security_center_config_updated

    - `actor: APIActor or UserActor or UnauthenticatedUserActor or 9 more`

      - `APIActor object`

        - `type: optional "api_actor"`

          default: api_actor

        - `api_key_id: string`

        - `ip_address: string`

        - `user_agent: string`

      - `UserActor object`

        - `type: optional "user_actor"`

          default: user_actor

        - `email_address: string`

          format: email

        - `ip_address: string`

        - `user_agent: string`

        - `user_id: string`

      - `UnauthenticatedUserActor object`

        - `type: optional "unauthenticated_user_actor"`

          default: unauthenticated_user_actor

        - `ip_address: string`

        - `user_agent: string`

        - `unauthenticated_email_address: optional string or null`

          format: email

      - `AnthropicActor object`

        - `type: optional "anthropic_actor"`

          default: anthropic_actor

        - `email_address: optional string or null`

          format: email

      - `SystemActor object`

        Automated background processing performed by Anthropic systems, acting
        without a user or customer credential.

        - `type: optional "system_actor"`

          default: system_actor

        - `service: optional string or null`

          Name of the automated process that performed the action, when known.

      - `AgentActor object`

        An agent acting under its own identity rather than a user's.

        - `type: optional "agent_actor"`

          default: agent_actor

        - `agent_id: string`

          The agent's ID, such as "cagt_01HX...".

      - `AdminAPIKeyActor object`

        - `type: optional "admin_api_key_actor"`

          default: admin_api_key_actor

        - `admin_api_key_id: string`

        - `ip_address: string`

        - `user_agent: string`

      - `ServiceAccountActor object`

        - `type: optional "service_account_actor"`

          default: service_account_actor

        - `ip_address: string`

        - `service_account_id: string`

        - `user_agent: string`

      - `ScimDirectorySyncActor object`

        - `type: optional "scim_directory_sync_actor"`

          default: scim_directory_sync_actor

        - `directory_id: string`

        - `workos_event_id: string`

        - `idp_connection_type: optional string or null`

      - `FederatedIdentityActor object`

        A federated external workload authenticated via a verified OIDC token.

        Carries the verified issuer, subject, and audience claims from the
        presented JWT.

        - `type: optional "federated_identity_actor"`

          default: federated_identity_actor

        - `issuer: string`

        - `subject: string`

        - `audience: optional array of string`

        - `ip_address: optional string or null`

        - `user_agent: optional string or null`

      - `FederatedActor object`

        An external identity asserted by a trusted provider — a cloud-provider
        gateway or a customer-registered federation issuer — acting without an
        Anthropic-provisioned account or service account.

        - `type: optional "federated_actor"`

          default: federated_actor

        - `provider: Aws or Azure or Gcp or Oidc`

          - `Aws object`

            Asserting party: the AWS account the organization is bound to.

            - `type: optional "aws"`

              default: aws

            - `account_id: string`

            - `signed_principal: string`

              The AWS-signed ARN of the IAM principal that requested the token.

          - `Azure object`

            Asserting party: the Azure subscription the organization is bound to.

            - `type: optional "azure"`

              default: azure

            - `subscription_id: string`

          - `Gcp object`

            Asserting party: the GCP project the organization is bound to.

            - `type: optional "gcp"`

              default: gcp

            - `project_number: string`

          - `Oidc object`

            Asserting party: a customer-registered OIDC federation issuer.

            - `type: optional "oidc"`

              default: oidc

            - `issuer: optional string or null`

              The federation issuer's URL. Null when the presented credential failed verification.

        - `ip_address: optional string or null`

        - `subject: optional string or null`

          The provider's verified identifier for the caller; its form depends on the provider.

        - `user_agent: optional string or null`

      - `AttestedDeviceActor object`

        An attested mobile device authenticated via Apple App Attest.

        - `type: optional "attested_device_actor"`

          default: attested_device_actor

        - `external_client_id: string`

        - `kid_hash: string`

        - `ip_address: optional string or null`

        - `user_agent: optional string or null`

    - `enabled: boolean`

      Whether Security Center is now enabled.

    - `id: optional string`

      Unique identifier for the activity, e.g. "activity_abcd1234".

    - `created_at: optional string`

      When this activity occurred.

      format: date-time

    - `environment_id: optional string or null`

      ID of the environment used for security scanning.

    - `organization_id: optional string or null`

      ID of the organization this activity is associated with.

    - `organization_uuid: optional string or null`

      Organization UUID where the activity occurred. Null when the activity is not tied to an organization (for example, login and logout events or calls to the Compliance API).
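
    Since `enabled` records the state after each change, the newest activity per organization indicates the last recorded setting. A minimal sketch that compares `created_at` values instead of assuming any feed order; the trimmed-down interface, the `latestScanningState` helper, and the sample IDs are hypothetical.

    ```typescript
    // Assumption: only the fields this sketch reads are modeled.
    interface SecurityCenterConfigUpdated {
      enabled: boolean;
      created_at?: string;
      organization_id?: string | null;
    }

    // Hypothetical helper: maps each organization ID to its newest `enabled` value.
    function latestScanningState(
      items: SecurityCenterConfigUpdated[],
    ): Record<string, boolean> {
      const newestTime: Record<string, number> = {};
      const state: Record<string, boolean> = {};
      for (const item of items) {
        // Both fields are optional; skip entries that cannot be ordered or attributed.
        if (!item.created_at || !item.organization_id) continue;
        const time = Date.parse(item.created_at);
        const seen = newestTime[item.organization_id];
        if (seen === undefined || time > seen) {
          newestTime[item.organization_id] = time;
          state[item.organization_id] = item.enabled;
        }
      }
      return state;
    }

    // Hypothetical sample data, deliberately listed newest first.
    const configSample: SecurityCenterConfigUpdated[] = [
      { enabled: false, created_at: "2025-02-01T00:00:00Z", organization_id: "org_a" },
      { enabled: true, created_at: "2025-01-01T00:00:00Z", organization_id: "org_a" },
    ];
    console.log(latestScanningState(configSample)["org_a"]); // false
    ```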

  - `ClaudeCodeSecurityScanCancelled object`

    In-flight Claude Code Security scans were cancelled for a project.

    - `type: optional "claude_code_security_scan_cancelled"`

      default: claude_code_security_scan_cancelled

    - `actor: APIActor or UserActor or UnauthenticatedUserActor or 9 more`

      - `APIActor object`

        - `type: optional "api_actor"`

          default: api_actor

        - `api_key_id: string`

        - `ip_address: string`

        - `user_agent: string`

      - `UserActor object`

        - `type: optional "user_actor"`

          default: user_actor

        - `email_address: string`

          format: email

        - `ip_address: string`

        - `user_agent: string`

        - `user_id: string`

      - `UnauthenticatedUserActor object`

        - `type: optional "unauthenticated_user_actor"`

          default: unauthenticated_user_actor

        - `ip_address: string`

        - `user_agent: string`

        - `unauthenticated_email_address: optional string or null`

          format: email

      - `AnthropicActor object`

        - `type: optional "anthropic_actor"`

          default: anthropic_actor

        - `email_address: optional string or null`

          format: email

      - `SystemActor object`

        Automated background processing performed by Anthropic systems, acting
        without a user or customer credential.

        - `type: optional "system_actor"`

          default: system_actor

        - `service: optional string or null`

          Name of the automated process that performed the action, when known.

      - `AgentActor object`

        An agent acting under its own identity rather than a user's.

        - `type: optional "agent_actor"`

          default: agent_actor

        - `agent_id: string`

          The agent's ID, such as "cagt_01HX...".

      - `AdminAPIKeyActor object`

        - `type: optional "admin_api_key_actor"`

          default: admin_api_key_actor

        - `admin_api_key_id: string`

        - `ip_address: string`

        - `user_agent: string`

      - `ServiceAccountActor object`

        - `type: optional "service_account_actor"`

          default: service_account_actor

        - `ip_address: string`

        - `service_account_id: string`

        - `user_agent: string`

      - `ScimDirectorySyncActor object`

        - `type: optional "scim_directory_sync_actor"`

          default: scim_directory_sync_actor

        - `directory_id: string`

        - `workos_event_id: string`

        - `idp_connection_type: optional string or null`

      - `FederatedIdentityActor object`

        A federated external workload authenticated via a verified OIDC token.

        Carries the verified issuer, subject, and audience claims from the
        presented JWT.

        - `type: optional "federated_identity_actor"`

          default: federated_identity_actor

        - `issuer: string`

        - `subject: string`

        - `audience: optional array of string`

        - `ip_address: optional string or null`

        - `user_agent: optional string or null`

      - `FederatedActor object`

        An external identity asserted by a trusted provider — a cloud-provider
        gateway or a customer-registered federation issuer — acting without an
        Anthropic-provisioned account or service account.

        - `type: optional "federated_actor"`

          default: federated_actor

        - `provider: Aws or Azure or Gcp or Oidc`

          - `Aws object`

            Asserting party: the AWS account the organization is bound to.

            - `type: optional "aws"`

              default: aws

            - `account_id: string`

            - `signed_principal: string`

              The AWS-signed ARN of the IAM principal that requested the token.

          - `Azure object`

            Asserting party: the Azure subscription the organization is bound to.

            - `type: optional "azure"`

              default: azure

            - `subscription_id: string`

          - `Gcp object`

            Asserting party: the GCP project the organization is bound to.

            - `type: optional "gcp"`

              default: gcp

            - `project_number: string`

          - `Oidc object`

            Asserting party: a customer-registered OIDC federation issuer.

            - `type: optional "oidc"`

              default: oidc

            - `issuer: optional string or null`

              The federation issuer's URL. Null when the presented credential failed verification.

        - `ip_address: optional string or null`

        - `subject: optional string or null`

          The provider's verified identifier for the caller; its form depends on the provider.

        - `user_agent: optional string or null`

      - `AttestedDeviceActor object`

        An attested mobile device authenticated via Apple App Attest.

        - `type: optional "attested_device_actor"`

          default: attested_device_actor

        - `external_client_id: string`

        - `kid_hash: string`

        - `ip_address: optional string or null`

        - `user_agent: optional string or null`

    - `scan_project_id: string`

      Tagged ID of the scan project.

    - `scans_cancelled: number`

    - `id: optional string`

      Unique identifier for the activity, e.g. "activity_abcd1234".

    - `created_at: optional string`

      When this activity occurred.

      format: date-time

    - `organization_id: optional string or null`

      ID of the organization this activity is associated with.

    - `organization_uuid: optional string or null`

      Organization UUID where the activity occurred. Null when the activity is not tied to an organization (for example, login and logout events or calls to the Compliance API).
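
    A minimal sketch of requesting only this activity type and totaling `scans_cancelled` per project. It assumes the `type` string is the value accepted by `activity_types[]`; the two helpers and the sample IDs are hypothetical, and authentication and paging are omitted.

    ```typescript
    // Hypothetical helper: builds the request path with repeated activity_types[] values.
    // Assumption: filter values match the activity `type` strings.
    function activitiesPath(types: string[]): string {
      const params = new URLSearchParams();
      for (const t of types) params.append("activity_types[]", t);
      return `/v1/compliance/activities?${params.toString()}`;
    }

    // Assumption: only the fields this sketch reads are modeled.
    interface ScanCancelled {
      scan_project_id: string;
      scans_cancelled: number;
    }

    // Hypothetical helper: sums cancelled scans for each project.
    function cancelledByProject(items: ScanCancelled[]): Record<string, number> {
      const totals: Record<string, number> = {};
      for (const item of items) {
        totals[item.scan_project_id] =
          (totals[item.scan_project_id] ?? 0) + item.scans_cancelled;
      }
      return totals;
    }

    console.log(activitiesPath(["claude_code_security_scan_cancelled"]));
    // Hypothetical sample data.
    console.log(
      cancelledByProject([
        { scan_project_id: "proj_a", scans_cancelled: 2 },
        { scan_project_id: "proj_a", scans_cancelled: 1 },
      ])["proj_a"],
    ); // 3
    ```

    `URLSearchParams` percent-encodes the brackets, so the parameter name appears as `activity_types%5B%5D` in the path.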

  - `ClaudeCodeSecurityScanCreated object`

    A Claude Code Security scan was started.

    - `type: optional "claude_code_security_scan_created"`

      default: claude_code_security_scan_created

    - `actor: APIActor or UserActor or UnauthenticatedUserActor or 9 more`

      - `APIActor object`

        - `type: optional "api_actor"`

          default: api_actor

        - `api_key_id: string`

        - `ip_address: string`

        - `user_agent: string`

      - `UserActor object`

        - `type: optional "user_actor"`

          default: user_actor

        - `email_address: string`

          format: email

        - `ip_address: string`

        - `user_agent: string`

        - `user_id: string`

      - `UnauthenticatedUserActor object`

        - `type: optional "unauthenticated_user_actor"`

          default: unauthenticated_user_actor

        - `ip_address: string`

        - `user_agent: string`

        - `unauthenticated_email_address: optional string or null`

          format: email

      - `AnthropicActor object`

        - `type: optional "anthropic_actor"`

          default: anthropic_actor

        - `email_address: optional string or null`

          format: email

      - `SystemActor object`

        Automated background processing performed by Anthropic systems, acting
        without a user or customer credential.

        - `type: optional "system_actor"`

          default: system_actor

        - `service: optional string or null`

          Name of the automated process that performed the action, when known.

      - `AgentActor object`

        An agent acting under its own identity rather than a user's.

        - `type: optional "agent_actor"`

          default: agent_actor

        - `agent_id: string`

          The agent's ID, such as "cagt_01HX...".

      - `AdminAPIKeyActor object`

        - `type: optional "admin_api_key_actor"`

          default: admin_api_key_actor

        - `admin_api_key_id: string`

        - `ip_address: string`

        - `user_agent: string`

      - `ServiceAccountActor object`

        - `type: optional "service_account_actor"`

          default: service_account_actor

        - `ip_address: string`

        - `service_account_id: string`

        - `user_agent: string`

      - `ScimDirectorySyncActor object`

        - `type: optional "scim_directory_sync_actor"`

          default: scim_directory_sync_actor

        - `directory_id: string`

        - `workos_event_id: string`

        - `idp_connection_type: optional string or null`

      - `FederatedIdentityActor object`

        A federated external workload authenticated via a verified OIDC token.

        Carries the verified issuer, subject, and audience claims from the
        presented JWT.

        - `type: optional "federated_identity_actor"`

          default: federated_identity_actor

        - `issuer: string`

        - `subject: string`

        - `audience: optional array of string`

        - `ip_address: optional string or null`

        - `user_agent: optional string or null`

      - `FederatedActor object`

        An external identity asserted by a trusted provider — a cloud-provider
        gateway or a customer-registered federation issuer — acting without an
        Anthropic-provisioned account or service account.

        - `type: optional "federated_actor"`

          default: federated_actor

        - `provider: Aws or Azure or Gcp or Oidc`

          - `Aws object`

            Asserting party: the AWS account the organization is bound to.

            - `type: optional "aws"`

              default: aws

            - `account_id: string`

            - `signed_principal: string`

              The AWS-signed ARN of the IAM principal that requested the token.

          - `Azure object`

            Asserting party: the Azure subscription the organization is bound to.

            - `type: optional "azure"`

              default: azure

            - `subscription_id: string`

          - `Gcp object`

            Asserting party: the GCP project the organization is bound to.

            - `type: optional "gcp"`

              default: gcp

            - `project_number: string`

          - `Oidc object`

            Asserting party: a customer-registered OIDC federation issuer.

            - `type: optional "oidc"`

              default: oidc

            - `issuer: optional string or null`

              The federation issuer's URL. Null when the presented credential failed verification.

        - `ip_address: optional string or null`

        - `subject: optional string or null`

          The provider's verified identifier for the caller; its form depends on the provider.

        - `user_agent: optional string or null`

      - `AttestedDeviceActor object`

        An attested mobile device authenticated via Apple App Attest.

        - `type: optional "attested_device_actor"`

          default: attested_device_actor

        - `external_client_id: string`

        - `kid_hash: string`

        - `ip_address: optional string or null`

        - `user_agent: optional string or null`

    - `scan_id: string`

      Tagged ID of the created scan.

    - `scan_project_id: string`

      Tagged ID of the scan project the scan belongs to.

    - `id: optional string`

      Unique identifier for the activity, e.g. "activity_abcd1234".

    - `created_at: optional string`

      When this activity occurred.

      format: date-time

    - `organization_id: optional string or null`

      ID of the organization this activity is associated with.

    - `organization_uuid: optional string or null`

      Organization UUID where the activity occurred. Null when the activity is not tied to an organization (for example, login and logout events or calls to the Compliance API).
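
    To report who started a scan, a consumer can branch on `actor.type`, and on `provider.type` for federated actors. A minimal sketch covering four of the actor variants; the schema marks `type` optional, so each `switch` has a fallback, and the helpers, label formats, and sample values are hypothetical.

    ```typescript
    // `type` is optional in the schema, so each switch falls back when it is absent.
    type Provider =
      | { type?: "aws"; account_id: string; signed_principal: string }
      | { type?: "azure"; subscription_id: string }
      | { type?: "gcp"; project_number: string }
      | { type?: "oidc"; issuer?: string | null };

    // Only four actor variants, and only the fields read below, are modeled.
    type Actor =
      | { type?: "api_actor"; api_key_id: string }
      | { type?: "user_actor"; email_address: string }
      | { type?: "system_actor"; service?: string | null }
      | { type?: "federated_actor"; provider: Provider };

    // Hypothetical helper: labels the asserting party of a federated actor.
    function providerLabel(provider: Provider): string {
      switch (provider.type) {
        case "aws":
          return `aws:${provider.account_id}`;
        case "azure":
          return `azure:${provider.subscription_id}`;
        case "gcp":
          return `gcp:${provider.project_number}`;
        case "oidc":
          // issuer can be missing or null, e.g. when verification failed.
          return `oidc:${provider.issuer ?? "unknown"}`;
        default:
          return "unknown";
      }
    }

    // Hypothetical helper: produces a short display label for an actor.
    function actorLabel(actor: Actor): string {
      switch (actor.type) {
        case "api_actor":
          return `key:${actor.api_key_id}`;
        case "user_actor":
          return actor.email_address;
        case "system_actor":
          return `system:${actor.service ?? "unknown"}`;
        case "federated_actor":
          return providerLabel(actor.provider);
        default:
          return "unknown";
      }
    }

    // Hypothetical sample value.
    console.log(
      actorLabel({ type: "federated_actor", provider: { type: "gcp", project_number: "123" } }),
    ); // gcp:123
    ```

    The remaining actor variants can be added as further union members and `case` branches.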

  - `ClaudeCodeSecurityScanProjectMemberUpdated object`

    A person's access to a Claude Code Security scan project was granted, changed, or revoked.

    - `type: optional "claude_code_security_scan_project_member_updated"`

      default: claude_code_security_scan_project_member_updated

    - `action: "member_added" or "member_removed" or "member_role_changed" or "unspecified"`

      Whether the member was granted access, had their role changed, or had their access revoked. A member who becomes the scan project's owner, as recorded by a `claude_security_scan_project_ownership_transferred` entry, is also recorded as "member_removed" but keeps access as the owner.

      - `"member_added"`

      - `"member_removed"`

      - `"member_role_changed"`

      - `"unspecified"`

    - `actor: APIActor or UserActor or UnauthenticatedUserActor or 9 more`

      - `APIActor object`

        - `type: optional "api_actor"`

          default: api_actor

        - `api_key_id: string`

        - `ip_address: string`

        - `user_agent: string`

      - `UserActor object`

        - `type: optional "user_actor"`

          default: user_actor

        - `email_address: string`

          format: email

        - `ip_address: string`

        - `user_agent: string`

        - `user_id: string`

      - `UnauthenticatedUserActor object`

        - `type: optional "unauthenticated_user_actor"`

          default: unauthenticated_user_actor

        - `ip_address: string`

        - `user_agent: string`

        - `unauthenticated_email_address: optional string or null`

          format: email

      - `AnthropicActor object`

        - `type: optional "anthropic_actor"`

          default: anthropic_actor

        - `email_address: optional string or null`

          format: email

      - `SystemActor object`

        Automated background processing performed by Anthropic systems, acting
        without a user or customer credential.

        - `type: optional "system_actor"`

          default: system_actor

        - `service: optional string or null`

          Name of the automated process that performed the action, when known.

      - `AgentActor object`

        An agent acting under its own identity rather than a user's.

        - `type: optional "agent_actor"`

          default: agent_actor

        - `agent_id: string`

          The agent's ID, such as "cagt_01HX...".

      - `AdminAPIKeyActor object`

        - `type: optional "admin_api_key_actor"`

          default: admin_api_key_actor

        - `admin_api_key_id: string`

        - `ip_address: string`

        - `user_agent: string`

      - `ServiceAccountActor object`

        - `type: optional "service_account_actor"`

          default: service_account_actor

        - `ip_address: string`

        - `service_account_id: string`

        - `user_agent: string`

      - `ScimDirectorySyncActor object`

        - `type: optional "scim_directory_sync_actor"`

          default: scim_directory_sync_actor

        - `directory_id: string`

        - `workos_event_id: string`

        - `idp_connection_type: optional string or null`

      - `FederatedIdentityActor object`

        A federated external workload authenticated via a verified OIDC token.

        Carries the verified issuer, subject, and audience claims from the
        presented JWT.

        - `type: optional "federated_identity_actor"`

          default: federated_identity_actor

        - `issuer: string`

        - `subject: string`

        - `audience: optional array of string`

        - `ip_address: optional string or null`

        - `user_agent: optional string or null`

      - `FederatedActor object`

        An external identity asserted by a trusted provider — a cloud-provider
        gateway or a customer-registered federation issuer — acting without an
        Anthropic-provisioned account or service account.

        - `type: optional "federated_actor"`

          default: federated_actor

        - `provider: Aws or Azure or Gcp or Oidc`

          - `Aws object`

            Asserting party: the AWS account the organization is bound to.

            - `type: optional "aws"`

              default: aws

            - `account_id: string`

            - `signed_principal: string`

              The AWS-signed ARN of the IAM principal that requested the token.

          - `Azure object`

            Asserting party: the Azure subscription the organization is bound to.

            - `type: optional "azure"`

              default: azure

            - `subscription_id: string`

          - `Gcp object`

            Asserting party: the GCP project the organization is bound to.

            - `type: optional "gcp"`

              default: gcp

            - `project_number: string`

          - `Oidc object`

            Asserting party: a customer-registered OIDC federation issuer.

            - `type: optional "oidc"`

              default: oidc

            - `issuer: optional string or null`

              The federation issuer's URL. Null when the presented credential failed verification.

        - `ip_address: optional string or null`

        - `subject: optional string or null`

          The provider's verified identifier for the caller; its form depends on the provider.

        - `user_agent: optional string or null`

      - `AttestedDeviceActor object`

        An attested mobile device authenticated via Apple App Attest.

        - `type: optional "attested_device_actor"`

          default: attested_device_actor

        - `external_client_id: string`

        - `kid_hash: string`

        - `ip_address: optional string or null`

        - `user_agent: optional string or null`

    - `member_id: string`

      Tagged ID of the member whose access changed.

    - `scan_project_id: string`

      Tagged ID of the scan project.

    - `id: optional string`

      Unique identifier for the activity, e.g. "activity_abcd1234".

    - `access_via: optional "member" or "organization_admin" or "organization_capability" or 3 more or null`

      How the actor was authorized to make this change. Absent when no project relationship was involved (for example, an automated change); events recorded before this field was introduced omit it.

      - `"member"`

        An individually added member.

      - `"organization_admin"`

        An administrator of the organization's security scanning.

      - `"organization_capability"`

        One of the organization's all-projects capabilities, such as "Manage all projects", which apply to every project in their workspace.

      - `"organization_share"`

        The project is shared with the actor's organization.

      - `"owner"`

        The scan project's owner.

      - `"unspecified"`

    - `created_at: optional string`

      When this activity occurred.

      format: date-time

    - `organization_id: optional string or null`

      ID of the organization this activity is associated with.

    - `organization_uuid: optional string or null`

      Organization UUID where the activity occurred. Null when the activity is not tied to an organization (for example, login and logout events or calls to the Compliance API).

    - `role: optional string or null`

      Role granted to the member ("full", "view_triage", or "view"). Omitted for revocations.
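
    A "member_removed" entry does not always mean lost access, because a member promoted to owner is recorded the same way. A minimal sketch of replaying these entries for one project; it assumes the entries are sorted oldest first, that the caller already knows the current owner, and that the owner's ID is comparable with `member_id`. The `replayAccess` helper, the `ownerId` parameter, the "owner" and "unknown" labels, and the sample IDs are hypothetical.

    ```typescript
    // Assumption: only the fields this sketch reads are modeled.
    interface MemberUpdated {
      action: "member_added" | "member_removed" | "member_role_changed" | "unspecified";
      member_id: string;
      role?: string | null;
    }

    // Hypothetical helper. Assumptions: `items` belong to one project, are sorted
    // oldest first, and `ownerId` uses the same ID form as `member_id`.
    function replayAccess(items: MemberUpdated[], ownerId: string): Record<string, string> {
      const access: Record<string, string> = {};
      for (const item of items) {
        if (item.action === "member_added" || item.action === "member_role_changed") {
          access[item.member_id] = item.role ?? "unknown";
        } else if (item.action === "member_removed") {
          delete access[item.member_id];
        }
        // "unspecified" entries are ignored.
      }
      // The owner keeps access even if a "member_removed" entry was recorded for them.
      access[ownerId] = "owner";
      return access;
    }

    // Hypothetical sample data: member_a becomes the owner, member_b is revoked.
    const memberSample: MemberUpdated[] = [
      { action: "member_added", member_id: "member_a", role: "full" },
      { action: "member_added", member_id: "member_b", role: "view" },
      { action: "member_removed", member_id: "member_b" },
      { action: "member_removed", member_id: "member_a" },
    ];
    console.log(replayAccess(memberSample, "member_a"));
    ```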

  - `ClaudeCodeSecurityScanProjectUpdated object`

    A Claude Code Security scan project was created, archived, unarchived, or migrated to a new product experience; or a user paused or unpaused the project's scheduled scanning, lifted a billing pause on it, or changed the project's settings.

    - `type: optional "claude_code_security_scan_project_updated"`

      default: claude_code_security_scan_project_updated

    - `action: "archived" or "billing_pause_lifted" or "created" or 7 more`

      The state change applied to the scan project.

      - `"archived"`

      - `"billing_pause_lifted"`

      - `"created"`

      - `"migrated"`

      - `"paused"`

      - `"resumed"`

      - `"settings_updated"`

      - `"unarchived"`

      - `"unpaused"`

      - `"unspecified"`

    - `actor: APIActor or UserActor or UnauthenticatedUserActor or 9 more`

      - `APIActor object`

        - `type: optional "api_actor"`

          default: api_actor

        - `api_key_id: string`

        - `ip_address: string`

        - `user_agent: string`

      - `UserActor object`

        - `type: optional "user_actor"`

          default: user_actor

        - `email_address: string`

          format: email

        - `ip_address: string`

        - `user_agent: string`

        - `user_id: string`

      - `UnauthenticatedUserActor object`

        - `type: optional "unauthenticated_user_actor"`

          default: unauthenticated_user_actor

        - `ip_address: string`

        - `user_agent: string`

        - `unauthenticated_email_address: optional string or null`

          format: email

      - `AnthropicActor object`

        - `type: optional "anthropic_actor"`

          default: anthropic_actor

        - `email_address: optional string or null`

          format: email

      - `SystemActor object`

        Automated background processing performed by Anthropic systems, acting
        without a user or customer credential.

        - `type: optional "system_actor"`

          default: system_actor

        - `service: optional string or null`

          Name of the automated process that performed the action, when known.

      - `AgentActor object`

        An agent acting under its own identity rather than a user's.

        - `type: optional "agent_actor"`

          default: agent_actor

        - `agent_id: string`

          The agent's ID, such as "cagt_01HX...".

      - `AdminAPIKeyActor object`

        - `type: optional "admin_api_key_actor"`

          default: admin_api_key_actor

        - `admin_api_key_id: string`

        - `ip_address: string`

        - `user_agent: string`

      - `ServiceAccountActor object`

        - `type: optional "service_account_actor"`

          default: service_account_actor

        - `ip_address: string`

        - `service_account_id: string`

        - `user_agent: string`

      - `ScimDirectorySyncActor object`

        - `type: optional "scim_directory_sync_actor"`

          default: scim_directory_sync_actor

        - `directory_id: string`

        - `workos_event_id: string`

        - `idp_connection_type: optional string or null`

      - `FederatedIdentityActor object`

        A federated external workload authenticated via a verified OIDC token.

        Carries the verified issuer, subject, and audience claims from the
        presented JWT.

        - `type: optional "federated_identity_actor"`

          default: federated_identity_actor

        - `issuer: string`

        - `subject: string`

        - `audience: optional array of string`

        - `ip_address: optional string or null`

        - `user_agent: optional string or null`

      - `FederatedActor object`

        An external identity asserted by a trusted provider — a cloud-provider
        gateway or a customer-registered federation issuer — acting without an
        Anthropic-provisioned account or service account.

        - `type: optional "federated_actor"`

          default: federated_actor

        - `provider: Aws or Azure or Gcp or Oidc`

          - `Aws object`

            Asserting party: the AWS account the organization is bound to.

            - `type: optional "aws"`

              default: aws

            - `account_id: string`

            - `signed_principal: string`

              The AWS-signed ARN of the IAM principal that requested the token.

          - `Azure object`

            Asserting party: the Azure subscription the organization is bound to.

            - `type: optional "azure"`

              default: azure

            - `subscription_id: string`

          - `Gcp object`

            Asserting party: the GCP project the organization is bound to.

            - `type: optional "gcp"`

              default: gcp

            - `project_number: string`

          - `Oidc object`

            Asserting party: a customer-registered OIDC federation issuer.

            - `type: optional "oidc"`

              default: oidc

            - `issuer: optional string or null`

              The federation issuer's URL. Null when the presented credential failed verification.

        - `ip_address: optional string or null`

        - `subject: optional string or null`

          The provider's verified identifier for the caller; its form depends on the provider.

        - `user_agent: optional string or null`

      - `AttestedDeviceActor object`

        An attested mobile device authenticated via Apple App Attest.

        - `type: optional "attested_device_actor"`

          default: attested_device_actor

        - `external_client_id: string`

        - `kid_hash: string`

        - `ip_address: optional string or null`

        - `user_agent: optional string or null`

    - `scan_project_id: string`

      Tagged ID of the scan project.

    - `id: optional string`

      Unique identifier for the activity, e.g. "activity_abcd1234".

    - `access_via: optional "member" or "organization_admin" or "organization_capability" or 3 more or null`

      How the actor was authorized to make this change: "owner" (the scan project's owner), "member" (an individually added member), "organization_share" (the project is shared with the actor's organization), "organization_admin" (an administrator of the organization's security scanning), or "organization_capability" (one of the organization's all-projects capabilities, such as "Manage all projects", which apply to every project in their workspace). Absent when no project relationship was involved (the project's creation, or an automated change) and on events recorded before this field was introduced.

      - `"member"`

      - `"organization_admin"`

      - `"organization_capability"`

      - `"organization_share"`

      - `"owner"`

      - `"unspecified"`

    - `created_at: optional string`

      When this activity occurred.

      format: date-time

    - `organization_id: optional string or null`

      ID of the organization this activity is associated with.

    - `organization_uuid: optional string or null`

      Organization UUID where the activity occurred. Null when the activity is not tied to an organization (for example, login and logout events or calls to the Compliance API).

    - `updated_fields: optional array of string`

      The settings that changed, e.g. "scan_effort". Empty unless the action is "settings_updated".
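
    Because `updated_fields` is only populated for "settings_updated", a client might collect the changed settings per project as in this sketch. The `ScanProjectUpdated` type and `changedSettingsByProject` helper are hypothetical, and the input is assumed to be already filtered to this activity type.

    ```typescript
    // Hypothetical type: a subset of this activity's documented fields.
    interface ScanProjectUpdated {
      action: string;
      scan_project_id: string;
      updated_fields?: string[];
    }

    // Hypothetical helper: maps each project ID to its distinct changed settings.
    // Assumption: every input item is a scan project update activity.
    function changedSettingsByProject(
      activities: ScanProjectUpdated[],
    ): Record<string, string[]> {
      const result: Record<string, string[]> = {};
      for (const activity of activities) {
        // Other actions carry no changed settings.
        if (activity.action !== "settings_updated") continue;
        const id = activity.scan_project_id;
        const seen = result[id] ?? (result[id] = []);
        for (const field of activity.updated_fields ?? []) {
          // Keep each setting name once, in first-seen order.
          if (seen.indexOf(field) === -1) seen.push(field);
        }
      }
      return result;
    }
    ```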

  - `ClaudeCodeSecurityScanProjectVisibilityUpdated object`

    A Claude Code Security scan project was shared with the organization or made private.

    - `type: optional "claude_code_security_scan_project_visibility_updated"`

      default: claude_code_security_scan_project_visibility_updated

    - `action: "shared" or "unshared" or "unspecified"`

      Whether the project was shared with the organization or made private.

      - `"shared"`

      - `"unshared"`

      - `"unspecified"`

    - `actor: APIActor or UserActor or UnauthenticatedUserActor or 9 more`

      - `APIActor object`

        - `type: optional "api_actor"`

          default: api_actor

        - `api_key_id: string`

        - `ip_address: string`

        - `user_agent: string`

      - `UserActor object`

        - `type: optional "user_actor"`

          default: user_actor

        - `email_address: string`

          format: email

        - `ip_address: string`

        - `user_agent: string`

        - `user_id: string`

      - `UnauthenticatedUserActor object`

        - `type: optional "unauthenticated_user_actor"`

          default: unauthenticated_user_actor

        - `ip_address: string`

        - `user_agent: string`

        - `unauthenticated_email_address: optional string or null`

          format: email

      - `AnthropicActor object`

        - `type: optional "anthropic_actor"`

          default: anthropic_actor

        - `email_address: optional string or null`

          format: email

      - `SystemActor object`

        Automated background processing performed by Anthropic systems, acting
        without a user or customer credential.

        - `type: optional "system_actor"`

          default: system_actor

        - `service: optional string or null`

          Name of the automated process that performed the action, when known.

      - `AgentActor object`

        An agent acting under its own identity rather than a user's.

        - `type: optional "agent_actor"`

          default: agent_actor

        - `agent_id: string`

          The agent's ID, such as "cagt_01HX...".

      - `AdminAPIKeyActor object`

        - `type: optional "admin_api_key_actor"`

          default: admin_api_key_actor

        - `admin_api_key_id: string`

        - `ip_address: string`

        - `user_agent: string`

      - `ServiceAccountActor object`

        - `type: optional "service_account_actor"`

          default: service_account_actor

        - `ip_address: string`

        - `service_account_id: string`

        - `user_agent: string`

      - `ScimDirectorySyncActor object`

        - `type: optional "scim_directory_sync_actor"`

          default: scim_directory_sync_actor

        - `directory_id: string`

        - `workos_event_id: string`

        - `idp_connection_type: optional string or null`

      - `FederatedIdentityActor object`

        A federated external workload authenticated via a verified OIDC token.

        Carries the verified issuer, subject, and audience claims from the
        presented JWT.

        - `type: optional "federated_identity_actor"`

          default: federated_identity_actor

        - `issuer: string`

        - `subject: string`

        - `audience: optional array of string`

        - `ip_address: optional string or null`

        - `user_agent: optional string or null`

      - `FederatedActor object`

        An external identity asserted by a trusted provider — a cloud-provider
        gateway or a customer-registered federation issuer — acting without an
        Anthropic-provisioned account or service account.

        - `type: optional "federated_actor"`

          default: federated_actor

        - `provider: Aws or Azure or Gcp or Oidc`

          - `Aws object`

            Asserting party: the AWS account the organization is bound to.

            - `type: optional "aws"`

              default: aws

            - `account_id: string`

            - `signed_principal: string`

              The AWS-signed ARN of the IAM principal that requested the token.

          - `Azure object`

            Asserting party: the Azure subscription the organization is bound to.

            - `type: optional "azure"`

              default: azure

            - `subscription_id: string`

          - `Gcp object`

            Asserting party: the GCP project the organization is bound to.

            - `type: optional "gcp"`

              default: gcp

            - `project_number: string`

          - `Oidc object`

            Asserting party: a customer-registered OIDC federation issuer.

            - `type: optional "oidc"`

              default: oidc

            - `issuer: optional string or null`

              The federation issuer's URL. Null when the presented credential failed verification.

        - `ip_address: optional string or null`

        - `subject: optional string or null`

          The provider's verified identifier for the caller; its form depends on the provider.

        - `user_agent: optional string or null`

      - `AttestedDeviceActor object`

        An attested mobile device authenticated via Apple App Attest.

        - `type: optional "attested_device_actor"`

          default: attested_device_actor

        - `external_client_id: string`

        - `kid_hash: string`

        - `ip_address: optional string or null`

        - `user_agent: optional string or null`

    - `scan_project_id: string`

      Tagged ID of the scan project.

    - `id: optional string`

      Unique identifier for the activity, e.g. "activity_abcd1234".

    - `access_level: optional string or null`

      Access level granted to organization members ("read_only" or "full"). Set only when the project was shared.

    - `access_via: optional "member" or "organization_admin" or "organization_capability" or 3 more or null`

      How the actor was authorized to make this change: "owner" (the scan project's owner), "member" (an individually added member), "organization_share" (the project is shared with the actor's organization), "organization_admin" (an administrator of the organization's security scanning), or "organization_capability" (one of the organization's all-projects capabilities, such as "Manage all projects", which apply to every project in their workspace). Absent when no project relationship was involved (for example, an automated change) and on events recorded before this field was introduced.

      - `"member"`

      - `"organization_admin"`

      - `"organization_capability"`

      - `"organization_share"`

      - `"owner"`

      - `"unspecified"`

    - `created_at: optional string`

      When this activity occurred.

      format: date-time

    - `organization_id: optional string or null`

      ID of the organization this activity is associated with.

    - `organization_uuid: optional string or null`

      Organization UUID where the activity occurred. Null when the activity is not tied to an organization (for example, login and logout events or calls to the Compliance API).
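
    One way to use these activities is to replay them in time order to find each project's last recorded visibility. This sketch assumes `created_at` is parseable by `Date.parse` and skips activities without it; the `VisibilityUpdated` type, `latestVisibility` helper, and output labels are hypothetical.

    ```typescript
    // Hypothetical type: a subset of this activity's documented fields.
    interface VisibilityUpdated {
      action: "shared" | "unshared" | "unspecified";
      scan_project_id: string;
      access_level?: string | null;
      created_at?: string;
    }

    // Hypothetical helper: returns the last recorded visibility per project.
    function latestVisibility(
      activities: VisibilityUpdated[],
    ): Record<string, string> {
      // Assumption: created_at is parseable; undated activities are skipped.
      const ordered = activities
        .filter((a) => a.created_at !== undefined)
        .sort(
          (a, b) =>
            Date.parse(a.created_at as string) -
            Date.parse(b.created_at as string),
        );
      const visibility: Record<string, string> = {};
      for (const a of ordered) {
        if (a.action === "shared") {
          // access_level is only set when the project was shared.
          visibility[a.scan_project_id] = `shared:${a.access_level ?? "unknown"}`;
        } else if (a.action === "unshared") {
          visibility[a.scan_project_id] = "private";
        }
        // "unspecified" leaves the previous value unchanged.
      }
      return visibility;
    }
    ```

    The result reflects only the activities passed in, so fetch every page before relying on it.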

  - `ClaudeCodeSecurityScanRunUpdated object`

    A single Claude Code Security scan run was archived, unarchived, or resumed after a billing pause.

    - `type: optional "claude_code_security_scan_run_updated"`

      default: claude_code_security_scan_run_updated

    - `action: "archived" or "created" or "migrated" or 3 more`

      The state change applied to the scan run.

      - `"archived"`

      - `"created"`

      - `"migrated"`

      - `"resumed"`

      - `"unarchived"`

      - `"unspecified"`

    - `actor: APIActor or UserActor or UnauthenticatedUserActor or 9 more`

      - `APIActor object`

        - `type: optional "api_actor"`

          default: api_actor

        - `api_key_id: string`

        - `ip_address: string`

        - `user_agent: string`

      - `UserActor object`

        - `type: optional "user_actor"`

          default: user_actor

        - `email_address: string`

          format: email

        - `ip_address: string`

        - `user_agent: string`

        - `user_id: string`

      - `UnauthenticatedUserActor object`

        - `type: optional "unauthenticated_user_actor"`

          default: unauthenticated_user_actor

        - `ip_address: string`

        - `user_agent: string`

        - `unauthenticated_email_address: optional string or null`

          format: email

      - `AnthropicActor object`

        - `type: optional "anthropic_actor"`

          default: anthropic_actor

        - `email_address: optional string or null`

          format: email

      - `SystemActor object`

        Automated background processing performed by Anthropic systems, acting
        without a user or customer credential.

        - `type: optional "system_actor"`

          default: system_actor

        - `service: optional string or null`

          Name of the automated process that performed the action, when known.

      - `AgentActor object`

        An agent acting under its own identity rather than a user's.

        - `type: optional "agent_actor"`

          default: agent_actor

        - `agent_id: string`

          The agent's ID, such as "cagt_01HX...".

      - `AdminAPIKeyActor object`

        - `type: optional "admin_api_key_actor"`

          default: admin_api_key_actor

        - `admin_api_key_id: string`

        - `ip_address: string`

        - `user_agent: string`

      - `ServiceAccountActor object`

        - `type: optional "service_account_actor"`

          default: service_account_actor

        - `ip_address: string`

        - `service_account_id: string`

        - `user_agent: string`

      - `ScimDirectorySyncActor object`

        - `type: optional "scim_directory_sync_actor"`

          default: scim_directory_sync_actor

        - `directory_id: string`

        - `workos_event_id: string`

        - `idp_connection_type: optional string or null`

      - `FederatedIdentityActor object`

        A federated external workload authenticated via a verified OIDC token.

        Carries the verified issuer, subject, and audience claims from the
        presented JWT.

        - `type: optional "federated_identity_actor"`

          default: federated_identity_actor

        - `issuer: string`

        - `subject: string`

        - `audience: optional array of string`

        - `ip_address: optional string or null`

        - `user_agent: optional string or null`

      - `FederatedActor object`

        An external identity asserted by a trusted provider — a cloud-provider
        gateway or a customer-registered federation issuer — acting without an
        Anthropic-provisioned account or service account.

        - `type: optional "federated_actor"`

          default: federated_actor

        - `provider: Aws or Azure or Gcp or Oidc`

          - `Aws object`

            Asserting party: the AWS account the organization is bound to.

            - `type: optional "aws"`

              default: aws

            - `account_id: string`

            - `signed_principal: string`

              The AWS-signed ARN of the IAM principal that requested the token.

          - `Azure object`

            Asserting party: the Azure subscription the organization is bound to.

            - `type: optional "azure"`

              default: azure

            - `subscription_id: string`

          - `Gcp object`

            Asserting party: the GCP project the organization is bound to.

            - `type: optional "gcp"`

              default: gcp

            - `project_number: string`

          - `Oidc object`

            Asserting party: a customer-registered OIDC federation issuer.

            - `type: optional "oidc"`

              default: oidc

            - `issuer: optional string or null`

              The federation issuer's URL. Null when the presented credential failed verification.

        - `ip_address: optional string or null`

        - `subject: optional string or null`

          The provider's verified identifier for the caller; its form depends on the provider.

        - `user_agent: optional string or null`

      - `AttestedDeviceActor object`

        An attested mobile device authenticated via Apple App Attest.

        - `type: optional "attested_device_actor"`

          default: attested_device_actor

        - `external_client_id: string`

        - `kid_hash: string`

        - `ip_address: optional string or null`

        - `user_agent: optional string or null`

    - `scan_id: string`

      Tagged ID of the scan named in the request. For archive and unarchive, this can be any scan in the run, not necessarily its canonical (run_index=0) scan. For resume, this is the paused scan.

    - `id: optional string`

      Unique identifier for the activity, e.g. "activity_abcd1234".

    - `created_at: optional string`

      When this activity occurred.

      format: date-time

    - `organization_id: optional string or null`

      ID of the organization this activity is associated with.

    - `organization_uuid: optional string or null`

      Organization UUID where the activity occurred. Null when the activity is not tied to an organization (for example, login and logout events or calls to the Compliance API).
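
    Since `scan_id` can name any scan in a run, two activities for the same run may carry different IDs. This sketch groups actions by run, assuming the caller keeps its own scan-to-run mapping. The `runOf` mapping, `ScanRunUpdated` type, and `actionsByRun` helper are hypothetical and are not returned by this endpoint.

    ```typescript
    // Hypothetical type: a subset of this activity's documented fields.
    interface ScanRunUpdated {
      action: string;
      scan_id: string;
    }

    // Hypothetical helper: groups actions by run rather than by scan.
    // Assumption: runOf is a caller-maintained map from scan ID to run key.
    function actionsByRun(
      activities: ScanRunUpdated[],
      runOf: Record<string, string | undefined>,
    ): Record<string, string[]> {
      const grouped: Record<string, string[]> = {};
      for (const activity of activities) {
        // Fall back to the scan ID when the run is unknown.
        const key = runOf[activity.scan_id] ?? activity.scan_id;
        const actions = grouped[key] ?? (grouped[key] = []);
        actions.push(activity.action);
      }
      return grouped;
    }
    ```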

  - `ClaudeCodeSecurityScanScheduleDeleted object`

    A recurring scan schedule for a Claude Code Security project was deleted.

    - `type: optional "claude_code_security_scan_schedule_deleted"`

      default: claude_code_security_scan_schedule_deleted

    - `actor: APIActor or UserActor or UnauthenticatedUserActor or 9 more`

      - `APIActor object`

        - `type: optional "api_actor"`

          default: api_actor

        - `api_key_id: string`

        - `ip_address: string`

        - `user_agent: string`

      - `UserActor object`

        - `type: optional "user_actor"`

          default: user_actor

        - `email_address: string`

          format: email

        - `ip_address: string`

        - `user_agent: string`

        - `user_id: string`

      - `UnauthenticatedUserActor object`

        - `type: optional "unauthenticated_user_actor"`

          default: unauthenticated_user_actor

        - `ip_address: string`

        - `user_agent: string`

        - `unauthenticated_email_address: optional string or null`

          format: email

      - `AnthropicActor object`

        - `type: optional "anthropic_actor"`

          default: anthropic_actor

        - `email_address: optional string or null`

          format: email

      - `SystemActor object`

        Automated background processing performed by Anthropic systems, acting
        without a user or customer credential.

        - `type: optional "system_actor"`

          default: system_actor

        - `service: optional string or null`

          Name of the automated process that performed the action, when known.

      - `AgentActor object`

        An agent acting under its own identity rather than a user's.

        - `type: optional "agent_actor"`

          default: agent_actor

        - `agent_id: string`

          The agent's ID, such as "cagt_01HX...".

      - `AdminAPIKeyActor object`

        - `type: optional "admin_api_key_actor"`

          default: admin_api_key_actor

        - `admin_api_key_id: string`

        - `ip_address: string`

        - `user_agent: string`

      - `ServiceAccountActor object`

        - `type: optional "service_account_actor"`

          default: service_account_actor

        - `ip_address: string`

        - `service_account_id: string`

        - `user_agent: string`

      - `ScimDirectorySyncActor object`

        - `type: optional "scim_directory_sync_actor"`

          default: scim_directory_sync_actor

        - `directory_id: string`

        - `workos_event_id: string`

        - `idp_connection_type: optional string or null`

      - `FederatedIdentityActor object`

        A federated external workload authenticated via a verified OIDC token.

        Carries the verified issuer, subject, and audience claims from the
        presented JWT.

        - `type: optional "federated_identity_actor"`

          default: federated_identity_actor

        - `issuer: string`

        - `subject: string`

        - `audience: optional array of string`

        - `ip_address: optional string or null`

        - `user_agent: optional string or null`

      - `FederatedActor object`

        An external identity asserted by a trusted provider — a cloud-provider
        gateway or a customer-registered federation issuer — acting without an
        Anthropic-provisioned account or service account.

        - `type: optional "federated_actor"`

          default: federated_actor

        - `provider: Aws or Azure or Gcp or Oidc`

          - `Aws object`

            Asserting party: the AWS account the organization is bound to.

            - `type: optional "aws"`

              default: aws

            - `account_id: string`

            - `signed_principal: string`

              The AWS-signed ARN of the IAM principal that requested the token.

          - `Azure object`

            Asserting party: the Azure subscription the organization is bound to.

            - `type: optional "azure"`

              default: azure

            - `subscription_id: string`

          - `Gcp object`

            Asserting party: the GCP project the organization is bound to.

            - `type: optional "gcp"`

              default: gcp

            - `project_number: string`

          - `Oidc object`

            Asserting party: a customer-registered OIDC federation issuer.

            - `type: optional "oidc"`

              default: oidc

            - `issuer: optional string or null`

              The federation issuer's URL. Null when the presented credential failed verification.

        - `ip_address: optional string or null`

        - `subject: optional string or null`

          The provider's verified identifier for the caller; its form depends on the provider.

        - `user_agent: optional string or null`

      - `AttestedDeviceActor object`

        An attested mobile device authenticated via Apple App Attest.

        - `type: optional "attested_device_actor"`

          default: attested_device_actor

        - `external_client_id: string`

        - `kid_hash: string`

        - `ip_address: optional string or null`

        - `user_agent: optional string or null`

    - `scan_project_id: string`

      Tagged ID of the scan project.

    - `id: optional string`

      Unique identifier for the activity, e.g. "activity_abcd1234".

    - `created_at: optional string`

      When this activity occurred.

      format: date-time

    - `organization_id: optional string or null`

      ID of the organization this activity is associated with.

    - `organization_uuid: optional string or null`

      Organization UUID where the activity occurred. Null when the activity is not tied to an organization (for example, login and logout events or calls to the Compliance API).
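
    To report who deleted a schedule, a client can branch on `actor.type`, since each actor variant carries different identifying fields. In this sketch, the choice of one field per variant is an assumption, and `ID_FIELD`, `actorLabel`, and the "unknown_actor" fallback are hypothetical.

    ```typescript
    // Assumption: the field chosen to identify each actor variant.
    const ID_FIELD: Record<string, string | undefined> = {
      api_actor: "api_key_id",
      user_actor: "user_id",
      unauthenticated_user_actor: "unauthenticated_email_address",
      anthropic_actor: "email_address",
      system_actor: "service",
      agent_actor: "agent_id",
      admin_api_key_actor: "admin_api_key_id",
      service_account_actor: "service_account_id",
      scim_directory_sync_actor: "directory_id",
      federated_identity_actor: "subject",
      federated_actor: "subject",
      attested_device_actor: "external_client_id",
    };

    // Hypothetical helper: returns "type:identifier", or just the type when
    // the identifying field is absent or null.
    function actorLabel(actor: { type?: string; [key: string]: unknown }): string {
      // type is optional in the schema, so use a placeholder when it is missing.
      const kind = actor.type ?? "unknown_actor";
      const field = ID_FIELD[kind];
      const value = field === undefined ? undefined : actor[field];
      return typeof value === "string" ? `${kind}:${value}` : kind;
    }
    ```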

  - `ClaudeCodeSecurityScanScheduleUpdated object`

    A recurring scan schedule for a Claude Code Security project was set or replaced.

    - `type: optional "claude_code_security_scan_schedule_updated"`

      default: claude_code_security_scan_schedule_updated

    - `actor: APIActor or UserActor or UnauthenticatedUserActor or 9 more`

      - `APIActor object`

        - `type: optional "api_actor"`

          default: api_actor

        - `api_key_id: string`

        - `ip_address: string`

        - `user_agent: string`

      - `UserActor object`

        - `type: optional "user_actor"`

          default: user_actor

        - `email_address: string`

          format: email

        - `ip_address: string`

        - `user_agent: string`

        - `user_id: string`

      - `UnauthenticatedUserActor object`

        - `type: optional "unauthenticated_user_actor"`

          default: unauthenticated_user_actor

        - `ip_address: string`

        - `user_agent: string`

        - `unauthenticated_email_address: optional string or null`

          format: email

      - `AnthropicActor object`

        - `type: optional "anthropic_actor"`

          default: anthropic_actor

        - `email_address: optional string or null`

          format: email

      - `SystemActor object`

        Automated background processing performed by Anthropic systems, acting
        without a user or customer credential.

        - `type: optional "system_actor"`

          default: system_actor

        - `service: optional string or null`

          Name of the automated process that performed the action, when known.

      - `AgentActor object`

        An agent acting under its own identity rather than a user's.

        - `type: optional "agent_actor"`

          default: agent_actor

        - `agent_id: string`

          The agent's ID, such as "cagt_01HX...".

      - `AdminAPIKeyActor object`

        - `type: optional "admin_api_key_actor"`

          default: admin_api_key_actor

        - `admin_api_key_id: string`

        - `ip_address: string`

        - `user_agent: string`

      - `ServiceAccountActor object`

        - `type: optional "service_account_actor"`

          default: service_account_actor

        - `ip_address: string`

        - `service_account_id: string`

        - `user_agent: string`

      - `ScimDirectorySyncActor object`

        - `type: optional "scim_directory_sync_actor"`

          default: scim_directory_sync_actor

        - `directory_id: string`

        - `workos_event_id: string`

        - `idp_connection_type: optional string or null`

      - `FederatedIdentityActor object`

        A federated external workload authenticated via a verified OIDC token.

        Carries the verified issuer, subject, and audience claims from the
        presented JWT.

        - `type: optional "federated_identity_actor"`

          default: federated_identity_actor

        - `issuer: string`

        - `subject: string`

        - `audience: optional array of string`

        - `ip_address: optional string or null`

        - `user_agent: optional string or null`

      - `FederatedActor object`

        An external identity asserted by a trusted provider — a cloud-provider
        gateway or a customer-registered federation issuer — acting without an
        Anthropic-provisioned account or service account.

        - `type: optional "federated_actor"`

          default: federated_actor

        - `provider: Aws or Azure or Gcp or Oidc`

          - `Aws object`

            Asserting party: the AWS account the organization is bound to.

            - `type: optional "aws"`

              default: aws

            - `account_id: string`

            - `signed_principal: string`

              The AWS-signed ARN of the IAM principal that requested the token.

          - `Azure object`

            Asserting party: the Azure subscription the organization is bound to.

            - `type: optional "azure"`

              default: azure

            - `subscription_id: string`

          - `Gcp object`

            Asserting party: the GCP project the organization is bound to.

            - `type: optional "gcp"`

              default: gcp

            - `project_number: string`

          - `Oidc object`

            Asserting party: a customer-registered OIDC federation issuer.

            - `type: optional "oidc"`

              default: oidc

            - `issuer: optional string or null`

              The federation issuer's URL. Null when the presented credential failed verification.

        - `ip_address: optional string or null`

        - `subject: optional string or null`

          The provider's verified identifier for the caller; its form depends on the provider.

        - `user_agent: optional string or null`

      - `AttestedDeviceActor object`

        An attested mobile device authenticated via Apple App Attest.

        - `type: optional "attested_device_actor"`

          default: attested_device_actor

        - `external_client_id: string`

        - `kid_hash: string`

        - `ip_address: optional string or null`

        - `user_agent: optional string or null`

    - `cadence: string`

    - `scan_project_id: string`

      Tagged ID of the scan project.

    - `id: optional string`

      Unique identifier for the activity, e.g. "activity_abcd1234".

    - `created_at: optional string`

      When this activity occurred.

      format: date-time

    - `organization_id: optional string or null`

      ID of the organization this activity is associated with.

    - `organization_uuid: optional string or null`

      Organization UUID where the activity occurred. Null when the activity is not tied to an organization (for example, login and logout events or calls to the Compliance API).
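
    Schedule updates and deletions can be combined to derive each project's last recorded cadence. This sketch assumes the input is sorted oldest first, skips activities without a `type` (the schema marks it optional), and treats `cadence` as an opaque string. The `ScheduleActivity` type and `currentCadences` helper are hypothetical.

    ```typescript
    // Hypothetical type. The schema marks type as optional.
    type ScheduleActivity =
      | {
          type?: "claude_code_security_scan_schedule_updated";
          scan_project_id: string;
          cadence: string;
        }
      | {
          type?: "claude_code_security_scan_schedule_deleted";
          scan_project_id: string;
        };

    // Hypothetical helper. Assumption: activities are sorted oldest first.
    function currentCadences(
      activities: ScheduleActivity[],
    ): Record<string, string> {
      const cadences: Record<string, string> = {};
      for (const activity of activities) {
        if (activity.type === "claude_code_security_scan_schedule_updated") {
          // An update sets or replaces the project's schedule.
          cadences[activity.scan_project_id] = activity.cadence;
        } else if (activity.type === "claude_code_security_scan_schedule_deleted") {
          // A deletion removes the project's schedule.
          delete cadences[activity.scan_project_id];
        }
      }
      return cadences;
    }
    ```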

  - `ClaudeCodeSecurityVulnerabilityDeleted object`

    A Claude Code Security vulnerability finding was permanently deleted.

    - `type: optional "claude_code_security_vulnerability_deleted"`

      default: claude_code_security_vulnerability_deleted

    - `actor: APIActor or UserActor or UnauthenticatedUserActor or 9 more`

      - `APIActor object`

        - `type: optional "api_actor"`

          default: api_actor

        - `api_key_id: string`

        - `ip_address: string`

        - `user_agent: string`

      - `UserActor object`

        - `type: optional "user_actor"`

          default: user_actor

        - `email_address: string`

          format: email

        - `ip_address: string`

        - `user_agent: string`

        - `user_id: string`

      - `UnauthenticatedUserActor object`

        - `type: optional "unauthenticated_user_actor"`

          default: unauthenticated_user_actor

        - `ip_address: string`

        - `user_agent: string`

        - `unauthenticated_email_address: optional string or null`

          format: email

      - `AnthropicActor object`

        - `type: optional "anthropic_actor"`

          default: anthropic_actor

        - `email_address: optional string or null`

          format: email

      - `SystemActor object`

        Automated background processing performed by Anthropic systems, acting
        without a user or customer credential.

        - `type: optional "system_actor"`

          default: system_actor

        - `service: optional string or null`

          Name of the automated process that performed the action, when known.

      - `AgentActor object`

        An agent acting under its own identity rather than a user's.

        - `type: optional "agent_actor"`

          default: agent_actor

        - `agent_id: string`

          The agent's ID, such as "cagt_01HX...".

      - `AdminAPIKeyActor object`

        - `type: optional "admin_api_key_actor"`

          default: admin_api_key_actor

        - `admin_api_key_id: string`

        - `ip_address: string`

        - `user_agent: string`

      - `ServiceAccountActor object`

        - `type: optional "service_account_actor"`

          default: service_account_actor

        - `ip_address: string`

        - `service_account_id: string`

        - `user_agent: string`

      - `ScimDirectorySyncActor object`

        - `type: optional "scim_directory_sync_actor"`

          default: scim_directory_sync_actor

        - `directory_id: string`

        - `workos_event_id: string`

        - `idp_connection_type: optional string or null`

      - `FederatedIdentityActor object`

        A federated external workload authenticated via a verified OIDC token.

        Carries the verified issuer, subject, and audience claims from the
        presented JWT.

        - `type: optional "federated_identity_actor"`

          default: federated_identity_actor

        - `issuer: string`

        - `subject: string`

        - `audience: optional array of string`

        - `ip_address: optional string or null`

        - `user_agent: optional string or null`

      - `FederatedActor object`

        An external identity asserted by a trusted provider — a cloud-provider
        gateway or a customer-registered federation issuer — acting without an
        Anthropic-provisioned account or service account.

        - `type: optional "federated_actor"`

          default: federated_actor

        - `provider: Aws or Azure or Gcp or Oidc`

          - `Aws object`

            Asserting party: the AWS account the organization is bound to.

            - `type: optional "aws"`

              default: aws

            - `account_id: string`

            - `signed_principal: string`

              The AWS-signed ARN of the IAM principal that requested the token.

          - `Azure object`

            Asserting party: the Azure subscription the organization is bound to.

            - `type: optional "azure"`

              default: azure

            - `subscription_id: string`

          - `Gcp object`

            Asserting party: the GCP project the organization is bound to.

            - `type: optional "gcp"`

              default: gcp

            - `project_number: string`

          - `Oidc object`

            Asserting party: a customer-registered OIDC federation issuer.

            - `type: optional "oidc"`

              default: oidc

            - `issuer: optional string or null`

              The federation issuer's URL. Null when the presented credential failed verification.

        - `ip_address: optional string or null`

        - `subject: optional string or null`

          The provider's verified identifier for the caller; its form depends on the provider.

        - `user_agent: optional string or null`

      - `AttestedDeviceActor object`

        An attested mobile device authenticated via Apple App Attest.

        - `type: optional "attested_device_actor"`

          default: attested_device_actor

        - `external_client_id: string`

        - `kid_hash: string`

        - `ip_address: optional string or null`

        - `user_agent: optional string or null`

    - `scan_id: string`

      Tagged ID of the scan the finding belonged to.

    - `vulnerability_id: number`

      Numeric ID of the deleted finding, as shown in the product.

    - `id: optional string`

      Unique identifier for the activity, e.g. `activity_abcd1234`.

    - `created_at: optional string`

      When this activity occurred.

      format: date-time

    - `organization_id: optional string or null`

      ID of the organization this activity is associated with.

    - `organization_uuid: optional string or null`

      Organization UUID where the activity occurred. Null when the activity is not tied to an organization (for example, login and logout events or calls to the Compliance API).
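
The `actor` field is a union distinguished by `type`, and `FederatedActor` nests a second union in `provider`. One way to turn a deletion record into a log line, as a sketch: the field names come from the schema above, while the choice of identifying field per variant, the helper names, and the sample values are assumptions.

```python
from typing import Any

# Assumption: one reasonable identifying field per actor variant.
ID_FIELD = {
    "api_actor": "api_key_id",
    "user_actor": "email_address",
    "unauthenticated_user_actor": "unauthenticated_email_address",
    "anthropic_actor": "email_address",
    "system_actor": "service",
    "agent_actor": "agent_id",
    "admin_api_key_actor": "admin_api_key_id",
    "service_account_actor": "service_account_id",
    "scim_directory_sync_actor": "directory_id",
    "federated_identity_actor": "subject",
    "federated_actor": "subject",
    "attested_device_actor": "external_client_id",
}

# The field that names the asserting party for each provider variant.
PROVIDER_FIELD = {
    "aws": "account_id",
    "azure": "subscription_id",
    "gcp": "project_number",
    "oidc": "issuer",
}


def describe_actor(actor: dict[str, Any]) -> str:
    """Hypothetical helper: build a short label for any actor variant."""
    kind = actor.get("type", "unknown")  # `type` is optional in the schema
    # Several identifying fields are nullable, so fall back to "?".
    label = f"{kind}:{actor.get(ID_FIELD.get(kind, '')) or '?'}"
    if kind == "federated_actor":
        provider = actor["provider"]
        provider_kind = provider.get("type", "unknown")
        party = provider.get(PROVIDER_FIELD.get(provider_kind, "")) or "?"
        label += f" via {provider_kind}:{party}"
    return label


def describe_deletion(activity: dict[str, Any]) -> str:
    """Hypothetical helper: summarize a vulnerability deletion."""
    return (
        f"{describe_actor(activity['actor'])} deleted finding "
        f"{activity['vulnerability_id']} from scan {activity['scan_id']}"
    )


# Placeholder values, for illustration only.
line = describe_deletion({
    "actor": {"type": "api_actor", "api_key_id": "key-example"},
    "scan_id": "scan-example",
    "vulnerability_id": 7,
})
```

Unrecognized `type` values fall through to a generic label instead of raising an error, so the helper keeps working on records it does not know.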

  - `ClaudeCodeSecurityVulnerabilityFixSessionCreated object`

    A Claude Code remediation session was created for a Claude Code Security vulnerability finding.

    - `type: optional "claude_code_security_vulnerability_fix_session_created"`

      default: claude_code_security_vulnerability_fix_session_created

    - `actor: APIActor or UserActor or UnauthenticatedUserActor or 9 more`

      - `APIActor object`

        - `type: optional "api_actor"`

          default: api_actor

        - `api_key_id: string`

        - `ip_address: string`

        - `user_agent: string`

      - `UserActor object`

        - `type: optional "user_actor"`

          default: user_actor

        - `email_address: string`

          format: email

        - `ip_address: string`

        - `user_agent: string`

        - `user_id: string`

      - `UnauthenticatedUserActor object`

        - `type: optional "unauthenticated_user_actor"`

          default: unauthenticated_user_actor

        - `ip_address: string`

        - `user_agent: string`

        - `unauthenticated_email_address: optional string or null`

          format: email

      - `AnthropicActor object`

        - `type: optional "anthropic_actor"`

          default: anthropic_actor

        - `email_address: optional string or null`

          format: email

      - `SystemActor object`

        Automated background processing performed by Anthropic systems, acting
        without a user or customer credential.

        - `type: optional "system_actor"`

          default: system_actor

        - `service: optional string or null`

          Name of the automated process that performed the action, when known.

      - `AgentActor object`

        An agent acting under its own identity rather than a user's.

        - `type: optional "agent_actor"`

          default: agent_actor

        - `agent_id: string`

          The agent's ID, such as "cagt_01HX...".

      - `AdminAPIKeyActor object`

        - `type: optional "admin_api_key_actor"`

          default: admin_api_key_actor

        - `admin_api_key_id: string`

        - `ip_address: string`

        - `user_agent: string`

      - `ServiceAccountActor object`

        - `type: optional "service_account_actor"`

          default: service_account_actor

        - `ip_address: string`

        - `service_account_id: string`

        - `user_agent: string`

      - `ScimDirectorySyncActor object`

        - `type: optional "scim_directory_sync_actor"`

          default: scim_directory_sync_actor

        - `directory_id: string`

        - `workos_event_id: string`

        - `idp_connection_type: optional string or null`

      - `FederatedIdentityActor object`

        A federated external workload authenticated via a verified OIDC token.

        Carries the verified issuer, subject, and audience claims from the
        presented JWT.

        - `type: optional "federated_identity_actor"`

          default: federated_identity_actor

        - `issuer: string`

        - `subject: string`

        - `audience: optional array of string`

        - `ip_address: optional string or null`

        - `user_agent: optional string or null`

      - `FederatedActor object`

        An external identity asserted by a trusted provider — a cloud-provider
        gateway or a customer-registered federation issuer — acting without an
        Anthropic-provisioned account or service account.

        - `type: optional "federated_actor"`

          default: federated_actor

        - `provider: Aws or Azure or Gcp or Oidc`

          - `Aws object`

            Asserting party: the AWS account the organization is bound to.

            - `type: optional "aws"`

              default: aws

            - `account_id: string`

            - `signed_principal: string`

              The AWS-signed ARN of the IAM principal that requested the token.

          - `Azure object`

            Asserting party: the Azure subscription the organization is bound to.

            - `type: optional "azure"`

              default: azure

            - `subscription_id: string`

          - `Gcp object`

            Asserting party: the GCP project the organization is bound to.

            - `type: optional "gcp"`

              default: gcp

            - `project_number: string`

          - `Oidc object`

            Asserting party: a customer-registered OIDC federation issuer.

            - `type: optional "oidc"`

              default: oidc

            - `issuer: optional string or null`

              The federation issuer's URL. Null when the presented credential failed verification.

        - `ip_address: optional string or null`

        - `subject: optional string or null`

          The provider's verified identifier for the caller; its form depends on the provider.

        - `user_agent: optional string or null`

      - `AttestedDeviceActor object`

        An attested mobile device authenticated via Apple App Attest.

        - `type: optional "attested_device_actor"`

          default: attested_device_actor

        - `external_client_id: string`

        - `kid_hash: string`

        - `ip_address: optional string or null`

        - `user_agent: optional string or null`

    - `scan_id: string`

      Tagged ID of the scan the finding belongs to.

    - `session_id: string`

      ID of the remediation session that was created.

    - `id: optional string`

      Unique identifier for the activity, e.g. `activity_abcd1234`.

    - `access_via: optional "member" or "organization_admin" or "organization_capability" or 3 more or null`

      How the actor was authorized to make this change: `"owner"` (the scan project's owner), `"member"` (an individually added member), `"organization_share"` (the project is shared with the actor's organization), `"organization_admin"` (an administrator of the organization's security scanning), or `"organization_capability"` (one of the organization's all-projects capabilities, such as "Manage all projects", which apply to every project in their workspace). Absent when no project relationship was involved, and on events recorded before this field was introduced.

      - `"member"`

      - `"organization_admin"`

      - `"organization_capability"`

      - `"organization_share"`

      - `"owner"`

      - `"unspecified"`

    - `created_at: optional string`

      When this activity occurred.

      format: date-time

    - `finding_id: optional string or null`

      Tagged ID of the finding the session was created for. Omitted from some events, such as those recorded before this field was introduced.

    - `organization_id: optional string or null`

      ID of the organization this activity is associated with.

    - `organization_uuid: optional string or null`

      Organization UUID where the activity occurred. Null when the activity is not tied to an organization (for example, login and logout events or calls to the Compliance API).

    - `scan_project_id: optional string or null`

      Tagged ID of the scan project the finding belongs to. Omitted from some events, such as those recorded before this field was introduced.
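
A missing `access_via` is ambiguous: it can mean no project relationship was involved, or that the event predates the field. A minimal sketch that reports the value without over-interpreting its absence; `describe_access`, the label wording, and the sample values are hypothetical.

```python
from typing import Any

# Labels paraphrase the documented `access_via` values.
ACCESS_LABELS = {
    "owner": "scan project owner",
    "member": "individually added member",
    "organization_share": "project shared with the organization",
    "organization_admin": "security scanning administrator",
    "organization_capability": "all-projects capability",
}


def describe_access(activity: dict[str, Any]) -> str:
    """Hypothetical helper: explain how a fix session was authorized."""
    value = activity.get("access_via")
    if value is None:
        # Either no project relationship or an older event; the record alone
        # does not say which.
        return "not recorded"
    # "unspecified" and any unrecognized value are passed through as-is.
    return ACCESS_LABELS.get(value, value)


# Placeholder values, for illustration only.
summary = describe_access(
    {"scan_id": "scan-example", "session_id": "session-example", "access_via": "owner"}
)
```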

  - `ClaudeCodeSecurityVulnerabilityUpdated object`

    A Claude Code Security vulnerability finding was dismissed, restored, marked fixed, or reopened.

    - `type: optional "claude_code_security_vulnerability_updated"`

      default: claude_code_security_vulnerability_updated

    - `action: "dismissed" or "fixed" or "restored" or 2 more`

      The state change applied to the finding. `"unfixed"` corresponds to reopening a finding.

      - `"dismissed"`

      - `"fixed"`

      - `"restored"`

      - `"unfixed"`

      - `"unspecified"`

    - `actor: APIActor or UserActor or UnauthenticatedUserActor or 9 more`

      - `APIActor object`

        - `type: optional "api_actor"`

          default: api_actor

        - `api_key_id: string`

        - `ip_address: string`

        - `user_agent: string`

      - `UserActor object`

        - `type: optional "user_actor"`

          default: user_actor

        - `email_address: string`

          format: email

        - `ip_address: string`

        - `user_agent: string`

        - `user_id: string`

      - `UnauthenticatedUserActor object`

        - `type: optional "unauthenticated_user_actor"`

          default: unauthenticated_user_actor

        - `ip_address: string`

        - `user_agent: string`

        - `unauthenticated_email_address: optional string or null`

          format: email

      - `AnthropicActor object`

        - `type: optional "anthropic_actor"`

          default: anthropic_actor

        - `email_address: optional string or null`

          format: email

      - `SystemActor object`

        Automated background processing performed by Anthropic systems, acting
        without a user or customer credential.

        - `type: optional "system_actor"`

          default: system_actor

        - `service: optional string or null`

          Name of the automated process that performed the action, when known.

      - `AgentActor object`

        An agent acting under its own identity rather than a user's.

        - `type: optional "agent_actor"`

          default: agent_actor

        - `agent_id: string`

          The agent's ID, such as "cagt_01HX...".

      - `AdminAPIKeyActor object`

        - `type: optional "admin_api_key_actor"`

          default: admin_api_key_actor

        - `admin_api_key_id: string`

        - `ip_address: string`

        - `user_agent: string`

      - `ServiceAccountActor object`

        - `type: optional "service_account_actor"`

          default: service_account_actor

        - `ip_address: string`

        - `service_account_id: string`

        - `user_agent: string`

      - `ScimDirectorySyncActor object`

        - `type: optional "scim_directory_sync_actor"`

          default: scim_directory_sync_actor

        - `directory_id: string`

        - `workos_event_id: string`

        - `idp_connection_type: optional string or null`

      - `FederatedIdentityActor object`

        A federated external workload authenticated via a verified OIDC token.

        Carries the verified issuer, subject, and audience claims from the
        presented JWT.

        - `type: optional "federated_identity_actor"`

          default: federated_identity_actor

        - `issuer: string`

        - `subject: string`

        - `audience: optional array of string`

        - `ip_address: optional string or null`

        - `user_agent: optional string or null`

      - `FederatedActor object`

        An external identity asserted by a trusted provider — a cloud-provider
        gateway or a customer-registered federation issuer — acting without an
        Anthropic-provisioned account or service account.

        - `type: optional "federated_actor"`

          default: federated_actor

        - `provider: Aws or Azure or Gcp or Oidc`

          - `Aws object`

            Asserting party: the AWS account the organization is bound to.

            - `type: optional "aws"`

              default: aws

            - `account_id: string`

            - `signed_principal: string`

              The AWS-signed ARN of the IAM principal that requested the token.

          - `Azure object`

            Asserting party: the Azure subscription the organization is bound to.

            - `type: optional "azure"`

              default: azure

            - `subscription_id: string`

          - `Gcp object`

            Asserting party: the GCP project the organization is bound to.

            - `type: optional "gcp"`

              default: gcp

            - `project_number: string`

          - `Oidc object`

            Asserting party: a customer-registered OIDC federation issuer.

            - `type: optional "oidc"`

              default: oidc

            - `issuer: optional string or null`

              The federation issuer's URL. Null when the presented credential failed verification.

        - `ip_address: optional string or null`

        - `subject: optional string or null`

          The provider's verified identifier for the caller; its form depends on the provider.

        - `user_agent: optional string or null`

      - `AttestedDeviceActor object`

        An attested mobile device authenticated via Apple App Attest.

        - `type: optional "attested_device_actor"`

          default: attested_device_actor

        - `external_client_id: string`

        - `kid_hash: string`

        - `ip_address: optional string or null`

        - `user_agent: optional string or null`

    - `scan_id: string`

      Tagged ID of the scan the finding belongs to.

    - `id: optional string`

      Unique identifier for the activity, e.g. `activity_abcd1234`.

    - `created_at: optional string`

      When this activity occurred.

      format: date-time

    - `dismissal_reason: optional string or null`

      The categorized dismissal reason. Set only when the finding was dismissed.

    - `organization_id: optional string or null`

      ID of the organization this activity is associated with.

    - `organization_uuid: optional string or null`

      Organization UUID where the activity occurred. Null when the activity is not tied to an organization (for example, login and logout events or calls to the Compliance API).
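
Each update carries an `action`, a `scan_id`, and, for dismissals, an optional `dismissal_reason`. A sketch of tallying these per scan, assuming the activities are already fetched and decoded; `tally_updates` and the sample values (including the reason string) are hypothetical.

```python
from collections import Counter, defaultdict
from typing import Any, Iterable

UPDATED = "claude_code_security_vulnerability_updated"


def tally_updates(
    activities: Iterable[dict[str, Any]],
) -> tuple[dict[str, Counter], Counter]:
    """Hypothetical helper: count actions per scan and dismissal reasons overall."""
    actions: dict[str, Counter] = defaultdict(Counter)
    reasons: Counter = Counter()
    for activity in activities:
        if activity.get("type") != UPDATED:
            continue  # skip other activity types in a mixed feed
        actions[activity["scan_id"]][activity["action"]] += 1
        if activity["action"] == "dismissed":
            # The reason is optional, so count missing reasons separately.
            reasons[activity.get("dismissal_reason") or "(none)"] += 1
    return dict(actions), reasons


# Placeholder values; "example_reason" is not a documented reason.
actions, reasons = tally_updates([
    {"type": UPDATED, "scan_id": "scan-a", "action": "dismissed", "dismissal_reason": "example_reason"},
    {"type": UPDATED, "scan_id": "scan-a", "action": "fixed"},
    {"type": UPDATED, "scan_id": "scan-b", "action": "dismissed"},
])
```

The fields listed for this type identify the scan but not the individual finding, so the sketch aggregates per scan.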

  - `ClaudeCodeSecurityWebhookCreated object`

    A Claude Code Security outbound webhook was created.

    - `type: optional "claude_code_security_webhook_created"`

      default: claude_code_security_webhook_created

    - `actor: APIActor or UserActor or UnauthenticatedUserActor or 9 more`

      - `APIActor object`

        - `type: optional "api_actor"`

          default: api_actor

        - `api_key_id: string`

        - `ip_address: string`

        - `user_agent: string`

      - `UserActor object`

        - `type: optional "user_actor"`

          default: user_actor

        - `email_address: string`

          format: email

        - `ip_address: string`

        - `user_agent: string`

        - `user_id: string`

      - `UnauthenticatedUserActor object`

        - `type: optional "unauthenticated_user_actor"`

          default: unauthenticated_user_actor

        - `ip_address: string`

        - `user_agent: string`

        - `unauthenticated_email_address: optional string or null`

          format: email

      - `AnthropicActor object`

        - `type: optional "anthropic_actor"`

          default: anthropic_actor

        - `email_address: optional string or null`

          format: email

      - `SystemActor object`

        Automated background processing performed by Anthropic systems, acting
        without a user or customer credential.

        - `type: optional "system_actor"`

          default: system_actor

        - `service: optional string or null`

          Name of the automated process that performed the action, when known.

      - `AgentActor object`

        An agent acting under its own identity rather than a user's.

        - `type: optional "agent_actor"`

          default: agent_actor

        - `agent_id: string`

          The agent's ID, such as "cagt_01HX...".

      - `AdminAPIKeyActor object`

        - `type: optional "admin_api_key_actor"`

          default: admin_api_key_actor

        - `admin_api_key_id: string`

        - `ip_address: string`

        - `user_agent: string`

      - `ServiceAccountActor object`

        - `type: optional "service_account_actor"`

          default: service_account_actor

        - `ip_address: string`

        - `service_account_id: string`

        - `user_agent: string`

      - `ScimDirectorySyncActor object`

        - `type: optional "scim_directory_sync_actor"`

          default: scim_directory_sync_actor

        - `directory_id: string`

        - `workos_event_id: string`

        - `idp_connection_type: optional string or null`

      - `FederatedIdentityActor object`

        A federated external workload authenticated via a verified OIDC token.

        Carries the verified issuer, subject, and audience claims from the
        presented JWT.

        - `type: optional "federated_identity_actor"`

          default: federated_identity_actor

        - `issuer: string`

        - `subject: string`

        - `audience: optional array of string`

        - `ip_address: optional string or null`

        - `user_agent: optional string or null`

      - `FederatedActor object`

        An external identity asserted by a trusted provider — a cloud-provider
        gateway or a customer-registered federation issuer — acting without an
        Anthropic-provisioned account or service account.

        - `type: optional "federated_actor"`

          default: federated_actor

        - `provider: Aws or Azure or Gcp or Oidc`

          - `Aws object`

            Asserting party: the AWS account the organization is bound to.

            - `type: optional "aws"`

              default: aws

            - `account_id: string`

            - `signed_principal: string`

              The AWS-signed ARN of the IAM principal that requested the token.

          - `Azure object`

            Asserting party: the Azure subscription the organization is bound to.

            - `type: optional "azure"`

              default: azure

            - `subscription_id: string`

          - `Gcp object`

            Asserting party: the GCP project the organization is bound to.

            - `type: optional "gcp"`

              default: gcp

            - `project_number: string`

          - `Oidc object`

            Asserting party: a customer-registered OIDC federation issuer.

            - `type: optional "oidc"`

              default: oidc

            - `issuer: optional string or null`

              The federation issuer's URL. Null when the presented credential failed verification.

        - `ip_address: optional string or null`

        - `subject: optional string or null`

          The provider's verified identifier for the caller; its form depends on the provider.

        - `user_agent: optional string or null`

      - `AttestedDeviceActor object`

        An attested mobile device authenticated via Apple App Attest.

        - `type: optional "attested_device_actor"`

          default: attested_device_actor

        - `external_client_id: string`

        - `kid_hash: string`

        - `ip_address: optional string or null`

        - `user_agent: optional string or null`

    - `url: string`

    - `webhook_id: string`

      Tagged ID of the webhook.

    - `id: optional string`

      Unique identifier for the activity, e.g. `activity_abcd1234`.

    - `created_at: optional string`

      When this activity occurred.

      format: date-time

    - `organization_id: optional string or null`

      ID of the organization this activity is associated with.

    - `organization_uuid: optional string or null`

      Organization UUID where the activity occurred. Null when the activity is not tied to an organization (for example, login and logout events or calls to the Compliance API).

    - `scan_project_id: optional string or null`

      Tagged ID of the scan project. Null for organization-wide webhooks.

    - `scope: optional "all" or "organization_shared_projects" or "single_project" or "unspecified" or null`

      Which scan projects in its workspace the webhook covers: `"single_project"` (the project in `scan_project_id`, shared or private), `"organization_shared_projects"` (any project while it is shared with the organization), or `"all"` (any project, shared or private). This setting can't be changed after creation. Absent on records written before this field was introduced.

      - `"all"`

      - `"organization_shared_projects"`

      - `"single_project"`

      - `"unspecified"`
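
The `scope` rules can be read as a predicate over a project. A minimal sketch, assuming the project is in the webhook's workspace and that its current sharing state comes from elsewhere; `webhook_covers`, its parameters, and the sample values are hypothetical.

```python
from typing import Any, Optional


def webhook_covers(
    created: dict[str, Any], project_id: str, shared_with_org: bool
) -> Optional[bool]:
    """Hypothetical helper: does the webhook cover this project? None means unknown.

    Assumption: the project belongs to the webhook's workspace.
    """
    scope = created.get("scope")
    if scope == "all":
        return True  # shared or private
    if scope == "organization_shared_projects":
        return shared_with_org  # covered only while shared
    if scope == "single_project":
        return created.get("scan_project_id") == project_id
    # Absent (older records), null, or "unspecified": not determined by `scope`.
    return None


# Placeholder values, for illustration only.
record = {"webhook_id": "webhook-example", "scope": "single_project", "scan_project_id": "project-a"}
covered = webhook_covers(record, "project-a", shared_with_org=False)
```

Because `scope` can't change after creation, the value on the creation record stays valid, but coverage under `"organization_shared_projects"` still changes as projects are shared and unshared.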

  - `ClaudeCodeSecurityWebhookDeleted object`

    A Claude Code Security outbound webhook was deleted.

    - `type: optional "claude_code_security_webhook_deleted"`

      default: claude_code_security_webhook_deleted

    - `actor: APIActor or UserActor or UnauthenticatedUserActor or 9 more`

      - `APIActor object`

        - `type: optional "api_actor"`

          default: api_actor

        - `api_key_id: string`

        - `ip_address: string`

        - `user_agent: string`

      - `UserActor object`

        - `type: optional "user_actor"`

          default: user_actor

        - `email_address: string`

          format: email

        - `ip_address: string`

        - `user_agent: string`

        - `user_id: string`

      - `UnauthenticatedUserActor object`

        - `type: optional "unauthenticated_user_actor"`

          default: unauthenticated_user_actor

        - `ip_address: string`

        - `user_agent: string`

        - `unauthenticated_email_address: optional string or null`

          format: email

      - `AnthropicActor object`

        - `type: optional "anthropic_actor"`

          default: anthropic_actor

        - `email_address: optional string or null`

          format: email

      - `SystemActor object`

        Automated background processing performed by Anthropic systems, acting
        without a user or customer credential.

        - `type: optional "system_actor"`

          default: system_actor

        - `service: optional string or null`

          Name of the automated process that performed the action, when known.

      - `AgentActor object`

        An agent acting under its own identity rather than a user's.

        - `type: optional "agent_actor"`

          default: agent_actor

        - `agent_id: string`

          The agent's ID, such as "cagt_01HX...".

      - `AdminAPIKeyActor object`

        - `type: optional "admin_api_key_actor"`

          default: admin_api_key_actor

        - `admin_api_key_id: string`

        - `ip_address: string`

        - `user_agent: string`

      - `ServiceAccountActor object`

        - `type: optional "service_account_actor"`

          default: service_account_actor

        - `ip_address: string`

        - `service_account_id: string`

        - `user_agent: string`

      - `ScimDirectorySyncActor object`

        - `type: optional "scim_directory_sync_actor"`

          default: scim_directory_sync_actor

        - `directory_id: string`

        - `workos_event_id: string`

        - `idp_connection_type: optional string or null`

      - `FederatedIdentityActor object`

        A federated external workload authenticated via a verified OIDC token.

        Carries the verified issuer, subject, and audience claims from the
        presented JWT.

        - `type: optional "federated_identity_actor"`

          default: federated_identity_actor

        - `issuer: string`

        - `subject: string`

        - `audience: optional array of string`

        - `ip_address: optional string or null`

        - `user_agent: optional string or null`

      - `FederatedActor object`

        An external identity asserted by a trusted provider — a cloud-provider
        gateway or a customer-registered federation issuer — acting without an
        Anthropic-provisioned account or service account.

        - `type: optional "federated_actor"`

          default: federated_actor

        - `provider: Aws or Azure or Gcp or Oidc`

          - `Aws object`

            Asserting party: the AWS account the organization is bound to.

            - `type: optional "aws"`

              default: aws

            - `account_id: string`

            - `signed_principal: string`

              The AWS-signed ARN of the IAM principal that requested the token.

          - `Azure object`

            Asserting party: the Azure subscription the organization is bound to.

            - `type: optional "azure"`

              default: azure

            - `subscription_id: string`

          - `Gcp object`

            Asserting party: the GCP project the organization is bound to.

            - `type: optional "gcp"`

              default: gcp

            - `project_number: string`

          - `Oidc object`

            Asserting party: a customer-registered OIDC federation issuer.

            - `type: optional "oidc"`

              default: oidc

            - `issuer: optional string or null`

              The federation issuer's URL. Null when the presented credential failed verification.

        - `ip_address: optional string or null`

        - `subject: optional string or null`

          The provider's verified identifier for the caller; its form depends on the provider.

        - `user_agent: optional string or null`

      - `AttestedDeviceActor object`

        An attested mobile device authenticated via Apple App Attest.

        - `type: optional "attested_device_actor"`

          default: attested_device_actor

        - `external_client_id: string`

        - `kid_hash: string`

        - `ip_address: optional string or null`

        - `user_agent: optional string or null`

    - `webhook_id: string`

      Tagged ID of the webhook.

    - `id: optional string`

      Unique identifier for the activity, e.g. `activity_abcd1234`.

    - `created_at: optional string`

      When this activity occurred.

      format: date-time

    - `organization_id: optional string or null`

      ID of the organization this activity is associated with.

    - `organization_uuid: optional string or null`

      Organization UUID where the activity occurred. Null when the activity is not tied to an organization (for example, login and logout events or calls to the Compliance API).

    - `scan_project_id: optional string or null`

      Tagged ID of the scan project. Null for organization-wide webhooks.
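
Creation and deletion records share `webhook_id`, so they can be matched to estimate which webhooks remain. A sketch, assuming the input holds every relevant activity; `remaining_webhooks` and the sample values are hypothetical.

```python
from typing import Any, Iterable

CREATED = "claude_code_security_webhook_created"
DELETED = "claude_code_security_webhook_deleted"


def remaining_webhooks(activities: Iterable[dict[str, Any]]) -> dict[str, str]:
    """Hypothetical helper: map webhook_id to its creation URL, minus deleted webhooks."""
    created: dict[str, str] = {}
    deleted: set[str] = set()
    for activity in activities:
        kind = activity.get("type")
        if kind == CREATED:
            created[activity["webhook_id"]] = activity["url"]
        elif kind == DELETED:
            deleted.add(activity["webhook_id"])
    # Any ID with a deletion record is left out, whatever the order of the input.
    return {wid: url for wid, url in created.items() if wid not in deleted}


# Placeholder values, for illustration only.
remaining = remaining_webhooks([
    {"type": DELETED, "webhook_id": "webhook-a"},
    {"type": CREATED, "webhook_id": "webhook-a", "url": "https://example.com/a"},
    {"type": CREATED, "webhook_id": "webhook-b", "url": "https://example.com/b"},
])
```

A webhook whose creation record is missing from the input does not appear in the result.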

  - `ClaudeCodeSecurityWebhookSecretUpdated object`

    The HMAC signing secret for a Claude Code Security webhook was rotated.

    - `type: optional "claude_code_security_webhook_secret_updated"`

      default: claude_code_security_webhook_secret_updated

    - `actor: APIActor or UserActor or UnauthenticatedUserActor or 9 more`

      - `APIActor object`

        - `type: optional "api_actor"`

          default: api_actor

        - `api_key_id: string`

        - `ip_address: string`

        - `user_agent: string`

      - `UserActor object`

        - `type: optional "user_actor"`

          default: user_actor

        - `email_address: string`

          format: email

        - `ip_address: string`

        - `user_agent: string`

        - `user_id: string`

      - `UnauthenticatedUserActor object`

        - `type: optional "unauthenticated_user_actor"`

          default: unauthenticated_user_actor

        - `ip_address: string`

        - `user_agent: string`

        - `unauthenticated_email_address: optional string or null`

          format: email

      - `AnthropicActor object`

        - `type: optional "anthropic_actor"`

          default: anthropic_actor

        - `email_address: optional string or null`

          format: email

      - `SystemActor object`

        Automated background processing performed by Anthropic systems, acting
        without a user or customer credential.

        - `type: optional "system_actor"`

          default: system_actor

        - `service: optional string or null`

          Name of the automated process that performed the action, when known.

      - `AgentActor object`

        An agent acting under its own identity rather than a user's.

        - `type: optional "agent_actor"`

          default: agent_actor

        - `agent_id: string`

          The agent's ID, such as "cagt_01HX...".

      - `AdminAPIKeyActor object`

        - `type: optional "admin_api_key_actor"`

          default: admin_api_key_actor

        - `admin_api_key_id: string`

        - `ip_address: string`

        - `user_agent: string`

      - `ServiceAccountActor object`

        - `type: optional "service_account_actor"`

          default: service_account_actor

        - `ip_address: string`

        - `service_account_id: string`

        - `user_agent: string`

      - `ScimDirectorySyncActor object`

        - `type: optional "scim_directory_sync_actor"`

          default: scim_directory_sync_actor

        - `directory_id: string`

        - `workos_event_id: string`

        - `idp_connection_type: optional string or null`

      - `FederatedIdentityActor object`

        A federated external workload authenticated via a verified OIDC token.

        Carries the verified issuer, subject, and audience claims from the
        presented JWT.

        - `type: optional "federated_identity_actor"`

          default: federated_identity_actor

        - `issuer: string`

        - `subject: string`

        - `audience: optional array of string`

        - `ip_address: optional string or null`

        - `user_agent: optional string or null`

      - `FederatedActor object`

        An external identity asserted by a trusted provider — a cloud-provider
        gateway or a customer-registered federation issuer — acting without an
        Anthropic-provisioned account or service account.

        - `type: optional "federated_actor"`

          default: federated_actor

        - `provider: Aws or Azure or Gcp or Oidc`

          - `Aws object`

            Asserting party: the AWS account the organization is bound to.

            - `type: optional "aws"`

              default: aws

            - `account_id: string`

            - `signed_principal: string`

              The AWS-signed ARN of the IAM principal that requested the token.

          - `Azure object`

            Asserting party: the Azure subscription the organization is bound to.

            - `type: optional "azure"`

              default: azure

            - `subscription_id: string`

          - `Gcp object`

            Asserting party: the GCP project the organization is bound to.

            - `type: optional "gcp"`

              default: gcp

            - `project_number: string`

          - `Oidc object`

            Asserting party: a customer-registered OIDC federation issuer.

            - `type: optional "oidc"`

              default: oidc

            - `issuer: optional string or null`

              The federation issuer's URL. Null when the presented credential failed verification.

        - `ip_address: optional string or null`

        - `subject: optional string or null`

          The provider's verified identifier for the caller; its form depends on the provider.

        - `user_agent: optional string or null`

      - `AttestedDeviceActor object`

        An attested mobile device authenticated via Apple App Attest.

        - `type: optional "attested_device_actor"`

          default: attested_device_actor

        - `external_client_id: string`

        - `kid_hash: string`

        - `ip_address: optional string or null`

        - `user_agent: optional string or null`

    - `webhook_id: string`

      Tagged ID of the webhook.

    - `id: optional string`

      Unique identifier for the activity, e.g. `activity_abcd1234`.

    - `created_at: optional string`

      When this activity occurred.

      format: date-time

    - `organization_id: optional string or null`

      ID of the organization this activity is associated with.

    - `organization_uuid: optional string or null`

      Organization UUID where the activity occurred. Null when the activity is not tied to an organization (for example, login and logout events or calls to the Compliance API).

    - `scan_project_id: optional string or null`

      Tagged ID of the scan project. Null for organization-wide webhooks.
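
    One possible use of this activity is finding when each webhook's signing secret was last rotated. A minimal sketch, assuming the activities have already been fetched and filtered to this type; the `latestRotations` helper and the sample values are hypothetical.

    ```typescript
    // Only the fields this sketch reads, taken from the schema above.
    interface SecretUpdated {
      webhook_id: string;
      created_at?: string; // format: date-time
    }

    // Hypothetical helper: maps each webhook ID to its most recent rotation time.
    function latestRotations(activities: SecretUpdated[]): Record<string, string> {
      const latest: Record<string, string> = {};
      for (const activity of activities) {
        // created_at is optional, so skip activities that cannot be ordered.
        if (activity.created_at === undefined) continue;
        const seen: string | undefined = latest[activity.webhook_id];
        // Compare parsed instants so that differing UTC offsets order correctly.
        if (seen === undefined || Date.parse(activity.created_at) > Date.parse(seen)) {
          latest[activity.webhook_id] = activity.created_at;
        }
      }
      return latest;
    }

    // Hypothetical sample data.
    const rotations = latestRotations([
      { webhook_id: "webhook_a", created_at: "2025-03-01T00:00:00Z" },
      { webhook_id: "webhook_a", created_at: "2025-01-01T00:00:00Z" },
    ]);
    console.log(rotations["webhook_a"]); // 2025-03-01T00:00:00Z
    ```

    Comparing timestamps means the result does not depend on the order in which pages were read.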

  - `ClaudeCodeSecurityWebhookUpdated object`

    A Claude Code Security outbound webhook was updated.

    - `type: optional "claude_code_security_webhook_updated"`

      default: claude_code_security_webhook_updated

    - `actor: APIActor or UserActor or UnauthenticatedUserActor or 9 more`

      - `APIActor object`

        - `type: optional "api_actor"`

          default: api_actor

        - `api_key_id: string`

        - `ip_address: string`

        - `user_agent: string`

      - `UserActor object`

        - `type: optional "user_actor"`

          default: user_actor

        - `email_address: string`

          format: email

        - `ip_address: string`

        - `user_agent: string`

        - `user_id: string`

      - `UnauthenticatedUserActor object`

        - `type: optional "unauthenticated_user_actor"`

          default: unauthenticated_user_actor

        - `ip_address: string`

        - `user_agent: string`

        - `unauthenticated_email_address: optional string or null`

          format: email

      - `AnthropicActor object`

        - `type: optional "anthropic_actor"`

          default: anthropic_actor

        - `email_address: optional string or null`

          format: email

      - `SystemActor object`

        Automated background processing performed by Anthropic systems, acting
        without a user or customer credential.

        - `type: optional "system_actor"`

          default: system_actor

        - `service: optional string or null`

          Name of the automated process that performed the action, when known.

      - `AgentActor object`

        An agent acting under its own identity rather than a user's.

        - `type: optional "agent_actor"`

          default: agent_actor

        - `agent_id: string`

          The agent's ID, such as "cagt_01HX...".

      - `AdminAPIKeyActor object`

        - `type: optional "admin_api_key_actor"`

          default: admin_api_key_actor

        - `admin_api_key_id: string`

        - `ip_address: string`

        - `user_agent: string`

      - `ServiceAccountActor object`

        - `type: optional "service_account_actor"`

          default: service_account_actor

        - `ip_address: string`

        - `service_account_id: string`

        - `user_agent: string`

      - `ScimDirectorySyncActor object`

        - `type: optional "scim_directory_sync_actor"`

          default: scim_directory_sync_actor

        - `directory_id: string`

        - `workos_event_id: string`

        - `idp_connection_type: optional string or null`

      - `FederatedIdentityActor object`

        A federated external workload authenticated via a verified OIDC token.

        Carries the verified issuer, subject, and audience claims from the
        presented JWT.

        - `type: optional "federated_identity_actor"`

          default: federated_identity_actor

        - `issuer: string`

        - `subject: string`

        - `audience: optional array of string`

        - `ip_address: optional string or null`

        - `user_agent: optional string or null`

      - `FederatedActor object`

        An external identity asserted by a trusted provider — a cloud-provider
        gateway or a customer-registered federation issuer — acting without an
        Anthropic-provisioned account or service account.

        - `type: optional "federated_actor"`

          default: federated_actor

        - `provider: Aws or Azure or Gcp or Oidc`

          - `Aws object`

            Asserting party: the AWS account the organization is bound to.

            - `type: optional "aws"`

              default: aws

            - `account_id: string`

            - `signed_principal: string`

              The AWS-signed ARN of the IAM principal that requested the token.

          - `Azure object`

            Asserting party: the Azure subscription the organization is bound to.

            - `type: optional "azure"`

              default: azure

            - `subscription_id: string`

          - `Gcp object`

            Asserting party: the GCP project the organization is bound to.

            - `type: optional "gcp"`

              default: gcp

            - `project_number: string`

          - `Oidc object`

            Asserting party: a customer-registered OIDC federation issuer.

            - `type: optional "oidc"`

              default: oidc

            - `issuer: optional string or null`

              The federation issuer's URL. Null when the presented credential failed verification.

        - `ip_address: optional string or null`

        - `subject: optional string or null`

          The provider's verified identifier for the caller; its form depends on the provider.

        - `user_agent: optional string or null`

      - `AttestedDeviceActor object`

        An attested mobile device authenticated via Apple App Attest.

        - `type: optional "attested_device_actor"`

          default: attested_device_actor

        - `external_client_id: string`

        - `kid_hash: string`

        - `ip_address: optional string or null`

        - `user_agent: optional string or null`

    - `webhook_id: string`

      Tagged ID of the webhook.

    - `id: optional string`

      Unique identifier for the activity, e.g. `activity_abcd1234`.

    - `created_at: optional string`

      When this activity occurred.

      format: date-time

    - `organization_id: optional string or null`

      ID of the organization this activity is associated with.

    - `organization_uuid: optional string or null`

      Organization UUID where the activity occurred. Null when the activity is not tied to an organization (for example, login and logout events or calls to the Compliance API).

    - `scan_project_id: optional string or null`

      Tagged ID of the scan project. Null for organization-wide webhooks.
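
    The `actor` field above is a union of twelve shapes distinguished by `type`, and `FederatedActor` nests a second union in `provider`. A minimal sketch of narrowing both, with a fallback for a missing `type` (the schema marks it optional); the `actorLabel` and `providerLabel` helpers, the fallback strings, and the sample values are hypothetical.

    ```typescript
    // `type` acts as the discriminant; the schema marks it optional.
    type Provider =
      | { type?: "aws"; account_id: string; signed_principal: string }
      | { type?: "azure"; subscription_id: string }
      | { type?: "gcp"; project_number: string }
      | { type?: "oidc"; issuer?: string | null };

    // Only the identifying fields of each actor shape are modeled here.
    type Actor =
      | { type?: "api_actor"; api_key_id: string }
      | { type?: "user_actor"; email_address: string }
      | { type?: "unauthenticated_user_actor"; ip_address: string; unauthenticated_email_address?: string | null }
      | { type?: "anthropic_actor"; email_address?: string | null }
      | { type?: "system_actor"; service?: string | null }
      | { type?: "agent_actor"; agent_id: string }
      | { type?: "admin_api_key_actor"; admin_api_key_id: string }
      | { type?: "service_account_actor"; service_account_id: string }
      | { type?: "scim_directory_sync_actor"; directory_id: string }
      | { type?: "federated_identity_actor"; issuer: string; subject: string }
      | { type?: "federated_actor"; provider: Provider; subject?: string | null }
      | { type?: "attested_device_actor"; external_client_id: string };

    // Hypothetical helper: names the party that asserted a federated identity.
    function providerLabel(provider: Provider): string {
      switch (provider.type) {
        case "aws": return `aws:${provider.account_id}`;
        case "azure": return `azure:${provider.subscription_id}`;
        case "gcp": return `gcp:${provider.project_number}`;
        // A null issuer means the presented credential failed verification.
        case "oidc": return `oidc:${provider.issuer ?? "unverified"}`;
        default: return "unknown";
      }
    }

    // Hypothetical helper: picks one identifier per actor shape.
    function actorLabel(actor: Actor): string {
      switch (actor.type) {
        case "api_actor": return actor.api_key_id;
        case "user_actor": return actor.email_address;
        case "unauthenticated_user_actor": return actor.unauthenticated_email_address ?? actor.ip_address;
        case "anthropic_actor": return actor.email_address ?? "anthropic";
        case "system_actor": return actor.service ?? "system";
        case "agent_actor": return actor.agent_id;
        case "admin_api_key_actor": return actor.admin_api_key_id;
        case "service_account_actor": return actor.service_account_id;
        case "scim_directory_sync_actor": return actor.directory_id;
        case "federated_identity_actor": return `${actor.issuer} ${actor.subject}`;
        case "federated_actor": return `${providerLabel(actor.provider)} ${actor.subject ?? "unknown"}`;
        case "attested_device_actor": return actor.external_client_id;
        default: return "unknown";
      }
    }

    // Hypothetical sample actor.
    console.log(actorLabel({ type: "federated_actor", provider: { type: "oidc", issuer: null } })); // oidc:unverified unknown
    ```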

  - `ClaudeCodeTeamMemoryACLUpdated object`

    An RBAC group was added to, updated in, or removed from the Claude Code team-memory ACL.

    - `type: optional "claude_code_team_memory_acl_updated"`

      default: claude_code_team_memory_acl_updated

    - `action: "removed" or "set" or "unspecified"`

      Whether the group was set (added or updated) or removed.

      - `"removed"`

      - `"set"`

      - `"unspecified"`

    - `actor: APIActor or UserActor or UnauthenticatedUserActor or 9 more`

      - `APIActor object`

        - `type: optional "api_actor"`

          default: api_actor

        - `api_key_id: string`

        - `ip_address: string`

        - `user_agent: string`

      - `UserActor object`

        - `type: optional "user_actor"`

          default: user_actor

        - `email_address: string`

          format: email

        - `ip_address: string`

        - `user_agent: string`

        - `user_id: string`

      - `UnauthenticatedUserActor object`

        - `type: optional "unauthenticated_user_actor"`

          default: unauthenticated_user_actor

        - `ip_address: string`

        - `user_agent: string`

        - `unauthenticated_email_address: optional string or null`

          format: email

      - `AnthropicActor object`

        - `type: optional "anthropic_actor"`

          default: anthropic_actor

        - `email_address: optional string or null`

          format: email

      - `SystemActor object`

        Automated background processing performed by Anthropic systems, acting
        without a user or customer credential.

        - `type: optional "system_actor"`

          default: system_actor

        - `service: optional string or null`

          Name of the automated process that performed the action, when known.

      - `AgentActor object`

        An agent acting under its own identity rather than a user's.

        - `type: optional "agent_actor"`

          default: agent_actor

        - `agent_id: string`

          The agent's ID, such as "cagt_01HX...".

      - `AdminAPIKeyActor object`

        - `type: optional "admin_api_key_actor"`

          default: admin_api_key_actor

        - `admin_api_key_id: string`

        - `ip_address: string`

        - `user_agent: string`

      - `ServiceAccountActor object`

        - `type: optional "service_account_actor"`

          default: service_account_actor

        - `ip_address: string`

        - `service_account_id: string`

        - `user_agent: string`

      - `ScimDirectorySyncActor object`

        - `type: optional "scim_directory_sync_actor"`

          default: scim_directory_sync_actor

        - `directory_id: string`

        - `workos_event_id: string`

        - `idp_connection_type: optional string or null`

      - `FederatedIdentityActor object`

        A federated external workload authenticated via a verified OIDC token.

        Carries the verified issuer, subject, and audience claims from the
        presented JWT.

        - `type: optional "federated_identity_actor"`

          default: federated_identity_actor

        - `issuer: string`

        - `subject: string`

        - `audience: optional array of string`

        - `ip_address: optional string or null`

        - `user_agent: optional string or null`

      - `FederatedActor object`

        An external identity asserted by a trusted provider — a cloud-provider
        gateway or a customer-registered federation issuer — acting without an
        Anthropic-provisioned account or service account.

        - `type: optional "federated_actor"`

          default: federated_actor

        - `provider: Aws or Azure or Gcp or Oidc`

          - `Aws object`

            Asserting party: the AWS account the organization is bound to.

            - `type: optional "aws"`

              default: aws

            - `account_id: string`

            - `signed_principal: string`

              The AWS-signed ARN of the IAM principal that requested the token.

          - `Azure object`

            Asserting party: the Azure subscription the organization is bound to.

            - `type: optional "azure"`

              default: azure

            - `subscription_id: string`

          - `Gcp object`

            Asserting party: the GCP project the organization is bound to.

            - `type: optional "gcp"`

              default: gcp

            - `project_number: string`

          - `Oidc object`

            Asserting party: a customer-registered OIDC federation issuer.

            - `type: optional "oidc"`

              default: oidc

            - `issuer: optional string or null`

              The federation issuer's URL. Null when the presented credential failed verification.

        - `ip_address: optional string or null`

        - `subject: optional string or null`

          The provider's verified identifier for the caller; its form depends on the provider.

        - `user_agent: optional string or null`

      - `AttestedDeviceActor object`

        An attested mobile device authenticated via Apple App Attest.

        - `type: optional "attested_device_actor"`

          default: attested_device_actor

        - `external_client_id: string`

        - `kid_hash: string`

        - `ip_address: optional string or null`

        - `user_agent: optional string or null`

    - `group_id: string`

      Tagged ID of the RBAC group.

    - `id: optional string`

      Unique identifier for the activity, e.g. `activity_abcd1234`.

    - `access_level: optional string or null`

      Access level granted when `action` is `"set"`.

    - `created_at: optional string`

      When this activity occurred.

      format: date-time

    - `organization_id: optional string or null`

      ID of the organization this activity is associated with.

    - `organization_uuid: optional string or null`

      Organization UUID where the activity occurred. Null when the activity is not tied to an organization (for example, login and logout events or calls to the Compliance API).

    - `previous_access_level: optional string or null`

      Access level the group had before this change; absent when the group was not previously in the access list. For removals, this is the access level that was removed.
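
    Because `"set"` covers both additions and updates, `previous_access_level` is what tells them apart. A minimal sketch of that check; the `describeAclChange` helper, its wording, and the sample group ID and access levels are hypothetical.

    ```typescript
    // Only the fields this sketch reads, taken from the schema above.
    interface AclUpdated {
      action: "removed" | "set" | "unspecified";
      group_id: string;
      access_level?: string | null;
      previous_access_level?: string | null;
    }

    // Hypothetical helper: renders one ACL change as an audit line.
    function describeAclChange(activity: AclUpdated): string {
      // Absent when the group was not previously in the access list.
      const before = activity.previous_access_level;
      if (activity.action === "set") {
        const after = activity.access_level ?? "unknown";
        return before === undefined
          ? `added ${activity.group_id} with ${after}`
          : `changed ${activity.group_id} from ${before ?? "unknown"} to ${after}`;
      }
      if (activity.action === "removed") {
        // For removals, the previous level is the one that was removed.
        return `removed ${activity.group_id} (had ${before ?? "unknown"})`;
      }
      return `unspecified change to ${activity.group_id}`;
    }

    // Hypothetical group ID and access levels.
    console.log(describeAclChange({
      action: "set",
      group_id: "group_example",
      access_level: "level_b",
      previous_access_level: "level_a",
    })); // changed group_example from level_a to level_b
    ```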

  - `ClaudeCodeTeamMemoryUpdated object`

    Claude Code team memory shared with the organization was updated.

    - `type: optional "claude_code_team_memory_updated"`

      default: claude_code_team_memory_updated

    - `actor: APIActor or UserActor or UnauthenticatedUserActor or 9 more`

      - `APIActor object`

        - `type: optional "api_actor"`

          default: api_actor

        - `api_key_id: string`

        - `ip_address: string`

        - `user_agent: string`

      - `UserActor object`

        - `type: optional "user_actor"`

          default: user_actor

        - `email_address: string`

          format: email

        - `ip_address: string`

        - `user_agent: string`

        - `user_id: string`

      - `UnauthenticatedUserActor object`

        - `type: optional "unauthenticated_user_actor"`

          default: unauthenticated_user_actor

        - `ip_address: string`

        - `user_agent: string`

        - `unauthenticated_email_address: optional string or null`

          format: email

      - `AnthropicActor object`

        - `type: optional "anthropic_actor"`

          default: anthropic_actor

        - `email_address: optional string or null`

          format: email

      - `SystemActor object`

        Automated background processing performed by Anthropic systems, acting
        without a user or customer credential.

        - `type: optional "system_actor"`

          default: system_actor

        - `service: optional string or null`

          Name of the automated process that performed the action, when known.

      - `AgentActor object`

        An agent acting under its own identity rather than a user's.

        - `type: optional "agent_actor"`

          default: agent_actor

        - `agent_id: string`

          The agent's ID, such as "cagt_01HX...".

      - `AdminAPIKeyActor object`

        - `type: optional "admin_api_key_actor"`

          default: admin_api_key_actor

        - `admin_api_key_id: string`

        - `ip_address: string`

        - `user_agent: string`

      - `ServiceAccountActor object`

        - `type: optional "service_account_actor"`

          default: service_account_actor

        - `ip_address: string`

        - `service_account_id: string`

        - `user_agent: string`

      - `ScimDirectorySyncActor object`

        - `type: optional "scim_directory_sync_actor"`

          default: scim_directory_sync_actor

        - `directory_id: string`

        - `workos_event_id: string`

        - `idp_connection_type: optional string or null`

      - `FederatedIdentityActor object`

        A federated external workload authenticated via a verified OIDC token.

        Carries the verified issuer, subject, and audience claims from the
        presented JWT.

        - `type: optional "federated_identity_actor"`

          default: federated_identity_actor

        - `issuer: string`

        - `subject: string`

        - `audience: optional array of string`

        - `ip_address: optional string or null`

        - `user_agent: optional string or null`

      - `FederatedActor object`

        An external identity asserted by a trusted provider — a cloud-provider
        gateway or a customer-registered federation issuer — acting without an
        Anthropic-provisioned account or service account.

        - `type: optional "federated_actor"`

          default: federated_actor

        - `provider: Aws or Azure or Gcp or Oidc`

          - `Aws object`

            Asserting party: the AWS account the organization is bound to.

            - `type: optional "aws"`

              default: aws

            - `account_id: string`

            - `signed_principal: string`

              The AWS-signed ARN of the IAM principal that requested the token.

          - `Azure object`

            Asserting party: the Azure subscription the organization is bound to.

            - `type: optional "azure"`

              default: azure

            - `subscription_id: string`

          - `Gcp object`

            Asserting party: the GCP project the organization is bound to.

            - `type: optional "gcp"`

              default: gcp

            - `project_number: string`

          - `Oidc object`

            Asserting party: a customer-registered OIDC federation issuer.

            - `type: optional "oidc"`

              default: oidc

            - `issuer: optional string or null`

              The federation issuer's URL. Null when the presented credential failed verification.

        - `ip_address: optional string or null`

        - `subject: optional string or null`

          The provider's verified identifier for the caller; its form depends on the provider.

        - `user_agent: optional string or null`

      - `AttestedDeviceActor object`

        An attested mobile device authenticated via Apple App Attest.

        - `type: optional "attested_device_actor"`

          default: attested_device_actor

        - `external_client_id: string`

        - `kid_hash: string`

        - `ip_address: optional string or null`

        - `user_agent: optional string or null`

    - `deleted_all: boolean`

      True when the entire team memory store for this scope was deleted in one request.

    - `id: optional string`

      Unique identifier for the activity, e.g. `activity_abcd1234`.

    - `created_at: optional string`

      When this activity occurred.

      format: date-time

    - `keys_deleted: optional array of string`

      Withdrawn and never populated. Use `keys_deleted_count` instead.

    - `keys_deleted_count: optional number or null`

      Number of team memory entries removed.

    - `keys_written: optional array of string`

      Withdrawn and never populated. Use `keys_written_count` instead.

    - `keys_written_count: optional number or null`

      Number of team memory entries created or updated.

    - `new_checksum: optional string or null`

      Checksum of the team memory after this change.

    - `organization_id: optional string or null`

      ID of the organization this activity is associated with.

    - `organization_uuid: optional string or null`

      Organization UUID where the activity occurred. Null when the activity is not tied to an organization (for example, login and logout events or calls to the Compliance API).

    - `previous_checksum: optional string or null`

      Checksum of the team memory before this change; null when the team memory did not exist.

    - `repo: optional string or null`

      Withdrawn and never populated.

    - `version: optional number or null`

      Version number of the team memory store after this change.
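
    Since `keys_written` and `keys_deleted` are never populated, the size of a change has to come from the count fields. A minimal sketch; the `summarizeMemoryUpdate` helper, its wording, and the sample values are hypothetical.

    ```typescript
    // Only the fields this sketch reads; the withdrawn arrays are left out.
    interface TeamMemoryUpdated {
      deleted_all: boolean;
      keys_deleted_count?: number | null;
      keys_written_count?: number | null;
      version?: number | null;
    }

    // Hypothetical helper: one summary line per team memory update.
    function summarizeMemoryUpdate(activity: TeamMemoryUpdated): string {
      const versionLabel = `v${activity.version ?? "?"}`;
      // The whole store for this scope was deleted in one request.
      if (activity.deleted_all) return `${versionLabel}: store deleted`;
      // The counts are optional and nullable in the schema. `??` keeps a real 0.
      const written = activity.keys_written_count ?? "?";
      const deleted = activity.keys_deleted_count ?? "?";
      return `${versionLabel}: ${written} written, ${deleted} deleted`;
    }

    // Hypothetical sample values.
    console.log(summarizeMemoryUpdate({
      deleted_all: false,
      keys_written_count: 3,
      keys_deleted_count: 0,
      version: 7,
    })); // v7: 3 written, 0 deleted
    ```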

  - `ClaudeCodeTeamOnboardingGuideUpdated object`

    A Claude Code team onboarding guide was created, updated, or deleted.

    - `type: optional "claude_code_team_onboarding_guide_updated"`

      default: claude_code_team_onboarding_guide_updated

    - `action: "created" or "deleted" or "unspecified" or "updated"`

      The state change applied to the onboarding guide.

      - `"created"`

      - `"deleted"`

      - `"unspecified"`

      - `"updated"`

    - `actor: APIActor or UserActor or UnauthenticatedUserActor or 9 more`

      - `APIActor object`

        - `type: optional "api_actor"`

          default: api_actor

        - `api_key_id: string`

        - `ip_address: string`

        - `user_agent: string`

      - `UserActor object`

        - `type: optional "user_actor"`

          default: user_actor

        - `email_address: string`

          format: email

        - `ip_address: string`

        - `user_agent: string`

        - `user_id: string`

      - `UnauthenticatedUserActor object`

        - `type: optional "unauthenticated_user_actor"`

          default: unauthenticated_user_actor

        - `ip_address: string`

        - `user_agent: string`

        - `unauthenticated_email_address: optional string or null`

          format: email

      - `AnthropicActor object`

        - `type: optional "anthropic_actor"`

          default: anthropic_actor

        - `email_address: optional string or null`

          format: email

      - `SystemActor object`

        Automated background processing performed by Anthropic systems, acting
        without a user or customer credential.

        - `type: optional "system_actor"`

          default: system_actor

        - `service: optional string or null`

          Name of the automated process that performed the action, when known.

      - `AgentActor object`

        An agent acting under its own identity rather than a user's.

        - `type: optional "agent_actor"`

          default: agent_actor

        - `agent_id: string`

          The agent's ID, such as "cagt_01HX...".

      - `AdminAPIKeyActor object`

        - `type: optional "admin_api_key_actor"`

          default: admin_api_key_actor

        - `admin_api_key_id: string`

        - `ip_address: string`

        - `user_agent: string`

      - `ServiceAccountActor object`

        - `type: optional "service_account_actor"`

          default: service_account_actor

        - `ip_address: string`

        - `service_account_id: string`

        - `user_agent: string`

      - `ScimDirectorySyncActor object`

        - `type: optional "scim_directory_sync_actor"`

          default: scim_directory_sync_actor

        - `directory_id: string`

        - `workos_event_id: string`

        - `idp_connection_type: optional string or null`

      - `FederatedIdentityActor object`

        A federated external workload authenticated via a verified OIDC token.

        Carries the verified issuer, subject, and audience claims from the
        presented JWT.

        - `type: optional "federated_identity_actor"`

          default: federated_identity_actor

        - `issuer: string`

        - `subject: string`

        - `audience: optional array of string`

        - `ip_address: optional string or null`

        - `user_agent: optional string or null`

      - `FederatedActor object`

        An external identity asserted by a trusted provider — a cloud-provider
        gateway or a customer-registered federation issuer — acting without an
        Anthropic-provisioned account or service account.

        - `type: optional "federated_actor"`

          default: federated_actor

        - `provider: Aws or Azure or Gcp or Oidc`

          - `Aws object`

            Asserting party: the AWS account the organization is bound to.

            - `type: optional "aws"`

              default: aws

            - `account_id: string`

            - `signed_principal: string`

              The AWS-signed ARN of the IAM principal that requested the token.

          - `Azure object`

            Asserting party: the Azure subscription the organization is bound to.

            - `type: optional "azure"`

              default: azure

            - `subscription_id: string`

          - `Gcp object`

            Asserting party: the GCP project the organization is bound to.

            - `type: optional "gcp"`

              default: gcp

            - `project_number: string`

          - `Oidc object`

            Asserting party: a customer-registered OIDC federation issuer.

            - `type: optional "oidc"`

              default: oidc

            - `issuer: optional string or null`

              The federation issuer's URL. Null when the presented credential failed verification.

        - `ip_address: optional string or null`

        - `subject: optional string or null`

          The provider's verified identifier for the caller; its form depends on the provider.

        - `user_agent: optional string or null`

      - `AttestedDeviceActor object`

        An attested mobile device authenticated via Apple App Attest.

        - `type: optional "attested_device_actor"`

          default: attested_device_actor

        - `external_client_id: string`

        - `kid_hash: string`

        - `ip_address: optional string or null`

        - `user_agent: optional string or null`

    - `guide_short_code: string`

      Short code identifying the onboarding guide. This is the public URL handle shown in the share link.

    - `id: optional string`

      Unique identifier for the activity, e.g. `activity_abcd1234`.

    - `created_at: optional string`

      When this activity occurred.

      format: date-time

    - `guide_id: optional string or null`

      Tagged ID of the onboarding guide.

    - `guide_name: optional string or null`

      Withdrawn and never populated.

    - `new_checksum: optional string or null`

      Checksum of the guide content after this change; null when the guide was deleted.

    - `organization_id: optional string or null`

      ID of the organization this activity is associated with.

    - `organization_uuid: optional string or null`

      Organization UUID where the activity occurred. Null when the activity is not tied to an organization (for example, login and logout events or calls to the Compliance API).

    - `previous_checksum: optional string or null`

      Checksum of the guide content before this change; null when the guide did not exist.

  - `ClaudeCodeUsageDataDeleted object`

    All of the organization's Claude Code usage data was deleted from its usage analytics.

    - `type: optional "claude_code_usage_data_deleted"`

      default: claude_code_usage_data_deleted

    - `actor: APIActor or UserActor or UnauthenticatedUserActor or 9 more`

      - `APIActor object`

        - `type: optional "api_actor"`

          default: api_actor

        - `api_key_id: string`

        - `ip_address: string`

        - `user_agent: string`

      - `UserActor object`

        - `type: optional "user_actor"`

          default: user_actor

        - `email_address: string`

          format: email

        - `ip_address: string`

        - `user_agent: string`

        - `user_id: string`

      - `UnauthenticatedUserActor object`

        - `type: optional "unauthenticated_user_actor"`

          default: unauthenticated_user_actor

        - `ip_address: string`

        - `user_agent: string`

        - `unauthenticated_email_address: optional string or null`

          format: email

      - `AnthropicActor object`

        - `type: optional "anthropic_actor"`

          default: anthropic_actor

        - `email_address: optional string or null`

          format: email

      - `SystemActor object`

        Automated background processing performed by Anthropic systems, acting
        without a user or customer credential.

        - `type: optional "system_actor"`

          default: system_actor

        - `service: optional string or null`

          Name of the automated process that performed the action, when known.

      - `AgentActor object`

        An agent acting under its own identity rather than a user's.

        - `type: optional "agent_actor"`

          default: agent_actor

        - `agent_id: string`

          The agent's ID, such as "cagt_01HX...".

      - `AdminAPIKeyActor object`

        - `type: optional "admin_api_key_actor"`

          default: admin_api_key_actor

        - `admin_api_key_id: string`

        - `ip_address: string`

        - `user_agent: string`

      - `ServiceAccountActor object`

        - `type: optional "service_account_actor"`

          default: service_account_actor

        - `ip_address: string`

        - `service_account_id: string`

        - `user_agent: string`

      - `ScimDirectorySyncActor object`

        - `type: optional "scim_directory_sync_actor"`

          default: scim_directory_sync_actor

        - `directory_id: string`

        - `workos_event_id: string`

        - `idp_connection_type: optional string or null`

      - `FederatedIdentityActor object`

        A federated external workload authenticated via a verified OIDC token.

        Carries the verified issuer, subject, and audience claims from the
        presented JWT.

        - `type: optional "federated_identity_actor"`

          default: federated_identity_actor

        - `issuer: string`

        - `subject: string`

        - `audience: optional array of string`

        - `ip_address: optional string or null`

        - `user_agent: optional string or null`

      - `FederatedActor object`

        An external identity asserted by a trusted provider — a cloud-provider
        gateway or a customer-registered federation issuer — acting without an
        Anthropic-provisioned account or service account.

        - `type: optional "federated_actor"`

          default: federated_actor

        - `provider: Aws or Azure or Gcp or Oidc`

          - `Aws object`

            Asserting party: the AWS account the organization is bound to.

            - `type: optional "aws"`

              default: aws

            - `account_id: string`

            - `signed_principal: string`

              The AWS-signed ARN of the IAM principal that requested the token.

          - `Azure object`

            Asserting party: the Azure subscription the organization is bound to.

            - `type: optional "azure"`

              default: azure

            - `subscription_id: string`

          - `Gcp object`

            Asserting party: the GCP project the organization is bound to.

            - `type: optional "gcp"`

              default: gcp

            - `project_number: string`

          - `Oidc object`

            Asserting party: a customer-registered OIDC federation issuer.

            - `type: optional "oidc"`

              default: oidc

            - `issuer: optional string or null`

              The federation issuer's URL. Null when the presented credential failed verification.

        - `ip_address: optional string or null`

        - `subject: optional string or null`

          The provider's verified identifier for the caller; its form depends on the provider.

        - `user_agent: optional string or null`

      - `AttestedDeviceActor object`

        An attested mobile device authenticated via Apple App Attest.

        - `type: optional "attested_device_actor"`

          default: attested_device_actor

        - `external_client_id: string`

        - `kid_hash: string`

        - `ip_address: optional string or null`

        - `user_agent: optional string or null`

    - `id: optional string`

      Unique identifier for the activity, e.g. `activity_abcd1234`.

    - `created_at: optional string`

      When this activity occurred.

      format: date-time

    - `organization_id: optional string or null`

      ID of the organization this activity is associated with.

    - `organization_uuid: optional string or null`

      UUID of the organization where the activity occurred. Null when the activity is not tied to an organization (for example, login and logout events or calls to the Compliance API).
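
    The `actor` variants carry different fields, so a client usually branches on `actor.type`. The following is a minimal sketch of that branching. The `describeActor` helper, the label format, and the choice of one identifying field per variant are assumptions for illustration; the type values and field names come from the schema.

    ```typescript
    // Assumption: one field per actor type is enough to label it in a report.
    // `anthropic_actor` is left out: its `email_address` is always null.
    const ID_FIELD = new Map<string, string>([
      ["api_actor", "api_key_id"],
      ["user_actor", "user_id"],
      ["unauthenticated_user_actor", "unauthenticated_email_address"],
      ["system_actor", "service"],
      ["agent_actor", "agent_id"],
      ["admin_api_key_actor", "admin_api_key_id"],
      ["service_account_actor", "service_account_id"],
      ["scim_directory_sync_actor", "directory_id"],
      ["federated_identity_actor", "subject"],
      ["federated_actor", "subject"],
      ["attested_device_actor", "external_client_id"],
    ]);

    // Hypothetical helper: returns "type:id", or only the type when no ID is available.
    function describeActor(actor: Record<string, unknown>): string {
      // `type` is optional in the schema, so fall back to a placeholder.
      const type = typeof actor.type === "string" ? actor.type : "unknown";
      const field = ID_FIELD.get(type);
      const id = field === undefined ? undefined : actor[field];
      // Several identifying fields are optional or nullable.
      return typeof id === "string" ? `${type}:${id}` : type;
    }
    ```

    Falling back to the bare type lets the helper handle null fields and unrecognized actor types without throwing.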

  - `ClaudeCodeUserMarketplacesUpdated object`

    A user's Claude Code plugin marketplace selections were updated on Anthropic servers.

    - `type: optional "claude_code_user_marketplaces_updated"`

      default: claude_code_user_marketplaces_updated

    - `actor: APIActor or UserActor or UnauthenticatedUserActor or 9 more`

      - `APIActor object`

        - `type: optional "api_actor"`

          default: api_actor

        - `api_key_id: string`

        - `ip_address: string`

        - `user_agent: string`

      - `UserActor object`

        - `type: optional "user_actor"`

          default: user_actor

        - `email_address: string`

          format: email

        - `ip_address: string`

        - `user_agent: string`

        - `user_id: string`

      - `UnauthenticatedUserActor object`

        - `type: optional "unauthenticated_user_actor"`

          default: unauthenticated_user_actor

        - `ip_address: string`

        - `user_agent: string`

        - `unauthenticated_email_address: optional string or null`

          format: email

      - `AnthropicActor object`

        - `type: optional "anthropic_actor"`

          default: anthropic_actor

        - `email_address: optional string or null`

          format: email

      - `SystemActor object`

        Automated background processing performed by Anthropic systems, acting
        without a user or customer credential.

        - `type: optional "system_actor"`

          default: system_actor

        - `service: optional string or null`

          Name of the automated process that performed the action, when known.

      - `AgentActor object`

        An agent acting under its own identity rather than a user's.

        - `type: optional "agent_actor"`

          default: agent_actor

        - `agent_id: string`

          The agent's ID, such as "cagt_01HX...".

      - `AdminAPIKeyActor object`

        - `type: optional "admin_api_key_actor"`

          default: admin_api_key_actor

        - `admin_api_key_id: string`

        - `ip_address: string`

        - `user_agent: string`

      - `ServiceAccountActor object`

        - `type: optional "service_account_actor"`

          default: service_account_actor

        - `ip_address: string`

        - `service_account_id: string`

        - `user_agent: string`

      - `ScimDirectorySyncActor object`

        - `type: optional "scim_directory_sync_actor"`

          default: scim_directory_sync_actor

        - `directory_id: string`

        - `workos_event_id: string`

        - `idp_connection_type: optional string or null`

      - `FederatedIdentityActor object`

        A federated external workload authenticated via a verified OIDC token.

        Carries the verified issuer, subject, and audience claims from the
        presented JWT.

        - `type: optional "federated_identity_actor"`

          default: federated_identity_actor

        - `issuer: string`

        - `subject: string`

        - `audience: optional array of string`

        - `ip_address: optional string or null`

        - `user_agent: optional string or null`

      - `FederatedActor object`

        An external identity asserted by a trusted provider — a cloud-provider
        gateway or a customer-registered federation issuer — acting without an
        Anthropic-provisioned account or service account.

        - `type: optional "federated_actor"`

          default: federated_actor

        - `provider: Aws or Azure or Gcp or Oidc`

          - `Aws object`

            Asserting party: the AWS account the organization is bound to.

            - `type: optional "aws"`

              default: aws

            - `account_id: string`

            - `signed_principal: string`

              The AWS-signed ARN of the IAM principal that requested the token.

          - `Azure object`

            Asserting party: the Azure subscription the organization is bound to.

            - `type: optional "azure"`

              default: azure

            - `subscription_id: string`

          - `Gcp object`

            Asserting party: the GCP project the organization is bound to.

            - `type: optional "gcp"`

              default: gcp

            - `project_number: string`

          - `Oidc object`

            Asserting party: a customer-registered OIDC federation issuer.

            - `type: optional "oidc"`

              default: oidc

            - `issuer: optional string or null`

              The federation issuer's URL. Null when the presented credential failed verification.

        - `ip_address: optional string or null`

        - `subject: optional string or null`

          The provider's verified identifier for the caller; its form depends on the provider.

        - `user_agent: optional string or null`

      - `AttestedDeviceActor object`

        An attested mobile device authenticated via Apple App Attest.

        - `type: optional "attested_device_actor"`

          default: attested_device_actor

        - `external_client_id: string`

        - `kid_hash: string`

        - `ip_address: optional string or null`

        - `user_agent: optional string or null`

    - `deleted_all: boolean`

      True when all of the user's marketplace selections were removed in one request.

    - `id: optional string`

      Unique identifier for the activity, e.g. `activity_abcd1234`.

    - `created_at: optional string`

      When this activity occurred.

      format: date-time

    - `keys_deleted: optional array of string`

      Withdrawn — never populated. See `keys_deleted_count`.

    - `keys_deleted_count: optional number or null`

      Number of marketplace selections removed.

    - `keys_written: optional array of string`

      Withdrawn — never populated. See `keys_written_count`.

    - `keys_written_count: optional number or null`

      Number of marketplace selections added or whose source changed.

    - `new_value: optional string or null`

      Withdrawn — never populated.

    - `organization_id: optional string or null`

      ID of the organization this activity is associated with.

    - `organization_uuid: optional string or null`

      UUID of the organization where the activity occurred. Null when the activity is not tied to an organization (for example, login and logout events or calls to the Compliance API).

    - `previous_value: optional string or null`

      Withdrawn — never populated.
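
    Because `keys_written`, `keys_deleted`, `new_value`, and `previous_value` are withdrawn for this activity, a summary has to rely on `deleted_all` and the two count fields. A minimal sketch follows; the interface name, the `summarizeMarketplaces` helper, and the wording of the summary are hypothetical.

    ```typescript
    // Hypothetical subset of the activity: only the change fields that are populated.
    interface MarketplacesUpdated {
      deleted_all: boolean;
      keys_written_count?: number | null;
      keys_deleted_count?: number | null;
    }

    // Hypothetical helper: builds a one-line summary of the change.
    function summarizeMarketplaces(activity: MarketplacesUpdated): string {
      if (activity.deleted_all) {
        return "all marketplace selections removed";
      }
      // The counts are optional and nullable in the schema.
      const written = activity.keys_written_count ?? "unknown";
      const deleted = activity.keys_deleted_count ?? "unknown";
      return `${written} added or changed, ${deleted} removed`;
    }
    ```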

  - `ClaudeCodeUserMemoryUpdated object`

    A user's synced private Claude Code memory was updated or deleted on Anthropic servers.

    - `type: optional "claude_code_user_memory_updated"`

      default: claude_code_user_memory_updated

    - `actor: APIActor or UserActor or UnauthenticatedUserActor or 9 more`

      - `APIActor object`

        - `type: optional "api_actor"`

          default: api_actor

        - `api_key_id: string`

        - `ip_address: string`

        - `user_agent: string`

      - `UserActor object`

        - `type: optional "user_actor"`

          default: user_actor

        - `email_address: string`

          format: email

        - `ip_address: string`

        - `user_agent: string`

        - `user_id: string`

      - `UnauthenticatedUserActor object`

        - `type: optional "unauthenticated_user_actor"`

          default: unauthenticated_user_actor

        - `ip_address: string`

        - `user_agent: string`

        - `unauthenticated_email_address: optional string or null`

          format: email

      - `AnthropicActor object`

        - `type: optional "anthropic_actor"`

          default: anthropic_actor

        - `email_address: optional string or null`

          format: email

      - `SystemActor object`

        Automated background processing performed by Anthropic systems, acting
        without a user or customer credential.

        - `type: optional "system_actor"`

          default: system_actor

        - `service: optional string or null`

          Name of the automated process that performed the action, when known.

      - `AgentActor object`

        An agent acting under its own identity rather than a user's.

        - `type: optional "agent_actor"`

          default: agent_actor

        - `agent_id: string`

          The agent's ID, such as "cagt_01HX...".

      - `AdminAPIKeyActor object`

        - `type: optional "admin_api_key_actor"`

          default: admin_api_key_actor

        - `admin_api_key_id: string`

        - `ip_address: string`

        - `user_agent: string`

      - `ServiceAccountActor object`

        - `type: optional "service_account_actor"`

          default: service_account_actor

        - `ip_address: string`

        - `service_account_id: string`

        - `user_agent: string`

      - `ScimDirectorySyncActor object`

        - `type: optional "scim_directory_sync_actor"`

          default: scim_directory_sync_actor

        - `directory_id: string`

        - `workos_event_id: string`

        - `idp_connection_type: optional string or null`

      - `FederatedIdentityActor object`

        A federated external workload authenticated via a verified OIDC token.

        Carries the verified issuer, subject, and audience claims from the
        presented JWT.

        - `type: optional "federated_identity_actor"`

          default: federated_identity_actor

        - `issuer: string`

        - `subject: string`

        - `audience: optional array of string`

        - `ip_address: optional string or null`

        - `user_agent: optional string or null`

      - `FederatedActor object`

        An external identity asserted by a trusted provider — a cloud-provider
        gateway or a customer-registered federation issuer — acting without an
        Anthropic-provisioned account or service account.

        - `type: optional "federated_actor"`

          default: federated_actor

        - `provider: Aws or Azure or Gcp or Oidc`

          - `Aws object`

            Asserting party: the AWS account the organization is bound to.

            - `type: optional "aws"`

              default: aws

            - `account_id: string`

            - `signed_principal: string`

              The AWS-signed ARN of the IAM principal that requested the token.

          - `Azure object`

            Asserting party: the Azure subscription the organization is bound to.

            - `type: optional "azure"`

              default: azure

            - `subscription_id: string`

          - `Gcp object`

            Asserting party: the GCP project the organization is bound to.

            - `type: optional "gcp"`

              default: gcp

            - `project_number: string`

          - `Oidc object`

            Asserting party: a customer-registered OIDC federation issuer.

            - `type: optional "oidc"`

              default: oidc

            - `issuer: optional string or null`

              The federation issuer's URL. Null when the presented credential failed verification.

        - `ip_address: optional string or null`

        - `subject: optional string or null`

          The provider's verified identifier for the caller; its form depends on the provider.

        - `user_agent: optional string or null`

      - `AttestedDeviceActor object`

        An attested mobile device authenticated via Apple App Attest.

        - `type: optional "attested_device_actor"`

          default: attested_device_actor

        - `external_client_id: string`

        - `kid_hash: string`

        - `ip_address: optional string or null`

        - `user_agent: optional string or null`

    - `deleted_all: boolean`

      True when the user's entire synced memory for this scope was deleted in one request.

    - `id: optional string`

      Unique identifier for the activity, e.g. `activity_abcd1234`.

    - `created_at: optional string`

      When this activity occurred.

      format: date-time

    - `keys_deleted: optional array of string`

      Withdrawn — never populated. See `keys_deleted_count`.

    - `keys_deleted_count: optional number or null`

      Number of memory file paths removed.

    - `keys_written: optional array of string`

      Withdrawn — never populated. See `keys_written_count`.

    - `keys_written_count: optional number or null`

      Number of memory file paths created or updated.

    - `new_checksum: optional string or null`

      Checksum of the user's synced memory after this change.

    - `organization_id: optional string or null`

      ID of the organization this activity is associated with.

    - `organization_uuid: optional string or null`

      UUID of the organization where the activity occurred. Null when the activity is not tied to an organization (for example, login and logout events or calls to the Compliance API).

    - `previous_checksum: optional string or null`

      Checksum of the user's synced memory before this change; null when the store did not exist.

    - `repo: optional string or null`

      Withdrawn — never populated.
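
    This activity type covers a first write, a later update, and a full deletion of the memory store. The sketch below tells them apart using `deleted_all` and `previous_checksum`. The `classifyMemoryChange` helper and its labels are hypothetical.

    ```typescript
    // Hypothetical subset of the activity fields used for classification.
    interface MemoryUpdated {
      deleted_all: boolean;
      previous_checksum?: string | null;
    }

    // Hypothetical labels, not values returned by the API.
    type MemoryChange = "deleted" | "created" | "updated";

    // Hypothetical helper: maps an activity to one of the labels.
    function classifyMemoryChange(activity: MemoryUpdated): MemoryChange {
      // The entire synced memory for this scope was deleted in one request.
      if (activity.deleted_all) return "deleted";
      // Null when the store did not exist.
      if (activity.previous_checksum === null) return "created";
      return "updated";
    }
    ```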

  - `ClaudeCodeUserPluginsUpdated object`

    A user's Claude Code plugin selections — which plugins are installed and enabled — were updated on Anthropic servers.

    - `type: optional "claude_code_user_plugins_updated"`

      default: claude_code_user_plugins_updated

    - `actor: APIActor or UserActor or UnauthenticatedUserActor or 9 more`

      - `APIActor object`

        - `type: optional "api_actor"`

          default: api_actor

        - `api_key_id: string`

        - `ip_address: string`

        - `user_agent: string`

      - `UserActor object`

        - `type: optional "user_actor"`

          default: user_actor

        - `email_address: string`

          format: email

        - `ip_address: string`

        - `user_agent: string`

        - `user_id: string`

      - `UnauthenticatedUserActor object`

        - `type: optional "unauthenticated_user_actor"`

          default: unauthenticated_user_actor

        - `ip_address: string`

        - `user_agent: string`

        - `unauthenticated_email_address: optional string or null`

          format: email

      - `AnthropicActor object`

        - `type: optional "anthropic_actor"`

          default: anthropic_actor

        - `email_address: optional string or null`

          format: email

      - `SystemActor object`

        Automated background processing performed by Anthropic systems, acting
        without a user or customer credential.

        - `type: optional "system_actor"`

          default: system_actor

        - `service: optional string or null`

          Name of the automated process that performed the action, when known.

      - `AgentActor object`

        An agent acting under its own identity rather than a user's.

        - `type: optional "agent_actor"`

          default: agent_actor

        - `agent_id: string`

          The agent's ID, such as "cagt_01HX...".

      - `AdminAPIKeyActor object`

        - `type: optional "admin_api_key_actor"`

          default: admin_api_key_actor

        - `admin_api_key_id: string`

        - `ip_address: string`

        - `user_agent: string`

      - `ServiceAccountActor object`

        - `type: optional "service_account_actor"`

          default: service_account_actor

        - `ip_address: string`

        - `service_account_id: string`

        - `user_agent: string`

      - `ScimDirectorySyncActor object`

        - `type: optional "scim_directory_sync_actor"`

          default: scim_directory_sync_actor

        - `directory_id: string`

        - `workos_event_id: string`

        - `idp_connection_type: optional string or null`

      - `FederatedIdentityActor object`

        A federated external workload authenticated via a verified OIDC token.

        Carries the verified issuer, subject, and audience claims from the
        presented JWT.

        - `type: optional "federated_identity_actor"`

          default: federated_identity_actor

        - `issuer: string`

        - `subject: string`

        - `audience: optional array of string`

        - `ip_address: optional string or null`

        - `user_agent: optional string or null`

      - `FederatedActor object`

        An external identity asserted by a trusted provider — a cloud-provider
        gateway or a customer-registered federation issuer — acting without an
        Anthropic-provisioned account or service account.

        - `type: optional "federated_actor"`

          default: federated_actor

        - `provider: Aws or Azure or Gcp or Oidc`

          - `Aws object`

            Asserting party: the AWS account the organization is bound to.

            - `type: optional "aws"`

              default: aws

            - `account_id: string`

            - `signed_principal: string`

              The AWS-signed ARN of the IAM principal that requested the token.

          - `Azure object`

            Asserting party: the Azure subscription the organization is bound to.

            - `type: optional "azure"`

              default: azure

            - `subscription_id: string`

          - `Gcp object`

            Asserting party: the GCP project the organization is bound to.

            - `type: optional "gcp"`

              default: gcp

            - `project_number: string`

          - `Oidc object`

            Asserting party: a customer-registered OIDC federation issuer.

            - `type: optional "oidc"`

              default: oidc

            - `issuer: optional string or null`

              The federation issuer's URL. Null when the presented credential failed verification.

        - `ip_address: optional string or null`

        - `subject: optional string or null`

          The provider's verified identifier for the caller; its form depends on the provider.

        - `user_agent: optional string or null`

      - `AttestedDeviceActor object`

        An attested mobile device authenticated via Apple App Attest.

        - `type: optional "attested_device_actor"`

          default: attested_device_actor

        - `external_client_id: string`

        - `kid_hash: string`

        - `ip_address: optional string or null`

        - `user_agent: optional string or null`

    - `deleted_all: boolean`

      True when all of the user's plugin selections were removed in one request.

    - `id: optional string`

      Unique identifier for the activity, e.g. `activity_abcd1234`.

    - `created_at: optional string`

      When this activity occurred.

      format: date-time

    - `keys_deleted: optional array of string`

      Withdrawn — never populated. See `keys_deleted_count`.

    - `keys_deleted_count: optional number or null`

      Number of plugin selections removed.

    - `keys_written: optional array of string`

      Withdrawn — never populated. See `keys_written_count`.

    - `keys_written_count: optional number or null`

      Number of plugin selections added or whose enabled state changed.

    - `new_value: optional string or null`

      The targeted plugin's new enabled state, when a single plugin's state changed.

    - `organization_id: optional string or null`

      ID of the organization this activity is associated with.

    - `organization_uuid: optional string or null`

      UUID of the organization where the activity occurred. Null when the activity is not tied to an organization (for example, login and logout events or calls to the Compliance API).

    - `previous_value: optional string or null`

      The targeted plugin's previous enabled state, when a single plugin's state changed; null when the plugin did not previously exist or multiple plugins changed.
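
    A null `previous_value` is ambiguous on its own: it can mean the plugin is new or that several plugins changed. Reading it together with `new_value` can separate the two cases. This minimal sketch assumes `new_value` is set only for single-plugin changes and treats both values as opaque strings; the `describePluginChange` helper and its messages are hypothetical.

    ```typescript
    // Hypothetical subset of the activity fields.
    interface PluginsUpdated {
      deleted_all: boolean;
      new_value?: string | null;
      previous_value?: string | null;
    }

    // Hypothetical helper: describes the change without parsing the state strings.
    function describePluginChange(activity: PluginsUpdated): string {
      if (activity.deleted_all) return "all plugin selections removed";
      // Assumption: no new_value means this was not a single-plugin state change.
      if (activity.new_value == null) return "see the count fields";
      // Assumption: a single-plugin change with no prior state is a newly added plugin.
      if (activity.previous_value == null) return `added as ${activity.new_value}`;
      return `changed from ${activity.previous_value} to ${activity.new_value}`;
    }
    ```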

  - `ClaudeCodeUserSettingsUpdated object`

    A user's synced Claude Code settings were updated or deleted on Anthropic servers.

    - `type: optional "claude_code_user_settings_updated"`

      default: claude_code_user_settings_updated

    - `actor: APIActor or UserActor or UnauthenticatedUserActor or 9 more`

      - `APIActor object`

        - `type: optional "api_actor"`

          default: api_actor

        - `api_key_id: string`

        - `ip_address: string`

        - `user_agent: string`

      - `UserActor object`

        - `type: optional "user_actor"`

          default: user_actor

        - `email_address: string`

          format: email

        - `ip_address: string`

        - `user_agent: string`

        - `user_id: string`

      - `UnauthenticatedUserActor object`

        - `type: optional "unauthenticated_user_actor"`

          default: unauthenticated_user_actor

        - `ip_address: string`

        - `user_agent: string`

        - `unauthenticated_email_address: optional string or null`

          format: email

      - `AnthropicActor object`

        - `type: optional "anthropic_actor"`

          default: anthropic_actor

        - `email_address: optional string or null`

          format: email

      - `SystemActor object`

        Automated background processing performed by Anthropic systems, acting
        without a user or customer credential.

        - `type: optional "system_actor"`

          default: system_actor

        - `service: optional string or null`

          Name of the automated process that performed the action, when known.

      - `AgentActor object`

        An agent acting under its own identity rather than a user's.

        - `type: optional "agent_actor"`

          default: agent_actor

        - `agent_id: string`

          The agent's ID, such as "cagt_01HX...".

      - `AdminAPIKeyActor object`

        - `type: optional "admin_api_key_actor"`

          default: admin_api_key_actor

        - `admin_api_key_id: string`

        - `ip_address: string`

        - `user_agent: string`

      - `ServiceAccountActor object`

        - `type: optional "service_account_actor"`

          default: service_account_actor

        - `ip_address: string`

        - `service_account_id: string`

        - `user_agent: string`

      - `ScimDirectorySyncActor object`

        - `type: optional "scim_directory_sync_actor"`

          default: scim_directory_sync_actor

        - `directory_id: string`

        - `workos_event_id: string`

        - `idp_connection_type: optional string or null`

      - `FederatedIdentityActor object`

        A federated external workload authenticated via a verified OIDC token.

        Carries the verified issuer, subject, and audience claims from the
        presented JWT.

        - `type: optional "federated_identity_actor"`

          default: federated_identity_actor

        - `issuer: string`

        - `subject: string`

        - `audience: optional array of string`

        - `ip_address: optional string or null`

        - `user_agent: optional string or null`

      - `FederatedActor object`

        An external identity asserted by a trusted provider — a cloud-provider
        gateway or a customer-registered federation issuer — acting without an
        Anthropic-provisioned account or service account.

        - `type: optional "federated_actor"`

          default: federated_actor

        - `provider: Aws or Azure or Gcp or Oidc`

          - `Aws object`

            Asserting party: the AWS account the organization is bound to.

            - `type: optional "aws"`

              default: aws

            - `account_id: string`

            - `signed_principal: string`

              The AWS-signed ARN of the IAM principal that requested the token.

          - `Azure object`

            Asserting party: the Azure subscription the organization is bound to.

            - `type: optional "azure"`

              default: azure

            - `subscription_id: string`

          - `Gcp object`

            Asserting party: the GCP project the organization is bound to.

            - `type: optional "gcp"`

              default: gcp

            - `project_number: string`

          - `Oidc object`

            Asserting party: a customer-registered OIDC federation issuer.

            - `type: optional "oidc"`

              default: oidc

            - `issuer: optional string or null`

              The federation issuer's URL. Null when the presented credential failed verification.

        - `ip_address: optional string or null`

        - `subject: optional string or null`

          The provider's verified identifier for the caller; its form depends on the provider.

        - `user_agent: optional string or null`

      - `AttestedDeviceActor object`

        An attested mobile device authenticated via Apple App Attest.

        - `type: optional "attested_device_actor"`

          default: attested_device_actor

        - `external_client_id: string`

        - `kid_hash: string`

        - `ip_address: optional string or null`

        - `user_agent: optional string or null`

    - `deleted_all: boolean`

      True when the user's entire synced settings store was deleted in one request.

    - `id: optional string`

      Unique identifier for the activity, e.g. `activity_abcd1234`.

    - `created_at: optional string`

      When this activity occurred.

      format: date-time

    - `keys_deleted: optional array of string`

      Withdrawn — never populated. See `keys_deleted_count`.

    - `keys_deleted_count: optional number or null`

      Number of settings entries removed.

    - `keys_written: optional array of string`

      Withdrawn — never populated. See `keys_written_count`.

    - `keys_written_count: optional number or null`

      Number of settings entries created or updated.

    - `new_checksum: optional string or null`

      Checksum of the user's synced settings after this change.

    - `organization_id: optional string or null`

      ID of the organization this activity is associated with.

    - `organization_uuid: optional string or null`

      UUID of the organization where the activity occurred. Null when the activity is not tied to an organization (for example, login and logout events or calls to the Compliance API).

    - `previous_checksum: optional string or null`

      Checksum of the user's synced settings before this change; null when the store did not exist.

  - `ClaudeDesktopDeploymentConfigurationUpdated object`

    An administrator created or replaced the organization's Claude Desktop deployment configuration, which tells members' desktop apps which inference provider to use and which desktop policies apply.

    The event does not include the configuration content. It records the resulting provider, status, and version; which endpoint settings changed and the host names they pointed at before and after; which settings that run or read something on members' machines changed; and which non-URL provider, project, account, or client settings changed.

    - `type: optional "claude_desktop_deployment_configuration_updated"`

      default: claude_desktop_deployment_configuration_updated

    - `actor: APIActor or UserActor or UnauthenticatedUserActor or 9 more`

      - `APIActor object`

        - `type: optional "api_actor"`

          default: api_actor

        - `api_key_id: string`

        - `ip_address: string`

        - `user_agent: string`

      - `UserActor object`

        - `type: optional "user_actor"`

          default: user_actor

        - `email_address: string`

          format: email

        - `ip_address: string`

        - `user_agent: string`

        - `user_id: string`

      - `UnauthenticatedUserActor object`

        - `type: optional "unauthenticated_user_actor"`

          default: unauthenticated_user_actor

        - `ip_address: string`

        - `user_agent: string`

        - `unauthenticated_email_address: optional string or null`

          format: email

      - `AnthropicActor object`

        - `type: optional "anthropic_actor"`

          default: anthropic_actor

        - `email_address: optional string or null`

          format: email

      - `SystemActor object`

        Automated background processing performed by Anthropic systems, acting
        without a user or customer credential.

        - `type: optional "system_actor"`

          default: system_actor

        - `service: optional string or null`

          Name of the automated process that performed the action, when known.

      - `AgentActor object`

        An agent acting under its own identity rather than a user's.

        - `type: optional "agent_actor"`

          default: agent_actor

        - `agent_id: string`

          The agent's ID, such as "cagt_01HX...".

      - `AdminAPIKeyActor object`

        - `type: optional "admin_api_key_actor"`

          default: admin_api_key_actor

        - `admin_api_key_id: string`

        - `ip_address: string`

        - `user_agent: string`

      - `ServiceAccountActor object`

        - `type: optional "service_account_actor"`

          default: service_account_actor

        - `ip_address: string`

        - `service_account_id: string`

        - `user_agent: string`

      - `ScimDirectorySyncActor object`

        - `type: optional "scim_directory_sync_actor"`

          default: scim_directory_sync_actor

        - `directory_id: string`

        - `workos_event_id: string`

        - `idp_connection_type: optional string or null`

      - `FederatedIdentityActor object`

        A federated external workload authenticated via a verified OIDC token.

        Carries the verified issuer, subject, and audience claims from the
        presented JWT.

        - `type: optional "federated_identity_actor"`

          default: federated_identity_actor

        - `issuer: string`

        - `subject: string`

        - `audience: optional array of string`

        - `ip_address: optional string or null`

        - `user_agent: optional string or null`

      - `FederatedActor object`

        An external identity asserted by a trusted provider — a cloud-provider
        gateway or a customer-registered federation issuer — acting without an
        Anthropic-provisioned account or service account.

        - `type: optional "federated_actor"`

          default: federated_actor

        - `provider: Aws or Azure or Gcp or Oidc`

          - `Aws object`

            Asserting party: the AWS account the organization is bound to.

            - `type: optional "aws"`

              default: aws

            - `account_id: string`

            - `signed_principal: string`

              The AWS-signed ARN of the IAM principal that requested the token.

          - `Azure object`

            Asserting party: the Azure subscription the organization is bound to.

            - `type: optional "azure"`

              default: azure

            - `subscription_id: string`

          - `Gcp object`

            Asserting party: the GCP project the organization is bound to.

            - `type: optional "gcp"`

              default: gcp

            - `project_number: string`

          - `Oidc object`

            Asserting party: a customer-registered OIDC federation issuer.

            - `type: optional "oidc"`

              default: oidc

            - `issuer: optional string or null`

              The federation issuer's URL. Null when the presented credential failed verification.

        - `ip_address: optional string or null`

        - `subject: optional string or null`

          The provider's verified identifier for the caller; its form depends on the provider.

        - `user_agent: optional string or null`

      - `AttestedDeviceActor object`

        An attested mobile device authenticated via Apple App Attest.

        - `type: optional "attested_device_actor"`

          default: attested_device_actor

        - `external_client_id: string`

        - `kid_hash: string`

        - `ip_address: optional string or null`

        - `user_agent: optional string or null`
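
      Each actor variant carries a different identifying field, so a client usually branches on `type` before reading one. The following is a minimal sketch of that lookup. The `type` values and field names come from the schema, while the `actorLabel` helper, the choice of field for each variant, and the sample values are illustrative assumptions.

      ```typescript
      // Loose shape: `type` is optional in the schema and the other fields vary by variant.
      type Actor = { type?: string; [field: string]: unknown };

      // Assumption: the field picked as the identifier for each variant is illustrative.
      const ID_FIELD: Record<string, string> = {
        api_actor: "api_key_id",
        user_actor: "user_id",
        unauthenticated_user_actor: "unauthenticated_email_address",
        anthropic_actor: "email_address",
        system_actor: "service",
        agent_actor: "agent_id",
        admin_api_key_actor: "admin_api_key_id",
        service_account_actor: "service_account_id",
        scim_directory_sync_actor: "directory_id",
        federated_identity_actor: "subject",
        federated_actor: "subject",
        attested_device_actor: "external_client_id",
      };

      // Hypothetical helper: returns "type:id", or only the type when no identifier is present.
      function actorLabel(actor: Actor): string {
        const type = actor.type ?? "unknown_actor";
        const field: string | undefined = ID_FIELD[type];
        const id = field === undefined ? undefined : actor[field];
        return typeof id === "string" ? `${type}:${id}` : type;
      }

      console.log(actorLabel({ type: "user_actor", user_id: "example-user" })); // user_actor:example-user
      console.log(actorLabel({ type: "system_actor", service: null })); // system_actor
      ```

      Falling back to the bare type covers the variants whose identifying field is nullable.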

    - `provider: "bedrock" or "foundry" or "gateway" or 3 more`

      The inference provider the configuration selects after the update.

      - `"bedrock"`

      - `"foundry"`

      - `"gateway"`

      - `"mantle"`

      - `"unspecified"`

      - `"vertex"`

    - `status: "active" or "disabled" or "unspecified"`

      Whether the configuration is active (delivered to members' desktop apps) or disabled after the update.

      - `"active"`

      - `"disabled"`

      - `"unspecified"`

    - `version: number`

      The configuration's version number after the update. It starts at 1 and increases by one each time the content or status changes.

    - `id: optional string`

      Unique identifier for the activity, e.g. "activity_abcd1234".

    - `created_at: optional string`

      When this activity occurred.

      format: date-time

    - `endpoint_changes: optional array of object`

      The endpoint settings whose value the update added, changed, or removed, given by setting path, each with the host it pointed at before and after. Endpoint settings are the inference endpoint, identity provider endpoints, telemetry collector, managed MCP servers, and banner links (organization-wide and per group). On the configuration's first version, this lists every endpoint setting the configuration states. Host lists that are not URLs are not endpoint entries: the workspace egress allowlist is reported under `local_execution_settings_changed`, and extra sign-in redirect referrer hosts are not reported.

      - `host: string`

        The host the setting points at after the update, in the same form as `previous_host`. Empty when the update removed the setting, or when its value has no recognizable host name. Equal to `previous_host` when another part of the URL (such as a tenant path) changed.

      - `previous_host: string`

        The host the setting pointed at before the update: a lowercase host name or IP literal, with the port when it is not 443. It never includes a path or query string. Empty when the setting was not set before the update, or when its stored value has no recognizable host name.

      - `setting: string`

        The setting, by path: `inference.baseUrl`, `inference.credential.ssoStartUrl`, `inference.credential.oidc.issuer` (or its siblings `.authorizationUrl`, `.tokenUrl`, and `.resource`), `otlp.endpoint`, `banner.linkUrl`, `mcp.managedServers["<server name>"].url`, or `group_settings["<group id>"].banner.linkUrl`. A list element is named in brackets by its JSON-quoted name.
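
      Comparing `previous_host` with `host` shows what kind of change an entry describes, although an empty string is ambiguous. The following is a minimal sketch of that comparison and of building a bracketed setting path. The helper names, result labels, and sample values are hypothetical, and it assumes `JSON.stringify` quotes a name the same way the API does.

      ```typescript
      interface EndpointChange {
        setting: string;
        previous_host: string;
        host: string;
      }

      // Hypothetical helper: the labels are illustrative, not API values.
      function classifyChange(change: EndpointChange): string {
        const { previous_host: before, host: after } = change;
        if (before === after) {
          // Equal non-empty hosts mean another part of the URL changed.
          return after === "" ? "no-recognizable-host" : "same-host";
        }
        // Empty can also mean the value has no recognizable host name.
        if (before === "") return "added-or-previously-unrecognizable";
        if (after === "") return "removed-or-unrecognizable";
        return "host-changed";
      }

      // Assumption: JSON.stringify matches the API's JSON quoting of list element names.
      function managedServerUrlPath(serverName: string): string {
        return `mcp.managedServers[${JSON.stringify(serverName)}].url`;
      }

      const sample: EndpointChange = {
        setting: managedServerUrlPath("docs"),
        previous_host: "old.example.com",
        host: "new.example.com:8443",
      };
      console.log(sample.setting); // mcp.managedServers["docs"].url
      console.log(classifyChange(sample)); // host-changed
      ```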

    - `identity_settings_changed: optional array of string`

      The non-URL settings whose value the update added, changed, or removed and that decide whose provider, project, account, tenant, or client members' desktop apps use. Each is given by setting path; the values themselves are never included. On the configuration's first version, this lists every such setting the configuration states.

      Within the inference settings, these are the provider itself (`inference.provider`) and its region; the Vertex AI project; the Azure AI Foundry resource and tenant; the Bedrock sign-in account, role, and region; the credential kind; the AWS region handed to a credential helper program; and the OAuth, OIDC, and workforce client IDs, audience, and billing project.

      Outside the inference settings, these are which preset a managed MCP server is; its search provider, tenant, client, cloud, and scope (for example, `mcp.managedServers["<server name>"].tenantId`); and the claude.ai import client ID (`claudeAiImport.oauthClientId`).

    - `local_execution_settings_changed: optional array of string`

      The local-execution settings, organization-wide and per group, whose value the update added, changed, or removed. Each is given by setting path, e.g. `inference.credential.command`, `mcp.localStdioEnabled`, or `mcp.managedServers["<server name>"].toolPolicy`; the values themselves are never included. On the configuration's first version, this lists every such setting the configuration states. Three kinds of setting are covered.

      Settings that name something on members' machines: a credential helper program; a local MCP server's command, arguments, or environment helper; a headers helper; or a cloud SDK directory, file, CLI, or named profile.

      Settings that decide what may run there without asking or where it may connect: a managed server's tool permissions and sign-in mode, the local-server and always-allow switches, extension loading and signing, auto mode, the disabled built-in tools, and the workspace egress allowlist.

      Settings that decide which managed servers a group's members are given: `group_settings["<group id>"].mcp.managedServers`, and `group_settings.entries` for the groups' priority order.

    - `organization_id: optional string or null`

      Organization ID this activity is associated with.

    - `organization_uuid: optional string or null`

      Organization UUID where the activity occurred. Null when the activity is not tied to an organization (for example, login and logout events or calls to the Compliance API).
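
    Because `version` starts at 1 and increases by one, a gap in the collected versions suggests a missed record, and version 1 lists every stated setting rather than a diff. The following is a minimal sketch of both checks, assuming the input is meant to hold one organization's full history of this activity. The helper names and sample records are hypothetical.

    ```typescript
    interface ConfigUpdate {
      version: number;
      identity_settings_changed?: string[];
      local_execution_settings_changed?: string[];
    }

    // Hypothetical helper: versions between 1 and the highest one seen that have no record.
    // Assumption: `updates` is meant to cover one organization's full history.
    function missingVersions(updates: ConfigUpdate[]): number[] {
      const versions = updates.map((u) => u.version);
      const seen = new Set(versions);
      const latest = Math.max(0, ...versions);
      const missing: number[] = [];
      for (let v = 1; v <= latest; v++) {
        if (!seen.has(v)) missing.push(v);
      }
      return missing;
    }

    // Hypothetical helper: identity and local-execution paths changed from an earlier version.
    function changedPaths(update: ConfigUpdate): string[] {
      // Version 1 lists every stated setting, so there is no earlier version to differ from.
      if (update.version === 1) return [];
      return [
        ...(update.identity_settings_changed ?? []),
        ...(update.local_execution_settings_changed ?? []),
      ];
    }

    const updates: ConfigUpdate[] = [
      { version: 1, identity_settings_changed: ["inference.provider"] },
      { version: 3, local_execution_settings_changed: ["mcp.localStdioEnabled"] },
    ];
    console.log(missingVersions(updates).join(",")); // 2
    console.log(changedPaths(updates[1]).join(",")); // mcp.localStdioEnabled
    ```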

  - `ClaudeDirectoryCaseCreated object`

    A member of the organization opened a case in the Claude directory, such as a request for Verified status or an appeal of a directory decision.

    - `type: optional "claude_directory_case_created"`

      default: claude_directory_case_created

    - `actor: APIActor or UserActor or UnauthenticatedUserActor or 9 more`

      - `APIActor object`

        - `type: optional "api_actor"`

          default: api_actor

        - `api_key_id: string`

        - `ip_address: string`

        - `user_agent: string`

      - `UserActor object`

        - `type: optional "user_actor"`

          default: user_actor

        - `email_address: string`

          format: email

        - `ip_address: string`

        - `user_agent: string`

        - `user_id: string`

      - `UnauthenticatedUserActor object`

        - `type: optional "unauthenticated_user_actor"`

          default: unauthenticated_user_actor

        - `ip_address: string`

        - `user_agent: string`

        - `unauthenticated_email_address: optional string or null`

          format: email

      - `AnthropicActor object`

        - `type: optional "anthropic_actor"`

          default: anthropic_actor

        - `email_address: optional string or null`

          format: email

      - `SystemActor object`

        Automated background processing performed by Anthropic systems, acting
        without a user or customer credential.

        - `type: optional "system_actor"`

          default: system_actor

        - `service: optional string or null`

          Name of the automated process that performed the action, when known.

      - `AgentActor object`

        An agent acting under its own identity rather than a user's.

        - `type: optional "agent_actor"`

          default: agent_actor

        - `agent_id: string`

          The agent's ID, such as "cagt_01HX...".

      - `AdminAPIKeyActor object`

        - `type: optional "admin_api_key_actor"`

          default: admin_api_key_actor

        - `admin_api_key_id: string`

        - `ip_address: string`

        - `user_agent: string`

      - `ServiceAccountActor object`

        - `type: optional "service_account_actor"`

          default: service_account_actor

        - `ip_address: string`

        - `service_account_id: string`

        - `user_agent: string`

      - `ScimDirectorySyncActor object`

        - `type: optional "scim_directory_sync_actor"`

          default: scim_directory_sync_actor

        - `directory_id: string`

        - `workos_event_id: string`

        - `idp_connection_type: optional string or null`

      - `FederatedIdentityActor object`

        A federated external workload authenticated via a verified OIDC token.

        Carries the verified issuer, subject, and audience claims from the
        presented JWT.

        - `type: optional "federated_identity_actor"`

          default: federated_identity_actor

        - `issuer: string`

        - `subject: string`

        - `audience: optional array of string`

        - `ip_address: optional string or null`

        - `user_agent: optional string or null`

      - `FederatedActor object`

        An external identity asserted by a trusted provider — a cloud-provider
        gateway or a customer-registered federation issuer — acting without an
        Anthropic-provisioned account or service account.

        - `type: optional "federated_actor"`

          default: federated_actor

        - `provider: Aws or Azure or Gcp or Oidc`

          - `Aws object`

            Asserting party: the AWS account the organization is bound to.

            - `type: optional "aws"`

              default: aws

            - `account_id: string`

            - `signed_principal: string`

              The AWS-signed ARN of the IAM principal that requested the token.

          - `Azure object`

            Asserting party: the Azure subscription the organization is bound to.

            - `type: optional "azure"`

              default: azure

            - `subscription_id: string`

          - `Gcp object`

            Asserting party: the GCP project the organization is bound to.

            - `type: optional "gcp"`

              default: gcp

            - `project_number: string`

          - `Oidc object`

            Asserting party: a customer-registered OIDC federation issuer.

            - `type: optional "oidc"`

              default: oidc

            - `issuer: optional string or null`

              The federation issuer's URL. Null when the presented credential failed verification.

        - `ip_address: optional string or null`

        - `subject: optional string or null`

          The provider's verified identifier for the caller; its form depends on the provider.

        - `user_agent: optional string or null`

      - `AttestedDeviceActor object`

        An attested mobile device authenticated via Apple App Attest.

        - `type: optional "attested_device_actor"`

          default: attested_device_actor

        - `external_client_id: string`

        - `kid_hash: string`

        - `ip_address: optional string or null`

        - `user_agent: optional string or null`

    - `case_id: string`

      The case that was opened, e.g. "dcas_01HX...".

    - `case_type: "appeal" or "oauth_app_review" or "unspecified" or 2 more`

      What the case asks for.

      - `"appeal"`

      - `"oauth_app_review"`

      - `"unspecified"`

      - `"upload_hosts_request"`

      - `"verified_request"`

    - `id: optional string`

      Unique identifier for the activity, e.g. "activity_abcd1234".

    - `created_at: optional string`

      When this activity occurred.

      format: date-time

    - `organization_id: optional string or null`

      Organization ID this activity is associated with.

    - `organization_uuid: optional string or null`

      Organization UUID where the activity occurred. Null when the activity is not tied to an organization (for example, login and logout events or calls to the Compliance API).

  - `ClaudeDirectoryCaseReplied object`

    A member of the organization replied to one of the organization's open cases in the Claude directory.

    - `type: optional "claude_directory_case_replied"`

      default: claude_directory_case_replied

    - `actor: APIActor or UserActor or UnauthenticatedUserActor or 9 more`

      - `APIActor object`

        - `type: optional "api_actor"`

          default: api_actor

        - `api_key_id: string`

        - `ip_address: string`

        - `user_agent: string`

      - `UserActor object`

        - `type: optional "user_actor"`

          default: user_actor

        - `email_address: string`

          format: email

        - `ip_address: string`

        - `user_agent: string`

        - `user_id: string`

      - `UnauthenticatedUserActor object`

        - `type: optional "unauthenticated_user_actor"`

          default: unauthenticated_user_actor

        - `ip_address: string`

        - `user_agent: string`

        - `unauthenticated_email_address: optional string or null`

          format: email

      - `AnthropicActor object`

        - `type: optional "anthropic_actor"`

          default: anthropic_actor

        - `email_address: optional string or null`

          format: email

      - `SystemActor object`

        Automated background processing performed by Anthropic systems, acting
        without a user or customer credential.

        - `type: optional "system_actor"`

          default: system_actor

        - `service: optional string or null`

          Name of the automated process that performed the action, when known.

      - `AgentActor object`

        An agent acting under its own identity rather than a user's.

        - `type: optional "agent_actor"`

          default: agent_actor

        - `agent_id: string`

          The agent's ID, such as "cagt_01HX...".

      - `AdminAPIKeyActor object`

        - `type: optional "admin_api_key_actor"`

          default: admin_api_key_actor

        - `admin_api_key_id: string`

        - `ip_address: string`

        - `user_agent: string`

      - `ServiceAccountActor object`

        - `type: optional "service_account_actor"`

          default: service_account_actor

        - `ip_address: string`

        - `service_account_id: string`

        - `user_agent: string`

      - `ScimDirectorySyncActor object`

        - `type: optional "scim_directory_sync_actor"`

          default: scim_directory_sync_actor

        - `directory_id: string`

        - `workos_event_id: string`

        - `idp_connection_type: optional string or null`

      - `FederatedIdentityActor object`

        A federated external workload authenticated via a verified OIDC token.

        Carries the verified issuer, subject, and audience claims from the
        presented JWT.

        - `type: optional "federated_identity_actor"`

          default: federated_identity_actor

        - `issuer: string`

        - `subject: string`

        - `audience: optional array of string`

        - `ip_address: optional string or null`

        - `user_agent: optional string or null`

      - `FederatedActor object`

        An external identity asserted by a trusted provider — a cloud-provider
        gateway or a customer-registered federation issuer — acting without an
        Anthropic-provisioned account or service account.

        - `type: optional "federated_actor"`

          default: federated_actor

        - `provider: Aws or Azure or Gcp or Oidc`

          - `Aws object`

            Asserting party: the AWS account the organization is bound to.

            - `type: optional "aws"`

              default: aws

            - `account_id: string`

            - `signed_principal: string`

              The AWS-signed ARN of the IAM principal that requested the token.

          - `Azure object`

            Asserting party: the Azure subscription the organization is bound to.

            - `type: optional "azure"`

              default: azure

            - `subscription_id: string`

          - `Gcp object`

            Asserting party: the GCP project the organization is bound to.

            - `type: optional "gcp"`

              default: gcp

            - `project_number: string`

          - `Oidc object`

            Asserting party: a customer-registered OIDC federation issuer.

            - `type: optional "oidc"`

              default: oidc

            - `issuer: optional string or null`

              The federation issuer's URL. Null when the presented credential failed verification.

        - `ip_address: optional string or null`

        - `subject: optional string or null`

          The provider's verified identifier for the caller; its form depends on the provider.

        - `user_agent: optional string or null`

      - `AttestedDeviceActor object`

        An attested mobile device authenticated via Apple App Attest.

        - `type: optional "attested_device_actor"`

          default: attested_device_actor

        - `external_client_id: string`

        - `kid_hash: string`

        - `ip_address: optional string or null`

        - `user_agent: optional string or null`

    - `case_id: string`

      The case that was replied to, e.g. "dcas_01HX...".

    - `case_type: "appeal" or "unspecified" or "upload_hosts_request" or "verified_request"`

      What the case asks for.

      - `"appeal"`

      - `"unspecified"`

      - `"upload_hosts_request"`

      - `"verified_request"`

    - `id: optional string`

      Unique identifier for the activity, e.g. "activity_abcd1234".

    - `created_at: optional string`

      When this activity occurred.

      format: date-time

    - `organization_id: optional string or null`

      Organization ID this activity is associated with.

    - `organization_uuid: optional string or null`

      Organization UUID where the activity occurred. Null when the activity is not tied to an organization (for example, login and logout events or calls to the Compliance API).
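
    Case creation and reply records both carry `case_id`, so they can be joined on it. The following is a minimal sketch that counts member replies per case regardless of the order in which records arrive. The `replyCounts` helper and the sample case IDs are hypothetical.

    ```typescript
    interface CaseActivity {
      type?: string;
      case_id: string;
    }

    // Hypothetical helper: maps each case_id to the number of reply records seen for it.
    function replyCounts(activities: CaseActivity[]): Map<string, number> {
      const counts = new Map<string, number>();
      for (const activity of activities) {
        const current = counts.get(activity.case_id) ?? 0;
        if (activity.type === "claude_directory_case_created") {
          // Keep any count already recorded, in case a reply was read first.
          counts.set(activity.case_id, current);
        } else if (activity.type === "claude_directory_case_replied") {
          counts.set(activity.case_id, current + 1);
        }
      }
      return counts;
    }

    // Hypothetical case IDs, not the real ID format.
    const counts = replyCounts([
      { type: "claude_directory_case_replied", case_id: "case-a" },
      { type: "claude_directory_case_created", case_id: "case-a" },
      { type: "claude_directory_case_created", case_id: "case-b" },
    ]);
    console.log(counts.get("case-a"), counts.get("case-b")); // 1 0
    ```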

  - `ClaudeDirectoryDomainAdded object`

    An organization added a domain name it intends to prove it controls; this is separate from the organization's email domains.

    - `type: optional "claude_directory_domain_added"`

      default: claude_directory_domain_added

    - `actor: APIActor or UserActor or UnauthenticatedUserActor or 9 more`

      - `APIActor object`

        - `type: optional "api_actor"`

          default: api_actor

        - `api_key_id: string`

        - `ip_address: string`

        - `user_agent: string`

      - `UserActor object`

        - `type: optional "user_actor"`

          default: user_actor

        - `email_address: string`

          format: email

        - `ip_address: string`

        - `user_agent: string`

        - `user_id: string`

      - `UnauthenticatedUserActor object`

        - `type: optional "unauthenticated_user_actor"`

          default: unauthenticated_user_actor

        - `ip_address: string`

        - `user_agent: string`

        - `unauthenticated_email_address: optional string or null`

          format: email

      - `AnthropicActor object`

        - `type: optional "anthropic_actor"`

          default: anthropic_actor

        - `email_address: optional string or null`

          format: email

      - `SystemActor object`

        Automated background processing performed by Anthropic systems, acting
        without a user or customer credential.

        - `type: optional "system_actor"`

          default: system_actor

        - `service: optional string or null`

          Name of the automated process that performed the action, when known.

      - `AgentActor object`

        An agent acting under its own identity rather than a user's.

        - `type: optional "agent_actor"`

          default: agent_actor

        - `agent_id: string`

          The agent's ID, such as "cagt_01HX...".

      - `AdminAPIKeyActor object`

        - `type: optional "admin_api_key_actor"`

          default: admin_api_key_actor

        - `admin_api_key_id: string`

        - `ip_address: string`

        - `user_agent: string`

      - `ServiceAccountActor object`

        - `type: optional "service_account_actor"`

          default: service_account_actor

        - `ip_address: string`

        - `service_account_id: string`

        - `user_agent: string`

      - `ScimDirectorySyncActor object`

        - `type: optional "scim_directory_sync_actor"`

          default: scim_directory_sync_actor

        - `directory_id: string`

        - `workos_event_id: string`

        - `idp_connection_type: optional string or null`

      - `FederatedIdentityActor object`

        A federated external workload authenticated via a verified OIDC token.

        Carries the verified issuer, subject, and audience claims from the
        presented JWT.

        - `type: optional "federated_identity_actor"`

          default: federated_identity_actor

        - `issuer: string`

        - `subject: string`

        - `audience: optional array of string`

        - `ip_address: optional string or null`

        - `user_agent: optional string or null`

      - `FederatedActor object`

        An external identity asserted by a trusted provider — a cloud-provider
        gateway or a customer-registered federation issuer — acting without an
        Anthropic-provisioned account or service account.

        - `type: optional "federated_actor"`

          default: federated_actor

        - `provider: Aws or Azure or Gcp or Oidc`

          - `Aws object`

            Asserting party: the AWS account the organization is bound to.

            - `type: optional "aws"`

              default: aws

            - `account_id: string`

            - `signed_principal: string`

              The AWS-signed ARN of the IAM principal that requested the token.

          - `Azure object`

            Asserting party: the Azure subscription the organization is bound to.

            - `type: optional "azure"`

              default: azure

            - `subscription_id: string`

          - `Gcp object`

            Asserting party: the GCP project the organization is bound to.

            - `type: optional "gcp"`

              default: gcp

            - `project_number: string`

          - `Oidc object`

            Asserting party: a customer-registered OIDC federation issuer.

            - `type: optional "oidc"`

              default: oidc

            - `issuer: optional string or null`

              The federation issuer's URL. Null when the presented credential failed verification.

        - `ip_address: optional string or null`

        - `subject: optional string or null`

          The provider's verified identifier for the caller; its form depends on the provider.

        - `user_agent: optional string or null`

      - `AttestedDeviceActor object`

        An attested mobile device authenticated via Apple App Attest.

        - `type: optional "attested_device_actor"`

          default: attested_device_actor

        - `external_client_id: string`

        - `kid_hash: string`

        - `ip_address: optional string or null`

        - `user_agent: optional string or null`

    - `domain: string`

      The domain name that was added, e.g. "example.com".

    - `id: optional string`

      Unique identifier for the activity, e.g. "activity_abcd1234".

    - `created_at: optional string`

      When this activity occurred.

      format: date-time

    - `organization_id: optional string or null`

      Organization ID this activity is associated with.

    - `organization_uuid: optional string or null`

      Organization UUID where the activity occurred. Null when the activity is not tied to an organization (for example, login and logout events or calls to the Compliance API).

  - `ClaudeDirectoryDomainChecked object`

    A check ran to determine whether an organization controls a domain name it added; this is separate from the organization's email domains.

    - `type: optional "claude_directory_domain_checked"`

      default: claude_directory_domain_checked

    - `actor: APIActor or UserActor or UnauthenticatedUserActor or 9 more`

      - `APIActor object`

        - `type: optional "api_actor"`

          default: api_actor

        - `api_key_id: string`

        - `ip_address: string`

        - `user_agent: string`

      - `UserActor object`

        - `type: optional "user_actor"`

          default: user_actor

        - `email_address: string`

          format: email

        - `ip_address: string`

        - `user_agent: string`

        - `user_id: string`

      - `UnauthenticatedUserActor object`

        - `type: optional "unauthenticated_user_actor"`

          default: unauthenticated_user_actor

        - `ip_address: string`

        - `user_agent: string`

        - `unauthenticated_email_address: optional string or null`

          format: email

      - `AnthropicActor object`

        - `type: optional "anthropic_actor"`

          default: anthropic_actor

        - `email_address: optional string or null`

          format: email

      - `SystemActor object`

        Automated background processing performed by Anthropic systems, acting
        without a user or customer credential.

        - `type: optional "system_actor"`

          default: system_actor

        - `service: optional string or null`

          Name of the automated process that performed the action, when known.

      - `AgentActor object`

        An agent acting under its own identity rather than a user's.

        - `type: optional "agent_actor"`

          default: agent_actor

        - `agent_id: string`

          The agent's ID, such as "cagt_01HX...".

      - `AdminAPIKeyActor object`

        - `type: optional "admin_api_key_actor"`

          default: admin_api_key_actor

        - `admin_api_key_id: string`

        - `ip_address: string`

        - `user_agent: string`

      - `ServiceAccountActor object`

        - `type: optional "service_account_actor"`

          default: service_account_actor

        - `ip_address: string`

        - `service_account_id: string`

        - `user_agent: string`

      - `ScimDirectorySyncActor object`

        - `type: optional "scim_directory_sync_actor"`

          default: scim_directory_sync_actor

        - `directory_id: string`

        - `workos_event_id: string`

        - `idp_connection_type: optional string or null`

      - `FederatedIdentityActor object`

        A federated external workload authenticated via a verified OIDC token.

        Carries the verified issuer, subject, and audience claims from the
        presented JWT.

        - `type: optional "federated_identity_actor"`

          default: federated_identity_actor

        - `issuer: string`

        - `subject: string`

        - `audience: optional array of string`

        - `ip_address: optional string or null`

        - `user_agent: optional string or null`

      - `FederatedActor object`

        An external identity asserted by a trusted provider — a cloud-provider
        gateway or a customer-registered federation issuer — acting without an
        Anthropic-provisioned account or service account.

        - `type: optional "federated_actor"`

          default: federated_actor

        - `provider: Aws or Azure or Gcp or Oidc`

          - `Aws object`

            Asserting party: the AWS account the organization is bound to.

            - `type: optional "aws"`

              default: aws

            - `account_id: string`

            - `signed_principal: string`

              The AWS-signed ARN of the IAM principal that requested the token.

          - `Azure object`

            Asserting party: the Azure subscription the organization is bound to.

            - `type: optional "azure"`

              default: azure

            - `subscription_id: string`

          - `Gcp object`

            Asserting party: the GCP project the organization is bound to.

            - `type: optional "gcp"`

              default: gcp

            - `project_number: string`

          - `Oidc object`

            Asserting party: a customer-registered OIDC federation issuer.

            - `type: optional "oidc"`

              default: oidc

            - `issuer: optional string or null`

              The federation issuer's URL. Null when the presented credential failed verification.

        - `ip_address: optional string or null`

        - `subject: optional string or null`

          The provider's verified identifier for the caller; its form depends on the provider.

        - `user_agent: optional string or null`

      - `AttestedDeviceActor object`

        An attested mobile device authenticated via Apple App Attest.

        - `type: optional "attested_device_actor"`

          default: attested_device_actor

        - `external_client_id: string`

        - `kid_hash: string`

        - `ip_address: optional string or null`

        - `user_agent: optional string or null`

    - `domain: string`

      The domain name that was checked, e.g. "example.com".

    - `method: "dns_txt" or "unspecified"`

      How the domain name was checked. `dns_txt`: by looking for a DNS TXT record for the domain name.

      - `"dns_txt"`

      - `"unspecified"`

    - `result: "could_not_check" or "not_proven" or "proven" or "unspecified"`

      What the check found. `proven`: the DNS TXT record that proves control was found. `not_proven`: the check got a usable answer from the domain's DNS, and that record was not in it. `could_not_check`: the check got no usable answer from the domain's DNS; this says nothing about who controls the domain name.

      - `"could_not_check"`

      - `"not_proven"`

      - `"proven"`

      - `"unspecified"`

    - `id: optional string`

      Unique identifier for the activity, e.g. "activity_abcd1234".

    - `created_at: optional string`

      When this activity occurred.

      format: date-time

    - `organization_id: optional string or null`

      ID of the organization this activity is associated with.

    - `organization_uuid: optional string or null`

      Organization UUID where the activity occurred. Null when the activity is not tied to an organization (for example, login and logout events or calls to the Compliance API).

    - `proven_after_check: optional boolean or null`

      Whether the domain name is proven after this check. This can differ from `result`: a domain name that an earlier check proved can stay proven when this check does not find the proof.
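
Because `result` and `proven_after_check` can disagree, a consumer may want to report them separately. This minimal sketch assumes each activity has been decoded from JSON into a `dict`; `describe_domain_check`, its labels, and the sample record are hypothetical.

```python
from typing import Any

# Hypothetical labels for the documented `result` values.
FINDINGS = {
    "proven": "TXT record found",
    "not_proven": "TXT record missing",
    "could_not_check": "no usable DNS answer",
}


def describe_domain_check(activity: dict[str, Any]) -> str:
    """Summarize what one check found and the proof state after it."""
    # "unspecified" (or any value not listed above) gets a neutral label.
    finding = FINDINGS.get(activity["result"], "result unspecified")

    # The field is optional and nullable, so a missing value means unknown, not false.
    proven = activity.get("proven_after_check")
    if proven is None:
        state = "proof state not reported"
    elif proven:
        state = "proven after check"
    else:
        state = "not proven after check"
    return f"{activity['domain']}: {finding}; {state}"


# Hypothetical record: this check missed the record, but an earlier proof still holds.
sample = {"domain": "example.com", "result": "not_proven", "proven_after_check": True}
print(describe_domain_check(sample))
# example.com: TXT record missing; proven after check
```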

  - `ClaudeDirectoryDomainRemoved object`

    An organization removed a domain name it had added; this is separate from the organization's email domains. Also recorded when an organization re-adds a domain name that it did not prove in the time allowed: the name is removed and then added again, so a `claude_directory_domain_added` record for the same name is created just after this one.

    - `type: optional "claude_directory_domain_removed"`

      default: claude_directory_domain_removed

    - `actor: APIActor or UserActor or UnauthenticatedUserActor or 9 more`

      - `APIActor object`

        - `type: optional "api_actor"`

          default: api_actor

        - `api_key_id: string`

        - `ip_address: string`

        - `user_agent: string`

      - `UserActor object`

        - `type: optional "user_actor"`

          default: user_actor

        - `email_address: string`

          format: email

        - `ip_address: string`

        - `user_agent: string`

        - `user_id: string`

      - `UnauthenticatedUserActor object`

        - `type: optional "unauthenticated_user_actor"`

          default: unauthenticated_user_actor

        - `ip_address: string`

        - `user_agent: string`

        - `unauthenticated_email_address: optional string or null`

          format: email

      - `AnthropicActor object`

        - `type: optional "anthropic_actor"`

          default: anthropic_actor

        - `email_address: optional string or null`

          format: email

      - `SystemActor object`

        Automated background processing performed by Anthropic systems, acting
        without a user or customer credential.

        - `type: optional "system_actor"`

          default: system_actor

        - `service: optional string or null`

          Name of the automated process that performed the action, when known.

      - `AgentActor object`

        An agent acting under its own identity rather than a user's.

        - `type: optional "agent_actor"`

          default: agent_actor

        - `agent_id: string`

          The agent's ID, such as "cagt_01HX...".

      - `AdminAPIKeyActor object`

        - `type: optional "admin_api_key_actor"`

          default: admin_api_key_actor

        - `admin_api_key_id: string`

        - `ip_address: string`

        - `user_agent: string`

      - `ServiceAccountActor object`

        - `type: optional "service_account_actor"`

          default: service_account_actor

        - `ip_address: string`

        - `service_account_id: string`

        - `user_agent: string`

      - `ScimDirectorySyncActor object`

        - `type: optional "scim_directory_sync_actor"`

          default: scim_directory_sync_actor

        - `directory_id: string`

        - `workos_event_id: string`

        - `idp_connection_type: optional string or null`

      - `FederatedIdentityActor object`

        A federated external workload authenticated via a verified OIDC token.

        Carries the verified issuer, subject, and audience claims from the
        presented JWT.

        - `type: optional "federated_identity_actor"`

          default: federated_identity_actor

        - `issuer: string`

        - `subject: string`

        - `audience: optional array of string`

        - `ip_address: optional string or null`

        - `user_agent: optional string or null`

      - `FederatedActor object`

        An external identity asserted by a trusted provider — a cloud-provider
        gateway or a customer-registered federation issuer — acting without an
        Anthropic-provisioned account or service account.

        - `type: optional "federated_actor"`

          default: federated_actor

        - `provider: Aws or Azure or Gcp or Oidc`

          - `Aws object`

            Asserting party: the AWS account the organization is bound to.

            - `type: optional "aws"`

              default: aws

            - `account_id: string`

            - `signed_principal: string`

              The AWS-signed ARN of the IAM principal that requested the token.

          - `Azure object`

            Asserting party: the Azure subscription the organization is bound to.

            - `type: optional "azure"`

              default: azure

            - `subscription_id: string`

          - `Gcp object`

            Asserting party: the GCP project the organization is bound to.

            - `type: optional "gcp"`

              default: gcp

            - `project_number: string`

          - `Oidc object`

            Asserting party: a customer-registered OIDC federation issuer.

            - `type: optional "oidc"`

              default: oidc

            - `issuer: optional string or null`

              The federation issuer's URL. Null when the presented credential failed verification.

        - `ip_address: optional string or null`

        - `subject: optional string or null`

          The provider's verified identifier for the caller; its form depends on the provider.

        - `user_agent: optional string or null`

      - `AttestedDeviceActor object`

        An attested mobile device authenticated via Apple App Attest.

        - `type: optional "attested_device_actor"`

          default: attested_device_actor

        - `external_client_id: string`

        - `kid_hash: string`

        - `ip_address: optional string or null`

        - `user_agent: optional string or null`

    - `domain: string`

      The domain name that was removed, e.g. "example.com".

    - `id: optional string`

      Unique identifier for the activity, e.g. "activity_abcd1234".

    - `created_at: optional string`

      When this activity occurred.

      format: date-time

    - `organization_id: optional string or null`

      ID of the organization this activity is associated with.

    - `organization_uuid: optional string or null`

      Organization UUID where the activity occurred. Null when the activity is not tied to an organization (for example, login and logout events or calls to the Compliance API).

  - `ClaudeEnterpriseUpgradeCreditUpdated object`

    An organization admin cancelled or turned back on the monthly usage credit that the organization receives for upgrading from the Team plan to the Enterprise plan. The change also applies to the recurring monthly charge that accompanies the credit.

    - `type: optional "claude_enterprise_upgrade_credit_updated"`

      default: claude_enterprise_upgrade_credit_updated

    - `action: "cancelled" or "resumed" or "unspecified"`

      Whether the credit was cancelled or turned back on.

      - `"cancelled"`

      - `"resumed"`

      - `"unspecified"`

    - `actor: APIActor or UserActor or UnauthenticatedUserActor or 9 more`

      - `APIActor object`

        - `type: optional "api_actor"`

          default: api_actor

        - `api_key_id: string`

        - `ip_address: string`

        - `user_agent: string`

      - `UserActor object`

        - `type: optional "user_actor"`

          default: user_actor

        - `email_address: string`

          format: email

        - `ip_address: string`

        - `user_agent: string`

        - `user_id: string`

      - `UnauthenticatedUserActor object`

        - `type: optional "unauthenticated_user_actor"`

          default: unauthenticated_user_actor

        - `ip_address: string`

        - `user_agent: string`

        - `unauthenticated_email_address: optional string or null`

          format: email

      - `AnthropicActor object`

        - `type: optional "anthropic_actor"`

          default: anthropic_actor

        - `email_address: optional string or null`

          format: email

      - `SystemActor object`

        Automated background processing performed by Anthropic systems, acting
        without a user or customer credential.

        - `type: optional "system_actor"`

          default: system_actor

        - `service: optional string or null`

          Name of the automated process that performed the action, when known.

      - `AgentActor object`

        An agent acting under its own identity rather than a user's.

        - `type: optional "agent_actor"`

          default: agent_actor

        - `agent_id: string`

          The agent's ID, such as "cagt_01HX...".

      - `AdminAPIKeyActor object`

        - `type: optional "admin_api_key_actor"`

          default: admin_api_key_actor

        - `admin_api_key_id: string`

        - `ip_address: string`

        - `user_agent: string`

      - `ServiceAccountActor object`

        - `type: optional "service_account_actor"`

          default: service_account_actor

        - `ip_address: string`

        - `service_account_id: string`

        - `user_agent: string`

      - `ScimDirectorySyncActor object`

        - `type: optional "scim_directory_sync_actor"`

          default: scim_directory_sync_actor

        - `directory_id: string`

        - `workos_event_id: string`

        - `idp_connection_type: optional string or null`

      - `FederatedIdentityActor object`

        A federated external workload authenticated via a verified OIDC token.

        Carries the verified issuer, subject, and audience claims from the
        presented JWT.

        - `type: optional "federated_identity_actor"`

          default: federated_identity_actor

        - `issuer: string`

        - `subject: string`

        - `audience: optional array of string`

        - `ip_address: optional string or null`

        - `user_agent: optional string or null`

      - `FederatedActor object`

        An external identity asserted by a trusted provider — a cloud-provider
        gateway or a customer-registered federation issuer — acting without an
        Anthropic-provisioned account or service account.

        - `type: optional "federated_actor"`

          default: federated_actor

        - `provider: Aws or Azure or Gcp or Oidc`

          - `Aws object`

            Asserting party: the AWS account the organization is bound to.

            - `type: optional "aws"`

              default: aws

            - `account_id: string`

            - `signed_principal: string`

              The AWS-signed ARN of the IAM principal that requested the token.

          - `Azure object`

            Asserting party: the Azure subscription the organization is bound to.

            - `type: optional "azure"`

              default: azure

            - `subscription_id: string`

          - `Gcp object`

            Asserting party: the GCP project the organization is bound to.

            - `type: optional "gcp"`

              default: gcp

            - `project_number: string`

          - `Oidc object`

            Asserting party: a customer-registered OIDC federation issuer.

            - `type: optional "oidc"`

              default: oidc

            - `issuer: optional string or null`

              The federation issuer's URL. Null when the presented credential failed verification.

        - `ip_address: optional string or null`

        - `subject: optional string or null`

          The provider's verified identifier for the caller; its form depends on the provider.

        - `user_agent: optional string or null`

      - `AttestedDeviceActor object`

        An attested mobile device authenticated via Apple App Attest.

        - `type: optional "attested_device_actor"`

          default: attested_device_actor

        - `external_client_id: string`

        - `kid_hash: string`

        - `ip_address: optional string or null`

        - `user_agent: optional string or null`

    - `id: optional string`

      Unique identifier for the activity, e.g. "activity_abcd1234".

    - `created_at: optional string`

      When this activity occurred.

      format: date-time

    - `organization_id: optional string or null`

      ID of the organization this activity is associated with.

    - `organization_uuid: optional string or null`

      Organization UUID where the activity occurred. Null when the activity is not tied to an organization (for example, login and logout events or calls to the Compliance API).
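
Each record of this type describes one change, so the most recent record per organization suggests whether the credit was last cancelled or resumed. A minimal sketch, assuming decoded JSON records; `latest_credit_actions` and the sample IDs are hypothetical.

```python
from datetime import datetime
from typing import Any, Optional


def latest_credit_actions(activities: list[dict[str, Any]]) -> dict[Optional[str], str]:
    """Map each organization_id to the action of its most recent credit update."""
    latest: dict[Optional[str], tuple[datetime, str]] = {}
    for activity in activities:
        if activity.get("type") != "claude_enterprise_upgrade_credit_updated":
            continue
        if not activity.get("created_at"):
            continue  # Records without a timestamp cannot be ordered.
        # Replace a trailing "Z" so Python versions before 3.11 can parse it.
        when = datetime.fromisoformat(activity["created_at"].replace("Z", "+00:00"))
        org = activity.get("organization_id")
        if org not in latest or when > latest[org][0]:
            latest[org] = (when, activity["action"])
    return {org: action for org, (_, action) in latest.items()}


# Hypothetical records, deliberately out of time order.
updates = [
    {"type": "claude_enterprise_upgrade_credit_updated", "organization_id": "org_a",
     "action": "resumed", "created_at": "2025-03-01T00:00:00Z"},
    {"type": "claude_enterprise_upgrade_credit_updated", "organization_id": "org_a",
     "action": "cancelled", "created_at": "2025-02-01T00:00:00Z"},
]
print(latest_credit_actions(updates))  # {'org_a': 'resumed'}
```

An `"unspecified"` action is passed through rather than skipped, so an older `"cancelled"` or `"resumed"` record is not mistaken for the latest change.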

  - `ClaudeFileAccessFailed object`

    A user was denied access to a file in Claude.ai.

    - `type: optional "claude_file_access_failed"`

      default: claude_file_access_failed

    - `actor: APIActor or UserActor or UnauthenticatedUserActor or 9 more`

      - `APIActor object`

        - `type: optional "api_actor"`

          default: api_actor

        - `api_key_id: string`

        - `ip_address: string`

        - `user_agent: string`

      - `UserActor object`

        - `type: optional "user_actor"`

          default: user_actor

        - `email_address: string`

          format: email

        - `ip_address: string`

        - `user_agent: string`

        - `user_id: string`

      - `UnauthenticatedUserActor object`

        - `type: optional "unauthenticated_user_actor"`

          default: unauthenticated_user_actor

        - `ip_address: string`

        - `user_agent: string`

        - `unauthenticated_email_address: optional string or null`

          format: email

      - `AnthropicActor object`

        - `type: optional "anthropic_actor"`

          default: anthropic_actor

        - `email_address: optional string or null`

          format: email

      - `SystemActor object`

        Automated background processing performed by Anthropic systems, acting
        without a user or customer credential.

        - `type: optional "system_actor"`

          default: system_actor

        - `service: optional string or null`

          Name of the automated process that performed the action, when known.

      - `AgentActor object`

        An agent acting under its own identity rather than a user's.

        - `type: optional "agent_actor"`

          default: agent_actor

        - `agent_id: string`

          The agent's ID, such as "cagt_01HX...".

      - `AdminAPIKeyActor object`

        - `type: optional "admin_api_key_actor"`

          default: admin_api_key_actor

        - `admin_api_key_id: string`

        - `ip_address: string`

        - `user_agent: string`

      - `ServiceAccountActor object`

        - `type: optional "service_account_actor"`

          default: service_account_actor

        - `ip_address: string`

        - `service_account_id: string`

        - `user_agent: string`

      - `ScimDirectorySyncActor object`

        - `type: optional "scim_directory_sync_actor"`

          default: scim_directory_sync_actor

        - `directory_id: string`

        - `workos_event_id: string`

        - `idp_connection_type: optional string or null`

      - `FederatedIdentityActor object`

        A federated external workload authenticated via a verified OIDC token.

        Carries the verified issuer, subject, and audience claims from the
        presented JWT.

        - `type: optional "federated_identity_actor"`

          default: federated_identity_actor

        - `issuer: string`

        - `subject: string`

        - `audience: optional array of string`

        - `ip_address: optional string or null`

        - `user_agent: optional string or null`

      - `FederatedActor object`

        An external identity asserted by a trusted provider — a cloud-provider
        gateway or a customer-registered federation issuer — acting without an
        Anthropic-provisioned account or service account.

        - `type: optional "federated_actor"`

          default: federated_actor

        - `provider: Aws or Azure or Gcp or Oidc`

          - `Aws object`

            Asserting party: the AWS account the organization is bound to.

            - `type: optional "aws"`

              default: aws

            - `account_id: string`

            - `signed_principal: string`

              The AWS-signed ARN of the IAM principal that requested the token.

          - `Azure object`

            Asserting party: the Azure subscription the organization is bound to.

            - `type: optional "azure"`

              default: azure

            - `subscription_id: string`

          - `Gcp object`

            Asserting party: the GCP project the organization is bound to.

            - `type: optional "gcp"`

              default: gcp

            - `project_number: string`

          - `Oidc object`

            Asserting party: a customer-registered OIDC federation issuer.

            - `type: optional "oidc"`

              default: oidc

            - `issuer: optional string or null`

              The federation issuer's URL. Null when the presented credential failed verification.

        - `ip_address: optional string or null`

        - `subject: optional string or null`

          The provider's verified identifier for the caller; its form depends on the provider.

        - `user_agent: optional string or null`

      - `AttestedDeviceActor object`

        An attested mobile device authenticated via Apple App Attest.

        - `type: optional "attested_device_actor"`

          default: attested_device_actor

        - `external_client_id: string`

        - `kid_hash: string`

        - `ip_address: optional string or null`

        - `user_agent: optional string or null`

    - `claude_file_id: string`

      The file the user was denied access to, e.g. "claude_file_01HX...".

    - `id: optional string`

      Unique identifier for the activity, e.g. "activity_abcd1234".

    - `claude_artifact_id: optional string or null`

      The artifact the file was accessed through, if any, e.g. "claude_artifact_01HX...".

    - `claude_project_id: optional string or null`

      The project the file was accessed through, if any, e.g. "claude_proj_01HX...".

    - `created_at: optional string`

      When this activity occurred.

      format: date-time

    - `organization_id: optional string or null`

      ID of the organization this activity is associated with.

    - `organization_uuid: optional string or null`

      Organization UUID where the activity occurred. Null when the activity is not tied to an organization (for example, login and logout events or calls to the Compliance API).

    - `filename: optional string or null`

      **Deprecated**

      Do not use. Always empty; the file's display name is intentionally omitted.
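
The `actor` field takes one of twelve shapes, distinguished by `type`, and each shape identifies the caller with different fields. This sketch counts denied file accesses per actor. Which field to treat as the identifier for each shape is an assumption, and the helper names and sample records are hypothetical.

```python
from collections import Counter
from typing import Any

# Assumption: the field chosen here is the most useful identifier for each shape.
ACTOR_ID_FIELDS = {
    "api_actor": "api_key_id",
    "user_actor": "user_id",
    "unauthenticated_user_actor": "unauthenticated_email_address",
    "anthropic_actor": "email_address",
    "system_actor": "service",
    "agent_actor": "agent_id",
    "admin_api_key_actor": "admin_api_key_id",
    "service_account_actor": "service_account_id",
    "scim_directory_sync_actor": "directory_id",
    "federated_identity_actor": "subject",
    "federated_actor": "subject",
    "attested_device_actor": "external_client_id",
}


def actor_label(actor: dict[str, Any]) -> str:
    """Build a "type:identifier" label, tolerating null or missing fields."""
    actor_type = actor.get("type", "unknown_actor")
    field = ACTOR_ID_FIELDS.get(actor_type)
    identifier = actor.get(field) if field else None
    return f"{actor_type}:{identifier or 'unknown'}"


def count_denials(activities: list[dict[str, Any]]) -> Counter:
    """Count claude_file_access_failed records per actor label."""
    return Counter(
        actor_label(a["actor"])
        for a in activities
        if a.get("type") == "claude_file_access_failed"
    )


# Hypothetical records, trimmed to the fields this sketch reads.
denials = [
    {"type": "claude_file_access_failed", "actor": {"type": "user_actor", "user_id": "u1"}},
    {"type": "claude_file_access_failed", "actor": {"type": "user_actor", "user_id": "u1"}},
    {"type": "claude_file_access_failed", "actor": {"type": "system_actor", "service": None}},
]
print(count_denials(denials).most_common())
# [('user_actor:u1', 2), ('system_actor:unknown', 1)]
```

A `subject` value depends on who asserted it, so a real report would likely also include `issuer` or `provider` for the two federated shapes.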

  - `ClaudeFileExported object`

    A file was exported from Claude to an external storage destination, or a person used a Claude app to download a file from a chat's sandbox (their own chat or one shared with them). Downloading several files at once is recorded as one activity. A file downloaded by its file ID is recorded as `claude_file_viewed` instead.

    - `type: optional "claude_file_exported"`

      default: claude_file_exported

    - `actor: APIActor or UserActor or UnauthenticatedUserActor or 9 more`

      - `APIActor object`

        - `type: optional "api_actor"`

          default: api_actor

        - `api_key_id: string`

        - `ip_address: string`

        - `user_agent: string`

      - `UserActor object`

        - `type: optional "user_actor"`

          default: user_actor

        - `email_address: string`

          format: email

        - `ip_address: string`

        - `user_agent: string`

        - `user_id: string`

      - `UnauthenticatedUserActor object`

        - `type: optional "unauthenticated_user_actor"`

          default: unauthenticated_user_actor

        - `ip_address: string`

        - `user_agent: string`

        - `unauthenticated_email_address: optional string or null`

          format: email

      - `AnthropicActor object`

        - `type: optional "anthropic_actor"`

          default: anthropic_actor

        - `email_address: optional string or null`

          format: email

      - `SystemActor object`

        Automated background processing performed by Anthropic systems, acting
        without a user or customer credential.

        - `type: optional "system_actor"`

          default: system_actor

        - `service: optional string or null`

          Name of the automated process that performed the action, when known.

      - `AgentActor object`

        An agent acting under its own identity rather than a user's.

        - `type: optional "agent_actor"`

          default: agent_actor

        - `agent_id: string`

          The agent's ID, such as "cagt_01HX...".

      - `AdminAPIKeyActor object`

        - `type: optional "admin_api_key_actor"`

          default: admin_api_key_actor

        - `admin_api_key_id: string`

        - `ip_address: string`

        - `user_agent: string`

      - `ServiceAccountActor object`

        - `type: optional "service_account_actor"`

          default: service_account_actor

        - `ip_address: string`

        - `service_account_id: string`

        - `user_agent: string`

      - `ScimDirectorySyncActor object`

        - `type: optional "scim_directory_sync_actor"`

          default: scim_directory_sync_actor

        - `directory_id: string`

        - `workos_event_id: string`

        - `idp_connection_type: optional string or null`

      - `FederatedIdentityActor object`

        A federated external workload authenticated via a verified OIDC token.

        Carries the verified issuer, subject, and audience claims from the
        presented JWT.

        - `type: optional "federated_identity_actor"`

          default: federated_identity_actor

        - `issuer: string`

        - `subject: string`

        - `audience: optional array of string`

        - `ip_address: optional string or null`

        - `user_agent: optional string or null`

      - `FederatedActor object`

        An external identity asserted by a trusted provider — a cloud-provider
        gateway or a customer-registered federation issuer — acting without an
        Anthropic-provisioned account or service account.

        - `type: optional "federated_actor"`

          default: federated_actor

        - `provider: Aws or Azure or Gcp or Oidc`

          - `Aws object`

            Asserting party: the AWS account the organization is bound to.

            - `type: optional "aws"`

              default: aws

            - `account_id: string`

            - `signed_principal: string`

              The AWS-signed ARN of the IAM principal that requested the token.

          - `Azure object`

            Asserting party: the Azure subscription the organization is bound to.

            - `type: optional "azure"`

              default: azure

            - `subscription_id: string`

          - `Gcp object`

            Asserting party: the GCP project the organization is bound to.

            - `type: optional "gcp"`

              default: gcp

            - `project_number: string`

          - `Oidc object`

            Asserting party: a customer-registered OIDC federation issuer.

            - `type: optional "oidc"`

              default: oidc

            - `issuer: optional string or null`

              The federation issuer's URL. Null when the presented credential failed verification.

        - `ip_address: optional string or null`

        - `subject: optional string or null`

          The provider's verified identifier for the caller; its form depends on the provider.

        - `user_agent: optional string or null`

      - `AttestedDeviceActor object`

        An attested mobile device authenticated via Apple App Attest.

        - `type: optional "attested_device_actor"`

          default: attested_device_actor

        - `external_client_id: string`

        - `kid_hash: string`

        - `ip_address: optional string or null`

        - `user_agent: optional string or null`

    - `export_destination: "connector" or "device" or "google_drive" or "unspecified"`

      The destination the file was exported to.

      - `"connector"`

      - `"device"`

      - `"google_drive"`

      - `"unspecified"`

    - `id: optional string`

      Unique identifier for the activity, e.g. "activity_abcd1234".

    - `claude_chat_id: optional string or null`

      The chat conversation the file was exported from, if the export originated in a chat, e.g. "claude_chat_01HX...".

    - `claude_file_id: optional string or null`

      The exported file, e.g. "claude_file_01HX...", if the file has a stored file record; files that exist only inside a session have no file ID.

    - `created_at: optional string`

      When this activity occurred.

      format: date-time

    - `destination_confirmed: optional boolean or null`

      Whether the destination confirmed that it received the whole file. `false` means receipt was not confirmed: some or all of the file was sent, and the destination may have kept it. Set when `export_destination` is `connector`.

    - `destination_origin: optional string or null`

      Scheme, host, and port of the storage the file was sent to, e.g. "https://upload.example.com"; the path and query are never included. If the host could contain a key or token, it is replaced by the connector's listed upload host that it matched, e.g. "*.example.com". If that listed host could also contain a key or token, "credential-redacted.invalid" is used instead. In both cases the scheme and port are kept. Set when `export_destination` is `connector`, unless the organization has a customer-managed key.

    - `file_sha256: optional string or null`

      SHA-256 digest (lowercase hex) of the exported file's bytes, so an auditor can match the event to a copy of the file; the file itself is never recorded. Set when `export_destination` is `connector`, unless the organization has a customer-managed key.

    - `mcp_server_id: optional string or null`

      Tagged ID of the connector (MCP server) the file was sent to, e.g. "mcpsrv_01Ab...". Set when `export_destination` is `connector`.

    - `organization_id: optional string or null`

      ID of the organization this activity is associated with.

    - `organization_uuid: optional string or null`

      Organization UUID where the activity occurred. Null when the activity is not tied to an organization (for example, login and logout events or calls to the Compliance API).

    - `size_bytes: optional number or null`

      Size of the exported file in bytes. Set when `export_destination` is `connector`.

    - `filename: string`

      **Deprecated**

      No longer populated. Where `claude_file_id` is present, resolve the name via the Compliance API files endpoint; sandbox and desktop exports carry no file ID.
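
The `file_sha256` and `size_bytes` fields let an auditor check whether a local copy is the file that was exported. A minimal sketch, assuming a decoded JSON record and a binary stream for the copy; `matches_export` and the sample data are hypothetical.

```python
import hashlib
import io
from typing import Any, BinaryIO, Optional


def matches_export(activity: dict[str, Any], copy: BinaryIO) -> Optional[bool]:
    """Return True or False for a match, or None when no digest was recorded."""
    expected = activity.get("file_sha256")
    if expected is None:
        # Not a connector export, or the organization has a customer-managed key.
        return None

    digest = hashlib.sha256()
    size = 0
    # Read in 64 KiB chunks so large files are not loaded into memory at once.
    for chunk in iter(lambda: copy.read(65536), b""):
        digest.update(chunk)
        size += len(chunk)

    expected_size = activity.get("size_bytes")
    if expected_size is not None and size != expected_size:
        return False
    # hexdigest() returns lowercase hex, the same form as file_sha256.
    return digest.hexdigest() == expected


# Hypothetical record built from sample bytes.
content = b"quarterly report"
event = {
    "type": "claude_file_exported",
    "export_destination": "connector",
    "file_sha256": hashlib.sha256(content).hexdigest(),
    "size_bytes": len(content),
}
print(matches_export(event, io.BytesIO(content)))      # True
print(matches_export(event, io.BytesIO(b"modified")))  # False
```

Returning `None` keeps "cannot verify" distinct from "does not match". For a file on disk, pass a handle opened with `open(path, "rb")`.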

  - `ClaudeFileImported object`

    Claude downloaded a file, or part of one, from a connector.

    - `type: optional "claude_file_imported"`

      default: claude_file_imported

    - `actor: APIActor or UserActor or UnauthenticatedUserActor or 9 more`

      - `APIActor object`

        - `type: optional "api_actor"`

          default: api_actor

        - `api_key_id: string`

        - `ip_address: string`

        - `user_agent: string`

      - `UserActor object`

        - `type: optional "user_actor"`

          default: user_actor

        - `email_address: string`

          format: email

        - `ip_address: string`

        - `user_agent: string`

        - `user_id: string`

      - `UnauthenticatedUserActor object`

        - `type: optional "unauthenticated_user_actor"`

          default: unauthenticated_user_actor

        - `ip_address: string`

        - `user_agent: string`

        - `unauthenticated_email_address: optional string or null`

          format: email

      - `AnthropicActor object`

        - `type: optional "anthropic_actor"`

          default: anthropic_actor

        - `email_address: optional string or null`

          format: email

      - `SystemActor object`

        Automated background processing performed by Anthropic systems, acting
        without a user or customer credential.

        - `type: optional "system_actor"`

          default: system_actor

        - `service: optional string or null`

          Name of the automated process that performed the action, when known.

      - `AgentActor object`

        An agent acting under its own identity rather than a user's.

        - `type: optional "agent_actor"`

          default: agent_actor

        - `agent_id: string`

          The agent's ID, such as "cagt_01HX...".

      - `AdminAPIKeyActor object`

        - `type: optional "admin_api_key_actor"`

          default: admin_api_key_actor

        - `admin_api_key_id: string`

        - `ip_address: string`

        - `user_agent: string`

      - `ServiceAccountActor object`

        - `type: optional "service_account_actor"`

          default: service_account_actor

        - `ip_address: string`

        - `service_account_id: string`

        - `user_agent: string`

      - `ScimDirectorySyncActor object`

        - `type: optional "scim_directory_sync_actor"`

          default: scim_directory_sync_actor

        - `directory_id: string`

        - `workos_event_id: string`

        - `idp_connection_type: optional string or null`

      - `FederatedIdentityActor object`

        A federated external workload authenticated via a verified OIDC token.

        Carries the verified issuer, subject, and audience claims from the
        presented JWT.

        - `type: optional "federated_identity_actor"`

          default: federated_identity_actor

        - `issuer: string`

        - `subject: string`

        - `audience: optional array of string`

        - `ip_address: optional string or null`

        - `user_agent: optional string or null`

      - `FederatedActor object`

        An external identity asserted by a trusted provider — a cloud-provider
        gateway or a customer-registered federation issuer — acting without an
        Anthropic-provisioned account or service account.

        - `type: optional "federated_actor"`

          default: federated_actor

        - `provider: Aws or Azure or Gcp or Oidc`

          - `Aws object`

            Asserting party: the AWS account the organization is bound to.

            - `type: optional "aws"`

              default: aws

            - `account_id: string`

            - `signed_principal: string`

              The AWS-signed ARN of the IAM principal that requested the token.

          - `Azure object`

            Asserting party: the Azure subscription the organization is bound to.

            - `type: optional "azure"`

              default: azure

            - `subscription_id: string`

          - `Gcp object`

            Asserting party: the GCP project the organization is bound to.

            - `type: optional "gcp"`

              default: gcp

            - `project_number: string`

          - `Oidc object`

            Asserting party: a customer-registered OIDC federation issuer.

            - `type: optional "oidc"`

              default: oidc

            - `issuer: optional string or null`

              The federation issuer's URL. Null when the presented credential failed verification.

        - `ip_address: optional string or null`

        - `subject: optional string or null`

          The provider's verified identifier for the caller; its form depends on the provider.

        - `user_agent: optional string or null`

      - `AttestedDeviceActor object`

        An attested mobile device authenticated via Apple App Attest.

        - `type: optional "attested_device_actor"`

          default: attested_device_actor

        - `external_client_id: string`

        - `kid_hash: string`

        - `ip_address: optional string or null`

        - `user_agent: optional string or null`

    - `mcp_server_id: string`

      ID of the connector (MCP server) that the file came from, e.g. "mcpsrv_01Ab...".

    - `size_bytes: number`

      Size of the whole file in bytes.

    - `id: optional string`

      Unique identifier for the activity, e.g. "activity_abcd1234".

    - `claude_chat_id: optional string or null`

      ID of the chat that the file was downloaded for, e.g. "claude_chat_01HX...". Null if it wasn't downloaded for a chat, or if the chat is incognito or couldn't be confirmed.

    - `created_at: optional string`

      When this activity occurred.

      format: date-time

    - `file_sha256: optional string or null`

      SHA-256 digest of the file's contents, in lowercase hex. Null if the file was downloaded in parts, if the download didn't finish, or if the organization has a customer-managed key.

    - `organization_id: optional string or null`

      ID of the organization this activity is associated with.

    - `organization_uuid: optional string or null`

      Organization UUID where the activity occurred. Null when the activity is not tied to an organization (for example, login and logout events or calls to the Compliance API).

    - `source_origin: optional string or null`

      Scheme, host, and port that the file came from, e.g. "https://files.example.com", without the path and query. A host that could contain a key or token is reported as the entry it matches in the connector's host list, e.g. "*.example.com", or as "credential-redacted.invalid". Null if the organization has a customer-managed key.
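
The `size_bytes` and `file_sha256` fields above can help check whether a file you hold is the one that was downloaded. The following is a minimal sketch, assuming the activity has already been parsed from JSON into a dictionary. The helper name `matches_local_copy` and the sample record are hypothetical.

```python
import hashlib
from typing import Optional


def matches_local_copy(activity: dict, contents: bytes) -> Optional[bool]:
    """Hypothetical helper: compare a download activity with a local file.

    Returns None when the sizes agree but there is no digest to compare.
    """
    # size_bytes describes the whole file, so a different length rules out a match.
    if activity["size_bytes"] != len(contents):
        return False

    expected = activity.get("file_sha256")
    if expected is None:
        # Downloaded in parts, unfinished, or a customer-managed key is in use.
        return None

    # hexdigest() returns lowercase hex, the same form as file_sha256.
    return hashlib.sha256(contents).hexdigest() == expected


# Hypothetical record, trimmed to the fields the helper reads.
sample = {"size_bytes": 3, "file_sha256": None}
print(matches_local_copy(sample, b"abc"))  # None
```

Returning `None` keeps "no digest available" separate from "different file", because a null digest says nothing about the file's contents.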

  - `ClaudeFileTextExtracted object`

    Text was extracted from a file that a user added, and the file had a Microsoft Purview sensitivity label.

    - `type: optional "claude_file_text_extracted"`

      default: claude_file_text_extracted

    - `actor: APIActor or UserActor or UnauthenticatedUserActor or 9 more`

      - `APIActor object`

        - `type: optional "api_actor"`

          default: api_actor

        - `api_key_id: string`

        - `ip_address: string`

        - `user_agent: string`

      - `UserActor object`

        - `type: optional "user_actor"`

          default: user_actor

        - `email_address: string`

          format: email

        - `ip_address: string`

        - `user_agent: string`

        - `user_id: string`

      - `UnauthenticatedUserActor object`

        - `type: optional "unauthenticated_user_actor"`

          default: unauthenticated_user_actor

        - `ip_address: string`

        - `user_agent: string`

        - `unauthenticated_email_address: optional string or null`

          format: email

      - `AnthropicActor object`

        - `type: optional "anthropic_actor"`

          default: anthropic_actor

        - `email_address: optional string or null`

          format: email

      - `SystemActor object`

        Automated background processing performed by Anthropic systems, acting
        without a user or customer credential.

        - `type: optional "system_actor"`

          default: system_actor

        - `service: optional string or null`

          Name of the automated process that performed the action, when known.

      - `AgentActor object`

        An agent acting under its own identity rather than a user's.

        - `type: optional "agent_actor"`

          default: agent_actor

        - `agent_id: string`

          The agent's ID, such as "cagt_01HX...".

      - `AdminAPIKeyActor object`

        - `type: optional "admin_api_key_actor"`

          default: admin_api_key_actor

        - `admin_api_key_id: string`

        - `ip_address: string`

        - `user_agent: string`

      - `ServiceAccountActor object`

        - `type: optional "service_account_actor"`

          default: service_account_actor

        - `ip_address: string`

        - `service_account_id: string`

        - `user_agent: string`

      - `ScimDirectorySyncActor object`

        - `type: optional "scim_directory_sync_actor"`

          default: scim_directory_sync_actor

        - `directory_id: string`

        - `workos_event_id: string`

        - `idp_connection_type: optional string or null`

      - `FederatedIdentityActor object`

        A federated external workload authenticated via a verified OIDC token.

        Carries the verified issuer, subject, and audience claims from the
        presented JWT.

        - `type: optional "federated_identity_actor"`

          default: federated_identity_actor

        - `issuer: string`

        - `subject: string`

        - `audience: optional array of string`

        - `ip_address: optional string or null`

        - `user_agent: optional string or null`

      - `FederatedActor object`

        An external identity asserted by a trusted provider — a cloud-provider
        gateway or a customer-registered federation issuer — acting without an
        Anthropic-provisioned account or service account.

        - `type: optional "federated_actor"`

          default: federated_actor

        - `provider: Aws or Azure or Gcp or Oidc`

          - `Aws object`

            Asserting party: the AWS account the organization is bound to.

            - `type: optional "aws"`

              default: aws

            - `account_id: string`

            - `signed_principal: string`

              The AWS-signed ARN of the IAM principal that requested the token.

          - `Azure object`

            Asserting party: the Azure subscription the organization is bound to.

            - `type: optional "azure"`

              default: azure

            - `subscription_id: string`

          - `Gcp object`

            Asserting party: the GCP project the organization is bound to.

            - `type: optional "gcp"`

              default: gcp

            - `project_number: string`

          - `Oidc object`

            Asserting party: a customer-registered OIDC federation issuer.

            - `type: optional "oidc"`

              default: oidc

            - `issuer: optional string or null`

              The federation issuer's URL. Null when the presented credential failed verification.

        - `ip_address: optional string or null`

        - `subject: optional string or null`

          The provider's verified identifier for the caller; its form depends on the provider.

        - `user_agent: optional string or null`

      - `AttestedDeviceActor object`

        An attested mobile device authenticated via Apple App Attest.

        - `type: optional "attested_device_actor"`

          default: attested_device_actor

        - `external_client_id: string`

        - `kid_hash: string`

        - `ip_address: optional string or null`

        - `user_agent: optional string or null`

    - `purview_sensitivity_labels: Found or NotApplicable or Unreadable or NotChecked`

      The Microsoft Purview sensitivity labels that the file had when its text was extracted. The original file is not kept, so the record names no file. The absence of a record does not mean that a file had no label, because the labels of some files are not read. A file that is also uploaded has a separate upload record. The values come from unsigned text inside the file, so treat them as a signal to alert on, not as proof of how the file is classified.

      - `Found object`

        The file's labels were read. If `labels` is empty, every place where a file of this type can store a label was read, and the file has no label other than ones marked disabled or removed.

        - `type: optional "found"`

          default: found

        - `labels: optional array of object`

          The labels that the file applies, in no particular order: at most 16, and no two with the same `label_id` and `entra_tenant_id`. If the list holds at least one label, the file may have others that are not listed, because part of the file could not be read, the file names more than 16 labels, or an ID in the file is not a GUID.

          - `label_id: string`

            ID of the label in Microsoft Purview, a lowercase GUID.

          - `entra_tenant_id: optional string or null`

            Directory (tenant) ID of the Microsoft Entra tenant that the label belongs to, a lowercase GUID. Null or absent when the file does not name exactly one tenant for the label, or names something that is not a GUID.

          - `has_protection: optional boolean or null`

            Whether the file says that the label encrypts it. Null or absent when the file does not say.

          - `label_name: optional string or null`

            The name that the file gives the label, at most 256 characters. Returned only in file metadata and on the files of chat messages, not in the Activity Feed. It can differ from the label's display name in Microsoft Purview, so use `label_id` to look that up. Null or absent when no name was recorded, for example because the file stores no usable name or was uploaded before Anthropic began recording names.

          - `set_at: optional string or null`

            When the file says the label was applied, in UTC and whole seconds. Null or absent when it gives no time that can be read.

            format: date-time

      - `NotApplicable object`

        Labels are not read from files of this type, whether or not such a file could hold one.

        - `type: optional "not_applicable"`

          default: not_applicable

      - `Unreadable object`

        No label could be read because of the file itself, for example because it is damaged or in an older Office format such as .doc.

        - `type: optional "unreadable"`

          default: unreadable

      - `NotChecked object`

        The labels were not read, or the read did not finish, for a reason unrelated to the file's content, such as a timeout.

        - `type: optional "not_checked"`

          default: not_checked

    - `id: optional string`

      Unique identifier for the activity, e.g. "activity_abcd1234".

    - `created_at: optional string`

      When this activity occurred.

      format: date-time

    - `organization_id: optional string or null`

      ID of the organization this activity is associated with.

    - `organization_uuid: optional string or null`

      Organization UUID where the activity occurred. Null when the activity is not tied to an organization (for example, login and logout events or calls to the Compliance API).
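
Among the `purview_sensitivity_labels` variants above, only `found` with an empty `labels` list indicates that the file has no active label. One possible way to triage these records is sketched here, assuming parsed JSON. The helper name `triage_labels`, its return values, and the sample GUID are hypothetical, and treating an absent `type` or `labels` field as inconclusive is an assumption.

```python
def triage_labels(activity: dict, watched_label_ids: set) -> str:
    """Hypothetical helper: return "alert", "unlabeled", or "inconclusive"."""
    result = activity["purview_sensitivity_labels"]

    # not_applicable, unreadable, and not_checked say nothing about labels.
    # Assumption: a missing type is handled the same way.
    if result.get("type") != "found":
        return "inconclusive"

    labels = result.get("labels")
    if labels is None:
        # Assumption: an absent list is not read as an empty one.
        return "inconclusive"
    if not labels:
        # Every place that can store a label was read and none is active.
        return "unlabeled"

    # label_id is a lowercase GUID, so normalize the watch list before comparing.
    watched = {label_id.lower() for label_id in watched_label_ids}
    if any(label["label_id"] in watched for label in labels):
        return "alert"

    # A non-empty list can be incomplete, so a watched label may still exist.
    return "inconclusive"


# Hypothetical record and label ID.
label_id = "11111111-2222-3333-4444-555555555555"
sample = {
    "purview_sensitivity_labels": {
        "type": "found",
        "labels": [{"label_id": label_id}],
    }
}
print(triage_labels(sample, {label_id}))  # alert
```

The sketch matches on `label_id` rather than `label_name`, because the name is not returned in the Activity Feed and can differ from the display name in Microsoft Purview.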

  - `ClaudeFileViewed object`

    A user viewed a file in Claude.ai.

    - `type: optional "claude_file_viewed"`

      default: claude_file_viewed

    - `actor: APIActor or UserActor or UnauthenticatedUserActor or 9 more`

      - `APIActor object`

        - `type: optional "api_actor"`

          default: api_actor

        - `api_key_id: string`

        - `ip_address: string`

        - `user_agent: string`

      - `UserActor object`

        - `type: optional "user_actor"`

          default: user_actor

        - `email_address: string`

          format: email

        - `ip_address: string`

        - `user_agent: string`

        - `user_id: string`

      - `UnauthenticatedUserActor object`

        - `type: optional "unauthenticated_user_actor"`

          default: unauthenticated_user_actor

        - `ip_address: string`

        - `user_agent: string`

        - `unauthenticated_email_address: optional string or null`

          format: email

      - `AnthropicActor object`

        - `type: optional "anthropic_actor"`

          default: anthropic_actor

        - `email_address: optional string or null`

          format: email

      - `SystemActor object`

        Automated background processing performed by Anthropic systems, acting
        without a user or customer credential.

        - `type: optional "system_actor"`

          default: system_actor

        - `service: optional string or null`

          Name of the automated process that performed the action, when known.

      - `AgentActor object`

        An agent acting under its own identity rather than a user's.

        - `type: optional "agent_actor"`

          default: agent_actor

        - `agent_id: string`

          The agent's ID, such as "cagt_01HX...".

      - `AdminAPIKeyActor object`

        - `type: optional "admin_api_key_actor"`

          default: admin_api_key_actor

        - `admin_api_key_id: string`

        - `ip_address: string`

        - `user_agent: string`

      - `ServiceAccountActor object`

        - `type: optional "service_account_actor"`

          default: service_account_actor

        - `ip_address: string`

        - `service_account_id: string`

        - `user_agent: string`

      - `ScimDirectorySyncActor object`

        - `type: optional "scim_directory_sync_actor"`

          default: scim_directory_sync_actor

        - `directory_id: string`

        - `workos_event_id: string`

        - `idp_connection_type: optional string or null`

      - `FederatedIdentityActor object`

        A federated external workload authenticated via a verified OIDC token.

        Carries the verified issuer, subject, and audience claims from the
        presented JWT.

        - `type: optional "federated_identity_actor"`

          default: federated_identity_actor

        - `issuer: string`

        - `subject: string`

        - `audience: optional array of string`

        - `ip_address: optional string or null`

        - `user_agent: optional string or null`

      - `FederatedActor object`

        An external identity asserted by a trusted provider — a cloud-provider
        gateway or a customer-registered federation issuer — acting without an
        Anthropic-provisioned account or service account.

        - `type: optional "federated_actor"`

          default: federated_actor

        - `provider: Aws or Azure or Gcp or Oidc`

          - `Aws object`

            Asserting party: the AWS account the organization is bound to.

            - `type: optional "aws"`

              default: aws

            - `account_id: string`

            - `signed_principal: string`

              The AWS-signed ARN of the IAM principal that requested the token.

          - `Azure object`

            Asserting party: the Azure subscription the organization is bound to.

            - `type: optional "azure"`

              default: azure

            - `subscription_id: string`

          - `Gcp object`

            Asserting party: the GCP project the organization is bound to.

            - `type: optional "gcp"`

              default: gcp

            - `project_number: string`

          - `Oidc object`

            Asserting party: a customer-registered OIDC federation issuer.

            - `type: optional "oidc"`

              default: oidc

            - `issuer: optional string or null`

              The federation issuer's URL. Null when the presented credential failed verification.

        - `ip_address: optional string or null`

        - `subject: optional string or null`

          The provider's verified identifier for the caller; its form depends on the provider.

        - `user_agent: optional string or null`

      - `AttestedDeviceActor object`

        An attested mobile device authenticated via Apple App Attest.

        - `type: optional "attested_device_actor"`

          default: attested_device_actor

        - `external_client_id: string`

        - `kid_hash: string`

        - `ip_address: optional string or null`

        - `user_agent: optional string or null`

    - `claude_file_id: string`

      The file that was viewed, e.g. "claude_file_01HX...".

    - `id: optional string`

      Unique identifier for the activity, e.g. "activity_abcd1234".

    - `claude_artifact_id: optional string or null`

      The artifact the file was accessed through, if any, e.g. "claude_artifact_01HX...".

    - `claude_project_id: optional string or null`

      The project the file was accessed through, if any, e.g. "claude_proj_01HX...".

    - `created_at: optional string`

      When this activity occurred.

      format: date-time

    - `organization_id: optional string or null`

      ID of the organization this activity is associated with.

    - `organization_uuid: optional string or null`

      Organization UUID where the activity occurred. Null when the activity is not tied to an organization (for example, login and logout events or calls to the Compliance API).

    - `filename: optional string or null`

      **Deprecated**

      Do not use. Always empty; the file's display name is intentionally omitted.
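
The `actor` field above is a union keyed by `type`, and each variant carries its own set of fields. A minimal sketch for summarizing a `claude_file_viewed` record, assuming parsed JSON, might look like this. The field used for each actor is this example's own choice, and the names `ACTOR_ID_FIELDS` and `describe_file_view` and the sample IDs are hypothetical.

```python
# One identifying field per actor type. anthropic_actor is left out
# because its email_address is always null.
ACTOR_ID_FIELDS = {
    "api_actor": "api_key_id",
    "user_actor": "user_id",
    "unauthenticated_user_actor": "unauthenticated_email_address",
    "system_actor": "service",
    "agent_actor": "agent_id",
    "admin_api_key_actor": "admin_api_key_id",
    "service_account_actor": "service_account_id",
    "scim_directory_sync_actor": "directory_id",
    "federated_identity_actor": "subject",
    "federated_actor": "subject",
    "attested_device_actor": "external_client_id",
}


def describe_file_view(activity: dict) -> str:
    """Hypothetical helper: one-line summary of a claude_file_viewed record."""
    actor = activity["actor"]
    actor_type = actor.get("type") or "unknown_actor"

    # Several identifying fields are optional or null, so fall back to a marker.
    field = ACTOR_ID_FIELDS.get(actor_type)
    actor_id = (actor.get(field) if field else None) or "unidentified"

    summary = f"{actor_type}:{actor_id} viewed {activity['claude_file_id']}"

    # Append the artifact and project the file was accessed through, if any.
    for key in ("claude_artifact_id", "claude_project_id"):
        if activity.get(key):
            summary += f" via {activity[key]}"
    return summary


# Hypothetical record, trimmed to the fields the helper reads.
sample = {
    "actor": {"type": "user_actor", "user_id": "user_example"},
    "claude_file_id": "claude_file_example",
}
print(describe_file_view(sample))  # user_actor:user_example viewed claude_file_example
```

The summary uses `claude_file_id` because the deprecated `filename` field is always empty.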

  - `ClaudeInsightsAttributionSettingUpdated object`

    An organization admin wrote the organization setting that controls whether Smart Reports can be opened in the rendering that attributes findings to individual, identified members. When the setting is off, no member can open that rendering. Every write is recorded, so `previous_value` and `current_value` are equal when the setting was written with the value it already had.

    - `type: optional "claude_insights_attribution_setting_updated"`

      default: claude_insights_attribution_setting_updated

    - `actor: APIActor or UserActor or UnauthenticatedUserActor or 9 more`

      - `APIActor object`

        - `type: optional "api_actor"`

          default: api_actor

        - `api_key_id: string`

        - `ip_address: string`

        - `user_agent: string`

      - `UserActor object`

        - `type: optional "user_actor"`

          default: user_actor

        - `email_address: string`

          format: email

        - `ip_address: string`

        - `user_agent: string`

        - `user_id: string`

      - `UnauthenticatedUserActor object`

        - `type: optional "unauthenticated_user_actor"`

          default: unauthenticated_user_actor

        - `ip_address: string`

        - `user_agent: string`

        - `unauthenticated_email_address: optional string or null`

          format: email

      - `AnthropicActor object`

        - `type: optional "anthropic_actor"`

          default: anthropic_actor

        - `email_address: optional string or null`

          format: email

      - `SystemActor object`

        Automated background processing performed by Anthropic systems, acting
        without a user or customer credential.

        - `type: optional "system_actor"`

          default: system_actor

        - `service: optional string or null`

          Name of the automated process that performed the action, when known.

      - `AgentActor object`

        An agent acting under its own identity rather than a user's.

        - `type: optional "agent_actor"`

          default: agent_actor

        - `agent_id: string`

          The agent's ID, such as "cagt_01HX...".

      - `AdminAPIKeyActor object`

        - `type: optional "admin_api_key_actor"`

          default: admin_api_key_actor

        - `admin_api_key_id: string`

        - `ip_address: string`

        - `user_agent: string`

      - `ServiceAccountActor object`

        - `type: optional "service_account_actor"`

          default: service_account_actor

        - `ip_address: string`

        - `service_account_id: string`

        - `user_agent: string`

      - `ScimDirectorySyncActor object`

        - `type: optional "scim_directory_sync_actor"`

          default: scim_directory_sync_actor

        - `directory_id: string`

        - `workos_event_id: string`

        - `idp_connection_type: optional string or null`

      - `FederatedIdentityActor object`

        A federated external workload authenticated via a verified OIDC token.

        Carries the verified issuer, subject, and audience claims from the
        presented JWT.

        - `type: optional "federated_identity_actor"`

          default: federated_identity_actor

        - `issuer: string`

        - `subject: string`

        - `audience: optional array of string`

        - `ip_address: optional string or null`

        - `user_agent: optional string or null`

      - `FederatedActor object`

        An external identity asserted by a trusted provider — a cloud-provider
        gateway or a customer-registered federation issuer — acting without an
        Anthropic-provisioned account or service account.

        - `type: optional "federated_actor"`

          default: federated_actor

        - `provider: Aws or Azure or Gcp or Oidc`

          - `Aws object`

            Asserting party: the AWS account the organization is bound to.

            - `type: optional "aws"`

              default: aws

            - `account_id: string`

            - `signed_principal: string`

              The AWS-signed ARN of the IAM principal that requested the token.

          - `Azure object`

            Asserting party: the Azure subscription the organization is bound to.

            - `type: optional "azure"`

              default: azure

            - `subscription_id: string`

          - `Gcp object`

            Asserting party: the GCP project the organization is bound to.

            - `type: optional "gcp"`

              default: gcp

            - `project_number: string`

          - `Oidc object`

            Asserting party: a customer-registered OIDC federation issuer.

            - `type: optional "oidc"`

              default: oidc

            - `issuer: optional string or null`

              The federation issuer's URL. Null when the presented credential failed verification.

        - `ip_address: optional string or null`

        - `subject: optional string or null`

          The provider's verified identifier for the caller; its form depends on the provider.

        - `user_agent: optional string or null`

      - `AttestedDeviceActor object`

        An attested mobile device authenticated via Apple App Attest.

        - `type: optional "attested_device_actor"`

          default: attested_device_actor

        - `external_client_id: string`

        - `kid_hash: string`

        - `ip_address: optional string or null`

        - `user_agent: optional string or null`

    - `id: optional string`

      Unique identifier for the activity, e.g. "activity_abcd1234".

    - `created_at: optional string`

      When this activity occurred.

      format: date-time

    - `current_value: optional boolean or null`

      Value of the setting immediately after this write.

    - `organization_id: optional string or null`

      ID of the organization this activity is associated with.

    - `organization_uuid: optional string or null`

      Organization UUID where the activity occurred. Null when the activity is not tied to an organization (for example, login and logout events or calls to the Compliance API).

    - `previous_value: optional boolean or null`

      Value of the setting immediately before this write.
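
Because every write to this setting is recorded, a record does not always mean that the setting changed. The sketch here separates real changes from repeated writes, assuming parsed JSON and assuming that `true` means the setting is on. The helper name `classify_write` and its return values are hypothetical.

```python
def classify_write(activity: dict) -> str:
    """Hypothetical helper: describe what a setting write did."""
    previous = activity.get("previous_value")
    current = activity.get("current_value")

    # Both fields are optional and nullable, so a change cannot always be derived.
    if previous is None or current is None:
        return "unknown"

    # The setting was written with the value it already had.
    if previous == current:
        return "unchanged"

    # Assumption: True means the attributed rendering can be opened.
    return "enabled" if current else "disabled"


print(classify_write({"previous_value": False, "current_value": True}))  # enabled
print(classify_write({"previous_value": True, "current_value": True}))  # unchanged
```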

  - `ClaudeInsightsReportArchived object`

    A Smart Report was archived, which hides it from the organization's default report list. It was archived by an organization admin or by the delegate who ran it (a member the organization allowed to run reports on a limited scope).

    - `type: optional "claude_insights_report_archived"`

      default: claude_insights_report_archived

    - `actor: APIActor or UserActor or UnauthenticatedUserActor or 9 more`

      - `APIActor object`

        - `type: optional "api_actor"`

          default: api_actor

        - `api_key_id: string`

        - `ip_address: string`

        - `user_agent: string`

      - `UserActor object`

        - `type: optional "user_actor"`

          default: user_actor

        - `email_address: string`

          format: email

        - `ip_address: string`

        - `user_agent: string`

        - `user_id: string`

      - `UnauthenticatedUserActor object`

        - `type: optional "unauthenticated_user_actor"`

          default: unauthenticated_user_actor

        - `ip_address: string`

        - `user_agent: string`

        - `unauthenticated_email_address: optional string or null`

          format: email

      - `AnthropicActor object`

        - `type: optional "anthropic_actor"`

          default: anthropic_actor

        - `email_address: optional string or null`

          format: email

      - `SystemActor object`

        Automated background processing performed by Anthropic systems, acting
        without a user or customer credential.

        - `type: optional "system_actor"`

          default: system_actor

        - `service: optional string or null`

          Name of the automated process that performed the action, when known.

      - `AgentActor object`

        An agent acting under its own identity rather than a user's.

        - `type: optional "agent_actor"`

          default: agent_actor

        - `agent_id: string`

          The agent's ID, such as "cagt_01HX...".

      - `AdminAPIKeyActor object`

        - `type: optional "admin_api_key_actor"`

          default: admin_api_key_actor

        - `admin_api_key_id: string`

        - `ip_address: string`

        - `user_agent: string`

      - `ServiceAccountActor object`

        - `type: optional "service_account_actor"`

          default: service_account_actor

        - `ip_address: string`

        - `service_account_id: string`

        - `user_agent: string`

      - `ScimDirectorySyncActor object`

        - `type: optional "scim_directory_sync_actor"`

          default: scim_directory_sync_actor

        - `directory_id: string`

        - `workos_event_id: string`

        - `idp_connection_type: optional string or null`

      - `FederatedIdentityActor object`

        A federated external workload authenticated via a verified OIDC token.

        Carries the verified issuer, subject, and audience claims from the
        presented JWT.

        - `type: optional "federated_identity_actor"`

          default: federated_identity_actor

        - `issuer: string`

        - `subject: string`

        - `audience: optional array of string`

        - `ip_address: optional string or null`

        - `user_agent: optional string or null`

      - `FederatedActor object`

        An external identity asserted by a trusted provider — a cloud-provider
        gateway or a customer-registered federation issuer — acting without an
        Anthropic-provisioned account or service account.

        - `type: optional "federated_actor"`

          default: federated_actor

        - `provider: Aws or Azure or Gcp or Oidc`

          - `Aws object`

            Asserting party: the AWS account the organization is bound to.

            - `type: optional "aws"`

              default: aws

            - `account_id: string`

            - `signed_principal: string`

              The AWS-signed ARN of the IAM principal that requested the token.

          - `Azure object`

            Asserting party: the Azure subscription the organization is bound to.

            - `type: optional "azure"`

              default: azure

            - `subscription_id: string`

          - `Gcp object`

            Asserting party: the GCP project the organization is bound to.

            - `type: optional "gcp"`

              default: gcp

            - `project_number: string`

          - `Oidc object`

            Asserting party: a customer-registered OIDC federation issuer.

            - `type: optional "oidc"`

              default: oidc

            - `issuer: optional string or null`

              The federation issuer's URL. Null when the presented credential failed verification.

        - `ip_address: optional string or null`

        - `subject: optional string or null`

          The provider's verified identifier for the caller; its form depends on the provider.

        - `user_agent: optional string or null`

      - `AttestedDeviceActor object`

        An attested mobile device authenticated via Apple App Attest.

        - `type: optional "attested_device_actor"`

          default: attested_device_actor

        - `external_client_id: string`

        - `kid_hash: string`

        - `ip_address: optional string or null`

        - `user_agent: optional string or null`

    - `report_id: string`

      The report that was archived, e.g. "insr_01HX...".

    - `id: optional string`

      Unique identifier for the activity, e.g. "activity_abcd1234".

    - `created_at: optional string`

      When this activity occurred.

      format: date-time

    - `organization_id: optional string or null`

      ID of the organization this activity is associated with.

    - `organization_uuid: optional string or null`

      Organization UUID where the activity occurred. Null when the activity is not tied to an organization (for example, login and logout events or calls to the Compliance API).
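
For a `federated_actor`, the nested `provider` union above names the party that asserted the identity, with a different field for each provider. One way to read it is sketched here, assuming parsed JSON. The helper name `asserting_party`, the `kind:value` output format, and the sample values are hypothetical.

```python
def asserting_party(actor: dict) -> str:
    """Hypothetical helper: label the party that asserted a federated_actor."""
    provider = actor["provider"]
    kind = provider.get("type")

    if kind == "aws":
        # signed_principal also holds the ARN of the requesting IAM principal.
        return f"aws:{provider['account_id']}"
    if kind == "azure":
        return f"azure:{provider['subscription_id']}"
    if kind == "gcp":
        return f"gcp:{provider['project_number']}"
    if kind == "oidc":
        # issuer is null when the presented credential failed verification.
        return f"oidc:{provider.get('issuer') or 'no-issuer'}"

    # Assumption: a missing or unrecognized type is reported, not raised.
    return "unknown"


# Hypothetical actor, trimmed to the fields the helper reads.
sample = {"type": "federated_actor", "provider": {"type": "oidc", "issuer": None}}
print(asserting_party(sample))  # oidc:no-issuer
```

The form of the actor's `subject` depends on the provider, so it may be safer to store it next to this label than to compare subjects across providers.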

  - `ClaudeInsightsReportAttributionViewed object`

    A Smart Report was accessed in a way that identifies members of the organization. This covers three cases: the report was viewed or downloaded with its usage findings attributed to individual, identified members (the default rendering identifies no member); one of the sessions it lists was inspected from that attributed rendering; or an organization admin was shown which members one of its recommendations suggests.

    - `type: optional "claude_insights_report_attribution_viewed"`

      default: claude_insights_report_attribution_viewed

    - `actor: APIActor or UserActor or UnauthenticatedUserActor or 9 more`

      - `APIActor object`

        - `type: optional "api_actor"`

          default: api_actor

        - `api_key_id: string`

        - `ip_address: string`

        - `user_agent: string`

      - `UserActor object`

        - `type: optional "user_actor"`

          default: user_actor

        - `email_address: string`

          format: email

        - `ip_address: string`

        - `user_agent: string`

        - `user_id: string`

      - `UnauthenticatedUserActor object`

        - `type: optional "unauthenticated_user_actor"`

          default: unauthenticated_user_actor

        - `ip_address: string`

        - `user_agent: string`

        - `unauthenticated_email_address: optional string or null`

          format: email

      - `AnthropicActor object`

        - `type: optional "anthropic_actor"`

          default: anthropic_actor

        - `email_address: optional string or null`

          format: email

      - `SystemActor object`

        Automated background processing performed by Anthropic systems, acting
        without a user or customer credential.

        - `type: optional "system_actor"`

          default: system_actor

        - `service: optional string or null`

          Name of the automated process that performed the action, when known.

      - `AgentActor object`

        An agent acting under its own identity rather than a user's.

        - `type: optional "agent_actor"`

          default: agent_actor

        - `agent_id: string`

          The agent's ID, such as "cagt_01HX...".

      - `AdminAPIKeyActor object`

        - `type: optional "admin_api_key_actor"`

          default: admin_api_key_actor

        - `admin_api_key_id: string`

        - `ip_address: string`

        - `user_agent: string`

      - `ServiceAccountActor object`

        - `type: optional "service_account_actor"`

          default: service_account_actor

        - `ip_address: string`

        - `service_account_id: string`

        - `user_agent: string`

      - `ScimDirectorySyncActor object`

        - `type: optional "scim_directory_sync_actor"`

          default: scim_directory_sync_actor

        - `directory_id: string`

        - `workos_event_id: string`

        - `idp_connection_type: optional string or null`

      - `FederatedIdentityActor object`

        A federated external workload authenticated via a verified OIDC token.

        Carries the verified issuer, subject, and audience claims from the
        presented JWT.

        - `type: optional "federated_identity_actor"`

          default: federated_identity_actor

        - `issuer: string`

        - `subject: string`

        - `audience: optional array of string`

        - `ip_address: optional string or null`

        - `user_agent: optional string or null`

      - `FederatedActor object`

        An external identity asserted by a trusted provider — a cloud-provider
        gateway or a customer-registered federation issuer — acting without an
        Anthropic-provisioned account or service account.

        - `type: optional "federated_actor"`

          default: federated_actor

        - `provider: Aws or Azure or Gcp or Oidc`

          - `Aws object`

            Asserting party: the AWS account the organization is bound to.

            - `type: optional "aws"`

              default: aws

            - `account_id: string`

            - `signed_principal: string`

              The AWS-signed ARN of the IAM principal that requested the token.

          - `Azure object`

            Asserting party: the Azure subscription the organization is bound to.

            - `type: optional "azure"`

              default: azure

            - `subscription_id: string`

          - `Gcp object`

            Asserting party: the GCP project the organization is bound to.

            - `type: optional "gcp"`

              default: gcp

            - `project_number: string`

          - `Oidc object`

            Asserting party: a customer-registered OIDC federation issuer.

            - `type: optional "oidc"`

              default: oidc

            - `issuer: optional string or null`

              The federation issuer's URL. Null when the presented credential failed verification.

        - `ip_address: optional string or null`

        - `subject: optional string or null`

          The provider's verified identifier for the caller; its form depends on the provider.

        - `user_agent: optional string or null`

      - `AttestedDeviceActor object`

        An attested mobile device authenticated via Apple App Attest.

        - `type: optional "attested_device_actor"`

          default: attested_device_actor

        - `external_client_id: string`

        - `kid_hash: string`

        - `ip_address: optional string or null`

        - `user_agent: optional string or null`

    - `report_id: string`

      The report that was viewed with attribution, e.g. "insr_01HX...".

    - `id: optional string`

      Unique identifier for the activity, e.g. "activity_abcd1234".

    - `admission_arm: optional "admin" or "delegate" or "share_recipient" or "unspecified" or null`

      How the member who viewed the attributed rendering was admitted: as an organization admin (`"admin"`), as a delegate allowed to run reports on a limited scope (`"delegate"`), or as a member the report was shared with (`"share_recipient"`). Not set on events recorded before this field existed.

      - `"admin"`

      - `"delegate"`

      - `"share_recipient"`

      - `"unspecified"`

    - `created_at: optional string`

      When this activity occurred.

      format: date-time

    - `organization_id: optional string or null`

      ID of the organization this activity is associated with.

    - `organization_uuid: optional string or null`

      Organization UUID where the activity occurred. Null when the activity is not tied to an organization (for example, login and logout events or calls to the Compliance API).
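
    Because `admission_arm` can be missing on older events, a consumer may want to count those separately from `"unspecified"`. The following is a minimal sketch: the type and function names and the `"not_recorded"` bucket are hypothetical, only two fields are modeled, and treating `null` the same as an absent field is an assumption.

    ```typescript
    type AdmissionArm = "admin" | "delegate" | "share_recipient" | "unspecified";

    // Hypothetical subset of the attribution-viewed activity.
    interface AttributionViewed {
      report_id: string;
      admission_arm?: AdmissionArm | null;
    }

    // Hypothetical helper: counts attributed views per admission path.
    function countByAdmission(events: AttributionViewed[]): Record<string, number> {
      const counts: Record<string, number> = {};
      for (const event of events) {
        // Assumption: null and absent both mean the value was not recorded.
        const key = event.admission_arm ?? "not_recorded";
        counts[key] = (counts[key] ?? 0) + 1;
      }
      return counts;
    }
    ```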

  - `ClaudeInsightsReportDeleted object`

    An archived Smart Report was permanently deleted by an organization admin or by the delegate who ran it (a member the organization allowed to run reports on a limited scope). The report document was removed; `purge_confirmed` indicates whether the report was also removed from the organization's report list.

    - `type: optional "claude_insights_report_deleted"`

      default: claude_insights_report_deleted

    - `actor: APIActor or UserActor or UnauthenticatedUserActor or 9 more`

      - `APIActor object`

        - `type: optional "api_actor"`

          default: api_actor

        - `api_key_id: string`

        - `ip_address: string`

        - `user_agent: string`

      - `UserActor object`

        - `type: optional "user_actor"`

          default: user_actor

        - `email_address: string`

          format: email

        - `ip_address: string`

        - `user_agent: string`

        - `user_id: string`

      - `UnauthenticatedUserActor object`

        - `type: optional "unauthenticated_user_actor"`

          default: unauthenticated_user_actor

        - `ip_address: string`

        - `user_agent: string`

        - `unauthenticated_email_address: optional string or null`

          format: email

      - `AnthropicActor object`

        - `type: optional "anthropic_actor"`

          default: anthropic_actor

        - `email_address: optional string or null`

          format: email

      - `SystemActor object`

        Automated background processing performed by Anthropic systems, acting
        without a user or customer credential.

        - `type: optional "system_actor"`

          default: system_actor

        - `service: optional string or null`

          Name of the automated process that performed the action, when known.

      - `AgentActor object`

        An agent acting under its own identity rather than a user's.

        - `type: optional "agent_actor"`

          default: agent_actor

        - `agent_id: string`

          The agent's ID, such as "cagt_01HX...".

      - `AdminAPIKeyActor object`

        - `type: optional "admin_api_key_actor"`

          default: admin_api_key_actor

        - `admin_api_key_id: string`

        - `ip_address: string`

        - `user_agent: string`

      - `ServiceAccountActor object`

        - `type: optional "service_account_actor"`

          default: service_account_actor

        - `ip_address: string`

        - `service_account_id: string`

        - `user_agent: string`

      - `ScimDirectorySyncActor object`

        - `type: optional "scim_directory_sync_actor"`

          default: scim_directory_sync_actor

        - `directory_id: string`

        - `workos_event_id: string`

        - `idp_connection_type: optional string or null`

      - `FederatedIdentityActor object`

        A federated external workload authenticated via a verified OIDC token.

        Carries the verified issuer, subject, and audience claims from the
        presented JWT.

        - `type: optional "federated_identity_actor"`

          default: federated_identity_actor

        - `issuer: string`

        - `subject: string`

        - `audience: optional array of string`

        - `ip_address: optional string or null`

        - `user_agent: optional string or null`

      - `FederatedActor object`

        An external identity asserted by a trusted provider — a cloud-provider
        gateway or a customer-registered federation issuer — acting without an
        Anthropic-provisioned account or service account.

        - `type: optional "federated_actor"`

          default: federated_actor

        - `provider: Aws or Azure or Gcp or Oidc`

          - `Aws object`

            Asserting party: the AWS account the organization is bound to.

            - `type: optional "aws"`

              default: aws

            - `account_id: string`

            - `signed_principal: string`

              The AWS-signed ARN of the IAM principal that requested the token.

          - `Azure object`

            Asserting party: the Azure subscription the organization is bound to.

            - `type: optional "azure"`

              default: azure

            - `subscription_id: string`

          - `Gcp object`

            Asserting party: the GCP project the organization is bound to.

            - `type: optional "gcp"`

              default: gcp

            - `project_number: string`

          - `Oidc object`

            Asserting party: a customer-registered OIDC federation issuer.

            - `type: optional "oidc"`

              default: oidc

            - `issuer: optional string or null`

              The federation issuer's URL. Null when the presented credential failed verification.

        - `ip_address: optional string or null`

        - `subject: optional string or null`

          The provider's verified identifier for the caller; its form depends on the provider.

        - `user_agent: optional string or null`

      - `AttestedDeviceActor object`

        An attested mobile device authenticated via Apple App Attest.

        - `type: optional "attested_device_actor"`

          default: attested_device_actor

        - `external_client_id: string`

        - `kid_hash: string`

        - `ip_address: optional string or null`

        - `user_agent: optional string or null`

    - `report_id: string`

      The report that was deleted, e.g. "insr_01HX...".

    - `id: optional string`

      Unique identifier for the activity, e.g. "activity_abcd1234".

    - `created_at: optional string`

      When this activity occurred.

      format: date-time

    - `organization_id: optional string or null`

      ID of the organization this activity is associated with.

    - `organization_uuid: optional string or null`

      Organization UUID where the activity occurred. Null when the activity is not tied to an organization (for example, login and logout events or calls to the Compliance API).

    - `purge_confirmed: optional boolean or null`

      Whether the report was also removed from the organization's report list. `false` means the report document was removed but the list entry was not (for example, because the report was unarchived at the same time), so the report may still appear in the list until a later delete succeeds. Not set on events recorded before this field existed.
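
    Since `purge_confirmed` has three states (`true`, `false`, and not set), one way to find reports that may still be listed is to replay delete events in order. This sketch assumes the caller has already sorted the events oldest first; the type and function names are hypothetical.

    ```typescript
    // Hypothetical subset of the report-deleted activity.
    interface ReportDeleted {
      report_id: string;
      purge_confirmed?: boolean | null;
    }

    // Hypothetical helper: returns IDs of reports that may still be in the list.
    // Assumption: `events` is sorted oldest first.
    function possiblyStillListed(events: ReportDeleted[]): string[] {
      const pending = new Set<string>();
      for (const event of events) {
        if (event.purge_confirmed === false) {
          pending.add(event.report_id); // document removed, list entry may remain
        } else if (event.purge_confirmed === true) {
          pending.delete(event.report_id); // this delete cleared the list entry
        }
        // null or absent: nothing is known, so the state is left unchanged
      }
      return Array.from(pending);
    }
    ```

    The strict `=== false` comparison keeps older events, where the field is not set, from being reported as incomplete purges.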

  - `ClaudeInsightsReportFeedbackSubmitted object`

    Feedback was submitted on a Smart Report by an organization admin, by the delegate who ran it (a member the organization allowed to run reports on a limited scope), or by a member it was shared with. The event records which report was rated, not the ratings themselves or the member's written comment.

    - `type: optional "claude_insights_report_feedback_submitted"`

      default: claude_insights_report_feedback_submitted

    - `actor: APIActor or UserActor or UnauthenticatedUserActor or 9 more`

      - `APIActor object`

        - `type: optional "api_actor"`

          default: api_actor

        - `api_key_id: string`

        - `ip_address: string`

        - `user_agent: string`

      - `UserActor object`

        - `type: optional "user_actor"`

          default: user_actor

        - `email_address: string`

          format: email

        - `ip_address: string`

        - `user_agent: string`

        - `user_id: string`

      - `UnauthenticatedUserActor object`

        - `type: optional "unauthenticated_user_actor"`

          default: unauthenticated_user_actor

        - `ip_address: string`

        - `user_agent: string`

        - `unauthenticated_email_address: optional string or null`

          format: email

      - `AnthropicActor object`

        - `type: optional "anthropic_actor"`

          default: anthropic_actor

        - `email_address: optional string or null`

          format: email

      - `SystemActor object`

        Automated background processing performed by Anthropic systems, acting
        without a user or customer credential.

        - `type: optional "system_actor"`

          default: system_actor

        - `service: optional string or null`

          Name of the automated process that performed the action, when known.

      - `AgentActor object`

        An agent acting under its own identity rather than a user's.

        - `type: optional "agent_actor"`

          default: agent_actor

        - `agent_id: string`

          The agent's ID, such as "cagt_01HX...".

      - `AdminAPIKeyActor object`

        - `type: optional "admin_api_key_actor"`

          default: admin_api_key_actor

        - `admin_api_key_id: string`

        - `ip_address: string`

        - `user_agent: string`

      - `ServiceAccountActor object`

        - `type: optional "service_account_actor"`

          default: service_account_actor

        - `ip_address: string`

        - `service_account_id: string`

        - `user_agent: string`

      - `ScimDirectorySyncActor object`

        - `type: optional "scim_directory_sync_actor"`

          default: scim_directory_sync_actor

        - `directory_id: string`

        - `workos_event_id: string`

        - `idp_connection_type: optional string or null`

      - `FederatedIdentityActor object`

        A federated external workload authenticated via a verified OIDC token.

        Carries the verified issuer, subject, and audience claims from the
        presented JWT.

        - `type: optional "federated_identity_actor"`

          default: federated_identity_actor

        - `issuer: string`

        - `subject: string`

        - `audience: optional array of string`

        - `ip_address: optional string or null`

        - `user_agent: optional string or null`

      - `FederatedActor object`

        An external identity asserted by a trusted provider — a cloud-provider
        gateway or a customer-registered federation issuer — acting without an
        Anthropic-provisioned account or service account.

        - `type: optional "federated_actor"`

          default: federated_actor

        - `provider: Aws or Azure or Gcp or Oidc`

          - `Aws object`

            Asserting party: the AWS account the organization is bound to.

            - `type: optional "aws"`

              default: aws

            - `account_id: string`

            - `signed_principal: string`

              The AWS-signed ARN of the IAM principal that requested the token.

          - `Azure object`

            Asserting party: the Azure subscription the organization is bound to.

            - `type: optional "azure"`

              default: azure

            - `subscription_id: string`

          - `Gcp object`

            Asserting party: the GCP project the organization is bound to.

            - `type: optional "gcp"`

              default: gcp

            - `project_number: string`

          - `Oidc object`

            Asserting party: a customer-registered OIDC federation issuer.

            - `type: optional "oidc"`

              default: oidc

            - `issuer: optional string or null`

              The federation issuer's URL. Null when the presented credential failed verification.

        - `ip_address: optional string or null`

        - `subject: optional string or null`

          The provider's verified identifier for the caller; its form depends on the provider.

        - `user_agent: optional string or null`

      - `AttestedDeviceActor object`

        An attested mobile device authenticated via Apple App Attest.

        - `type: optional "attested_device_actor"`

          default: attested_device_actor

        - `external_client_id: string`

        - `kid_hash: string`

        - `ip_address: optional string or null`

        - `user_agent: optional string or null`

    - `report_id: string`

      The report the feedback was submitted on, e.g. "insr_01HX...".

    - `id: optional string`

      Unique identifier for the activity, e.g. "activity_abcd1234".

    - `created_at: optional string`

      When this activity occurred.

      format: date-time

    - `organization_id: optional string or null`

      ID of the organization this activity is associated with.

    - `organization_uuid: optional string or null`

      Organization UUID where the activity occurred. Null when the activity is not tied to an organization (for example, login and logout events or calls to the Compliance API).
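
    The event carries no ratings or comments, so it mainly supports counting submissions per report. A minimal sketch that builds the filtered request path and tallies the results follows; the helper names are hypothetical, and authentication and paging are left out.

    ```typescript
    // Hypothetical helper: request path filtered to feedback events.
    function feedbackQueryPath(): string {
      return "/v1/compliance/activities?activity_types[]=claude_insights_report_feedback_submitted";
    }

    // Hypothetical helper: number of feedback submissions per report ID.
    function feedbackPerReport(events: { report_id: string }[]): Map<string, number> {
      const totals = new Map<string, number>();
      for (const event of events) {
        totals.set(event.report_id, (totals.get(event.report_id) ?? 0) + 1);
      }
      return totals;
    }
    ```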

  - `ClaudeInsightsReportRenamed object`

    A Smart Report was renamed by an organization admin or by the delegate who ran it (a member the organization allowed to run reports on a limited scope).

    - `type: optional "claude_insights_report_renamed"`

      default: claude_insights_report_renamed

    - `actor: APIActor or UserActor or UnauthenticatedUserActor or 9 more`

      - `APIActor object`

        - `type: optional "api_actor"`

          default: api_actor

        - `api_key_id: string`

        - `ip_address: string`

        - `user_agent: string`

      - `UserActor object`

        - `type: optional "user_actor"`

          default: user_actor

        - `email_address: string`

          format: email

        - `ip_address: string`

        - `user_agent: string`

        - `user_id: string`

      - `UnauthenticatedUserActor object`

        - `type: optional "unauthenticated_user_actor"`

          default: unauthenticated_user_actor

        - `ip_address: string`

        - `user_agent: string`

        - `unauthenticated_email_address: optional string or null`

          format: email

      - `AnthropicActor object`

        - `type: optional "anthropic_actor"`

          default: anthropic_actor

        - `email_address: optional string or null`

          format: email

      - `SystemActor object`

        Automated background processing performed by Anthropic systems, acting
        without a user or customer credential.

        - `type: optional "system_actor"`

          default: system_actor

        - `service: optional string or null`

          Name of the automated process that performed the action, when known.

      - `AgentActor object`

        An agent acting under its own identity rather than a user's.

        - `type: optional "agent_actor"`

          default: agent_actor

        - `agent_id: string`

          The agent's ID, such as "cagt_01HX...".

      - `AdminAPIKeyActor object`

        - `type: optional "admin_api_key_actor"`

          default: admin_api_key_actor

        - `admin_api_key_id: string`

        - `ip_address: string`

        - `user_agent: string`

      - `ServiceAccountActor object`

        - `type: optional "service_account_actor"`

          default: service_account_actor

        - `ip_address: string`

        - `service_account_id: string`

        - `user_agent: string`

      - `ScimDirectorySyncActor object`

        - `type: optional "scim_directory_sync_actor"`

          default: scim_directory_sync_actor

        - `directory_id: string`

        - `workos_event_id: string`

        - `idp_connection_type: optional string or null`

      - `FederatedIdentityActor object`

        A federated external workload authenticated via a verified OIDC token.

        Carries the verified issuer, subject, and audience claims from the
        presented JWT.

        - `type: optional "federated_identity_actor"`

          default: federated_identity_actor

        - `issuer: string`

        - `subject: string`

        - `audience: optional array of string`

        - `ip_address: optional string or null`

        - `user_agent: optional string or null`

      - `FederatedActor object`

        An external identity asserted by a trusted provider — a cloud-provider
        gateway or a customer-registered federation issuer — acting without an
        Anthropic-provisioned account or service account.

        - `type: optional "federated_actor"`

          default: federated_actor

        - `provider: Aws or Azure or Gcp or Oidc`

          - `Aws object`

            Asserting party: the AWS account the organization is bound to.

            - `type: optional "aws"`

              default: aws

            - `account_id: string`

            - `signed_principal: string`

              The AWS-signed ARN of the IAM principal that requested the token.

          - `Azure object`

            Asserting party: the Azure subscription the organization is bound to.

            - `type: optional "azure"`

              default: azure

            - `subscription_id: string`

          - `Gcp object`

            Asserting party: the GCP project the organization is bound to.

            - `type: optional "gcp"`

              default: gcp

            - `project_number: string`

          - `Oidc object`

            Asserting party: a customer-registered OIDC federation issuer.

            - `type: optional "oidc"`

              default: oidc

            - `issuer: optional string or null`

              The federation issuer's URL. Null when the presented credential failed verification.

        - `ip_address: optional string or null`

        - `subject: optional string or null`

          The provider's verified identifier for the caller; its form depends on the provider.

        - `user_agent: optional string or null`

      - `AttestedDeviceActor object`

        An attested mobile device authenticated via Apple App Attest.

        - `type: optional "attested_device_actor"`

          default: attested_device_actor

        - `external_client_id: string`

        - `kid_hash: string`

        - `ip_address: optional string or null`

        - `user_agent: optional string or null`

    - `report_id: string`

      The report that was renamed, e.g. "insr_01HX...".

    - `id: optional string`

      Unique identifier for the activity, e.g. "activity_abcd1234".

    - `created_at: optional string`

      When this activity occurred.

      format: date-time

    - `organization_id: optional string or null`

      ID of the organization this activity is associated with.

    - `organization_uuid: optional string or null`

      Organization UUID where the activity occurred. Null when the activity is not tied to an organization (for example, login and logout events or calls to the Compliance API).
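
    Each `actor` variant carries its own set of fields, so showing who renamed a report means branching on `actor.type`. The sketch below is one possible approach: the field names come from the schema, the field used for each variant is this example's own choice, and the helper names and label format are hypothetical.

    ```typescript
    // Loose, hypothetical model of the actor union.
    interface Actor {
      type?: string;
      [field: string]: unknown;
    }

    // The field chosen as the identifier for each actor type. anthropic_actor
    // is left out because its email_address is always null.
    const ID_FIELD: Record<string, string | undefined> = {
      api_actor: "api_key_id",
      user_actor: "user_id",
      unauthenticated_user_actor: "unauthenticated_email_address",
      system_actor: "service",
      agent_actor: "agent_id",
      admin_api_key_actor: "admin_api_key_id",
      service_account_actor: "service_account_id",
      scim_directory_sync_actor: "directory_id",
      federated_identity_actor: "subject",
      federated_actor: "subject",
      attested_device_actor: "external_client_id",
    };

    // Hypothetical helper: returns "type:identifier", or only the type when
    // the identifier is null, absent, or the type is not in the table.
    function actorLabel(actor: Actor): string {
      const type = actor.type ?? "unknown_actor"; // placeholder for a missing type
      const field = ID_FIELD[type];
      const value = field === undefined ? undefined : actor[field];
      return typeof value === "string" ? `${type}:${value}` : type;
    }
    ```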

  - `ClaudeInsightsReportSharingUpdated object`

    A Smart Report's sharing settings were changed by an organization admin or by the delegate who ran it (a member the organization allowed to run reports on a limited scope). These settings control which organization members may open the report by link, and whether they may open the rendering that attributes findings to individual members.

    - `type: optional "claude_insights_report_sharing_updated"`

      default: claude_insights_report_sharing_updated

    - `actor: APIActor or UserActor or UnauthenticatedUserActor or 9 more`

      - `APIActor object`

        - `type: optional "api_actor"`

          default: api_actor

        - `api_key_id: string`

        - `ip_address: string`

        - `user_agent: string`

      - `UserActor object`

        - `type: optional "user_actor"`

          default: user_actor

        - `email_address: string`

          format: email

        - `ip_address: string`

        - `user_agent: string`

        - `user_id: string`

      - `UnauthenticatedUserActor object`

        - `type: optional "unauthenticated_user_actor"`

          default: unauthenticated_user_actor

        - `ip_address: string`

        - `user_agent: string`

        - `unauthenticated_email_address: optional string or null`

          format: email

      - `AnthropicActor object`

        - `type: optional "anthropic_actor"`

          default: anthropic_actor

        - `email_address: optional string or null`

          format: email

      - `SystemActor object`

        Automated background processing performed by Anthropic systems, acting
        without a user or customer credential.

        - `type: optional "system_actor"`

          default: system_actor

        - `service: optional string or null`

          Name of the automated process that performed the action, when known.

      - `AgentActor object`

        An agent acting under its own identity rather than a user's.

        - `type: optional "agent_actor"`

          default: agent_actor

        - `agent_id: string`

          The agent's ID, such as "cagt_01HX...".

      - `AdminAPIKeyActor object`

        - `type: optional "admin_api_key_actor"`

          default: admin_api_key_actor

        - `admin_api_key_id: string`

        - `ip_address: string`

        - `user_agent: string`

      - `ServiceAccountActor object`

        - `type: optional "service_account_actor"`

          default: service_account_actor

        - `ip_address: string`

        - `service_account_id: string`

        - `user_agent: string`

      - `ScimDirectorySyncActor object`

        - `type: optional "scim_directory_sync_actor"`

          default: scim_directory_sync_actor

        - `directory_id: string`

        - `workos_event_id: string`

        - `idp_connection_type: optional string or null`

      - `FederatedIdentityActor object`

        A federated external workload authenticated via a verified OIDC token.

        Carries the verified issuer, subject, and audience claims from the
        presented JWT.

        - `type: optional "federated_identity_actor"`

          default: federated_identity_actor

        - `issuer: string`

        - `subject: string`

        - `audience: optional array of string`

        - `ip_address: optional string or null`

        - `user_agent: optional string or null`

      - `FederatedActor object`

        An external identity asserted by a trusted provider — a cloud-provider
        gateway or a customer-registered federation issuer — acting without an
        Anthropic-provisioned account or service account.

        - `type: optional "federated_actor"`

          default: federated_actor

        - `provider: Aws or Azure or Gcp or Oidc`

          - `Aws object`

            Asserting party: the AWS account the organization is bound to.

            - `type: optional "aws"`

              default: aws

            - `account_id: string`

            - `signed_principal: string`

              The AWS-signed ARN of the IAM principal that requested the token.

          - `Azure object`

            Asserting party: the Azure subscription the organization is bound to.

            - `type: optional "azure"`

              default: azure

            - `subscription_id: string`

          - `Gcp object`

            Asserting party: the GCP project the organization is bound to.

            - `type: optional "gcp"`

              default: gcp

            - `project_number: string`

          - `Oidc object`

            Asserting party: a customer-registered OIDC federation issuer.

            - `type: optional "oidc"`

              default: oidc

            - `issuer: optional string or null`

              The federation issuer's URL. Null when the presented credential failed verification.

        - `ip_address: optional string or null`

        - `subject: optional string or null`

          The provider's verified identifier for the caller; its form depends on the provider.

        - `user_agent: optional string or null`

      - `AttestedDeviceActor object`

        An attested mobile device authenticated via Apple App Attest.

        - `type: optional "attested_device_actor"`

          default: attested_device_actor

        - `external_client_id: string`

        - `kid_hash: string`

        - `ip_address: optional string or null`

        - `user_agent: optional string or null`

    - `attributed_view_allowed: boolean`

      Whether, after the change, the members the report is shared with may open the rendering that attributes findings to individual members.

    - `report_id: string`

      The report whose sharing was changed, e.g. "insr_01HX...".

    - `id: optional string`

      Unique identifier for the activity, e.g. "activity_abcd1234".

    - `added_account_ids: optional array of string`

      IDs of the members granted access by this change, e.g. "user_01HX...".

    - `created_at: optional string`

      When this activity occurred.

      format: date-time

    - `organization_id: optional string or null`

      ID of the organization this activity is associated with.

    - `organization_uuid: optional string or null`

      Organization UUID where the activity occurred. Null when the activity is not tied to an organization (for example, login and logout events or calls to the Compliance API).

    - `removed_account_ids: optional array of string`

      IDs of the members whose access was removed by this change, e.g. "user_01HX...".
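
    `added_account_ids` and `removed_account_ids` describe only the change, while `attributed_view_allowed` gives the value after the change. A minimal sketch of folding one event into a report's known sharing state follows; the type and function names are hypothetical, and it assumes events for a single report are applied oldest first.

    ```typescript
    // Hypothetical subset of the sharing-updated activity.
    interface SharingUpdated {
      attributed_view_allowed: boolean;
      added_account_ids?: string[];
      removed_account_ids?: string[];
    }

    // Hypothetical local state for one report.
    interface SharingState {
      members: Set<string>;
      attributedViewAllowed: boolean;
    }

    // Returns a new state without mutating the input.
    // Assumption: events are applied oldest first.
    function applySharingUpdate(state: SharingState, event: SharingUpdated): SharingState {
      const members = new Set(state.members);
      for (const id of event.added_account_ids ?? []) members.add(id);
      for (const id of event.removed_account_ids ?? []) members.delete(id);
      // The flag is the post-change value, so it overwrites the previous one.
      return { members, attributedViewAllowed: event.attributed_view_allowed };
    }
    ```

    The reconstructed member set is complete only if every sharing event for the report has been replayed.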

  - `ClaudeInsightsReportTemplateCreated object`

    An organization admin saved a new Smart Reports template that reports can be started from.

    - `type: optional "claude_insights_report_template_created"`

      default: claude_insights_report_template_created

    - `actor: APIActor or UserActor or UnauthenticatedUserActor or 9 more`

      - `APIActor object`

        - `type: optional "api_actor"`

          default: api_actor

        - `api_key_id: string`

        - `ip_address: string`

        - `user_agent: string`

      - `UserActor object`

        - `type: optional "user_actor"`

          default: user_actor

        - `email_address: string`

          format: email

        - `ip_address: string`

        - `user_agent: string`

        - `user_id: string`

      - `UnauthenticatedUserActor object`

        - `type: optional "unauthenticated_user_actor"`

          default: unauthenticated_user_actor

        - `ip_address: string`

        - `user_agent: string`

        - `unauthenticated_email_address: optional string or null`

          format: email

      - `AnthropicActor object`

        - `type: optional "anthropic_actor"`

          default: anthropic_actor

        - `email_address: optional string or null`

          format: email

      - `SystemActor object`

        Automated background processing performed by Anthropic systems, acting
        without a user or customer credential.

        - `type: optional "system_actor"`

          default: system_actor

        - `service: optional string or null`

          Name of the automated process that performed the action, when known.

      - `AgentActor object`

        An agent acting under its own identity rather than a user's.

        - `type: optional "agent_actor"`

          default: agent_actor

        - `agent_id: string`

          The agent's ID, such as "cagt_01HX...".

      - `AdminAPIKeyActor object`

        - `type: optional "admin_api_key_actor"`

          default: admin_api_key_actor

        - `admin_api_key_id: string`

        - `ip_address: string`

        - `user_agent: string`

      - `ServiceAccountActor object`

        - `type: optional "service_account_actor"`

          default: service_account_actor

        - `ip_address: string`

        - `service_account_id: string`

        - `user_agent: string`

      - `ScimDirectorySyncActor object`

        - `type: optional "scim_directory_sync_actor"`

          default: scim_directory_sync_actor

        - `directory_id: string`

        - `workos_event_id: string`

        - `idp_connection_type: optional string or null`

      - `FederatedIdentityActor object`

        A federated external workload authenticated via a verified OIDC token.

        Carries the verified issuer, subject, and audience claims from the
        presented JWT.

        - `type: optional "federated_identity_actor"`

          default: federated_identity_actor

        - `issuer: string`

        - `subject: string`

        - `audience: optional array of string`

        - `ip_address: optional string or null`

        - `user_agent: optional string or null`

      - `FederatedActor object`

        An external identity asserted by a trusted provider (a cloud-provider
        gateway or a customer-registered federation issuer), acting without an
        Anthropic-provisioned account or service account.

        - `type: optional "federated_actor"`

          default: federated_actor

        - `provider: Aws or Azure or Gcp or Oidc`

          - `Aws object`

            Asserting party: the AWS account the organization is bound to.

            - `type: optional "aws"`

              default: aws

            - `account_id: string`

            - `signed_principal: string`

              The AWS-signed ARN of the IAM principal that requested the token.

          - `Azure object`

            Asserting party: the Azure subscription the organization is bound to.

            - `type: optional "azure"`

              default: azure

            - `subscription_id: string`

          - `Gcp object`

            Asserting party: the GCP project the organization is bound to.

            - `type: optional "gcp"`

              default: gcp

            - `project_number: string`

          - `Oidc object`

            Asserting party: a customer-registered OIDC federation issuer.

            - `type: optional "oidc"`

              default: oidc

            - `issuer: optional string or null`

              The federation issuer's URL. Null when the presented credential failed verification.

        - `ip_address: optional string or null`

        - `subject: optional string or null`

          The provider's verified identifier for the caller; its form depends on the provider.

        - `user_agent: optional string or null`

      - `AttestedDeviceActor object`

        An attested mobile device authenticated via Apple App Attest.

        - `type: optional "attested_device_actor"`

          default: attested_device_actor

        - `external_client_id: string`

        - `kid_hash: string`

        - `ip_address: optional string or null`

        - `user_agent: optional string or null`

    - `template_id: string`

      The template that was created, e.g. "itpl_01HX...".

    - `id: optional string`

      Unique identifier for the activity, e.g. "activity_abcd1234".

    - `created_at: optional string`

      When this activity occurred.

      format: date-time

    - `organization_id: optional string or null`

      Organization ID this activity is associated with.

    - `organization_uuid: optional string or null`

      Organization UUID where the activity occurred. Null when the activity is not tied to an organization (for example, login and logout events or calls to the Compliance API).
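
    The `actor` union, and the `provider` union nested inside `FederatedActor`, can be told apart by their `type` values. A minimal sketch covering four actor variants, with `type` optional as the schema marks it. The type aliases, `describeProvider`, `describeActor`, and the label format are hypothetical, and only some fields of each variant are modeled.

    ```typescript
    // `type` acts as the discriminator; the schema marks it optional.
    type Provider =
      | { type?: "aws"; account_id: string; signed_principal: string }
      | { type?: "azure"; subscription_id: string }
      | { type?: "gcp"; project_number: string }
      | { type?: "oidc"; issuer?: string | null };

    // Only a subset of actor variants and fields is modeled here.
    type Actor =
      | { type?: "user_actor"; user_id: string; email_address: string }
      | { type?: "system_actor"; service?: string | null }
      | { type?: "agent_actor"; agent_id: string }
      | { type?: "federated_actor"; provider: Provider; subject?: string | null };

    // Hypothetical helper: label the asserting party of a federated actor.
    function describeProvider(p: Provider): string {
      switch (p.type) {
        case "aws":
          return `aws:${p.account_id}`;
        case "azure":
          return `azure:${p.subscription_id}`;
        case "gcp":
          return `gcp:${p.project_number}`;
        case "oidc":
          // A null issuer means the presented credential failed verification.
          return `oidc:${p.issuer === null ? "unverified" : p.issuer ?? "unknown"}`;
        default:
          return "unknown provider";
      }
    }

    // Hypothetical helper: build a one-line label for an audit log.
    function describeActor(a: Actor): string {
      switch (a.type) {
        case "user_actor":
          return `user ${a.email_address}`;
        case "system_actor":
          return `system ${a.service ?? "unknown"}`;
        case "agent_actor":
          return `agent ${a.agent_id}`;
        case "federated_actor":
          return `federated ${a.subject ?? "unknown"} via ${describeProvider(a.provider)}`;
        default:
          return "unknown actor";
      }
    }
    ```

    A real client would also model the remaining variants.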

  - `ClaudeInsightsReportTemplateDeleted object`

    An organization admin permanently deleted one of the organization's Smart Reports templates; reports already started from it are kept.

    - `type: optional "claude_insights_report_template_deleted"`

      default: claude_insights_report_template_deleted

    - `actor: APIActor or UserActor or UnauthenticatedUserActor or 9 more`

      - `APIActor object`

        - `type: optional "api_actor"`

          default: api_actor

        - `api_key_id: string`

        - `ip_address: string`

        - `user_agent: string`

      - `UserActor object`

        - `type: optional "user_actor"`

          default: user_actor

        - `email_address: string`

          format: email

        - `ip_address: string`

        - `user_agent: string`

        - `user_id: string`

      - `UnauthenticatedUserActor object`

        - `type: optional "unauthenticated_user_actor"`

          default: unauthenticated_user_actor

        - `ip_address: string`

        - `user_agent: string`

        - `unauthenticated_email_address: optional string or null`

          format: email

      - `AnthropicActor object`

        - `type: optional "anthropic_actor"`

          default: anthropic_actor

        - `email_address: optional string or null`

          format: email

      - `SystemActor object`

        Automated background processing performed by Anthropic systems, acting
        without a user or customer credential.

        - `type: optional "system_actor"`

          default: system_actor

        - `service: optional string or null`

          Name of the automated process that performed the action, when known.

      - `AgentActor object`

        An agent acting under its own identity rather than a user's.

        - `type: optional "agent_actor"`

          default: agent_actor

        - `agent_id: string`

          The agent's ID, such as "cagt_01HX...".

      - `AdminAPIKeyActor object`

        - `type: optional "admin_api_key_actor"`

          default: admin_api_key_actor

        - `admin_api_key_id: string`

        - `ip_address: string`

        - `user_agent: string`

      - `ServiceAccountActor object`

        - `type: optional "service_account_actor"`

          default: service_account_actor

        - `ip_address: string`

        - `service_account_id: string`

        - `user_agent: string`

      - `ScimDirectorySyncActor object`

        - `type: optional "scim_directory_sync_actor"`

          default: scim_directory_sync_actor

        - `directory_id: string`

        - `workos_event_id: string`

        - `idp_connection_type: optional string or null`

      - `FederatedIdentityActor object`

        A federated external workload authenticated via a verified OIDC token.

        Carries the verified issuer, subject, and audience claims from the
        presented JWT.

        - `type: optional "federated_identity_actor"`

          default: federated_identity_actor

        - `issuer: string`

        - `subject: string`

        - `audience: optional array of string`

        - `ip_address: optional string or null`

        - `user_agent: optional string or null`

      - `FederatedActor object`

        An external identity asserted by a trusted provider (a cloud-provider
        gateway or a customer-registered federation issuer), acting without an
        Anthropic-provisioned account or service account.

        - `type: optional "federated_actor"`

          default: federated_actor

        - `provider: Aws or Azure or Gcp or Oidc`

          - `Aws object`

            Asserting party: the AWS account the organization is bound to.

            - `type: optional "aws"`

              default: aws

            - `account_id: string`

            - `signed_principal: string`

              The AWS-signed ARN of the IAM principal that requested the token.

          - `Azure object`

            Asserting party: the Azure subscription the organization is bound to.

            - `type: optional "azure"`

              default: azure

            - `subscription_id: string`

          - `Gcp object`

            Asserting party: the GCP project the organization is bound to.

            - `type: optional "gcp"`

              default: gcp

            - `project_number: string`

          - `Oidc object`

            Asserting party: a customer-registered OIDC federation issuer.

            - `type: optional "oidc"`

              default: oidc

            - `issuer: optional string or null`

              The federation issuer's URL. Null when the presented credential failed verification.

        - `ip_address: optional string or null`

        - `subject: optional string or null`

          The provider's verified identifier for the caller; its form depends on the provider.

        - `user_agent: optional string or null`

      - `AttestedDeviceActor object`

        An attested mobile device authenticated via Apple App Attest.

        - `type: optional "attested_device_actor"`

          default: attested_device_actor

        - `external_client_id: string`

        - `kid_hash: string`

        - `ip_address: optional string or null`

        - `user_agent: optional string or null`

    - `template_id: string`

      The template that was deleted, e.g. "itpl_01HX...".

    - `id: optional string`

      Unique identifier for the activity, e.g. "activity_abcd1234".

    - `created_at: optional string`

      When this activity occurred.

      format: date-time

    - `organization_id: optional string or null`

      Organization ID this activity is associated with.

    - `organization_uuid: optional string or null`

      Organization UUID where the activity occurred. Null when the activity is not tied to an organization (for example, login and logout events or calls to the Compliance API).
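
    To list only template deletions, the activity's `type` value can be passed as an `activity_types[]` filter. A minimal sketch that builds the request path, assuming the filter accepts this value and that array parameters are sent by repeating the key. `activitiesPath` is a hypothetical helper and the `limit` value is arbitrary; host and authentication are left out.

    ```typescript
    // Hypothetical helper: build the request path for a set of activity types.
    function activitiesPath(activityTypes: string[], limit: number): string {
      const params = new URLSearchParams();
      for (const activityType of activityTypes) {
        // Assumption: array parameters are sent by repeating the key.
        params.append("activity_types[]", activityType);
      }
      params.set("limit", String(limit));
      return `/v1/compliance/activities?${params.toString()}`;
    }

    const deletionsPath = activitiesPath(["claude_insights_report_template_deleted"], 50);
    ```

    `URLSearchParams` percent-encodes the brackets, so the key appears as `activity_types%5B%5D` in the resulting path.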

  - `ClaudeInsightsReportTemplateUpdated object`

    An organization admin saved changes to one of the organization's Smart Reports templates.

    - `type: optional "claude_insights_report_template_updated"`

      default: claude_insights_report_template_updated

    - `actor: APIActor or UserActor or UnauthenticatedUserActor or 9 more`

      - `APIActor object`

        - `type: optional "api_actor"`

          default: api_actor

        - `api_key_id: string`

        - `ip_address: string`

        - `user_agent: string`

      - `UserActor object`

        - `type: optional "user_actor"`

          default: user_actor

        - `email_address: string`

          format: email

        - `ip_address: string`

        - `user_agent: string`

        - `user_id: string`

      - `UnauthenticatedUserActor object`

        - `type: optional "unauthenticated_user_actor"`

          default: unauthenticated_user_actor

        - `ip_address: string`

        - `user_agent: string`

        - `unauthenticated_email_address: optional string or null`

          format: email

      - `AnthropicActor object`

        - `type: optional "anthropic_actor"`

          default: anthropic_actor

        - `email_address: optional string or null`

          format: email

      - `SystemActor object`

        Automated background processing performed by Anthropic systems, acting
        without a user or customer credential.

        - `type: optional "system_actor"`

          default: system_actor

        - `service: optional string or null`

          Name of the automated process that performed the action, when known.

      - `AgentActor object`

        An agent acting under its own identity rather than a user's.

        - `type: optional "agent_actor"`

          default: agent_actor

        - `agent_id: string`

          The agent's ID, such as "cagt_01HX...".

      - `AdminAPIKeyActor object`

        - `type: optional "admin_api_key_actor"`

          default: admin_api_key_actor

        - `admin_api_key_id: string`

        - `ip_address: string`

        - `user_agent: string`

      - `ServiceAccountActor object`

        - `type: optional "service_account_actor"`

          default: service_account_actor

        - `ip_address: string`

        - `service_account_id: string`

        - `user_agent: string`

      - `ScimDirectorySyncActor object`

        - `type: optional "scim_directory_sync_actor"`

          default: scim_directory_sync_actor

        - `directory_id: string`

        - `workos_event_id: string`

        - `idp_connection_type: optional string or null`

      - `FederatedIdentityActor object`

        A federated external workload authenticated via a verified OIDC token.

        Carries the verified issuer, subject, and audience claims from the
        presented JWT.

        - `type: optional "federated_identity_actor"`

          default: federated_identity_actor

        - `issuer: string`

        - `subject: string`

        - `audience: optional array of string`

        - `ip_address: optional string or null`

        - `user_agent: optional string or null`

      - `FederatedActor object`

        An external identity asserted by a trusted provider (a cloud-provider
        gateway or a customer-registered federation issuer), acting without an
        Anthropic-provisioned account or service account.

        - `type: optional "federated_actor"`

          default: federated_actor

        - `provider: Aws or Azure or Gcp or Oidc`

          - `Aws object`

            Asserting party: the AWS account the organization is bound to.

            - `type: optional "aws"`

              default: aws

            - `account_id: string`

            - `signed_principal: string`

              The AWS-signed ARN of the IAM principal that requested the token.

          - `Azure object`

            Asserting party: the Azure subscription the organization is bound to.

            - `type: optional "azure"`

              default: azure

            - `subscription_id: string`

          - `Gcp object`

            Asserting party: the GCP project the organization is bound to.

            - `type: optional "gcp"`

              default: gcp

            - `project_number: string`

          - `Oidc object`

            Asserting party: a customer-registered OIDC federation issuer.

            - `type: optional "oidc"`

              default: oidc

            - `issuer: optional string or null`

              The federation issuer's URL. Null when the presented credential failed verification.

        - `ip_address: optional string or null`

        - `subject: optional string or null`

          The provider's verified identifier for the caller; its form depends on the provider.

        - `user_agent: optional string or null`

      - `AttestedDeviceActor object`

        An attested mobile device authenticated via Apple App Attest.

        - `type: optional "attested_device_actor"`

          default: attested_device_actor

        - `external_client_id: string`

        - `kid_hash: string`

        - `ip_address: optional string or null`

        - `user_agent: optional string or null`

    - `template_id: string`

      The template that was changed, e.g. "itpl_01HX...".

    - `version: number`

      The template's version number after this save. The first save is version 1, and each later save increments the version by one.

    - `id: optional string`

      Unique identifier for the activity, e.g. "activity_abcd1234".

    - `created_at: optional string`

      When this activity occurred.

      format: date-time

    - `organization_id: optional string or null`

      Organization ID this activity is associated with.

    - `organization_uuid: optional string or null`

      Organization UUID where the activity occurred. Null when the activity is not tied to an organization (for example, login and logout events or calls to the Compliance API).
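
    Because each save raises `version` by one, the highest `version` seen for a `template_id` identifies its most recent save among the fetched activities, whatever order they arrive in. A minimal sketch; `TemplateUpdated`, `latestVersions`, and the template IDs are hypothetical, and only the two required non-actor fields are modeled.

    ```typescript
    // Hypothetical type: only the fields this example needs.
    interface TemplateUpdated {
      template_id: string;
      version: number;
    }

    // Hypothetical helper: keep the highest version seen for each template.
    function latestVersions(activities: TemplateUpdated[]): Record<string, number> {
      const latest: Record<string, number> = {};
      for (const a of activities) {
        const seen = latest[a.template_id];
        if (seen === undefined || a.version > seen) {
          latest[a.template_id] = a.version;
        }
      }
      return latest;
    }

    // Made-up template IDs, deliberately out of order.
    const latestByTemplate = latestVersions([
      { template_id: "itpl_example_a", version: 3 },
      { template_id: "itpl_example_b", version: 2 },
      { template_id: "itpl_example_a", version: 2 },
    ]);
    ```

    Comparing `version` avoids depending on `created_at`, which is optional.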

  - `ClaudeInsightsReportTriggered object`

    An organization admin or a delegate (a member the organization allowed to run reports on a limited scope) triggered a Smart Report. A Smart Report is an aggregate analysis of the organization's usage over a date range, optionally scoped to one or more directory groups, to a directory attribute's values, or to product surfaces.

    - `type: optional "claude_insights_report_triggered"`

      default: claude_insights_report_triggered

    - `actor: APIActor or UserActor or UnauthenticatedUserActor or 9 more`

      - `APIActor object`

        - `type: optional "api_actor"`

          default: api_actor

        - `api_key_id: string`

        - `ip_address: string`

        - `user_agent: string`

      - `UserActor object`

        - `type: optional "user_actor"`

          default: user_actor

        - `email_address: string`

          format: email

        - `ip_address: string`

        - `user_agent: string`

        - `user_id: string`

      - `UnauthenticatedUserActor object`

        - `type: optional "unauthenticated_user_actor"`

          default: unauthenticated_user_actor

        - `ip_address: string`

        - `user_agent: string`

        - `unauthenticated_email_address: optional string or null`

          format: email

      - `AnthropicActor object`

        - `type: optional "anthropic_actor"`

          default: anthropic_actor

        - `email_address: optional string or null`

          format: email

      - `SystemActor object`

        Automated background processing performed by Anthropic systems, acting
        without a user or customer credential.

        - `type: optional "system_actor"`

          default: system_actor

        - `service: optional string or null`

          Name of the automated process that performed the action, when known.

      - `AgentActor object`

        An agent acting under its own identity rather than a user's.

        - `type: optional "agent_actor"`

          default: agent_actor

        - `agent_id: string`

          The agent's ID, such as "cagt_01HX...".

      - `AdminAPIKeyActor object`

        - `type: optional "admin_api_key_actor"`

          default: admin_api_key_actor

        - `admin_api_key_id: string`

        - `ip_address: string`

        - `user_agent: string`

      - `ServiceAccountActor object`

        - `type: optional "service_account_actor"`

          default: service_account_actor

        - `ip_address: string`

        - `service_account_id: string`

        - `user_agent: string`

      - `ScimDirectorySyncActor object`

        - `type: optional "scim_directory_sync_actor"`

          default: scim_directory_sync_actor

        - `directory_id: string`

        - `workos_event_id: string`

        - `idp_connection_type: optional string or null`

      - `FederatedIdentityActor object`

        A federated external workload authenticated via a verified OIDC token.

        Carries the verified issuer, subject, and audience claims from the
        presented JWT.

        - `type: optional "federated_identity_actor"`

          default: federated_identity_actor

        - `issuer: string`

        - `subject: string`

        - `audience: optional array of string`

        - `ip_address: optional string or null`

        - `user_agent: optional string or null`

      - `FederatedActor object`

        An external identity asserted by a trusted provider (a cloud-provider
        gateway or a customer-registered federation issuer), acting without an
        Anthropic-provisioned account or service account.

        - `type: optional "federated_actor"`

          default: federated_actor

        - `provider: Aws or Azure or Gcp or Oidc`

          - `Aws object`

            Asserting party: the AWS account the organization is bound to.

            - `type: optional "aws"`

              default: aws

            - `account_id: string`

            - `signed_principal: string`

              The AWS-signed ARN of the IAM principal that requested the token.

          - `Azure object`

            Asserting party: the Azure subscription the organization is bound to.

            - `type: optional "azure"`

              default: azure

            - `subscription_id: string`

          - `Gcp object`

            Asserting party: the GCP project the organization is bound to.

            - `type: optional "gcp"`

              default: gcp

            - `project_number: string`

          - `Oidc object`

            Asserting party: a customer-registered OIDC federation issuer.

            - `type: optional "oidc"`

              default: oidc

            - `issuer: optional string or null`

              The federation issuer's URL. Null when the presented credential failed verification.

        - `ip_address: optional string or null`

        - `subject: optional string or null`

          The provider's verified identifier for the caller; its form depends on the provider.

        - `user_agent: optional string or null`

      - `AttestedDeviceActor object`

        An attested mobile device authenticated via Apple App Attest.

        - `type: optional "attested_device_actor"`

          default: attested_device_actor

        - `external_client_id: string`

        - `kid_hash: string`

        - `ip_address: optional string or null`

        - `user_agent: optional string or null`

    - `report_id: string`

      The report that was triggered, e.g. "insr_01HX...".

    - `id: optional string`

      Unique identifier for the activity, e.g. "activity_abcd1234".

    - `admission_arm: optional "admin" or "delegate" or "unspecified" or null`

      How the member who triggered the report was admitted: as an organization admin or as a delegate. Not set on events recorded before this field existed.

      - `"admin"`

      - `"delegate"`

      - `"unspecified"`

    - `created_at: optional string`

      When this activity occurred.

      format: date-time

    - `end_date: optional string or null`

      Last day (ISO 8601 date) of the date range the report covers, when specified.

    - `organization_id: optional string or null`

      Organization ID this activity is associated with.

    - `organization_uuid: optional string or null`

      Organization UUID where the activity occurred. Null when the activity is not tied to an organization (for example, login and logout events or calls to the Compliance API).

    - `products: optional array of string`

      Product surfaces the report was scoped to, for example "chat", "cc" (Claude Code), or "cowork". Empty when the report covers all products.

    - `requester_account_id: optional string or null`

      The member who triggered the report, e.g. "user_01HX...". Not set on events recorded before this field existed.

    - `resolved_population: optional number or null`

      How many accounts the directory listed under the selected groups or attribute values when the report was triggered. Not set for a report covering the whole organization or on events recorded before this field existed.

    - `scim_group_ids: optional array of string`

      Directory groups the report was scoped to. Empty when the report covers the whole organization.

    - `scope_attribute: optional string or null`

      Directory attribute ("department" or "cost_center") the report was scoped to. Not set when the report is not attribute-scoped.

    - `scope_attribute_values: optional array of string`

      The selected values of `scope_attribute`, as they appear in the directory (customer directory text). Empty when the report is not attribute-scoped.

    - `scope_kind: optional "attribute" or "groups" or "unspecified" or "whole_organization" or null`

      What the report's population was scoped to. Not set on events recorded before this field existed.

      - `"attribute"`

      - `"groups"`

      - `"unspecified"`

      - `"whole_organization"`

    - `start_date: optional string or null`

      First day (ISO 8601 date) of the date range the report covers, when specified.
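
    The scope fields work together: `scope_kind` names the scope when it is set, and older events leave it unset. A minimal sketch that resolves the population scope. The fallback for older events, which infers the scope from `scope_attribute` and `scim_group_ids`, is an assumption based on the field descriptions rather than documented behavior. `ReportTriggered`, `resolveScope`, and the `"unknown"` result are hypothetical.

    ```typescript
    type ScopeKind = "attribute" | "groups" | "unspecified" | "whole_organization";

    // Hypothetical type: only the population-scope fields are modeled.
    interface ReportTriggered {
      scope_kind?: ScopeKind | null;
      scope_attribute?: string | null;
      scim_group_ids?: string[];
    }

    // Hypothetical helper: return the recorded scope, or infer one for older events.
    function resolveScope(a: ReportTriggered): ScopeKind | "unknown" {
      // Prefer the recorded value, including "unspecified".
      if (a.scope_kind) {
        return a.scope_kind;
      }
      // Assumption: the remaining branches infer the scope when `scope_kind` is not set.
      if (a.scope_attribute) {
        return "attribute";
      }
      if (a.scim_group_ids === undefined) {
        return "unknown";
      }
      return a.scim_group_ids.length > 0 ? "groups" : "whole_organization";
    }
    ```

    `products` is not consulted, because it narrows which product surfaces the report covers rather than its population.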

  - `ClaudeInsightsReportUnarchived object`

    An organization admin, or the delegate who ran the report (a member the organization allowed to run reports on a limited scope), restored an archived Smart Report to the organization's default report list.

    - `type: optional "claude_insights_report_unarchived"`

      default: claude_insights_report_unarchived

    - `actor: APIActor or UserActor or UnauthenticatedUserActor or 9 more`

      - `APIActor object`

        - `type: optional "api_actor"`

          default: api_actor

        - `api_key_id: string`

        - `ip_address: string`

        - `user_agent: string`

      - `UserActor object`

        - `type: optional "user_actor"`

          default: user_actor

        - `email_address: string`

          format: email

        - `ip_address: string`

        - `user_agent: string`

        - `user_id: string`

      - `UnauthenticatedUserActor object`

        - `type: optional "unauthenticated_user_actor"`

          default: unauthenticated_user_actor

        - `ip_address: string`

        - `user_agent: string`

        - `unauthenticated_email_address: optional string or null`

          format: email

      - `AnthropicActor object`

        - `type: optional "anthropic_actor"`

          default: anthropic_actor

        - `email_address: optional string or null`

          format: email

      - `SystemActor object`

        Automated background processing performed by Anthropic systems, acting
        without a user or customer credential.

        - `type: optional "system_actor"`

          default: system_actor

        - `service: optional string or null`

          Name of the automated process that performed the action, when known.

      - `AgentActor object`

        An agent acting under its own identity rather than a user's.

        - `type: optional "agent_actor"`

          default: agent_actor

        - `agent_id: string`

          The agent's ID, such as "cagt_01HX...".

      - `AdminAPIKeyActor object`

        - `type: optional "admin_api_key_actor"`

          default: admin_api_key_actor

        - `admin_api_key_id: string`

        - `ip_address: string`

        - `user_agent: string`

      - `ServiceAccountActor object`

        - `type: optional "service_account_actor"`

          default: service_account_actor

        - `ip_address: string`

        - `service_account_id: string`

        - `user_agent: string`

      - `ScimDirectorySyncActor object`

        - `type: optional "scim_directory_sync_actor"`

          default: scim_directory_sync_actor

        - `directory_id: string`

        - `workos_event_id: string`

        - `idp_connection_type: optional string or null`

      - `FederatedIdentityActor object`

        A federated external workload authenticated via a verified OIDC token.

        Carries the verified issuer, subject, and audience claims from the
        presented JWT.

        - `type: optional "federated_identity_actor"`

          default: federated_identity_actor

        - `issuer: string`

        - `subject: string`

        - `audience: optional array of string`

        - `ip_address: optional string or null`

        - `user_agent: optional string or null`

      - `FederatedActor object`

        An external identity asserted by a trusted provider (a cloud-provider
        gateway or a customer-registered federation issuer), acting without an
        Anthropic-provisioned account or service account.

        - `type: optional "federated_actor"`

          default: federated_actor

        - `provider: Aws or Azure or Gcp or Oidc`

          - `Aws object`

            Asserting party: the AWS account the organization is bound to.

            - `type: optional "aws"`

              default: aws

            - `account_id: string`

            - `signed_principal: string`

              The AWS-signed ARN of the IAM principal that requested the token.

          - `Azure object`

            Asserting party: the Azure subscription the organization is bound to.

            - `type: optional "azure"`

              default: azure

            - `subscription_id: string`

          - `Gcp object`

            Asserting party: the GCP project the organization is bound to.

            - `type: optional "gcp"`

              default: gcp

            - `project_number: string`

          - `Oidc object`

            Asserting party: a customer-registered OIDC federation issuer.

            - `type: optional "oidc"`

              default: oidc

            - `issuer: optional string or null`

              The federation issuer's URL. Null when the presented credential failed verification.

        - `ip_address: optional string or null`

        - `subject: optional string or null`

          The provider's verified identifier for the caller; its form depends on the provider.

        - `user_agent: optional string or null`

      - `AttestedDeviceActor object`

        An attested mobile device authenticated via Apple App Attest.

        - `type: optional "attested_device_actor"`

          default: attested_device_actor

        - `external_client_id: string`

        - `kid_hash: string`

        - `ip_address: optional string or null`

        - `user_agent: optional string or null`

    - `report_id: string`

      The report that was restored, e.g. "insr_01HX...".

    - `id: optional string`

      Unique identifier for the activity, e.g. "activity_abcd1234".

    - `created_at: optional string`

      When this activity occurred.

      format: date-time

    - `organization_id: optional string or null`

      Organization ID this activity is associated with.

    - `organization_uuid: optional string or null`

      Organization UUID where the activity occurred. Null when the activity is not tied to an organization (for example, login and logout events or calls to the Compliance API).
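
    Triggered and unarchived activities both carry `report_id`, so they can be grouped into a per-report timeline ordered by `created_at`. A minimal sketch, assuming `created_at` parses with `Date.parse`. `ReportActivity`, `reportTimelines`, the report ID, and the timestamps are hypothetical.

    ```typescript
    // Hypothetical type: only the fields this example needs.
    interface ReportActivity {
      type: string;
      report_id: string;
      created_at?: string;
    }

    // Hypothetical helper: group by report, oldest first.
    function reportTimelines(activities: ReportActivity[]): Record<string, ReportActivity[]> {
      const byReport: Record<string, ReportActivity[]> = {};
      for (const a of activities) {
        if (byReport[a.report_id] === undefined) {
          byReport[a.report_id] = [];
        }
        byReport[a.report_id].push(a);
      }
      // Assumption: activities without `created_at` sort last.
      const timeOf = (a: ReportActivity): number =>
        a.created_at === undefined ? Number.MAX_VALUE : Date.parse(a.created_at);
      for (const reportId of Object.keys(byReport)) {
        byReport[reportId].sort((x, y) => timeOf(x) - timeOf(y));
      }
      return byReport;
    }

    // Made-up report ID and timestamps, deliberately out of order.
    const timelines = reportTimelines([
      { type: "claude_insights_report_unarchived", report_id: "insr_example", created_at: "2025-02-01T00:00:00Z" },
      { type: "claude_insights_report_triggered", report_id: "insr_example", created_at: "2025-01-01T00:00:00Z" },
    ]);
    ```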

  - `ClaudeInsightsReportViewed object`

    A Smart Report was viewed or downloaded in its default rendering, which identifies no member of the organization. Viewing or downloading the rendering that attributes findings to individual members is recorded as a separate activity.

    - `type: optional "claude_insights_report_viewed"`

      default: claude_insights_report_viewed

    - `actor: APIActor or UserActor or UnauthenticatedUserActor or 9 more`

      - `APIActor object`

        - `type: optional "api_actor"`

          default: api_actor

        - `api_key_id: string`

        - `ip_address: string`

        - `user_agent: string`

      - `UserActor object`

        - `type: optional "user_actor"`

          default: user_actor

        - `email_address: string`

          format: email

        - `ip_address: string`

        - `user_agent: string`

        - `user_id: string`

      - `UnauthenticatedUserActor object`

        - `type: optional "unauthenticated_user_actor"`

          default: unauthenticated_user_actor

        - `ip_address: string`

        - `user_agent: string`

        - `unauthenticated_email_address: optional string or null`

          format: email

      - `AnthropicActor object`

        - `type: optional "anthropic_actor"`

          default: anthropic_actor

        - `email_address: optional string or null`

          format: email

      - `SystemActor object`

        Automated background processing performed by Anthropic systems, acting
        without a user or customer credential.

        - `type: optional "system_actor"`

          default: system_actor

        - `service: optional string or null`

          Name of the automated process that performed the action, when known.

      - `AgentActor object`

        An agent acting under its own identity rather than a user's.

        - `type: optional "agent_actor"`

          default: agent_actor

        - `agent_id: string`

          The agent's ID, such as "cagt_01HX...".

      - `AdminAPIKeyActor object`

        - `type: optional "admin_api_key_actor"`

          default: admin_api_key_actor

        - `admin_api_key_id: string`

        - `ip_address: string`

        - `user_agent: string`

      - `ServiceAccountActor object`

        - `type: optional "service_account_actor"`

          default: service_account_actor

        - `ip_address: string`

        - `service_account_id: string`

        - `user_agent: string`

      - `ScimDirectorySyncActor object`

        - `type: optional "scim_directory_sync_actor"`

          default: scim_directory_sync_actor

        - `directory_id: string`

        - `workos_event_id: string`

        - `idp_connection_type: optional string or null`

      - `FederatedIdentityActor object`

        A federated external workload authenticated via a verified OIDC token.

        Carries the verified issuer, subject, and audience claims from the
        presented JWT.

        - `type: optional "federated_identity_actor"`

          default: federated_identity_actor

        - `issuer: string`

        - `subject: string`

        - `audience: optional array of string`

        - `ip_address: optional string or null`

        - `user_agent: optional string or null`

      - `FederatedActor object`

        An external identity asserted by a trusted provider — a cloud-provider
        gateway or a customer-registered federation issuer — acting without an
        Anthropic-provisioned account or service account.

        - `type: optional "federated_actor"`

          default: federated_actor

        - `provider: Aws or Azure or Gcp or Oidc`

          - `Aws object`

            Asserting party: the AWS account the organization is bound to.

            - `type: optional "aws"`

              default: aws

            - `account_id: string`

            - `signed_principal: string`

              The AWS-signed ARN of the IAM principal that requested the token.

          - `Azure object`

            Asserting party: the Azure subscription the organization is bound to.

            - `type: optional "azure"`

              default: azure

            - `subscription_id: string`

          - `Gcp object`

            Asserting party: the GCP project the organization is bound to.

            - `type: optional "gcp"`

              default: gcp

            - `project_number: string`

          - `Oidc object`

            Asserting party: a customer-registered OIDC federation issuer.

            - `type: optional "oidc"`

              default: oidc

            - `issuer: optional string or null`

              The federation issuer's URL. Null when the presented credential failed verification.

        - `ip_address: optional string or null`

        - `subject: optional string or null`

          The provider's verified identifier for the caller; its form depends on the provider.

        - `user_agent: optional string or null`

      - `AttestedDeviceActor object`

        An attested mobile device authenticated via Apple App Attest.

        - `type: optional "attested_device_actor"`

          default: attested_device_actor

        - `external_client_id: string`

        - `kid_hash: string`

        - `ip_address: optional string or null`

        - `user_agent: optional string or null`

    - `report_id: string`

      The report that was viewed, e.g. "insr_01HX...".

    - `id: optional string`

      Unique identifier for the activity, e.g. "activity_abcd1234".

    - `admission_arm: optional "admin" or "delegate" or "share_recipient" or "unspecified" or null`

      How the member who viewed the report was admitted: as an organization admin (`admin`), as a delegate, meaning a member allowed to run reports on a limited scope (`delegate`), or as a member the report was shared with (`share_recipient`).

      - `"admin"`

      - `"delegate"`

      - `"share_recipient"`

      - `"unspecified"`

    - `created_at: optional string`

      When this activity occurred.

      format: date-time

    - `organization_id: optional string or null`

      ID of the organization this activity is associated with.

    - `organization_uuid: optional string or null`

      Organization UUID where the activity occurred. Null when the activity is not tied to an organization (for example, login and logout events or calls to the Compliance API).
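
The actor variants carry different sets of fields, so a consumer typically branches on the actor's `type`. The following is a minimal sketch of that dispatch, applied to a report-viewed activity already decoded from JSON into a dict. The field names come from the schema; the helper names, the choice of which field labels each variant, and the sample values are hypothetical.

```python
from typing import Any

# Assumption: one representative field per actor variant, chosen for display.
ACTOR_ID_FIELD = {
    "api_actor": "api_key_id",
    "user_actor": "user_id",
    "unauthenticated_user_actor": "unauthenticated_email_address",
    "anthropic_actor": "email_address",
    "system_actor": "service",
    "agent_actor": "agent_id",
    "admin_api_key_actor": "admin_api_key_id",
    "service_account_actor": "service_account_id",
    "scim_directory_sync_actor": "directory_id",
    "federated_identity_actor": "subject",
    "federated_actor": "subject",
    "attested_device_actor": "external_client_id",
}


def describe_actor(actor: dict[str, Any]) -> str:
    """Hypothetical helper: build a short label for any actor variant."""
    # `type` is optional in the schema, so fall back when it is absent.
    kind = actor.get("type") or "unknown"
    # Some identifying fields are nullable; show "?" when missing or null.
    value = actor.get(ACTOR_ID_FIELD.get(kind, "")) or "?"
    if kind == "federated_actor":
        # The form of `subject` depends on the provider, so include it.
        kind = f"{kind}/{actor['provider'].get('type') or 'unknown'}"
    return f"{kind}:{value}"


def summarize_report_view(activity: dict[str, Any]) -> str:
    """Hypothetical helper: one line per report-viewed activity."""
    # Assumption: a missing or null admission_arm is shown as "unspecified".
    arm = activity.get("admission_arm") or "unspecified"
    actor = describe_actor(activity["actor"])
    return f"{activity['report_id']} viewed by {actor} as {arm}"


# Hypothetical sample values.
sample = {
    "report_id": "insr_example",
    "admission_arm": "delegate",
    "actor": {"type": "user_actor", "user_id": "user_example"},
}
print(summarize_report_view(sample))
# insr_example viewed by user_actor:user_example as delegate
```

A lookup table with a fallback keeps the code working if it meets an actor type it does not recognize.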

  - `ClaudeInsightsResourceAccessUpdated object`

    A member's delegated scope changed. The delegated scope is the set of directory groups, or of values of one directory attribute, that the member may run Smart Reports on. Either an organization admin set or revoked the scope, or Smart Reports itself (a system actor) revoked it when the member left the organization.

    - `type: optional "claude_insights_resource_access_updated"`

      default: claude_insights_resource_access_updated

    - `account_id: string`

      The member whose delegated scope changed, e.g. "user_01HX...".

    - `actor: APIActor or UserActor or UnauthenticatedUserActor or 9 more`

      - `APIActor object`

        - `type: optional "api_actor"`

          default: api_actor

        - `api_key_id: string`

        - `ip_address: string`

        - `user_agent: string`

      - `UserActor object`

        - `type: optional "user_actor"`

          default: user_actor

        - `email_address: string`

          format: email

        - `ip_address: string`

        - `user_agent: string`

        - `user_id: string`

      - `UnauthenticatedUserActor object`

        - `type: optional "unauthenticated_user_actor"`

          default: unauthenticated_user_actor

        - `ip_address: string`

        - `user_agent: string`

        - `unauthenticated_email_address: optional string or null`

          format: email

      - `AnthropicActor object`

        - `type: optional "anthropic_actor"`

          default: anthropic_actor

        - `email_address: optional string or null`

          format: email

      - `SystemActor object`

        Automated background processing performed by Anthropic systems, acting
        without a user or customer credential.

        - `type: optional "system_actor"`

          default: system_actor

        - `service: optional string or null`

          Name of the automated process that performed the action, when known.

      - `AgentActor object`

        An agent acting under its own identity rather than a user's.

        - `type: optional "agent_actor"`

          default: agent_actor

        - `agent_id: string`

          The agent's ID, such as "cagt_01HX...".

      - `AdminAPIKeyActor object`

        - `type: optional "admin_api_key_actor"`

          default: admin_api_key_actor

        - `admin_api_key_id: string`

        - `ip_address: string`

        - `user_agent: string`

      - `ServiceAccountActor object`

        - `type: optional "service_account_actor"`

          default: service_account_actor

        - `ip_address: string`

        - `service_account_id: string`

        - `user_agent: string`

      - `ScimDirectorySyncActor object`

        - `type: optional "scim_directory_sync_actor"`

          default: scim_directory_sync_actor

        - `directory_id: string`

        - `workos_event_id: string`

        - `idp_connection_type: optional string or null`

      - `FederatedIdentityActor object`

        A federated external workload authenticated via a verified OIDC token.

        Carries the verified issuer, subject, and audience claims from the
        presented JWT.

        - `type: optional "federated_identity_actor"`

          default: federated_identity_actor

        - `issuer: string`

        - `subject: string`

        - `audience: optional array of string`

        - `ip_address: optional string or null`

        - `user_agent: optional string or null`

      - `FederatedActor object`

        An external identity asserted by a trusted provider — a cloud-provider
        gateway or a customer-registered federation issuer — acting without an
        Anthropic-provisioned account or service account.

        - `type: optional "federated_actor"`

          default: federated_actor

        - `provider: Aws or Azure or Gcp or Oidc`

          - `Aws object`

            Asserting party: the AWS account the organization is bound to.

            - `type: optional "aws"`

              default: aws

            - `account_id: string`

            - `signed_principal: string`

              The AWS-signed ARN of the IAM principal that requested the token.

          - `Azure object`

            Asserting party: the Azure subscription the organization is bound to.

            - `type: optional "azure"`

              default: azure

            - `subscription_id: string`

          - `Gcp object`

            Asserting party: the GCP project the organization is bound to.

            - `type: optional "gcp"`

              default: gcp

            - `project_number: string`

          - `Oidc object`

            Asserting party: a customer-registered OIDC federation issuer.

            - `type: optional "oidc"`

              default: oidc

            - `issuer: optional string or null`

              The federation issuer's URL. Null when the presented credential failed verification.

        - `ip_address: optional string or null`

        - `subject: optional string or null`

          The provider's verified identifier for the caller; its form depends on the provider.

        - `user_agent: optional string or null`

      - `AttestedDeviceActor object`

        An attested mobile device authenticated via Apple App Attest.

        - `type: optional "attested_device_actor"`

          default: attested_device_actor

        - `external_client_id: string`

        - `kid_hash: string`

        - `ip_address: optional string or null`

        - `user_agent: optional string or null`

    - `id: optional string`

      Unique identifier for the activity, e.g. "activity_abcd1234".

    - `added_scim_group_ids: optional array of string`

      Directory groups this change added to the member's scope.

    - `added_scope_attribute: optional string or null`

      The directory attribute ("department" or "cost_center") that the values in `added_scope_attribute_values` belong to. Unset when no attribute value was added.

    - `added_scope_attribute_values: optional array of string`

      The values of `added_scope_attribute` that this change added, as they appear in the customer's directory.

    - `created_at: optional string`

      When this activity occurred.

      format: date-time

    - `organization_id: optional string or null`

      ID of the organization this activity is associated with.

    - `organization_uuid: optional string or null`

      Organization UUID where the activity occurred. Null when the activity is not tied to an organization (for example, login and logout events or calls to the Compliance API).

    - `removed_scim_group_ids: optional array of string`

      Directory groups this change removed from the member's scope.

    - `removed_scope_attribute: optional string or null`

      The directory attribute that the values in `removed_scope_attribute_values` belong to. Unset when no attribute value was removed.

    - `removed_scope_attribute_values: optional array of string`

      The values of `removed_scope_attribute` that this change removed.
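
This activity describes a change as `added_*` and `removed_*` fields rather than as the resulting scope. A minimal sketch that rebuilds a member's scope by replaying changes, given activities that belong to one `account_id` and are supplied oldest first. The `DelegatedScope` type, the helper name, and the sample values are hypothetical.

```python
from dataclasses import dataclass, field
from typing import Any


@dataclass
class DelegatedScope:
    """Hypothetical local model of one member's delegated scope."""
    group_ids: set[str] = field(default_factory=set)
    # Stored as (attribute, value) pairs, e.g. ("department", "Sales").
    attribute_values: set[tuple[str, str]] = field(default_factory=set)


def apply_scope_change(scope: DelegatedScope, activity: dict[str, Any]) -> None:
    """Apply one claude_insights_resource_access_updated activity in place."""
    scope.group_ids -= set(activity.get("removed_scim_group_ids") or [])
    removed_attr = activity.get("removed_scope_attribute")
    if removed_attr:
        for value in activity.get("removed_scope_attribute_values") or []:
            scope.attribute_values.discard((removed_attr, value))

    scope.group_ids |= set(activity.get("added_scim_group_ids") or [])
    added_attr = activity.get("added_scope_attribute")
    if added_attr:
        for value in activity.get("added_scope_attribute_values") or []:
            scope.attribute_values.add((added_attr, value))


# Hypothetical history: a group grant replaced by a department grant.
history = [
    {"added_scim_group_ids": ["group_a"]},
    {
        "removed_scim_group_ids": ["group_a"],
        "added_scope_attribute": "department",
        "added_scope_attribute_values": ["Sales"],
    },
]
scope = DelegatedScope()
for change in history:
    apply_scope_change(scope, change)
print(sorted(scope.group_ids), sorted(scope.attribute_values))
# [] [('department', 'Sales')]
```

The replayed scope is only complete if the history starts before the member's first grant.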

  - `ClaudePluginArchiveAccessed object`

    The archive of one version of a member-owned plugin, which contains that member's own files, was downloaded.

    - `type: optional "claude_plugin_archive_accessed"`

      default: claude_plugin_archive_accessed

    - `actor: APIActor or UserActor or UnauthenticatedUserActor or 9 more`

      - `APIActor object`

        - `type: optional "api_actor"`

          default: api_actor

        - `api_key_id: string`

        - `ip_address: string`

        - `user_agent: string`

      - `UserActor object`

        - `type: optional "user_actor"`

          default: user_actor

        - `email_address: string`

          format: email

        - `ip_address: string`

        - `user_agent: string`

        - `user_id: string`

      - `UnauthenticatedUserActor object`

        - `type: optional "unauthenticated_user_actor"`

          default: unauthenticated_user_actor

        - `ip_address: string`

        - `user_agent: string`

        - `unauthenticated_email_address: optional string or null`

          format: email

      - `AnthropicActor object`

        - `type: optional "anthropic_actor"`

          default: anthropic_actor

        - `email_address: optional string or null`

          format: email

      - `SystemActor object`

        Automated background processing performed by Anthropic systems, acting
        without a user or customer credential.

        - `type: optional "system_actor"`

          default: system_actor

        - `service: optional string or null`

          Name of the automated process that performed the action, when known.

      - `AgentActor object`

        An agent acting under its own identity rather than a user's.

        - `type: optional "agent_actor"`

          default: agent_actor

        - `agent_id: string`

          The agent's ID, such as "cagt_01HX...".

      - `AdminAPIKeyActor object`

        - `type: optional "admin_api_key_actor"`

          default: admin_api_key_actor

        - `admin_api_key_id: string`

        - `ip_address: string`

        - `user_agent: string`

      - `ServiceAccountActor object`

        - `type: optional "service_account_actor"`

          default: service_account_actor

        - `ip_address: string`

        - `service_account_id: string`

        - `user_agent: string`

      - `ScimDirectorySyncActor object`

        - `type: optional "scim_directory_sync_actor"`

          default: scim_directory_sync_actor

        - `directory_id: string`

        - `workos_event_id: string`

        - `idp_connection_type: optional string or null`

      - `FederatedIdentityActor object`

        A federated external workload authenticated via a verified OIDC token.

        Carries the verified issuer, subject, and audience claims from the
        presented JWT.

        - `type: optional "federated_identity_actor"`

          default: federated_identity_actor

        - `issuer: string`

        - `subject: string`

        - `audience: optional array of string`

        - `ip_address: optional string or null`

        - `user_agent: optional string or null`

      - `FederatedActor object`

        An external identity asserted by a trusted provider — a cloud-provider
        gateway or a customer-registered federation issuer — acting without an
        Anthropic-provisioned account or service account.

        - `type: optional "federated_actor"`

          default: federated_actor

        - `provider: Aws or Azure or Gcp or Oidc`

          - `Aws object`

            Asserting party: the AWS account the organization is bound to.

            - `type: optional "aws"`

              default: aws

            - `account_id: string`

            - `signed_principal: string`

              The AWS-signed ARN of the IAM principal that requested the token.

          - `Azure object`

            Asserting party: the Azure subscription the organization is bound to.

            - `type: optional "azure"`

              default: azure

            - `subscription_id: string`

          - `Gcp object`

            Asserting party: the GCP project the organization is bound to.

            - `type: optional "gcp"`

              default: gcp

            - `project_number: string`

          - `Oidc object`

            Asserting party: a customer-registered OIDC federation issuer.

            - `type: optional "oidc"`

              default: oidc

            - `issuer: optional string or null`

              The federation issuer's URL. Null when the presented credential failed verification.

        - `ip_address: optional string or null`

        - `subject: optional string or null`

          The provider's verified identifier for the caller; its form depends on the provider.

        - `user_agent: optional string or null`

      - `AttestedDeviceActor object`

        An attested mobile device authenticated via Apple App Attest.

        - `type: optional "attested_device_actor"`

          default: attested_device_actor

        - `external_client_id: string`

        - `kid_hash: string`

        - `ip_address: optional string or null`

        - `user_agent: optional string or null`

    - `marketplace_id: string`

      The owning member's personal marketplace, which the plugin belongs to.

    - `owner_user_id: string`

      The member who owns the plugin.

    - `plugin_id: string`

      The plugin whose archive was downloaded.

    - `plugin_version_id: string`

      The version whose archive was downloaded.

    - `id: optional string`

      Unique identifier for the activity, e.g. "activity_abcd1234".

    - `created_at: optional string`

      When this activity occurred.

      format: date-time

    - `organization_id: optional string or null`

      ID of the organization this activity is associated with.

    - `organization_uuid: optional string or null`

      Organization UUID where the activity occurred. Null when the activity is not tied to an organization (for example, login and logout events or calls to the Compliance API).
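
Because the archive holds the owner's own files, an audit may want to separate downloads by the owner from downloads by anyone else. A minimal sketch, assuming the input is already filtered to `claude_plugin_archive_accessed` activities and that a `user_actor`'s `user_id` uses the same identifier form as `owner_user_id`. The helper name and sample values are hypothetical.

```python
from typing import Any


def accessed_by_non_owner(activity: dict[str, Any]) -> bool:
    """Hypothetical helper: True unless the owner downloaded the archive."""
    actor = activity["actor"]
    # Non-user actors (API keys, service accounts, ...) have no user_id,
    # so this sketch counts them as non-owner access.
    if actor.get("type") != "user_actor":
        return True
    # Assumption: user_id and owner_user_id are directly comparable.
    return actor["user_id"] != activity["owner_user_id"]


# Hypothetical sample activities.
activities = [
    {"plugin_id": "p1", "owner_user_id": "u1",
     "actor": {"type": "user_actor", "user_id": "u1"}},
    {"plugin_id": "p2", "owner_user_id": "u1",
     "actor": {"type": "user_actor", "user_id": "u2"}},
    {"plugin_id": "p3", "owner_user_id": "u1",
     "actor": {"type": "api_actor", "api_key_id": "k1"}},
]
flagged = [a["plugin_id"] for a in activities if accessed_by_non_owner(a)]
print(flagged)  # ['p2', 'p3']
```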

  - `ClaudePluginDownloaded object`

    The archive of the plugin version served to a member was downloaded to install or update the plugin in one of the member's Claude apps (Claude in the browser, the Claude desktop app, Claude Code, or a cloud session).

    Recorded in two cases: when the member explicitly installs, updates, or downloads the plugin (`user_action`), and when a fetch creates the member's install record for the plugin (`first_delivery`). That first delivery is either a background sync of a plugin distributed to the member or the member's own first install; the member's own first install carries both records.

    A plugin the member enabled in Claude appears on the feed as `claude_plugin_enabled`, and its later delivery by a client's background sync is not recorded again. Re-syncs, and fetches that only display the plugin's files in the browser, are not recorded either.

    - `type: optional "claude_plugin_downloaded"`

      default: claude_plugin_downloaded

    - `actor: APIActor or UserActor or UnauthenticatedUserActor or 9 more`

      - `APIActor object`

        - `type: optional "api_actor"`

          default: api_actor

        - `api_key_id: string`

        - `ip_address: string`

        - `user_agent: string`

      - `UserActor object`

        - `type: optional "user_actor"`

          default: user_actor

        - `email_address: string`

          format: email

        - `ip_address: string`

        - `user_agent: string`

        - `user_id: string`

      - `UnauthenticatedUserActor object`

        - `type: optional "unauthenticated_user_actor"`

          default: unauthenticated_user_actor

        - `ip_address: string`

        - `user_agent: string`

        - `unauthenticated_email_address: optional string or null`

          format: email

      - `AnthropicActor object`

        - `type: optional "anthropic_actor"`

          default: anthropic_actor

        - `email_address: optional string or null`

          format: email

      - `SystemActor object`

        Automated background processing performed by Anthropic systems, acting
        without a user or customer credential.

        - `type: optional "system_actor"`

          default: system_actor

        - `service: optional string or null`

          Name of the automated process that performed the action, when known.

      - `AgentActor object`

        An agent acting under its own identity rather than a user's.

        - `type: optional "agent_actor"`

          default: agent_actor

        - `agent_id: string`

          The agent's ID, such as "cagt_01HX...".

      - `AdminAPIKeyActor object`

        - `type: optional "admin_api_key_actor"`

          default: admin_api_key_actor

        - `admin_api_key_id: string`

        - `ip_address: string`

        - `user_agent: string`

      - `ServiceAccountActor object`

        - `type: optional "service_account_actor"`

          default: service_account_actor

        - `ip_address: string`

        - `service_account_id: string`

        - `user_agent: string`

      - `ScimDirectorySyncActor object`

        - `type: optional "scim_directory_sync_actor"`

          default: scim_directory_sync_actor

        - `directory_id: string`

        - `workos_event_id: string`

        - `idp_connection_type: optional string or null`

      - `FederatedIdentityActor object`

        A federated external workload authenticated via a verified OIDC token.

        Carries the verified issuer, subject, and audience claims from the
        presented JWT.

        - `type: optional "federated_identity_actor"`

          default: federated_identity_actor

        - `issuer: string`

        - `subject: string`

        - `audience: optional array of string`

        - `ip_address: optional string or null`

        - `user_agent: optional string or null`

      - `FederatedActor object`

        An external identity asserted by a trusted provider — a cloud-provider
        gateway or a customer-registered federation issuer — acting without an
        Anthropic-provisioned account or service account.

        - `type: optional "federated_actor"`

          default: federated_actor

        - `provider: Aws or Azure or Gcp or Oidc`

          - `Aws object`

            Asserting party: the AWS account the organization is bound to.

            - `type: optional "aws"`

              default: aws

            - `account_id: string`

            - `signed_principal: string`

              The AWS-signed ARN of the IAM principal that requested the token.

          - `Azure object`

            Asserting party: the Azure subscription the organization is bound to.

            - `type: optional "azure"`

              default: azure

            - `subscription_id: string`

          - `Gcp object`

            Asserting party: the GCP project the organization is bound to.

            - `type: optional "gcp"`

              default: gcp

            - `project_number: string`

          - `Oidc object`

            Asserting party: a customer-registered OIDC federation issuer.

            - `type: optional "oidc"`

              default: oidc

            - `issuer: optional string or null`

              The federation issuer's URL. Null when the presented credential failed verification.

        - `ip_address: optional string or null`

        - `subject: optional string or null`

          The provider's verified identifier for the caller; its form depends on the provider.

        - `user_agent: optional string or null`

      - `AttestedDeviceActor object`

        An attested mobile device authenticated via Apple App Attest.

        - `type: optional "attested_device_actor"`

          default: attested_device_actor

        - `external_client_id: string`

        - `kid_hash: string`

        - `ip_address: optional string or null`

        - `user_agent: optional string or null`

    - `marketplace_id: string`

      The marketplace the plugin belongs to.

    - `plugin_id: string`

      The plugin that was downloaded.

    - `id: optional string`

      Unique identifier for the activity, e.g. "activity_abcd1234".

    - `created_at: optional string`

      When this activity occurred.

      format: date-time

    - `organization_id: optional string or null`

      ID of the organization this activity is associated with.

    - `organization_uuid: optional string or null`

      Organization UUID where the activity occurred. Null when the activity is not tied to an organization (for example, login and logout events or calls to the Compliance API).

    - `plugin_version_id: optional string or null`

      The version whose archive was downloaded; unset for a plugin that predates version records.

    - `reason: optional "first_delivery" or "unspecified" or "user_action" or null`

      Why this download was recorded: the member's explicit action (`user_action`) or the archive's first delivery to them (`first_delivery`).

      - `"first_delivery"`

      - `"unspecified"`

      - `"user_action"`
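
A member's own first install is recorded under both `user_action` and `first_delivery`, so counting raw activities can count that install twice. One way to avoid this is to group records by member, plugin, and version, as in the sketch below. It assumes the input is already filtered to `claude_plugin_downloaded` activities and that each actor is a `user_actor` identifying the member; the helper name and sample values are hypothetical.

```python
from collections import defaultdict
from typing import Any


def reasons_by_download(activities: list[dict[str, Any]]) -> dict:
    """Hypothetical helper: map (user, plugin, version) to the reasons seen."""
    grouped = defaultdict(set)
    for activity in activities:
        key = (
            activity["actor"].get("user_id"),  # assumption: a user_actor
            activity["plugin_id"],
            # Unset for plugins that predate version records.
            activity.get("plugin_version_id"),
        )
        # Assumption: a missing or null reason is treated as "unspecified".
        grouped[key].add(activity.get("reason") or "unspecified")
    return dict(grouped)


# Hypothetical records: u1 installed the plugin, u2 received it by sync.
records = [
    {"actor": {"user_id": "u1"}, "plugin_id": "p1",
     "plugin_version_id": "v1", "reason": "user_action"},
    {"actor": {"user_id": "u1"}, "plugin_id": "p1",
     "plugin_version_id": "v1", "reason": "first_delivery"},
    {"actor": {"user_id": "u2"}, "plugin_id": "p1",
     "plugin_version_id": "v1", "reason": "first_delivery"},
]
grouped = reasons_by_download(records)
print(len(records), len(grouped))  # 3 2
```

This grouping also merges repeated explicit downloads of the same version, so it counts distinct member and version pairs rather than individual downloads.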

  - `ClaudePluginListedWebRequestSitesAccepted object`

    An admin accepted the new sites in a plugin version for the organization, so Claude can reach them.

    - `type: optional "claude_plugin_listed_web_request_sites_accepted"`

      default: claude_plugin_listed_web_request_sites_accepted

    - `actor: APIActor or UserActor or UnauthenticatedUserActor or 9 more`

      - `APIActor object`

        - `type: optional "api_actor"`

          default: api_actor

        - `api_key_id: string`

        - `ip_address: string`

        - `user_agent: string`

      - `UserActor object`

        - `type: optional "user_actor"`

          default: user_actor

        - `email_address: string`

          format: email

        - `ip_address: string`

        - `user_agent: string`

        - `user_id: string`

      - `UnauthenticatedUserActor object`

        - `type: optional "unauthenticated_user_actor"`

          default: unauthenticated_user_actor

        - `ip_address: string`

        - `user_agent: string`

        - `unauthenticated_email_address: optional string or null`

          format: email

      - `AnthropicActor object`

        - `type: optional "anthropic_actor"`

          default: anthropic_actor

        - `email_address: optional string or null`

          format: email

      - `SystemActor object`

        Automated background processing performed by Anthropic systems, acting
        without a user or customer credential.

        - `type: optional "system_actor"`

          default: system_actor

        - `service: optional string or null`

          Name of the automated process that performed the action, when known.

      - `AgentActor object`

        An agent acting under its own identity rather than a user's.

        - `type: optional "agent_actor"`

          default: agent_actor

        - `agent_id: string`

          The agent's ID, such as "cagt_01HX...".

      - `AdminAPIKeyActor object`

        - `type: optional "admin_api_key_actor"`

          default: admin_api_key_actor

        - `admin_api_key_id: string`

        - `ip_address: string`

        - `user_agent: string`

      - `ServiceAccountActor object`

        - `type: optional "service_account_actor"`

          default: service_account_actor

        - `ip_address: string`

        - `service_account_id: string`

        - `user_agent: string`

      - `ScimDirectorySyncActor object`

        - `type: optional "scim_directory_sync_actor"`

          default: scim_directory_sync_actor

        - `directory_id: string`

        - `workos_event_id: string`

        - `idp_connection_type: optional string or null`

      - `FederatedIdentityActor object`

        A federated external workload authenticated via a verified OIDC token.

        Carries the verified issuer, subject, and audience claims from the
        presented JWT.

        - `type: optional "federated_identity_actor"`

          default: federated_identity_actor

        - `issuer: string`

        - `subject: string`

        - `audience: optional array of string`

        - `ip_address: optional string or null`

        - `user_agent: optional string or null`

      - `FederatedActor object`

        An external identity asserted by a trusted provider — a cloud-provider
        gateway or a customer-registered federation issuer — acting without an
        Anthropic-provisioned account or service account.

        - `type: optional "federated_actor"`

          default: federated_actor

        - `provider: Aws or Azure or Gcp or Oidc`

          - `Aws object`

            Asserting party: the AWS account the organization is bound to.

            - `type: optional "aws"`

              default: aws

            - `account_id: string`

            - `signed_principal: string`

              The AWS-signed ARN of the IAM principal that requested the token.

          - `Azure object`

            Asserting party: the Azure subscription the organization is bound to.

            - `type: optional "azure"`

              default: azure

            - `subscription_id: string`

          - `Gcp object`

            Asserting party: the GCP project the organization is bound to.

            - `type: optional "gcp"`

              default: gcp

            - `project_number: string`

          - `Oidc object`

            Asserting party: a customer-registered OIDC federation issuer.

            - `type: optional "oidc"`

              default: oidc

            - `issuer: optional string or null`

              The federation issuer's URL. Null when the presented credential failed verification.

        - `ip_address: optional string or null`

        - `subject: optional string or null`

          The provider's verified identifier for the caller; its form depends on the provider.

        - `user_agent: optional string or null`

      - `AttestedDeviceActor object`

        An attested mobile device authenticated via Apple App Attest.

        - `type: optional "attested_device_actor"`

          default: attested_device_actor

        - `external_client_id: string`

        - `kid_hash: string`

        - `ip_address: optional string or null`

        - `user_agent: optional string or null`

    - `marketplace_id: string`

      The marketplace the plugin belongs to.

    - `opened_site_count: number`

      How many sites this change opened for the organization.

    - `plugin_id: string`

      The plugin whose new sites were accepted.

    - `plugin_version_id: string`

      The version whose sites were accepted.

    - `id: optional string`

      Unique identifier for the activity, e.g. "activity_abcd1234".

    - `created_at: optional string`

      When this activity occurred.

      format: date-time

    - `organization_id: optional string or null`

      ID of the organization this activity is associated with.

    - `organization_uuid: optional string or null`

      Organization UUID where the activity occurred. Null when the activity is not tied to an organization (for example, login and logout events or calls to the Compliance API).

    - `previous_plugin_version_id: optional string or null`

      The version whose sites the organization had accepted before this change. Unset when there was none.
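
Each acceptance names the version accepted before it, so the activities for one plugin form a chain that can be checked for missing links. A minimal sketch for input filtered to `claude_plugin_listed_web_request_sites_accepted` activities; `created_at` is optional in the schema, so activities without it are skipped. The helper name and sample values are hypothetical.

```python
from datetime import datetime
from typing import Any


def replay_acceptances(activities: list[dict[str, Any]]) -> tuple[dict, list]:
    """Hypothetical helper: return (latest accepted versions, chain gaps)."""
    def occurred_at(activity: dict[str, Any]) -> datetime:
        # Normalize a trailing "Z".
        return datetime.fromisoformat(activity["created_at"].replace("Z", "+00:00"))

    # created_at is optional; skip activities that lack it.
    dated = [activity for activity in activities if activity.get("created_at")]
    latest: dict = {}
    gaps: list = []
    for activity in sorted(dated, key=occurred_at):
        key = (activity.get("organization_id"), activity["plugin_id"])
        # The stated previous version should match the last one seen;
        # both are None for a plugin's first acceptance.
        if activity.get("previous_plugin_version_id") != latest.get(key):
            gaps.append(activity["plugin_version_id"])
        latest[key] = activity["plugin_version_id"]
    return latest, gaps


# Hypothetical records: the acceptance of v2 is missing.
records = [
    {"organization_id": "o1", "plugin_id": "p1", "plugin_version_id": "v3",
     "previous_plugin_version_id": "v2", "created_at": "2025-03-01T00:00:00Z"},
    {"organization_id": "o1", "plugin_id": "p1", "plugin_version_id": "v1",
     "created_at": "2025-01-01T00:00:00Z"},
]
latest, gaps = replay_acceptances(records)
print(latest, gaps)  # {('o1', 'p1'): 'v3'} ['v3']
```

A gap may simply mean that an earlier acceptance falls outside the range of activities fetched.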

  - `ClaudePluginSecurityScanOverrideUpdated object`

    An administrator allowed a plugin version despite its security scan's verdict, or that allowance was revoked.

    - `type: optional "claude_plugin_security_scan_override_updated"`

      default: claude_plugin_security_scan_override_updated

    - `action: "allowed" or "revoked" or "unspecified"`

      Whether the allowance was granted (`allowed`) or revoked (`revoked`).

      - `"allowed"`

      - `"revoked"`

      - `"unspecified"`

    - `actor: APIActor or UserActor or UnauthenticatedUserActor or 9 more`

      - `APIActor object`

        - `type: optional "api_actor"`

          default: api_actor

        - `api_key_id: string`

        - `ip_address: string`

        - `user_agent: string`

      - `UserActor object`

        - `type: optional "user_actor"`

          default: user_actor

        - `email_address: string`

          format: email

        - `ip_address: string`

        - `user_agent: string`

        - `user_id: string`

      - `UnauthenticatedUserActor object`

        - `type: optional "unauthenticated_user_actor"`

          default: unauthenticated_user_actor

        - `ip_address: string`

        - `user_agent: string`

        - `unauthenticated_email_address: optional string or null`

          format: email

      - `AnthropicActor object`

        - `type: optional "anthropic_actor"`

          default: anthropic_actor

        - `email_address: optional string or null`

          format: email

      - `SystemActor object`

        Automated background processing performed by Anthropic systems, acting
        without a user or customer credential.

        - `type: optional "system_actor"`

          default: system_actor

        - `service: optional string or null`

          Name of the automated process that performed the action, when known.

      - `AgentActor object`

        An agent acting under its own identity rather than a user's.

        - `type: optional "agent_actor"`

          default: agent_actor

        - `agent_id: string`

          The agent's ID, such as "cagt_01HX...".

      - `AdminAPIKeyActor object`

        - `type: optional "admin_api_key_actor"`

          default: admin_api_key_actor

        - `admin_api_key_id: string`

        - `ip_address: string`

        - `user_agent: string`

      - `ServiceAccountActor object`

        - `type: optional "service_account_actor"`

          default: service_account_actor

        - `ip_address: string`

        - `service_account_id: string`

        - `user_agent: string`

      - `ScimDirectorySyncActor object`

        - `type: optional "scim_directory_sync_actor"`

          default: scim_directory_sync_actor

        - `directory_id: string`

        - `workos_event_id: string`

        - `idp_connection_type: optional string or null`

      - `FederatedIdentityActor object`

        A federated external workload authenticated via a verified OIDC token.

        Carries the verified issuer, subject, and audience claims from the
        presented JWT.

        - `type: optional "federated_identity_actor"`

          default: federated_identity_actor

        - `issuer: string`

        - `subject: string`

        - `audience: optional array of string`

        - `ip_address: optional string or null`

        - `user_agent: optional string or null`

      - `FederatedActor object`

        An external identity asserted by a trusted provider — a cloud-provider
        gateway or a customer-registered federation issuer — acting without an
        Anthropic-provisioned account or service account.

        - `type: optional "federated_actor"`

          default: federated_actor

        - `provider: Aws or Azure or Gcp or Oidc`

          - `Aws object`

            Asserting party: the AWS account the organization is bound to.

            - `type: optional "aws"`

              default: aws

            - `account_id: string`

            - `signed_principal: string`

              The AWS-signed ARN of the IAM principal that requested the token.

          - `Azure object`

            Asserting party: the Azure subscription the organization is bound to.

            - `type: optional "azure"`

              default: azure

            - `subscription_id: string`

          - `Gcp object`

            Asserting party: the GCP project the organization is bound to.

            - `type: optional "gcp"`

              default: gcp

            - `project_number: string`

          - `Oidc object`

            Asserting party: a customer-registered OIDC federation issuer.

            - `type: optional "oidc"`

              default: oidc

            - `issuer: optional string or null`

              The federation issuer's URL. Null when the presented credential failed verification.

        - `ip_address: optional string or null`

        - `subject: optional string or null`

          The provider's verified identifier for the caller; its form depends on the provider.

        - `user_agent: optional string or null`

      - `AttestedDeviceActor object`

        An attested mobile device authenticated via Apple App Attest.

        - `type: optional "attested_device_actor"`

          default: attested_device_actor

        - `external_client_id: string`

        - `kid_hash: string`

        - `ip_address: optional string or null`

        - `user_agent: optional string or null`
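
      A client can usually tell these actor variants apart by their `type` value. This minimal sketch covers only some of the variants and fields. The schema marks `type` optional, so a missing value falls through to the default case; `Actor` and `describeActor` are hypothetical names, not part of an SDK.

      ```typescript
      // Hypothetical client-side type: a subset of the variants and their fields.
      // `type` acts as the discriminant; it is optional in the schema.
      type Actor =
        | { type?: "api_actor"; api_key_id: string }
        | { type?: "user_actor"; user_id: string; email_address: string }
        | { type?: "system_actor"; service?: string | null }
        | { type?: "agent_actor"; agent_id: string }
        | { type?: "federated_identity_actor"; issuer: string; subject: string };

      // Hypothetical helper: returns a short label for display in an audit log.
      function describeActor(actor: Actor): string {
        switch (actor.type) {
          case "api_actor":
            return `API key ${actor.api_key_id}`;
          case "user_actor":
            return `user ${actor.email_address}`;
          case "system_actor":
            // `service` is set only when the process name is known.
            return `system (${actor.service ?? "unknown service"})`;
          case "agent_actor":
            return `agent ${actor.agent_id}`;
          case "federated_identity_actor":
            return `${actor.subject} via ${actor.issuer}`;
          default:
            // Reached at runtime by any variant not modeled in `Actor`, or when `type` is absent.
            return "unrecognized actor";
        }
      }
      ```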

    - `marketplace_id: string`

      Identifier of the marketplace the plugin belongs to.

    - `plugin_id: string`

      Identifier of the plugin.

    - `plugin_version: string`

      Version of the plugin the decision applies to, as the security scan reported it.

    - `plugin_version_id: string`

      Identifier of the plugin version the decision applies to.

    - `revocation_reason: "admin" or "superseded" or "unspecified"`

      Why the allowance was revoked.

      - `"admin"`

        An administrator revoked the allowance.

      - `"superseded"`

        The system revoked the allowance because a newer completed scan replaced the allowed one, or the allowed scan was no longer on record. The system records this revocation only when an administrator next records or revokes an allowance on the version, so the event can come long after the allowance stopped applying, or not at all.

      - `"unspecified"`

        The allowance was recorded rather than revoked.

    - `scan_id: string`

      Identifier of the security scan whose verdict the decision applies to.

    - `id: optional string`

      Unique identifier for the activity, e.g. `activity_abcd1234`.

    - `allowed_at: optional string or null`

      When the allowance was recorded. On a revocation, this is when the revoked allowance was originally recorded.

      format: date-time

    - `allowed_by_user_id: optional string or null`

      On a revocation, the user ID of the administrator who recorded the allowance. Null when `action` is `allowed`, because the event's `actor` is then the administrator who allowed it.

    - `created_at: optional string`

      When this activity occurred.

      format: date-time

    - `organization_id: optional string or null`

      Organization ID this activity is associated with.

    - `organization_uuid: optional string or null`

      Organization UUID where the activity occurred. Null when the activity is not tied to an organization (for example, login and logout events or calls to the Compliance API).

    - `scan: optional object or null`

      A snapshot of the security scan in effect for the version when the activity occurred. Null when the version had no scan or the scan's result could not be read.

      - `assessment: "fail" or "pass" or "unknown" or 2 more`

        The Anthropic security scan's own verdict.

        - `"fail"`

        - `"pass"`

        - `"unknown"`

        - `"unspecified"`

        - `"warn"`

      - `combined_assessment: "fail" or "pass" or "unknown" or 2 more`

        The scan's overall verdict; never less strict than `assessment`. From least to most strict: `pass`, `warn`, `unknown`, `fail`.

        - `"fail"`

        - `"pass"`

        - `"unknown"`

        - `"unspecified"`

        - `"warn"`
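
        One way to use this ordering is to flag scans whose overall verdict is stricter than the scan's own. In this sketch, the numeric ranks and the `combinedIsStricter` helper are hypothetical, and `unspecified` is assumed to be unranked because the ordering does not include it.

        ```typescript
        type Assessment = "fail" | "pass" | "unknown" | "unspecified" | "warn";

        // Hypothetical ranks following pass < warn < unknown < fail.
        // Assumption: "unspecified" has no place in the ordering.
        const STRICTNESS: Record<Assessment, number | null> = {
          pass: 0,
          warn: 1,
          unknown: 2,
          fail: 3,
          unspecified: null,
        };

        // Hypothetical helper: true when the combined verdict is stricter,
        // false when it is not, null when either verdict is unranked.
        function combinedIsStricter(
          assessment: Assessment,
          combined: Assessment,
        ): boolean | null {
          const own = STRICTNESS[assessment];
          const overall = STRICTNESS[combined];
          if (own === null || overall === null) return null;
          return overall > own;
        }
        ```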

      - `scan_id: string`

        Identifier of the scan described here. It differs from the event's `scan_id` when a newer completed scan had replaced the allowed one, or the allowed scan was no longer on record.

      - `content_hash: optional string or null`

        A fingerprint of the scanned files: scans with the same value scanned the same content. Null when the scan had not completed, or was recorded before fingerprints were kept.

      - `reason: optional string or null`

        The main reason code behind the scan's own `warn` or `fail` verdict, for example `covert-record-tampering`.

      - `secondary_reasons: optional array of string`

        Further reason codes the scan reported.
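
    The administrator behind an allowance appears in a different field depending on `action`, and the two `scan_id` values reveal whether the allowed scan was still in effect. A minimal sketch of both checks follows; the interface and helper names are hypothetical, and it assumes the allowing administrator is a `UserActor` with a `user_id`.

    ```typescript
    // Hypothetical client-side type: only the fields these checks read.
    interface ScanOverrideActivity {
      action: "allowed" | "revoked" | "unspecified";
      actor: { type?: string; user_id?: string };
      scan_id: string;
      allowed_by_user_id?: string | null;
      scan?: { scan_id: string } | null;
    }

    // Hypothetical helper: user ID of the administrator who allowed the version.
    function allowingAdmin(activity: ScanOverrideActivity): string | null {
      if (activity.action === "revoked") {
        return activity.allowed_by_user_id ?? null;
      }
      if (activity.action === "allowed") {
        // Assumption: the actor is a UserActor; other variants have no user_id.
        return activity.actor.user_id ?? null;
      }
      return null;
    }

    // Hypothetical helper: true when the snapshot describes a different scan
    // than the one the decision applies to; false when there is no snapshot.
    function snapshotIsDifferentScan(activity: ScanOverrideActivity): boolean {
      return activity.scan != null && activity.scan.scan_id !== activity.scan_id;
    }
    ```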

  - `ClaudePluginServedVersionUpdated object`

    A plugin's served version was updated: an administrator or the owner chose a version, a saved or synchronized version became the served version, or an accepted library submission was published into the plugin.

    - `type: optional "claude_plugin_served_version_updated"`

      default: claude_plugin_served_version_updated

    - `actor: APIActor or UserActor or UnauthenticatedUserActor or 9 more`

      - `APIActor object`

        - `type: optional "api_actor"`

          default: api_actor

        - `api_key_id: string`

        - `ip_address: string`

        - `user_agent: string`

      - `UserActor object`

        - `type: optional "user_actor"`

          default: user_actor

        - `email_address: string`

          format: email

        - `ip_address: string`

        - `user_agent: string`

        - `user_id: string`

      - `UnauthenticatedUserActor object`

        - `type: optional "unauthenticated_user_actor"`

          default: unauthenticated_user_actor

        - `ip_address: string`

        - `user_agent: string`

        - `unauthenticated_email_address: optional string or null`

          format: email

      - `AnthropicActor object`

        - `type: optional "anthropic_actor"`

          default: anthropic_actor

        - `email_address: optional string or null`

          format: email

      - `SystemActor object`

        Automated background processing performed by Anthropic systems, acting
        without a user or customer credential.

        - `type: optional "system_actor"`

          default: system_actor

        - `service: optional string or null`

          Name of the automated process that performed the action, when known.

      - `AgentActor object`

        An agent acting under its own identity rather than a user's.

        - `type: optional "agent_actor"`

          default: agent_actor

        - `agent_id: string`

          The agent's ID, such as "cagt_01HX...".

      - `AdminAPIKeyActor object`

        - `type: optional "admin_api_key_actor"`

          default: admin_api_key_actor

        - `admin_api_key_id: string`

        - `ip_address: string`

        - `user_agent: string`

      - `ServiceAccountActor object`

        - `type: optional "service_account_actor"`

          default: service_account_actor

        - `ip_address: string`

        - `service_account_id: string`

        - `user_agent: string`

      - `ScimDirectorySyncActor object`

        - `type: optional "scim_directory_sync_actor"`

          default: scim_directory_sync_actor

        - `directory_id: string`

        - `workos_event_id: string`

        - `idp_connection_type: optional string or null`

      - `FederatedIdentityActor object`

        A federated external workload authenticated via a verified OIDC token.

        Carries the verified issuer, subject, and audience claims from the
        presented JWT.

        - `type: optional "federated_identity_actor"`

          default: federated_identity_actor

        - `issuer: string`

        - `subject: string`

        - `audience: optional array of string`

        - `ip_address: optional string or null`

        - `user_agent: optional string or null`

      - `FederatedActor object`

        An external identity asserted by a trusted provider — a cloud-provider
        gateway or a customer-registered federation issuer — acting without an
        Anthropic-provisioned account or service account.

        - `type: optional "federated_actor"`

          default: federated_actor

        - `provider: Aws or Azure or Gcp or Oidc`

          - `Aws object`

            Asserting party: the AWS account the organization is bound to.

            - `type: optional "aws"`

              default: aws

            - `account_id: string`

            - `signed_principal: string`

              The AWS-signed ARN of the IAM principal that requested the token.

          - `Azure object`

            Asserting party: the Azure subscription the organization is bound to.

            - `type: optional "azure"`

              default: azure

            - `subscription_id: string`

          - `Gcp object`

            Asserting party: the GCP project the organization is bound to.

            - `type: optional "gcp"`

              default: gcp

            - `project_number: string`

          - `Oidc object`

            Asserting party: a customer-registered OIDC federation issuer.

            - `type: optional "oidc"`

              default: oidc

            - `issuer: optional string or null`

              The federation issuer's URL. Null when the presented credential failed verification.

        - `ip_address: optional string or null`

        - `subject: optional string or null`

          The provider's verified identifier for the caller; its form depends on the provider.

        - `user_agent: optional string or null`

      - `AttestedDeviceActor object`

        An attested mobile device authenticated via Apple App Attest.

        - `type: optional "attested_device_actor"`

          default: attested_device_actor

        - `external_client_id: string`

        - `kid_hash: string`

        - `ip_address: optional string or null`

        - `user_agent: optional string or null`

    - `marketplace_id: string`

      Identifier of the marketplace the plugin belongs to.

    - `plugin_id: string`

      Identifier of the plugin whose served version was updated.

    - `to_plugin_version_id: string`

      Identifier of the served version after the update.

    - `trigger: "library_publish" or "manual" or "marketplace_sync" or 2 more`

      What caused the update.

      - `"library_publish"`

      - `"manual"`

      - `"marketplace_sync"`

      - `"save"`

      - `"unspecified"`

    - `id: optional string`

      Unique identifier for the activity, e.g. `activity_abcd1234`.

    - `created_at: optional string`

      When this activity occurred.

      format: date-time

    - `from_plugin_version_id: optional string or null`

      Identifier of the served version before the update. Equal to `to_plugin_version_id` when the update kept the served version; unset when the plugin had no served version.

    - `organization_id: optional string or null`

      Organization ID this activity is associated with.

    - `organization_uuid: optional string or null`

      Organization UUID where the activity occurred. Null when the activity is not tied to an organization (for example, login and logout events or calls to the Compliance API).
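
    Because an update can keep the same served version, comparing the two version IDs separates real changes from no-ops. In this sketch, the type, helper, and result labels are hypothetical, and an unset `from_plugin_version_id` is assumed to arrive as either a missing field or `null`.

    ```typescript
    // Hypothetical client-side type: only the version fields are modeled.
    interface ServedVersionUpdate {
      to_plugin_version_id: string;
      from_plugin_version_id?: string | null;
    }

    // Hypothetical labels for the three possible outcomes.
    type ServedVersionChange = "first" | "unchanged" | "changed";

    function classifyServedVersionUpdate(
      update: ServedVersionUpdate,
    ): ServedVersionChange {
      // Assumption: "unset" means missing or null; `== null` matches both.
      if (update.from_plugin_version_id == null) return "first";
      return update.from_plugin_version_id === update.to_plugin_version_id
        ? "unchanged"
        : "changed";
    }
    ```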

  - `ClaudePluginVersionCreated object`

    A new version of a plugin was created.

    - `type: optional "claude_plugin_version_created"`

      default: claude_plugin_version_created

    - `actor: APIActor or UserActor or UnauthenticatedUserActor or 9 more`

      - `APIActor object`

        - `type: optional "api_actor"`

          default: api_actor

        - `api_key_id: string`

        - `ip_address: string`

        - `user_agent: string`

      - `UserActor object`

        - `type: optional "user_actor"`

          default: user_actor

        - `email_address: string`

          format: email

        - `ip_address: string`

        - `user_agent: string`

        - `user_id: string`

      - `UnauthenticatedUserActor object`

        - `type: optional "unauthenticated_user_actor"`

          default: unauthenticated_user_actor

        - `ip_address: string`

        - `user_agent: string`

        - `unauthenticated_email_address: optional string or null`

          format: email

      - `AnthropicActor object`

        - `type: optional "anthropic_actor"`

          default: anthropic_actor

        - `email_address: optional string or null`

          format: email

      - `SystemActor object`

        Automated background processing performed by Anthropic systems, acting
        without a user or customer credential.

        - `type: optional "system_actor"`

          default: system_actor

        - `service: optional string or null`

          Name of the automated process that performed the action, when known.

      - `AgentActor object`

        An agent acting under its own identity rather than a user's.

        - `type: optional "agent_actor"`

          default: agent_actor

        - `agent_id: string`

          The agent's ID, such as "cagt_01HX...".

      - `AdminAPIKeyActor object`

        - `type: optional "admin_api_key_actor"`

          default: admin_api_key_actor

        - `admin_api_key_id: string`

        - `ip_address: string`

        - `user_agent: string`

      - `ServiceAccountActor object`

        - `type: optional "service_account_actor"`

          default: service_account_actor

        - `ip_address: string`

        - `service_account_id: string`

        - `user_agent: string`

      - `ScimDirectorySyncActor object`

        - `type: optional "scim_directory_sync_actor"`

          default: scim_directory_sync_actor

        - `directory_id: string`

        - `workos_event_id: string`

        - `idp_connection_type: optional string or null`

      - `FederatedIdentityActor object`

        A federated external workload authenticated via a verified OIDC token.

        Carries the verified issuer, subject, and audience claims from the
        presented JWT.

        - `type: optional "federated_identity_actor"`

          default: federated_identity_actor

        - `issuer: string`

        - `subject: string`

        - `audience: optional array of string`

        - `ip_address: optional string or null`

        - `user_agent: optional string or null`

      - `FederatedActor object`

        An external identity asserted by a trusted provider — a cloud-provider
        gateway or a customer-registered federation issuer — acting without an
        Anthropic-provisioned account or service account.

        - `type: optional "federated_actor"`

          default: federated_actor

        - `provider: Aws or Azure or Gcp or Oidc`

          - `Aws object`

            Asserting party: the AWS account the organization is bound to.

            - `type: optional "aws"`

              default: aws

            - `account_id: string`

            - `signed_principal: string`

              The AWS-signed ARN of the IAM principal that requested the token.

          - `Azure object`

            Asserting party: the Azure subscription the organization is bound to.

            - `type: optional "azure"`

              default: azure

            - `subscription_id: string`

          - `Gcp object`

            Asserting party: the GCP project the organization is bound to.

            - `type: optional "gcp"`

              default: gcp

            - `project_number: string`

          - `Oidc object`

            Asserting party: a customer-registered OIDC federation issuer.

            - `type: optional "oidc"`

              default: oidc

            - `issuer: optional string or null`

              The federation issuer's URL. Null when the presented credential failed verification.

        - `ip_address: optional string or null`

        - `subject: optional string or null`

          The provider's verified identifier for the caller; its form depends on the provider.

        - `user_agent: optional string or null`

      - `AttestedDeviceActor object`

        An attested mobile device authenticated via Apple App Attest.

        - `type: optional "attested_device_actor"`

          default: attested_device_actor

        - `external_client_id: string`

        - `kid_hash: string`

        - `ip_address: optional string or null`

        - `user_agent: optional string or null`

    - `is_initial_version: boolean`

      Whether this version also created the plugin (its first version).

    - `marketplace_id: string`

      Identifier of the marketplace the plugin belongs to.

    - `origin: "library_publish" or "marketplace_sync" or "unspecified" or "upload"`

      How the version came to exist.

      - `"library_publish"`

      - `"marketplace_sync"`

      - `"unspecified"`

      - `"upload"`

    - `plugin_id: string`

      Identifier of the plugin that gained a version.

    - `plugin_version_id: string`

      Identifier of the new version.

    - `id: optional string`

      Unique identifier for the activity, e.g. `activity_abcd1234`.

    - `became_served_version: optional boolean or null`

      Whether this version became the plugin's served version as soon as it was created. When `true`, there may be no `claude_plugin_served_version_updated` record for the change. When `false`, the served version stayed as it was; if this version is served later, that change is recorded as `claude_plugin_served_version_updated`.

    - `created_at: optional string`

      When this activity occurred.

      format: date-time

    - `organization_id: optional string or null`

      Organization ID this activity is associated with.

    - `organization_uuid: optional string or null`

      Organization UUID where the activity occurred. Null when the activity is not tied to an organization (for example, login and logout events or calls to the Compliance API).
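
    Since a version that is served on creation may have no `claude_plugin_served_version_updated` record, tracking the served version means reading both activity types. This sketch replays them in time order. The schema marks `type` and `created_at` optional, so it skips activities that lack either, and it counts a created version as served only when `became_served_version` is `true`; `PluginActivity` and `latestServedVersions` are hypothetical names.

    ```typescript
    // Hypothetical client-side type.
    // `type` and `created_at` are optional in the schema.
    type PluginActivity =
      | {
          type?: "claude_plugin_version_created";
          created_at?: string;
          plugin_id: string;
          plugin_version_id: string;
          became_served_version?: boolean | null;
        }
      | {
          type?: "claude_plugin_served_version_updated";
          created_at?: string;
          plugin_id: string;
          to_plugin_version_id: string;
        };

    // Hypothetical helper: maps each plugin ID to its last known served version.
    function latestServedVersions(
      activities: PluginActivity[],
    ): Record<string, string> {
      // Sort a copy oldest first so later activities overwrite earlier ones.
      const ordered = activities
        .filter((a) => a.created_at !== undefined)
        .sort((a, b) => Date.parse(a.created_at!) - Date.parse(b.created_at!));
      const served: Record<string, string> = {};
      for (const activity of ordered) {
        if (activity.type === "claude_plugin_served_version_updated") {
          served[activity.plugin_id] = activity.to_plugin_version_id;
        } else if (
          activity.type === "claude_plugin_version_created" &&
          activity.became_served_version === true
        ) {
          // Only an explicit true counts as served on creation.
          served[activity.plugin_id] = activity.plugin_version_id;
        }
      }
      return served;
    }
    ```

    The result reflects only the activities passed in, so collect every page before calling the helper.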

  - `ClaudeProjectSyncSourceCreated object`

    A sync source was connected to a Claude project's knowledge base.

    - `type: optional "claude_project_sync_source_created"`

      default: claude_project_sync_source_created

    - `actor: APIActor or UserActor or UnauthenticatedUserActor or 9 more`

      - `APIActor object`

        - `type: optional "api_actor"`

          default: api_actor

        - `api_key_id: string`

        - `ip_address: string`

        - `user_agent: string`

      - `UserActor object`

        - `type: optional "user_actor"`

          default: user_actor

        - `email_address: string`

          format: email

        - `ip_address: string`

        - `user_agent: string`

        - `user_id: string`

      - `UnauthenticatedUserActor object`

        - `type: optional "unauthenticated_user_actor"`

          default: unauthenticated_user_actor

        - `ip_address: string`

        - `user_agent: string`

        - `unauthenticated_email_address: optional string or null`

          format: email

      - `AnthropicActor object`

        - `type: optional "anthropic_actor"`

          default: anthropic_actor

        - `email_address: optional string or null`

          format: email

      - `SystemActor object`

        Automated background processing performed by Anthropic systems, acting
        without a user or customer credential.

        - `type: optional "system_actor"`

          default: system_actor

        - `service: optional string or null`

          Name of the automated process that performed the action, when known.

      - `AgentActor object`

        An agent acting under its own identity rather than a user's.

        - `type: optional "agent_actor"`

          default: agent_actor

        - `agent_id: string`

          The agent's ID, such as "cagt_01HX...".

      - `AdminAPIKeyActor object`

        - `type: optional "admin_api_key_actor"`

          default: admin_api_key_actor

        - `admin_api_key_id: string`

        - `ip_address: string`

        - `user_agent: string`

      - `ServiceAccountActor object`

        - `type: optional "service_account_actor"`

          default: service_account_actor

        - `ip_address: string`

        - `service_account_id: string`

        - `user_agent: string`

      - `ScimDirectorySyncActor object`

        - `type: optional "scim_directory_sync_actor"`

          default: scim_directory_sync_actor

        - `directory_id: string`

        - `workos_event_id: string`

        - `idp_connection_type: optional string or null`

      - `FederatedIdentityActor object`

        A federated external workload authenticated via a verified OIDC token.

        Carries the verified issuer, subject, and audience claims from the
        presented JWT.

        - `type: optional "federated_identity_actor"`

          default: federated_identity_actor

        - `issuer: string`

        - `subject: string`

        - `audience: optional array of string`

        - `ip_address: optional string or null`

        - `user_agent: optional string or null`

      - `FederatedActor object`

        An external identity asserted by a trusted provider — a cloud-provider
        gateway or a customer-registered federation issuer — acting without an
        Anthropic-provisioned account or service account.

        - `type: optional "federated_actor"`

          default: federated_actor

        - `provider: Aws or Azure or Gcp or Oidc`

          - `Aws object`

            Asserting party: the AWS account the organization is bound to.

            - `type: optional "aws"`

              default: aws

            - `account_id: string`

            - `signed_principal: string`

              The AWS-signed ARN of the IAM principal that requested the token.

          - `Azure object`

            Asserting party: the Azure subscription the organization is bound to.

            - `type: optional "azure"`

              default: azure

            - `subscription_id: string`

          - `Gcp object`

            Asserting party: the GCP project the organization is bound to.

            - `type: optional "gcp"`

              default: gcp

            - `project_number: string`

          - `Oidc object`

            Asserting party: a customer-registered OIDC federation issuer.

            - `type: optional "oidc"`

              default: oidc

            - `issuer: optional string or null`

              The federation issuer's URL. Null when the presented credential failed verification.

        - `ip_address: optional string or null`

        - `subject: optional string or null`

          The provider's verified identifier for the caller; its form depends on the provider.

        - `user_agent: optional string or null`

      - `AttestedDeviceActor object`

        An attested mobile device authenticated via Apple App Attest.

        - `type: optional "attested_device_actor"`

          default: attested_device_actor

        - `external_client_id: string`

        - `kid_hash: string`

        - `ip_address: optional string or null`

        - `user_agent: optional string or null`

    - `claude_project_id: string`

      Tagged ID of the project the sync source was connected to.

    - `claude_project_sync_source_id: string`

      Tagged ID of the per-project sync source that was created.

    - `provider: string`

      The external provider backing the sync source, e.g. `github`, `google_drive`, `outline`, `slack`, `salesforce`, `google_calendar`, `gmail`, `asana`, or `mcp_resources`.

    - `id: optional string`

      Unique identifier for the activity, e.g. `activity_abcd1234`.

    - `created_at: optional string`

      When this activity occurred.

      format: date-time

    - `organization_id: optional string or null`

      Organization ID this activity is associated with.

    - `organization_uuid: optional string or null`

      Organization UUID where the activity occurred. Null when the activity is not tied to an organization (for example, login and logout events or calls to the Compliance API).

    - `resource_descriptor: optional string or null`

      A short provider-specific identifier for the external resource that was connected, e.g. `owner/repo` for GitHub or a file ID for Google Drive.
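
    `provider` is a plain string rather than an enum, and `resource_descriptor` can be missing, so display code should tolerate both unfamiliar providers and absent descriptors. A minimal sketch follows; the display names and the `describeSyncSource` helper are hypothetical.

    ```typescript
    // Hypothetical display names for a few of the documented providers.
    const PROVIDER_NAMES: Record<string, string | undefined> = {
      github: "GitHub",
      google_drive: "Google Drive",
      slack: "Slack",
    };

    // Hypothetical helper: builds a label from the provider and descriptor.
    function describeSyncSource(
      provider: string,
      resourceDescriptor?: string | null,
    ): string {
      // Fall back to the raw value for providers without a display name.
      const label = PROVIDER_NAMES[provider] ?? provider;
      return resourceDescriptor ? `${label}: ${resourceDescriptor}` : label;
    }
    ```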

  - `ClaudeProjectSyncSourceDeleted object`

    A sync source was disconnected from a Claude project's knowledge base.

    - `type: optional "claude_project_sync_source_deleted"`

      default: claude_project_sync_source_deleted

    - `actor: APIActor or UserActor or UnauthenticatedUserActor or 9 more`

      - `APIActor object`

        - `type: optional "api_actor"`

          default: api_actor

        - `api_key_id: string`

        - `ip_address: string`

        - `user_agent: string`

      - `UserActor object`

        - `type: optional "user_actor"`

          default: user_actor

        - `email_address: string`

          format: email

        - `ip_address: string`

        - `user_agent: string`

        - `user_id: string`

      - `UnauthenticatedUserActor object`

        - `type: optional "unauthenticated_user_actor"`

          default: unauthenticated_user_actor

        - `ip_address: string`

        - `user_agent: string`

        - `unauthenticated_email_address: optional string or null`

          format: email

      - `AnthropicActor object`

        - `type: optional "anthropic_actor"`

          default: anthropic_actor

        - `email_address: optional string or null`

          format: email

      - `SystemActor object`

        Automated background processing performed by Anthropic systems, acting
        without a user or customer credential.

        - `type: optional "system_actor"`

          default: system_actor

        - `service: optional string or null`

          Name of the automated process that performed the action, when known.

      - `AgentActor object`

        An agent acting under its own identity rather than a user's.

        - `type: optional "agent_actor"`

          default: agent_actor

        - `agent_id: string`

          The agent's ID, such as "cagt_01HX...".

      - `AdminAPIKeyActor object`

        - `type: optional "admin_api_key_actor"`

          default: admin_api_key_actor

        - `admin_api_key_id: string`

        - `ip_address: string`

        - `user_agent: string`

      - `ServiceAccountActor object`

        - `type: optional "service_account_actor"`

          default: service_account_actor

        - `ip_address: string`

        - `service_account_id: string`

        - `user_agent: string`

      - `ScimDirectorySyncActor object`

        - `type: optional "scim_directory_sync_actor"`

          default: scim_directory_sync_actor

        - `directory_id: string`

        - `workos_event_id: string`

        - `idp_connection_type: optional string or null`

      - `FederatedIdentityActor object`

        A federated external workload authenticated via a verified OIDC token.

        Carries the verified issuer, subject, and audience claims from the
        presented JWT.

        - `type: optional "federated_identity_actor"`

          default: federated_identity_actor

        - `issuer: string`

        - `subject: string`

        - `audience: optional array of string`

        - `ip_address: optional string or null`

        - `user_agent: optional string or null`

      - `FederatedActor object`

        An external identity asserted by a trusted provider — a cloud-provider
        gateway or a customer-registered federation issuer — acting without an
        Anthropic-provisioned account or service account.

        - `type: optional "federated_actor"`

          default: federated_actor

        - `provider: Aws or Azure or Gcp or Oidc`

          - `Aws object`

            Asserting party: the AWS account the organization is bound to.

            - `type: optional "aws"`

              default: aws

            - `account_id: string`

            - `signed_principal: string`

              The AWS-signed ARN of the IAM principal that requested the token.

          - `Azure object`

            Asserting party: the Azure subscription the organization is bound to.

            - `type: optional "azure"`

              default: azure

            - `subscription_id: string`

          - `Gcp object`

            Asserting party: the GCP project the organization is bound to.

            - `type: optional "gcp"`

              default: gcp

            - `project_number: string`

          - `Oidc object`

            Asserting party: a customer-registered OIDC federation issuer.

            - `type: optional "oidc"`

              default: oidc

            - `issuer: optional string or null`

              The federation issuer's URL. Null when the presented credential failed verification.

        - `ip_address: optional string or null`

        - `subject: optional string or null`

          The provider's verified identifier for the caller; its form depends on the provider.

        - `user_agent: optional string or null`

      - `AttestedDeviceActor object`

        An attested mobile device authenticated via Apple App Attest.

        - `type: optional "attested_device_actor"`

          default: attested_device_actor

        - `external_client_id: string`

        - `kid_hash: string`

        - `ip_address: optional string or null`

        - `user_agent: optional string or null`

    - `claude_project_id: string`

      Tagged ID of the project the sync source was disconnected from.

    - `claude_project_sync_source_id: string`

      Tagged ID of the per-project sync source that was deleted.

    - `provider: string`

      The external provider backing the sync source. Always `unspecified` for deletion events.

    - `id: optional string`

      Unique identifier for the activity, e.g. `activity_abcd1234`.

    - `created_at: optional string`

      When this activity occurred.

      format: date-time

    - `organization_id: optional string or null`

      Organization ID this activity is associated with.

    - `organization_uuid: optional string or null`

      Organization UUID where the activity occurred. Null when the activity is not tied to an organization (for example, login and logout events or calls to the Compliance API).
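
    Because `provider` is always `unspecified` on deletion events, one way to recover it is to look at other activities for the same `claude_project_sync_source_id`. This is a minimal sketch. The `SyncSourceActivity` type, the `resolveProvider` helper, and the sample IDs are hypothetical.

    ```typescript
    // Hypothetical type holding only the fields this sketch reads.
    interface SyncSourceActivity {
      claude_project_sync_source_id: string;
      provider: string;
    }

    // Hypothetical helper: returns the provider named by another activity for
    // the same sync source, or null when none of them names one.
    function resolveProvider(
      deleted: SyncSourceActivity,
      others: SyncSourceActivity[],
    ): string | null {
      const match = others.find(
        (activity) =>
          activity.claude_project_sync_source_id ===
            deleted.claude_project_sync_source_id &&
          activity.provider !== "unspecified",
      );
      return match ? match.provider : null;
    }

    // Sample IDs are placeholders, not the real tagged ID format.
    const resolvedProvider = resolveProvider(
      { claude_project_sync_source_id: "source_1", provider: "unspecified" },
      [{ claude_project_sync_source_id: "source_1", provider: "github" }],
    ); // "github"
    ```

    A `null` result means only that none of the supplied activities named a provider for that source.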

  - `ClaudeProjectSyncSourceUpdated object`

    A Claude project sync source's configuration was updated.

    - `type: optional "claude_project_sync_source_updated"`

      default: claude_project_sync_source_updated

    - `actor: APIActor or UserActor or UnauthenticatedUserActor or 9 more`

      - `APIActor object`

        - `type: optional "api_actor"`

          default: api_actor

        - `api_key_id: string`

        - `ip_address: string`

        - `user_agent: string`

      - `UserActor object`

        - `type: optional "user_actor"`

          default: user_actor

        - `email_address: string`

          format: email

        - `ip_address: string`

        - `user_agent: string`

        - `user_id: string`

      - `UnauthenticatedUserActor object`

        - `type: optional "unauthenticated_user_actor"`

          default: unauthenticated_user_actor

        - `ip_address: string`

        - `user_agent: string`

        - `unauthenticated_email_address: optional string or null`

          format: email

      - `AnthropicActor object`

        - `type: optional "anthropic_actor"`

          default: anthropic_actor

        - `email_address: optional string or null`

          format: email

      - `SystemActor object`

        Automated background processing performed by Anthropic systems, acting
        without a user or customer credential.

        - `type: optional "system_actor"`

          default: system_actor

        - `service: optional string or null`

          Name of the automated process that performed the action, when known.

      - `AgentActor object`

        An agent acting under its own identity rather than a user's.

        - `type: optional "agent_actor"`

          default: agent_actor

        - `agent_id: string`

          The agent's ID, such as "cagt_01HX...".

      - `AdminAPIKeyActor object`

        - `type: optional "admin_api_key_actor"`

          default: admin_api_key_actor

        - `admin_api_key_id: string`

        - `ip_address: string`

        - `user_agent: string`

      - `ServiceAccountActor object`

        - `type: optional "service_account_actor"`

          default: service_account_actor

        - `ip_address: string`

        - `service_account_id: string`

        - `user_agent: string`

      - `ScimDirectorySyncActor object`

        - `type: optional "scim_directory_sync_actor"`

          default: scim_directory_sync_actor

        - `directory_id: string`

        - `workos_event_id: string`

        - `idp_connection_type: optional string or null`

      - `FederatedIdentityActor object`

        A federated external workload authenticated via a verified OIDC token.

        Carries the verified issuer, subject, and audience claims from the
        presented JWT.

        - `type: optional "federated_identity_actor"`

          default: federated_identity_actor

        - `issuer: string`

        - `subject: string`

        - `audience: optional array of string`

        - `ip_address: optional string or null`

        - `user_agent: optional string or null`

      - `FederatedActor object`

        An external identity asserted by a trusted provider (a cloud-provider
        gateway or a customer-registered federation issuer), acting without an
        Anthropic-provisioned account or service account.

        - `type: optional "federated_actor"`

          default: federated_actor

        - `provider: Aws or Azure or Gcp or Oidc`

          - `Aws object`

            Asserting party: the AWS account the organization is bound to.

            - `type: optional "aws"`

              default: aws

            - `account_id: string`

            - `signed_principal: string`

              The AWS-signed ARN of the IAM principal that requested the token.

          - `Azure object`

            Asserting party: the Azure subscription the organization is bound to.

            - `type: optional "azure"`

              default: azure

            - `subscription_id: string`

          - `Gcp object`

            Asserting party: the GCP project the organization is bound to.

            - `type: optional "gcp"`

              default: gcp

            - `project_number: string`

          - `Oidc object`

            Asserting party: a customer-registered OIDC federation issuer.

            - `type: optional "oidc"`

              default: oidc

            - `issuer: optional string or null`

              The federation issuer's URL. Null when the presented credential failed verification.

        - `ip_address: optional string or null`

        - `subject: optional string or null`

          The provider's verified identifier for the caller; its form depends on the provider.

        - `user_agent: optional string or null`

      - `AttestedDeviceActor object`

        An attested mobile device authenticated via Apple App Attest.

        - `type: optional "attested_device_actor"`

          default: attested_device_actor

        - `external_client_id: string`

        - `kid_hash: string`

        - `ip_address: optional string or null`

        - `user_agent: optional string or null`

    - `claude_project_id: string`

      Tagged ID of the project the sync source belongs to.

    - `claude_project_sync_source_id: string`

      Tagged ID of the per-project sync source that was updated.

    - `provider: string`

      The external provider backing the sync source, e.g. `github`, `google_drive`, `outline`, `slack`, `salesforce`, `google_calendar`, `gmail`, `asana`, or `mcp_resources`.

    - `id: optional string`

      Unique identifier for the activity, e.g. `activity_abcd1234`.

    - `config_changed: optional boolean or null`

      Whether the update changed the stored sync-source configuration, including sync settings such as path filters. False for a re-sync or a metadata-only refresh of the same resource.

    - `created_at: optional string`

      When this activity occurred.

      format: date-time

    - `organization_id: optional string or null`

      ID of the organization this activity is associated with.

    - `organization_uuid: optional string or null`

      Organization UUID where the activity occurred. Null when the activity is not tied to an organization (for example, login and logout events or calls to the Compliance API).

    - `resource_descriptor: optional string or null`

      A short provider-specific identifier for the external resource after the update, e.g. `owner/repo` for GitHub or a file ID for Google Drive.
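
    Since `config_changed` can be `true`, `false`, `null`, or absent, a plain truthiness check would treat a missing value as a re-sync. The sketch below keeps those cases apart and labels a null or absent value `"unknown"`. The type and function names are hypothetical.

    ```typescript
    // Hypothetical type holding only the field this sketch reads.
    interface SyncSourceUpdated {
      config_changed?: boolean | null;
    }

    type UpdateKind = "config_changed" | "resync_or_refresh" | "unknown";

    // Hypothetical helper that classifies a sync source update.
    function classifyUpdate(activity: SyncSourceUpdated): UpdateKind {
      if (activity.config_changed === true) {
        // The stored configuration changed, e.g. its path filters.
        return "config_changed";
      }
      if (activity.config_changed === false) {
        // A re-sync or a metadata-only refresh of the same resource.
        return "resync_or_refresh";
      }
      // The field is null or absent.
      return "unknown";
    }

    const updateKind = classifyUpdate({ config_changed: false }); // "resync_or_refresh"
    ```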

  - `ClaudeProjectTagKeyCreated object`

    A tag key for Claude projects, such as a cost code, was created.

    - `type: optional "claude_project_tag_key_created"`

      default: claude_project_tag_key_created

    - `actor: APIActor or UserActor or UnauthenticatedUserActor or 9 more`

      - `APIActor object`

        - `type: optional "api_actor"`

          default: api_actor

        - `api_key_id: string`

        - `ip_address: string`

        - `user_agent: string`

      - `UserActor object`

        - `type: optional "user_actor"`

          default: user_actor

        - `email_address: string`

          format: email

        - `ip_address: string`

        - `user_agent: string`

        - `user_id: string`

      - `UnauthenticatedUserActor object`

        - `type: optional "unauthenticated_user_actor"`

          default: unauthenticated_user_actor

        - `ip_address: string`

        - `user_agent: string`

        - `unauthenticated_email_address: optional string or null`

          format: email

      - `AnthropicActor object`

        - `type: optional "anthropic_actor"`

          default: anthropic_actor

        - `email_address: optional string or null`

          format: email

      - `SystemActor object`

        Automated background processing performed by Anthropic systems, acting
        without a user or customer credential.

        - `type: optional "system_actor"`

          default: system_actor

        - `service: optional string or null`

          Name of the automated process that performed the action, when known.

      - `AgentActor object`

        An agent acting under its own identity rather than a user's.

        - `type: optional "agent_actor"`

          default: agent_actor

        - `agent_id: string`

          The agent's ID, such as "cagt_01HX...".

      - `AdminAPIKeyActor object`

        - `type: optional "admin_api_key_actor"`

          default: admin_api_key_actor

        - `admin_api_key_id: string`

        - `ip_address: string`

        - `user_agent: string`

      - `ServiceAccountActor object`

        - `type: optional "service_account_actor"`

          default: service_account_actor

        - `ip_address: string`

        - `service_account_id: string`

        - `user_agent: string`

      - `ScimDirectorySyncActor object`

        - `type: optional "scim_directory_sync_actor"`

          default: scim_directory_sync_actor

        - `directory_id: string`

        - `workos_event_id: string`

        - `idp_connection_type: optional string or null`

      - `FederatedIdentityActor object`

        A federated external workload authenticated via a verified OIDC token.

        Carries the verified issuer, subject, and audience claims from the
        presented JWT.

        - `type: optional "federated_identity_actor"`

          default: federated_identity_actor

        - `issuer: string`

        - `subject: string`

        - `audience: optional array of string`

        - `ip_address: optional string or null`

        - `user_agent: optional string or null`

      - `FederatedActor object`

        An external identity asserted by a trusted provider (a cloud-provider
        gateway or a customer-registered federation issuer), acting without an
        Anthropic-provisioned account or service account.

        - `type: optional "federated_actor"`

          default: federated_actor

        - `provider: Aws or Azure or Gcp or Oidc`

          - `Aws object`

            Asserting party: the AWS account the organization is bound to.

            - `type: optional "aws"`

              default: aws

            - `account_id: string`

            - `signed_principal: string`

              The AWS-signed ARN of the IAM principal that requested the token.

          - `Azure object`

            Asserting party: the Azure subscription the organization is bound to.

            - `type: optional "azure"`

              default: azure

            - `subscription_id: string`

          - `Gcp object`

            Asserting party: the GCP project the organization is bound to.

            - `type: optional "gcp"`

              default: gcp

            - `project_number: string`

          - `Oidc object`

            Asserting party: a customer-registered OIDC federation issuer.

            - `type: optional "oidc"`

              default: oidc

            - `issuer: optional string or null`

              The federation issuer's URL. Null when the presented credential failed verification.

        - `ip_address: optional string or null`

        - `subject: optional string or null`

          The provider's verified identifier for the caller; its form depends on the provider.

        - `user_agent: optional string or null`

      - `AttestedDeviceActor object`

        An attested mobile device authenticated via Apple App Attest.

        - `type: optional "attested_device_actor"`

          default: attested_device_actor

        - `external_client_id: string`

        - `kid_hash: string`

        - `ip_address: optional string or null`

        - `user_agent: optional string or null`

    - `claude_project_tag_key_id: string`

      Tagged ID of the tag key, e.g. "tkey_01Ab...".

    - `id: optional string`

      Unique identifier for the activity, e.g. `activity_abcd1234`.

    - `created_at: optional string`

      When this activity occurred.

      format: date-time

    - `organization_id: optional string or null`

      ID of the organization this activity is associated with.

    - `organization_uuid: optional string or null`

      Organization UUID where the activity occurred. Null when the activity is not tied to an organization (for example, login and logout events or calls to the Compliance API).
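
    Each `actor` variant carries a different identifying field, so reporting who created a tag key means branching on `type`. This is a minimal sketch that models `actor` as a discriminated union. The schema marks `type` optional, so the sketch covers only actors that carry it. The type names, the helpers, the label format, and the sample values are hypothetical.

    ```typescript
    // Hypothetical types with only the identifying fields of each variant.
    // `type` is optional in the schema; these types cover objects that carry it.
    type FederatedProvider =
      | { type: "aws"; account_id: string }
      | { type: "azure"; subscription_id: string }
      | { type: "gcp"; project_number: string }
      | { type: "oidc"; issuer?: string | null };

    type Actor =
      | { type: "api_actor"; api_key_id: string }
      | { type: "user_actor"; user_id: string }
      | { type: "unauthenticated_user_actor"; ip_address: string }
      | { type: "anthropic_actor"; email_address?: string | null }
      | { type: "system_actor"; service?: string | null }
      | { type: "agent_actor"; agent_id: string }
      | { type: "admin_api_key_actor"; admin_api_key_id: string }
      | { type: "service_account_actor"; service_account_id: string }
      | { type: "scim_directory_sync_actor"; directory_id: string }
      | { type: "federated_identity_actor"; issuer: string; subject: string }
      | { type: "federated_actor"; provider: FederatedProvider }
      | { type: "attested_device_actor"; external_client_id: string };

    // Picks an identifier for the party asserting a federated identity.
    function providerId(provider: FederatedProvider): string {
      switch (provider.type) {
        case "aws":
          return provider.account_id;
        case "azure":
          return provider.subscription_id;
        case "gcp":
          return provider.project_number;
        case "oidc":
          // The issuer is null when the credential failed verification.
          return provider.issuer ?? "unverified";
      }
    }

    // Picks one identifying value per actor variant.
    function actorId(actor: Actor): string {
      switch (actor.type) {
        case "api_actor":
          return actor.api_key_id;
        case "user_actor":
          return actor.user_id;
        case "unauthenticated_user_actor":
          return actor.ip_address;
        case "anthropic_actor":
          return actor.email_address ?? "unknown";
        case "system_actor":
          return actor.service ?? "unknown";
        case "agent_actor":
          return actor.agent_id;
        case "admin_api_key_actor":
          return actor.admin_api_key_id;
        case "service_account_actor":
          return actor.service_account_id;
        case "scim_directory_sync_actor":
          return actor.directory_id;
        case "federated_identity_actor":
          return `${actor.issuer}#${actor.subject}`;
        case "federated_actor":
          return `${actor.provider.type}/${providerId(actor.provider)}`;
        case "attested_device_actor":
          return actor.external_client_id;
      }
    }

    // Builds a "type:identifier" label for display.
    function actorLabel(actor: Actor): string {
      return `${actor.type}:${actorId(actor)}`;
    }

    const sampleLabel = actorLabel({ type: "user_actor", user_id: "u1" }); // "user_actor:u1"
    ```

    Under `strict` type checking, leaving out a `default` branch lets the compiler flag any variant added to the union without a matching case.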

  - `ClaudeProjectTagKeyUpdated object`

    A tag key for Claude projects was updated in one of these ways: it was archived or made active again; its setting for asking for a value on new projects, or for allowing or requiring the key on chats and sessions, was changed; or it was switched between accepting any value and accepting only values from its list.

    - `type: optional "claude_project_tag_key_updated"`

      default: claude_project_tag_key_updated

    - `action: "allow_on_chats_and_sessions_updated" or "allowed_values_changed" or "archived" or 4 more`

      What changed about the tag key.

      - `"allow_on_chats_and_sessions_updated"`

        The setting for allowing the key on chats and sessions was changed.

      - `"allowed_values_changed"`

        The key was switched between accepting any value and accepting only values from its list.

      - `"archived"`

        The key can no longer be given a new value on a project, and projects keep the value they have.

      - `"prompt_on_new_projects_updated"`

        The setting for asking for a value on new projects was changed.

      - `"require_on_chats_and_sessions_updated"`

        The setting for requiring the key on chats and sessions was changed.

      - `"unarchived"`

        The archived key is active again.

      - `"unspecified"`

    - `actor: APIActor or UserActor or UnauthenticatedUserActor or 9 more`

      - `APIActor object`

        - `type: optional "api_actor"`

          default: api_actor

        - `api_key_id: string`

        - `ip_address: string`

        - `user_agent: string`

      - `UserActor object`

        - `type: optional "user_actor"`

          default: user_actor

        - `email_address: string`

          format: email

        - `ip_address: string`

        - `user_agent: string`

        - `user_id: string`

      - `UnauthenticatedUserActor object`

        - `type: optional "unauthenticated_user_actor"`

          default: unauthenticated_user_actor

        - `ip_address: string`

        - `user_agent: string`

        - `unauthenticated_email_address: optional string or null`

          format: email

      - `AnthropicActor object`

        - `type: optional "anthropic_actor"`

          default: anthropic_actor

        - `email_address: optional string or null`

          format: email

      - `SystemActor object`

        Automated background processing performed by Anthropic systems, acting
        without a user or customer credential.

        - `type: optional "system_actor"`

          default: system_actor

        - `service: optional string or null`

          Name of the automated process that performed the action, when known.

      - `AgentActor object`

        An agent acting under its own identity rather than a user's.

        - `type: optional "agent_actor"`

          default: agent_actor

        - `agent_id: string`

          The agent's ID, such as "cagt_01HX...".

      - `AdminAPIKeyActor object`

        - `type: optional "admin_api_key_actor"`

          default: admin_api_key_actor

        - `admin_api_key_id: string`

        - `ip_address: string`

        - `user_agent: string`

      - `ServiceAccountActor object`

        - `type: optional "service_account_actor"`

          default: service_account_actor

        - `ip_address: string`

        - `service_account_id: string`

        - `user_agent: string`

      - `ScimDirectorySyncActor object`

        - `type: optional "scim_directory_sync_actor"`

          default: scim_directory_sync_actor

        - `directory_id: string`

        - `workos_event_id: string`

        - `idp_connection_type: optional string or null`

      - `FederatedIdentityActor object`

        A federated external workload authenticated via a verified OIDC token.

        Carries the verified issuer, subject, and audience claims from the
        presented JWT.

        - `type: optional "federated_identity_actor"`

          default: federated_identity_actor

        - `issuer: string`

        - `subject: string`

        - `audience: optional array of string`

        - `ip_address: optional string or null`

        - `user_agent: optional string or null`

      - `FederatedActor object`

        An external identity asserted by a trusted provider (a cloud-provider
        gateway or a customer-registered federation issuer), acting without an
        Anthropic-provisioned account or service account.

        - `type: optional "federated_actor"`

          default: federated_actor

        - `provider: Aws or Azure or Gcp or Oidc`

          - `Aws object`

            Asserting party: the AWS account the organization is bound to.

            - `type: optional "aws"`

              default: aws

            - `account_id: string`

            - `signed_principal: string`

              The AWS-signed ARN of the IAM principal that requested the token.

          - `Azure object`

            Asserting party: the Azure subscription the organization is bound to.

            - `type: optional "azure"`

              default: azure

            - `subscription_id: string`

          - `Gcp object`

            Asserting party: the GCP project the organization is bound to.

            - `type: optional "gcp"`

              default: gcp

            - `project_number: string`

          - `Oidc object`

            Asserting party: a customer-registered OIDC federation issuer.

            - `type: optional "oidc"`

              default: oidc

            - `issuer: optional string or null`

              The federation issuer's URL. Null when the presented credential failed verification.

        - `ip_address: optional string or null`

        - `subject: optional string or null`

          The provider's verified identifier for the caller; its form depends on the provider.

        - `user_agent: optional string or null`

      - `AttestedDeviceActor object`

        An attested mobile device authenticated via Apple App Attest.

        - `type: optional "attested_device_actor"`

          default: attested_device_actor

        - `external_client_id: string`

        - `kid_hash: string`

        - `ip_address: optional string or null`

        - `user_agent: optional string or null`

    - `claude_project_tag_key_id: string`

      Tagged ID of the tag key, e.g. "tkey_01Ab...".

    - `id: optional string`

      Unique identifier for the activity, e.g. `activity_abcd1234`.

    - `allow_on_chats_and_sessions: optional boolean or null`

      True when people can now put this key on chats and sessions. Null unless `action` is `allow_on_chats_and_sessions_updated`.

    - `allowed_values_type: optional "any" or "list" or "unspecified" or null`

      Which values the key accepts after the change. Present only when `action` is `allowed_values_changed`.

      - `"any"`

        A value need not be on the key's list.

      - `"list"`

        Only values from the key's list are accepted.

      - `"unspecified"`

    - `created_at: optional string`

      When this activity occurred.

      format: date-time

    - `organization_id: optional string or null`

      ID of the organization this activity is associated with.

    - `organization_uuid: optional string or null`

      Organization UUID where the activity occurred. Null when the activity is not tied to an organization (for example, login and logout events or calls to the Compliance API).

    - `prompt_on_new_projects: optional boolean or null`

      True when someone creating a project is now asked for a value for this key. Present only when `action` is `prompt_on_new_projects_updated` or `unarchived`.

    - `require_on_chats_and_sessions: optional boolean or null`

      True when an admin now requires this key on chats and sessions. Null unless `action` is `require_on_chats_and_sessions_updated`.
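
    Each setting field is populated only for the actions that report it, so a consumer can track a key's settings by copying the non-null fields from each activity. This is a minimal sketch, assuming activities for one key are applied oldest first and that `unspecified` values should be ignored. `TagKeySettings`, its field names, and `applyTagKeyUpdate` are hypothetical.

    ```typescript
    // Hypothetical type holding only the fields this sketch reads.
    interface TagKeyUpdated {
      action: string;
      allow_on_chats_and_sessions?: boolean | null;
      allowed_values_type?: "any" | "list" | "unspecified" | null;
      prompt_on_new_projects?: boolean | null;
      require_on_chats_and_sessions?: boolean | null;
    }

    // Hypothetical local view of a tag key; absent fields are not yet known.
    interface TagKeySettings {
      archived?: boolean;
      allowOnChats?: boolean;
      requireOnChats?: boolean;
      promptOnNewProjects?: boolean;
      allowedValues?: "any" | "list";
    }

    // Returns new settings with one activity applied.
    // Assumption: callers apply activities in `created_at` order, oldest first.
    function applyTagKeyUpdate(
      settings: TagKeySettings,
      activity: TagKeyUpdated,
    ): TagKeySettings {
      const next: TagKeySettings = { ...settings };
      if (activity.action === "archived") next.archived = true;
      if (activity.action === "unarchived") next.archived = false;

      // `!= null` skips both null and absent fields but keeps `false`.
      if (activity.allow_on_chats_and_sessions != null) {
        next.allowOnChats = activity.allow_on_chats_and_sessions;
      }
      if (activity.require_on_chats_and_sessions != null) {
        next.requireOnChats = activity.require_on_chats_and_sessions;
      }
      if (activity.prompt_on_new_projects != null) {
        next.promptOnNewProjects = activity.prompt_on_new_projects;
      }
      // Assumption: "unspecified" leaves the known value unchanged.
      const valuesType = activity.allowed_values_type;
      if (valuesType === "any" || valuesType === "list") {
        next.allowedValues = valuesType;
      }
      return next;
    }

    const afterUnarchive = applyTagKeyUpdate(
      { archived: true },
      { action: "unarchived", prompt_on_new_projects: false },
    ); // { archived: false, promptOnNewProjects: false }
    ```

    Copying by field rather than by action also covers `unarchived`, which can carry `prompt_on_new_projects`.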

  - `ClaudeProjectTagKeyValuesUpdated object`

    Values were added to, put back on, or archived from the list of values that a tag key for Claude projects accepts.

    - `type: optional "claude_project_tag_key_values_updated"`

      default: claude_project_tag_key_values_updated

    - `actor: APIActor or UserActor or UnauthenticatedUserActor or 9 more`

      - `APIActor object`

        - `type: optional "api_actor"`

          default: api_actor

        - `api_key_id: string`

        - `ip_address: string`

        - `user_agent: string`

      - `UserActor object`

        - `type: optional "user_actor"`

          default: user_actor

        - `email_address: string`

          format: email

        - `ip_address: string`

        - `user_agent: string`

        - `user_id: string`

      - `UnauthenticatedUserActor object`

        - `type: optional "unauthenticated_user_actor"`

          default: unauthenticated_user_actor

        - `ip_address: string`

        - `user_agent: string`

        - `unauthenticated_email_address: optional string or null`

          format: email

      - `AnthropicActor object`

        - `type: optional "anthropic_actor"`

          default: anthropic_actor

        - `email_address: optional string or null`

          format: email

      - `SystemActor object`

        Automated background processing performed by Anthropic systems, acting
        without a user or customer credential.

        - `type: optional "system_actor"`

          default: system_actor

        - `service: optional string or null`

          Name of the automated process that performed the action, when known.

      - `AgentActor object`

        An agent acting under its own identity rather than a user's.

        - `type: optional "agent_actor"`

          default: agent_actor

        - `agent_id: string`

          The agent's ID, such as "cagt_01HX...".

      - `AdminAPIKeyActor object`

        - `type: optional "admin_api_key_actor"`

          default: admin_api_key_actor

        - `admin_api_key_id: string`

        - `ip_address: string`

        - `user_agent: string`

      - `ServiceAccountActor object`

        - `type: optional "service_account_actor"`

          default: service_account_actor

        - `ip_address: string`

        - `service_account_id: string`

        - `user_agent: string`

      - `ScimDirectorySyncActor object`

        - `type: optional "scim_directory_sync_actor"`

          default: scim_directory_sync_actor

        - `directory_id: string`

        - `workos_event_id: string`

        - `idp_connection_type: optional string or null`

      - `FederatedIdentityActor object`

        A federated external workload authenticated via a verified OIDC token.

        Carries the verified issuer, subject, and audience claims from the
        presented JWT.

        - `type: optional "federated_identity_actor"`

          default: federated_identity_actor

        - `issuer: string`

        - `subject: string`

        - `audience: optional array of string`

        - `ip_address: optional string or null`

        - `user_agent: optional string or null`

      - `FederatedActor object`

        An external identity asserted by a trusted provider (a cloud-provider
        gateway or a customer-registered federation issuer), acting without an
        Anthropic-provisioned account or service account.

        - `type: optional "federated_actor"`

          default: federated_actor

        - `provider: Aws or Azure or Gcp or Oidc`

          - `Aws object`

            Asserting party: the AWS account the organization is bound to.

            - `type: optional "aws"`

              default: aws

            - `account_id: string`

            - `signed_principal: string`

              The AWS-signed ARN of the IAM principal that requested the token.

          - `Azure object`

            Asserting party: the Azure subscription the organization is bound to.

            - `type: optional "azure"`

              default: azure

            - `subscription_id: string`

          - `Gcp object`

            Asserting party: the GCP project the organization is bound to.

            - `type: optional "gcp"`

              default: gcp

            - `project_number: string`

          - `Oidc object`

            Asserting party: a customer-registered OIDC federation issuer.

            - `type: optional "oidc"`

              default: oidc

            - `issuer: optional string or null`

              The federation issuer's URL. Null when the presented credential failed verification.

        - `ip_address: optional string or null`

        - `subject: optional string or null`

          The provider's verified identifier for the caller; its form depends on the provider.

        - `user_agent: optional string or null`

      - `AttestedDeviceActor object`

        An attested mobile device authenticated via Apple App Attest.

        - `type: optional "attested_device_actor"`

          default: attested_device_actor

        - `external_client_id: string`

        - `kid_hash: string`

        - `ip_address: optional string or null`

        - `user_agent: optional string or null`

    - `added_count: number`

      Number of values added to the list.

    - `archived_count: number`

      Number of values archived from the list.

    - `claude_project_tag_key_id: string`

      Tagged ID of the tag key whose list changed, e.g. "tkey_01Ab...".

    - `unarchived_count: number`

      Number of archived values put back on the list.

    - `id: optional string`

      Unique identifier for the activity, e.g. `activity_abcd1234`.

    - `created_at: optional string`

      When this activity occurred.

      format: date-time

    - `organization_id: optional string or null`

      ID of the organization this activity is associated with.

    - `organization_uuid: optional string or null`

      Organization UUID where the activity occurred. Null when the activity is not tied to an organization (for example, login and logout events or calls to the Compliance API).
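
    The three counts can be combined into the net change in a key's list of active values. This is a minimal sketch. The type name, the `netValueChangeByKey` helper, and the sample IDs are hypothetical.

    ```typescript
    // Hypothetical type holding only the fields this sketch reads.
    interface TagKeyValuesUpdated {
      claude_project_tag_key_id: string;
      added_count: number;
      archived_count: number;
      unarchived_count: number;
    }

    // Hypothetical helper: sums the net change in active values per tag key.
    function netValueChangeByKey(
      activities: TagKeyValuesUpdated[],
    ): Map<string, number> {
      const totals = new Map<string, number>();
      for (const activity of activities) {
        const delta =
          activity.added_count +
          activity.unarchived_count -
          activity.archived_count;
        const keyId = activity.claude_project_tag_key_id;
        totals.set(keyId, (totals.get(keyId) ?? 0) + delta);
      }
      return totals;
    }

    // Sample IDs are placeholders, not the real tagged ID format.
    const netChange = netValueChangeByKey([
      { claude_project_tag_key_id: "key_a", added_count: 3, archived_count: 1, unarchived_count: 0 },
      { claude_project_tag_key_id: "key_a", added_count: 0, archived_count: 0, unarchived_count: 1 },
    ]).get("key_a"); // 3
    ```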

  - `ClaudeProjectTagsUpdated object`

    The tags on a Claude project were changed: a value was set or changed for some tag keys, or removed for others.

    - `type: optional "claude_project_tags_updated"`

      default: claude_project_tags_updated

    - `actor: APIActor or UserActor or UnauthenticatedUserActor or 9 more`

      - `APIActor object`

        - `type: optional "api_actor"`

          default: api_actor

        - `api_key_id: string`

        - `ip_address: string`

        - `user_agent: string`

      - `UserActor object`

        - `type: optional "user_actor"`

          default: user_actor

        - `email_address: string`

          format: email

        - `ip_address: string`

        - `user_agent: string`

        - `user_id: string`

      - `UnauthenticatedUserActor object`

        - `type: optional "unauthenticated_user_actor"`

          default: unauthenticated_user_actor

        - `ip_address: string`

        - `user_agent: string`

        - `unauthenticated_email_address: optional string or null`

          format: email

      - `AnthropicActor object`

        - `type: optional "anthropic_actor"`

          default: anthropic_actor

        - `email_address: optional string or null`

          format: email

      - `SystemActor object`

        Automated background processing performed by Anthropic systems, acting
        without a user or customer credential.

        - `type: optional "system_actor"`

          default: system_actor

        - `service: optional string or null`

          Name of the automated process that performed the action, when known.

      - `AgentActor object`

        An agent acting under its own identity rather than a user's.

        - `type: optional "agent_actor"`

          default: agent_actor

        - `agent_id: string`

          The agent's ID, such as "cagt_01HX...".

      - `AdminAPIKeyActor object`

        - `type: optional "admin_api_key_actor"`

          default: admin_api_key_actor

        - `admin_api_key_id: string`

        - `ip_address: string`

        - `user_agent: string`

      - `ServiceAccountActor object`

        - `type: optional "service_account_actor"`

          default: service_account_actor

        - `ip_address: string`

        - `service_account_id: string`

        - `user_agent: string`

      - `ScimDirectorySyncActor object`

        - `type: optional "scim_directory_sync_actor"`

          default: scim_directory_sync_actor

        - `directory_id: string`

        - `workos_event_id: string`

        - `idp_connection_type: optional string or null`

      - `FederatedIdentityActor object`

        A federated external workload authenticated via a verified OIDC token.

        Carries the verified issuer, subject, and audience claims from the
        presented JWT.

        - `type: optional "federated_identity_actor"`

          default: federated_identity_actor

        - `issuer: string`

        - `subject: string`

        - `audience: optional array of string`

        - `ip_address: optional string or null`

        - `user_agent: optional string or null`

      - `FederatedActor object`

        An external identity asserted by a trusted provider (a cloud-provider
        gateway or a customer-registered federation issuer), acting without an
        Anthropic-provisioned account or service account.

        - `type: optional "federated_actor"`

          default: federated_actor

        - `provider: Aws or Azure or Gcp or Oidc`

          - `Aws object`

            Asserting party: the AWS account the organization is bound to.

            - `type: optional "aws"`

              default: aws

            - `account_id: string`

            - `signed_principal: string`

              The AWS-signed ARN of the IAM principal that requested the token.

          - `Azure object`

            Asserting party: the Azure subscription the organization is bound to.

            - `type: optional "azure"`

              default: azure

            - `subscription_id: string`

          - `Gcp object`

            Asserting party: the GCP project the organization is bound to.

            - `type: optional "gcp"`

              default: gcp

            - `project_number: string`

          - `Oidc object`

            Asserting party: a customer-registered OIDC federation issuer.

            - `type: optional "oidc"`

              default: oidc

            - `issuer: optional string or null`

              The federation issuer's URL. Null when the presented credential failed verification.

        - `ip_address: optional string or null`

        - `subject: optional string or null`

          The provider's verified identifier for the caller; its form depends on the provider.

        - `user_agent: optional string or null`

      - `AttestedDeviceActor object`

        An attested mobile device authenticated via Apple App Attest.

        - `type: optional "attested_device_actor"`

          default: attested_device_actor

        - `external_client_id: string`

        - `kid_hash: string`

        - `ip_address: optional string or null`

        - `user_agent: optional string or null`

    - `claude_project_id: string`

      Tagged ID of the project.

    - `id: optional string`

      Unique identifier for the activity, e.g. `activity_abcd1234`.

    - `created_at: optional string`

      When this activity occurred.

      format: date-time

    - `organization_id: optional string or null`

      ID of the organization this activity is associated with.

    - `organization_uuid: optional string or null`

      UUID of the organization where the activity occurred. Null when the activity is not tied to an organization (for example, login and logout events or calls to the Compliance API).

    - `removed_claude_project_tag_key_ids: optional array of string`

      Tagged IDs of the tag keys whose value was removed from the project.

    - `set_claude_project_tag_key_ids: optional array of string`

      Tagged IDs of the tag keys whose value on the project was set or changed.
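
    The two arrays carry tag key IDs rather than tag values, so they can track which keys hold a value on a project. A minimal sketch, assuming activities are applied oldest first; the `applyTagChange` helper is hypothetical:

    ```typescript
    // Only the fields this sketch reads.
    interface ProjectTagChange {
      claude_project_id: string;
      removed_claude_project_tag_key_ids?: string[];
      set_claude_project_tag_key_ids?: string[];
    }

    // Hypothetical helper. Assumption: changes are applied oldest first.
    function applyTagChange(
      keysByProject: Map<string, Set<string>>,
      change: ProjectTagChange,
    ): void {
      const keys = keysByProject.get(change.claude_project_id) ?? new Set<string>();
      // Both arrays are optional, so treat a missing array as empty.
      for (const keyId of change.removed_claude_project_tag_key_ids ?? []) keys.delete(keyId);
      for (const keyId of change.set_claude_project_tag_key_ids ?? []) keys.add(keyId);
      keysByProject.set(change.claude_project_id, keys);
    }
    ```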

  - `ClaudePublishedArtifactRestored object`

    Anthropic made a published artifact available again after having unpublished it, reversing any `claude_published_artifact_deleted` activity recorded for it.

    - `type: optional "claude_published_artifact_restored"`

      default: claude_published_artifact_restored

    - `actor: APIActor or UserActor or UnauthenticatedUserActor or 9 more`

      - `APIActor object`

        - `type: optional "api_actor"`

          default: api_actor

        - `api_key_id: string`

        - `ip_address: string`

        - `user_agent: string`

      - `UserActor object`

        - `type: optional "user_actor"`

          default: user_actor

        - `email_address: string`

          format: email

        - `ip_address: string`

        - `user_agent: string`

        - `user_id: string`

      - `UnauthenticatedUserActor object`

        - `type: optional "unauthenticated_user_actor"`

          default: unauthenticated_user_actor

        - `ip_address: string`

        - `user_agent: string`

        - `unauthenticated_email_address: optional string or null`

          format: email

      - `AnthropicActor object`

        - `type: optional "anthropic_actor"`

          default: anthropic_actor

        - `email_address: optional string or null`

          format: email

      - `SystemActor object`

        Automated background processing performed by Anthropic systems, acting
        without a user or customer credential.

        - `type: optional "system_actor"`

          default: system_actor

        - `service: optional string or null`

          Name of the automated process that performed the action, when known.

      - `AgentActor object`

        An agent acting under its own identity rather than a user's.

        - `type: optional "agent_actor"`

          default: agent_actor

        - `agent_id: string`

          The agent's ID, such as "cagt_01HX...".

      - `AdminAPIKeyActor object`

        - `type: optional "admin_api_key_actor"`

          default: admin_api_key_actor

        - `admin_api_key_id: string`

        - `ip_address: string`

        - `user_agent: string`

      - `ServiceAccountActor object`

        - `type: optional "service_account_actor"`

          default: service_account_actor

        - `ip_address: string`

        - `service_account_id: string`

        - `user_agent: string`

      - `ScimDirectorySyncActor object`

        - `type: optional "scim_directory_sync_actor"`

          default: scim_directory_sync_actor

        - `directory_id: string`

        - `workos_event_id: string`

        - `idp_connection_type: optional string or null`

      - `FederatedIdentityActor object`

        A federated external workload authenticated via a verified OIDC token.

        Carries the verified issuer, subject, and audience claims from the
        presented JWT.

        - `type: optional "federated_identity_actor"`

          default: federated_identity_actor

        - `issuer: string`

        - `subject: string`

        - `audience: optional array of string`

        - `ip_address: optional string or null`

        - `user_agent: optional string or null`

      - `FederatedActor object`

        An external identity asserted by a trusted provider (a cloud-provider
        gateway or a customer-registered federation issuer), acting without an
        Anthropic-provisioned account or service account.

        - `type: optional "federated_actor"`

          default: federated_actor

        - `provider: Aws or Azure or Gcp or Oidc`

          - `Aws object`

            Asserting party: the AWS account the organization is bound to.

            - `type: optional "aws"`

              default: aws

            - `account_id: string`

            - `signed_principal: string`

              The AWS-signed ARN of the IAM principal that requested the token.

          - `Azure object`

            Asserting party: the Azure subscription the organization is bound to.

            - `type: optional "azure"`

              default: azure

            - `subscription_id: string`

          - `Gcp object`

            Asserting party: the GCP project the organization is bound to.

            - `type: optional "gcp"`

              default: gcp

            - `project_number: string`

          - `Oidc object`

            Asserting party: a customer-registered OIDC federation issuer.

            - `type: optional "oidc"`

              default: oidc

            - `issuer: optional string or null`

              The federation issuer's URL. Null when the presented credential failed verification.

        - `ip_address: optional string or null`

        - `subject: optional string or null`

          The provider's verified identifier for the caller; its form depends on the provider.

        - `user_agent: optional string or null`

      - `AttestedDeviceActor object`

        An attested mobile device authenticated via Apple App Attest.

        - `type: optional "attested_device_actor"`

          default: attested_device_actor

        - `external_client_id: string`

        - `kid_hash: string`

        - `ip_address: optional string or null`

        - `user_agent: optional string or null`
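
      Actor types carry different fields. A minimal sketch that produces one display label per actor; the `actorLabel` helper is hypothetical, and the field for each type is picked for illustration:

      ```typescript
      // Loose view of any actor object.
      type ActorRecord = { type?: string; [field: string]: unknown };

      // The field this sketch shows for each actor type.
      const ACTOR_ID_FIELD: Record<string, string | undefined> = {
        api_actor: "api_key_id",
        user_actor: "user_id",
        unauthenticated_user_actor: "unauthenticated_email_address",
        anthropic_actor: undefined, // its `email_address` is always null
        system_actor: "service",
        agent_actor: "agent_id",
        admin_api_key_actor: "admin_api_key_id",
        service_account_actor: "service_account_id",
        scim_directory_sync_actor: "directory_id",
        federated_identity_actor: "subject",
        federated_actor: "subject",
        attested_device_actor: "external_client_id",
      };

      // Hypothetical helper: returns "<type>:<id>", or only the type when the
      // identifying field is absent or null.
      function actorLabel(actor: ActorRecord): string {
        const kind = actor.type ?? "unknown_actor"; // "unknown_actor" is a local placeholder
        const field = ACTOR_ID_FIELD[kind];
        const value = field === undefined ? undefined : actor[field];
        return typeof value === "string" ? `${kind}:${value}` : kind;
      }
      ```

      The fallback matters because several of these fields, such as `service` and the `subject` of a `federated_actor`, can be null.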

    - `claude_published_artifact_id: string`

      The published artifact's identifier.

    - `id: optional string`

      Unique identifier for the activity, e.g. "activity_abcd1234".

    - `created_at: optional string`

      When this activity occurred.

      format: date-time

    - `organization_id: optional string or null`

      ID of the organization this activity is associated with.

    - `organization_uuid: optional string or null`

      UUID of the organization where the activity occurred. Null when the activity is not tied to an organization (for example, login and logout events or calls to the Compliance API).

  - `ClaudeSecurityAccessTokenCreated object`

    A user created a personal access token for the Claude Security API.

    - `type: optional "claude_security_access_token_created"`

      default: claude_security_access_token_created

    - `actor: APIActor or UserActor or UnauthenticatedUserActor or 9 more`

      - `APIActor object`

        - `type: optional "api_actor"`

          default: api_actor

        - `api_key_id: string`

        - `ip_address: string`

        - `user_agent: string`

      - `UserActor object`

        - `type: optional "user_actor"`

          default: user_actor

        - `email_address: string`

          format: email

        - `ip_address: string`

        - `user_agent: string`

        - `user_id: string`

      - `UnauthenticatedUserActor object`

        - `type: optional "unauthenticated_user_actor"`

          default: unauthenticated_user_actor

        - `ip_address: string`

        - `user_agent: string`

        - `unauthenticated_email_address: optional string or null`

          format: email

      - `AnthropicActor object`

        - `type: optional "anthropic_actor"`

          default: anthropic_actor

        - `email_address: optional string or null`

          format: email

      - `SystemActor object`

        Automated background processing performed by Anthropic systems, acting
        without a user or customer credential.

        - `type: optional "system_actor"`

          default: system_actor

        - `service: optional string or null`

          Name of the automated process that performed the action, when known.

      - `AgentActor object`

        An agent acting under its own identity rather than a user's.

        - `type: optional "agent_actor"`

          default: agent_actor

        - `agent_id: string`

          The agent's ID, such as "cagt_01HX...".

      - `AdminAPIKeyActor object`

        - `type: optional "admin_api_key_actor"`

          default: admin_api_key_actor

        - `admin_api_key_id: string`

        - `ip_address: string`

        - `user_agent: string`

      - `ServiceAccountActor object`

        - `type: optional "service_account_actor"`

          default: service_account_actor

        - `ip_address: string`

        - `service_account_id: string`

        - `user_agent: string`

      - `ScimDirectorySyncActor object`

        - `type: optional "scim_directory_sync_actor"`

          default: scim_directory_sync_actor

        - `directory_id: string`

        - `workos_event_id: string`

        - `idp_connection_type: optional string or null`

      - `FederatedIdentityActor object`

        A federated external workload authenticated via a verified OIDC token.

        Carries the verified issuer, subject, and audience claims from the
        presented JWT.

        - `type: optional "federated_identity_actor"`

          default: federated_identity_actor

        - `issuer: string`

        - `subject: string`

        - `audience: optional array of string`

        - `ip_address: optional string or null`

        - `user_agent: optional string or null`

      - `FederatedActor object`

        An external identity asserted by a trusted provider (a cloud-provider
        gateway or a customer-registered federation issuer), acting without an
        Anthropic-provisioned account or service account.

        - `type: optional "federated_actor"`

          default: federated_actor

        - `provider: Aws or Azure or Gcp or Oidc`

          - `Aws object`

            Asserting party: the AWS account the organization is bound to.

            - `type: optional "aws"`

              default: aws

            - `account_id: string`

            - `signed_principal: string`

              The AWS-signed ARN of the IAM principal that requested the token.

          - `Azure object`

            Asserting party: the Azure subscription the organization is bound to.

            - `type: optional "azure"`

              default: azure

            - `subscription_id: string`

          - `Gcp object`

            Asserting party: the GCP project the organization is bound to.

            - `type: optional "gcp"`

              default: gcp

            - `project_number: string`

          - `Oidc object`

            Asserting party: a customer-registered OIDC federation issuer.

            - `type: optional "oidc"`

              default: oidc

            - `issuer: optional string or null`

              The federation issuer's URL. Null when the presented credential failed verification.

        - `ip_address: optional string or null`

        - `subject: optional string or null`

          The provider's verified identifier for the caller; its form depends on the provider.

        - `user_agent: optional string or null`

      - `AttestedDeviceActor object`

        An attested mobile device authenticated via Apple App Attest.

        - `type: optional "attested_device_actor"`

          default: attested_device_actor

        - `external_client_id: string`

        - `kid_hash: string`

        - `ip_address: optional string or null`

        - `user_agent: optional string or null`

    - `token_id: string`

      Tagged ID of the created token, e.g. "sctk_...". The token itself is never recorded.

    - `id: optional string`

      Unique identifier for the activity, e.g. "activity_abcd1234".

    - `created_at: optional string`

      When this activity occurred.

      format: date-time

    - `expires_at: optional string or null`

      When the token expires.

      format: date-time

    - `organization_id: optional string or null`

      ID of the organization this activity is associated with.

    - `organization_uuid: optional string or null`

      UUID of the organization where the activity occurred. Null when the activity is not tied to an organization (for example, login and logout events or calls to the Compliance API).
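
    The `expires_at` field can be absent or null, so an expiry check needs a third outcome. A minimal sketch, in which the `expiryState` helper and its state names are hypothetical:

    ```typescript
    // Only the fields this sketch reads.
    interface TokenCreated {
      token_id: string;
      expires_at?: string | null;
    }

    // Hypothetical state names.
    type ExpiryState = "expired" | "unexpired" | "no_recorded_expiry";

    // Hypothetical helper: compares the recorded expiry with a reference time.
    function expiryState(activity: TokenCreated, now: Date): ExpiryState {
      // `== null` matches both an absent field and an explicit null.
      if (activity.expires_at == null) return "no_recorded_expiry";
      return Date.parse(activity.expires_at) <= now.getTime() ? "expired" : "unexpired";
    }
    ```

    The sketch reports a missing value as "no recorded expiry" rather than "never expires", because the schema does not define what a null `expires_at` means.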

  - `ClaudeSecurityAccessTokenRevoked object`

    A user revoked one of their personal access tokens for the Claude Security API. Some revocations are not recorded, such as those made outside Claude Security.

    - `type: optional "claude_security_access_token_revoked"`

      default: claude_security_access_token_revoked

    - `actor: APIActor or UserActor or UnauthenticatedUserActor or 9 more`

      - `APIActor object`

        - `type: optional "api_actor"`

          default: api_actor

        - `api_key_id: string`

        - `ip_address: string`

        - `user_agent: string`

      - `UserActor object`

        - `type: optional "user_actor"`

          default: user_actor

        - `email_address: string`

          format: email

        - `ip_address: string`

        - `user_agent: string`

        - `user_id: string`

      - `UnauthenticatedUserActor object`

        - `type: optional "unauthenticated_user_actor"`

          default: unauthenticated_user_actor

        - `ip_address: string`

        - `user_agent: string`

        - `unauthenticated_email_address: optional string or null`

          format: email

      - `AnthropicActor object`

        - `type: optional "anthropic_actor"`

          default: anthropic_actor

        - `email_address: optional string or null`

          format: email

      - `SystemActor object`

        Automated background processing performed by Anthropic systems, acting
        without a user or customer credential.

        - `type: optional "system_actor"`

          default: system_actor

        - `service: optional string or null`

          Name of the automated process that performed the action, when known.

      - `AgentActor object`

        An agent acting under its own identity rather than a user's.

        - `type: optional "agent_actor"`

          default: agent_actor

        - `agent_id: string`

          The agent's ID, such as "cagt_01HX...".

      - `AdminAPIKeyActor object`

        - `type: optional "admin_api_key_actor"`

          default: admin_api_key_actor

        - `admin_api_key_id: string`

        - `ip_address: string`

        - `user_agent: string`

      - `ServiceAccountActor object`

        - `type: optional "service_account_actor"`

          default: service_account_actor

        - `ip_address: string`

        - `service_account_id: string`

        - `user_agent: string`

      - `ScimDirectorySyncActor object`

        - `type: optional "scim_directory_sync_actor"`

          default: scim_directory_sync_actor

        - `directory_id: string`

        - `workos_event_id: string`

        - `idp_connection_type: optional string or null`

      - `FederatedIdentityActor object`

        A federated external workload authenticated via a verified OIDC token.

        Carries the verified issuer, subject, and audience claims from the
        presented JWT.

        - `type: optional "federated_identity_actor"`

          default: federated_identity_actor

        - `issuer: string`

        - `subject: string`

        - `audience: optional array of string`

        - `ip_address: optional string or null`

        - `user_agent: optional string or null`

      - `FederatedActor object`

        An external identity asserted by a trusted provider (a cloud-provider
        gateway or a customer-registered federation issuer), acting without an
        Anthropic-provisioned account or service account.

        - `type: optional "federated_actor"`

          default: federated_actor

        - `provider: Aws or Azure or Gcp or Oidc`

          - `Aws object`

            Asserting party: the AWS account the organization is bound to.

            - `type: optional "aws"`

              default: aws

            - `account_id: string`

            - `signed_principal: string`

              The AWS-signed ARN of the IAM principal that requested the token.

          - `Azure object`

            Asserting party: the Azure subscription the organization is bound to.

            - `type: optional "azure"`

              default: azure

            - `subscription_id: string`

          - `Gcp object`

            Asserting party: the GCP project the organization is bound to.

            - `type: optional "gcp"`

              default: gcp

            - `project_number: string`

          - `Oidc object`

            Asserting party: a customer-registered OIDC federation issuer.

            - `type: optional "oidc"`

              default: oidc

            - `issuer: optional string or null`

              The federation issuer's URL. Null when the presented credential failed verification.

        - `ip_address: optional string or null`

        - `subject: optional string or null`

          The provider's verified identifier for the caller; its form depends on the provider.

        - `user_agent: optional string or null`

      - `AttestedDeviceActor object`

        An attested mobile device authenticated via Apple App Attest.

        - `type: optional "attested_device_actor"`

          default: attested_device_actor

        - `external_client_id: string`

        - `kid_hash: string`

        - `ip_address: optional string or null`

        - `user_agent: optional string or null`

    - `token_id: string`

      Tagged ID of the revoked token, e.g. "sctk_...".

    - `id: optional string`

      Unique identifier for the activity, e.g. "activity_abcd1234".

    - `created_at: optional string`

      When this activity occurred.

      format: date-time

    - `organization_id: optional string or null`

      ID of the organization this activity is associated with.

    - `organization_uuid: optional string or null`

      UUID of the organization where the activity occurred. Null when the activity is not tied to an organization (for example, login and logout events or calls to the Compliance API).
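
    Created and revoked activities both carry `token_id`, so they can be matched to find tokens with no recorded revocation. A minimal sketch; the `tokensWithoutRecordedRevocation` helper is hypothetical:

    ```typescript
    interface TokenActivity {
      // `type` is optional in the schema.
      type?: "claude_security_access_token_created" | "claude_security_access_token_revoked";
      token_id: string;
    }

    // Hypothetical helper: created token IDs with no matching revoked activity.
    function tokensWithoutRecordedRevocation(activities: TokenActivity[]): string[] {
      const revoked = new Set(
        activities
          .filter((a) => a.type === "claude_security_access_token_revoked")
          .map((a) => a.token_id),
      );
      return activities
        .filter((a) => a.type === "claude_security_access_token_created")
        .map((a) => a.token_id)
        .filter((tokenId) => !revoked.has(tokenId));
    }
    ```

    The result is not a list of active tokens: it can include expired tokens and tokens whose revocation was not recorded.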

  - `ClaudeSecurityFindingDeleted object`

    A user permanently deleted a Claude Security finding.

    - `type: optional "claude_security_finding_deleted"`

      default: claude_security_finding_deleted

    - `actor: APIActor or UserActor or UnauthenticatedUserActor or 9 more`

      - `APIActor object`

        - `type: optional "api_actor"`

          default: api_actor

        - `api_key_id: string`

        - `ip_address: string`

        - `user_agent: string`

      - `UserActor object`

        - `type: optional "user_actor"`

          default: user_actor

        - `email_address: string`

          format: email

        - `ip_address: string`

        - `user_agent: string`

        - `user_id: string`

      - `UnauthenticatedUserActor object`

        - `type: optional "unauthenticated_user_actor"`

          default: unauthenticated_user_actor

        - `ip_address: string`

        - `user_agent: string`

        - `unauthenticated_email_address: optional string or null`

          format: email

      - `AnthropicActor object`

        - `type: optional "anthropic_actor"`

          default: anthropic_actor

        - `email_address: optional string or null`

          format: email

      - `SystemActor object`

        Automated background processing performed by Anthropic systems, acting
        without a user or customer credential.

        - `type: optional "system_actor"`

          default: system_actor

        - `service: optional string or null`

          Name of the automated process that performed the action, when known.

      - `AgentActor object`

        An agent acting under its own identity rather than a user's.

        - `type: optional "agent_actor"`

          default: agent_actor

        - `agent_id: string`

          The agent's ID, such as "cagt_01HX...".

      - `AdminAPIKeyActor object`

        - `type: optional "admin_api_key_actor"`

          default: admin_api_key_actor

        - `admin_api_key_id: string`

        - `ip_address: string`

        - `user_agent: string`

      - `ServiceAccountActor object`

        - `type: optional "service_account_actor"`

          default: service_account_actor

        - `ip_address: string`

        - `service_account_id: string`

        - `user_agent: string`

      - `ScimDirectorySyncActor object`

        - `type: optional "scim_directory_sync_actor"`

          default: scim_directory_sync_actor

        - `directory_id: string`

        - `workos_event_id: string`

        - `idp_connection_type: optional string or null`

      - `FederatedIdentityActor object`

        A federated external workload authenticated via a verified OIDC token.

        Carries the verified issuer, subject, and audience claims from the
        presented JWT.

        - `type: optional "federated_identity_actor"`

          default: federated_identity_actor

        - `issuer: string`

        - `subject: string`

        - `audience: optional array of string`

        - `ip_address: optional string or null`

        - `user_agent: optional string or null`

      - `FederatedActor object`

        An external identity asserted by a trusted provider (a cloud-provider
        gateway or a customer-registered federation issuer), acting without an
        Anthropic-provisioned account or service account.

        - `type: optional "federated_actor"`

          default: federated_actor

        - `provider: Aws or Azure or Gcp or Oidc`

          - `Aws object`

            Asserting party: the AWS account the organization is bound to.

            - `type: optional "aws"`

              default: aws

            - `account_id: string`

            - `signed_principal: string`

              The AWS-signed ARN of the IAM principal that requested the token.

          - `Azure object`

            Asserting party: the Azure subscription the organization is bound to.

            - `type: optional "azure"`

              default: azure

            - `subscription_id: string`

          - `Gcp object`

            Asserting party: the GCP project the organization is bound to.

            - `type: optional "gcp"`

              default: gcp

            - `project_number: string`

          - `Oidc object`

            Asserting party: a customer-registered OIDC federation issuer.

            - `type: optional "oidc"`

              default: oidc

            - `issuer: optional string or null`

              The federation issuer's URL. Null when the presented credential failed verification.

        - `ip_address: optional string or null`

        - `subject: optional string or null`

          The provider's verified identifier for the caller; its form depends on the provider.

        - `user_agent: optional string or null`

      - `AttestedDeviceActor object`

        An attested mobile device authenticated via Apple App Attest.

        - `type: optional "attested_device_actor"`

          default: attested_device_actor

        - `external_client_id: string`

        - `kid_hash: string`

        - `ip_address: optional string or null`

        - `user_agent: optional string or null`

    - `finding_id: string`

      ID of the deleted finding, e.g. "find_...".

    - `scan_project_id: string`

      ID of the scan project the finding belonged to, e.g. "spj_...".

    - `id: optional string`

      Unique identifier for the activity, e.g. "activity_abcd1234".

    - `access_via: optional "member" or "organization_admin" or "organization_capability" or 3 more or null`

      How the actor was authorized to make this change. Absent when no project relationship was involved; events recorded before this field was introduced omit it.

      - `"member"`

        An individually added member.

      - `"organization_admin"`

        An administrator of the organization's security scanning.

      - `"organization_capability"`

        One of the organization's all-projects capabilities, such as "Manage all projects", which apply to every project in their workspace.

      - `"organization_share"`

        The project is shared with the actor's organization.

      - `"owner"`

        The scan project's owner.

      - `"unspecified"`

    - `created_at: optional string`

      When this activity occurred.

      format: date-time

    - `organization_id: optional string or null`

      ID of the organization this activity is associated with.

    - `organization_uuid: optional string or null`

      UUID of the organization where the activity occurred. Null when the activity is not tied to an organization (for example, login and logout events or calls to the Compliance API).
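
    When summarizing deletions by `access_via`, a missing value needs its own bucket. A minimal sketch, in which the `countByAccessPath` helper and the `"not_recorded"` bucket name are hypothetical:

    ```typescript
    type AccessVia =
      | "member"
      | "organization_admin"
      | "organization_capability"
      | "organization_share"
      | "owner"
      | "unspecified";

    // Only the fields this sketch reads.
    interface FindingDeleted {
      finding_id: string;
      access_via?: AccessVia | null;
    }

    // Hypothetical helper: number of deletions per authorization path.
    function countByAccessPath(activities: FindingDeleted[]): Map<string, number> {
      const counts = new Map<string, number>();
      for (const activity of activities) {
        // "not_recorded" is a local bucket name, not an API value.
        const bucket = activity.access_via ?? "not_recorded";
        counts.set(bucket, (counts.get(bucket) ?? 0) + 1);
      }
      return counts;
    }
    ```

    That bucket mixes events with no project relationship and events recorded before the field existed; `access_via` alone cannot separate them.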

  - `ClaudeSecurityFindingUpdated object`

    A user or an automated Claude Security process (a `system_actor` whose `service` field names the process) resolved or reopened a Claude Security finding.

    - `type: optional "claude_security_finding_updated"`

      default: claude_security_finding_updated

    - `action: "reopened" or "resolved" or "unspecified"`

      The state change applied to the finding.

      - `"reopened"`

      - `"resolved"`

      - `"unspecified"`

    - `actor: APIActor or UserActor or UnauthenticatedUserActor or 9 more`

      - `APIActor object`

        - `type: optional "api_actor"`

          default: api_actor

        - `api_key_id: string`

        - `ip_address: string`

        - `user_agent: string`

      - `UserActor object`

        - `type: optional "user_actor"`

          default: user_actor

        - `email_address: string`

          format: email

        - `ip_address: string`

        - `user_agent: string`

        - `user_id: string`

      - `UnauthenticatedUserActor object`

        - `type: optional "unauthenticated_user_actor"`

          default: unauthenticated_user_actor

        - `ip_address: string`

        - `user_agent: string`

        - `unauthenticated_email_address: optional string or null`

          format: email

      - `AnthropicActor object`

        - `type: optional "anthropic_actor"`

          default: anthropic_actor

        - `email_address: optional string or null`

          format: email

      - `SystemActor object`

        Automated background processing performed by Anthropic systems, acting
        without a user or customer credential.

        - `type: optional "system_actor"`

          default: system_actor

        - `service: optional string or null`

          Name of the automated process that performed the action, when known.

      - `AgentActor object`

        An agent acting under its own identity rather than a user's.

        - `type: optional "agent_actor"`

          default: agent_actor

        - `agent_id: string`

          The agent's ID, such as "cagt_01HX...".

      - `AdminAPIKeyActor object`

        - `type: optional "admin_api_key_actor"`

          default: admin_api_key_actor

        - `admin_api_key_id: string`

        - `ip_address: string`

        - `user_agent: string`

      - `ServiceAccountActor object`

        - `type: optional "service_account_actor"`

          default: service_account_actor

        - `ip_address: string`

        - `service_account_id: string`

        - `user_agent: string`

      - `ScimDirectorySyncActor object`

        - `type: optional "scim_directory_sync_actor"`

          default: scim_directory_sync_actor

        - `directory_id: string`

        - `workos_event_id: string`

        - `idp_connection_type: optional string or null`

      - `FederatedIdentityActor object`

        A federated external workload authenticated via a verified OIDC token.

        Carries the verified issuer, subject, and audience claims from the
        presented JWT.

        - `type: optional "federated_identity_actor"`

          default: federated_identity_actor

        - `issuer: string`

        - `subject: string`

        - `audience: optional array of string`

        - `ip_address: optional string or null`

        - `user_agent: optional string or null`

      - `FederatedActor object`

        An external identity asserted by a trusted provider (a cloud-provider
        gateway or a customer-registered federation issuer), acting without an
        Anthropic-provisioned account or service account.

        - `type: optional "federated_actor"`

          default: federated_actor

        - `provider: Aws or Azure or Gcp or Oidc`

          - `Aws object`

            Asserting party: the AWS account the organization is bound to.

            - `type: optional "aws"`

              default: aws

            - `account_id: string`

            - `signed_principal: string`

              The AWS-signed ARN of the IAM principal that requested the token.

          - `Azure object`

            Asserting party: the Azure subscription the organization is bound to.

            - `type: optional "azure"`

              default: azure

            - `subscription_id: string`

          - `Gcp object`

            Asserting party: the GCP project the organization is bound to.

            - `type: optional "gcp"`

              default: gcp

            - `project_number: string`

          - `Oidc object`

            Asserting party: a customer-registered OIDC federation issuer.

            - `type: optional "oidc"`

              default: oidc

            - `issuer: optional string or null`

              The federation issuer's URL. Null when the presented credential failed verification.

        - `ip_address: optional string or null`

        - `subject: optional string or null`

          The provider's verified identifier for the caller; its form depends on the provider.

        - `user_agent: optional string or null`

      - `AttestedDeviceActor object`

        An attested mobile device authenticated via Apple App Attest.

        - `type: optional "attested_device_actor"`

          default: attested_device_actor

        - `external_client_id: string`

        - `kid_hash: string`

        - `ip_address: optional string or null`

        - `user_agent: optional string or null`

    - `finding_id: string`

      ID of the finding that was acted on, e.g. "find_...".

    - `scan_project_id: string`

      ID of the scan project the finding belongs to, e.g. "spj_...".

    - `id: optional string`

      Unique identifier for the activity, e.g. "activity_abcd1234".

    - `access_via: optional "member" or "organization_admin" or "organization_capability" or 3 more or null`

      How the actor was authorized to make this change. Absent when the change was made by an automated process, or when no project relationship was involved; events recorded before this field was introduced omit it.

      - `"member"`

        An individually added member.

      - `"organization_admin"`

        An administrator of the organization's security scanning.

      - `"organization_capability"`

        One of the organization's all-projects capabilities, such as "Manage all projects", which apply to every project in their workspace.

      - `"organization_share"`

        The project is shared with the actor's organization.

      - `"owner"`

        The scan project's owner.

      - `"unspecified"`

    - `created_at: optional string`

      When this activity occurred.

      format: date-time

    - `organization_id: optional string or null`

      ID of the organization this activity is associated with.

    - `organization_uuid: optional string or null`

      UUID of the organization where the activity occurred. Null when the activity is not tied to an organization (for example, login and logout events or calls to the Compliance API).

    - `resolution_reason: optional string or null`

      The categorized reason the finding was resolved: "false_positive", "accepted_risk", "fixed", "duplicate", or "other". Set only when the action is "resolved".
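
    `access_via` can be missing for more than one reason, so a consumer should not read meaning into its absence. The following minimal sketch shows one way to turn a finding activity into an audit-log line. The field names come from this schema; `FindingActivity`, `summarizeFinding`, and the output format are hypothetical.

    ```typescript
    // Values listed for `access_via` in the schema.
    type AccessVia =
      | "member"
      | "organization_admin"
      | "organization_capability"
      | "organization_share"
      | "owner"
      | "unspecified";

    // Hypothetical type: only the fields this sketch reads.
    interface FindingActivity {
      finding_id: string;
      scan_project_id: string;
      access_via?: AccessVia | null;
      resolution_reason?: string | null;
    }

    // Hypothetical helper: builds one audit-log line per activity.
    function summarizeFinding(activity: FindingActivity): string {
      // A missing value could mean an automated process, no project
      // relationship, or an older event, so use a neutral label.
      const access = activity.access_via ?? "not_recorded";
      const parts = [activity.scan_project_id, activity.finding_id, `access=${access}`];

      // Present only for resolved findings.
      if (activity.resolution_reason) {
        parts.push(`reason=${activity.resolution_reason}`);
      }
      return parts.join(" ");
    }
    ```

    The sketch keeps a missing `access_via` distinct from the explicit `"unspecified"` value, because the schema lists them separately.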

  - `ClaudeSecurityKnowledgeDocumentCreated object`

    A knowledge document was created in a Claude Security scan project.

    - `type: optional "claude_security_knowledge_document_created"`

      default: claude_security_knowledge_document_created

    - `actor: APIActor or UserActor or UnauthenticatedUserActor or 9 more`

      - `APIActor object`

        - `type: optional "api_actor"`

          default: api_actor

        - `api_key_id: string`

        - `ip_address: string`

        - `user_agent: string`

      - `UserActor object`

        - `type: optional "user_actor"`

          default: user_actor

        - `email_address: string`

          format: email

        - `ip_address: string`

        - `user_agent: string`

        - `user_id: string`

      - `UnauthenticatedUserActor object`

        - `type: optional "unauthenticated_user_actor"`

          default: unauthenticated_user_actor

        - `ip_address: string`

        - `user_agent: string`

        - `unauthenticated_email_address: optional string or null`

          format: email

      - `AnthropicActor object`

        - `type: optional "anthropic_actor"`

          default: anthropic_actor

        - `email_address: optional string or null`

          format: email

      - `SystemActor object`

        Automated background processing performed by Anthropic systems, acting
        without a user or customer credential.

        - `type: optional "system_actor"`

          default: system_actor

        - `service: optional string or null`

          Name of the automated process that performed the action, when known.

      - `AgentActor object`

        An agent acting under its own identity rather than a user's.

        - `type: optional "agent_actor"`

          default: agent_actor

        - `agent_id: string`

          The agent's ID, such as "cagt_01HX...".

      - `AdminAPIKeyActor object`

        - `type: optional "admin_api_key_actor"`

          default: admin_api_key_actor

        - `admin_api_key_id: string`

        - `ip_address: string`

        - `user_agent: string`

      - `ServiceAccountActor object`

        - `type: optional "service_account_actor"`

          default: service_account_actor

        - `ip_address: string`

        - `service_account_id: string`

        - `user_agent: string`

      - `ScimDirectorySyncActor object`

        - `type: optional "scim_directory_sync_actor"`

          default: scim_directory_sync_actor

        - `directory_id: string`

        - `workos_event_id: string`

        - `idp_connection_type: optional string or null`

      - `FederatedIdentityActor object`

        A federated external workload authenticated via a verified OIDC token.

        Carries the verified issuer, subject, and audience claims from the
        presented JWT.

        - `type: optional "federated_identity_actor"`

          default: federated_identity_actor

        - `issuer: string`

        - `subject: string`

        - `audience: optional array of string`

        - `ip_address: optional string or null`

        - `user_agent: optional string or null`

      - `FederatedActor object`

        An external identity asserted by a trusted provider — a cloud-provider
        gateway or a customer-registered federation issuer — acting without an
        Anthropic-provisioned account or service account.

        - `type: optional "federated_actor"`

          default: federated_actor

        - `provider: Aws or Azure or Gcp or Oidc`

          - `Aws object`

            Asserting party: the AWS account the organization is bound to.

            - `type: optional "aws"`

              default: aws

            - `account_id: string`

            - `signed_principal: string`

              The AWS-signed ARN of the IAM principal that requested the token.

          - `Azure object`

            Asserting party: the Azure subscription the organization is bound to.

            - `type: optional "azure"`

              default: azure

            - `subscription_id: string`

          - `Gcp object`

            Asserting party: the GCP project the organization is bound to.

            - `type: optional "gcp"`

              default: gcp

            - `project_number: string`

          - `Oidc object`

            Asserting party: a customer-registered OIDC federation issuer.

            - `type: optional "oidc"`

              default: oidc

            - `issuer: optional string or null`

              The federation issuer's URL. Null when the presented credential failed verification.

        - `ip_address: optional string or null`

        - `subject: optional string or null`

          The provider's verified identifier for the caller; its form depends on the provider.

        - `user_agent: optional string or null`

      - `AttestedDeviceActor object`

        An attested mobile device authenticated via Apple App Attest.

        - `type: optional "attested_device_actor"`

          default: attested_device_actor

        - `external_client_id: string`

        - `kid_hash: string`

        - `ip_address: optional string or null`

        - `user_agent: optional string or null`

    - `memory_id: string`

      The memory ID of the knowledge document that was created, e.g. "mem_...".

    - `scan_project_id: string`

      The scan project the document belongs to, e.g. "spj_...".

    - `workspace_id: string`

      The workspace the scan project belongs to, e.g. "wrkspc_...".

    - `id: optional string`

      Unique identifier for the activity, e.g. "activity_abcd1234".

    - `access_via: optional "member" or "organization_admin" or "organization_capability" or 3 more or null`

      How the actor was authorized to make this change: "owner" (the scan project's owner), "member" (an individually added member), "organization_share" (the project is shared with the actor's organization), "organization_admin" (an administrator of the organization's security scanning), or "organization_capability" (one of the organization's all-projects capabilities, such as "Manage all projects", which apply to every project in their workspace). Absent when no project relationship was involved. Events recorded before this field was introduced also omit it.

      - `"member"`

      - `"organization_admin"`

      - `"organization_capability"`

      - `"organization_share"`

      - `"owner"`

      - `"unspecified"`

    - `created_at: optional string`

      When this activity occurred.

      format: date-time

    - `memory_version_id: optional string or null`

      The version of the document this change produced, e.g. "memver_...". Links this event to the document's version history. Absent in the rare case that no version identifier is available for the change.

    - `organization_id: optional string or null`

      ID of the organization this activity is associated with.

    - `organization_uuid: optional string or null`

      Organization UUID where the activity occurred. Null when the activity is not tied to an organization (for example, login and logout events or calls to the Compliance API).
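
    The `actor` field is a union of twelve shapes, each identified by its `type` value. The sketch below picks one display identifier per shape by switching on `type`, which the schema marks optional with a default; `Actor`, `actorLabel`, and the choice of identifying field are hypothetical.

    ```typescript
    // Hypothetical type: each variant lists only the fields read below.
    type Actor =
      | { type?: "api_actor"; api_key_id: string }
      | { type?: "user_actor"; email_address: string }
      | { type?: "unauthenticated_user_actor"; unauthenticated_email_address?: string | null }
      | { type?: "anthropic_actor"; email_address?: string | null }
      | { type?: "system_actor"; service?: string | null }
      | { type?: "agent_actor"; agent_id: string }
      | { type?: "admin_api_key_actor"; admin_api_key_id: string }
      | { type?: "service_account_actor"; service_account_id: string }
      | { type?: "scim_directory_sync_actor"; directory_id: string }
      | { type?: "federated_identity_actor"; issuer: string; subject: string }
      | {
          type?: "federated_actor";
          provider: { type?: "aws" | "azure" | "gcp" | "oidc" };
          subject?: string | null;
        }
      | { type?: "attested_device_actor"; external_client_id: string };

    // Hypothetical helper: returns a short label for an actor, falling back
    // to a placeholder when the identifying field is optional and missing.
    function actorLabel(actor: Actor): string {
      switch (actor.type) {
        case "api_actor":
          return actor.api_key_id;
        case "user_actor":
          return actor.email_address;
        case "unauthenticated_user_actor":
          return actor.unauthenticated_email_address ?? "unauthenticated";
        case "anthropic_actor":
          return actor.email_address ?? "anthropic";
        case "system_actor":
          return actor.service ?? "system";
        case "agent_actor":
          return actor.agent_id;
        case "admin_api_key_actor":
          return actor.admin_api_key_id;
        case "service_account_actor":
          return actor.service_account_id;
        case "scim_directory_sync_actor":
          return actor.directory_id;
        case "federated_identity_actor":
          // A subject is only meaningful together with its issuer.
          return `${actor.issuer} ${actor.subject}`;
        case "federated_actor":
          // The form of `subject` depends on the provider, so include both.
          return `${actor.provider.type ?? "provider"}:${actor.subject ?? "unknown"}`;
        case "attested_device_actor":
          return actor.external_client_id;
        default:
          // Covers a missing or unrecognized `type` at run time.
          return "unknown actor";
      }
    }
    ```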

  - `ClaudeSecurityKnowledgeDocumentDeleted object`

    A knowledge document was deleted from a Claude Security scan project.

    - `type: optional "claude_security_knowledge_document_deleted"`

      default: claude_security_knowledge_document_deleted

    - `actor: APIActor or UserActor or UnauthenticatedUserActor or 9 more`

      - `APIActor object`

        - `type: optional "api_actor"`

          default: api_actor

        - `api_key_id: string`

        - `ip_address: string`

        - `user_agent: string`

      - `UserActor object`

        - `type: optional "user_actor"`

          default: user_actor

        - `email_address: string`

          format: email

        - `ip_address: string`

        - `user_agent: string`

        - `user_id: string`

      - `UnauthenticatedUserActor object`

        - `type: optional "unauthenticated_user_actor"`

          default: unauthenticated_user_actor

        - `ip_address: string`

        - `user_agent: string`

        - `unauthenticated_email_address: optional string or null`

          format: email

      - `AnthropicActor object`

        - `type: optional "anthropic_actor"`

          default: anthropic_actor

        - `email_address: optional string or null`

          format: email

      - `SystemActor object`

        Automated background processing performed by Anthropic systems, acting
        without a user or customer credential.

        - `type: optional "system_actor"`

          default: system_actor

        - `service: optional string or null`

          Name of the automated process that performed the action, when known.

      - `AgentActor object`

        An agent acting under its own identity rather than a user's.

        - `type: optional "agent_actor"`

          default: agent_actor

        - `agent_id: string`

          The agent's ID, such as "cagt_01HX...".

      - `AdminAPIKeyActor object`

        - `type: optional "admin_api_key_actor"`

          default: admin_api_key_actor

        - `admin_api_key_id: string`

        - `ip_address: string`

        - `user_agent: string`

      - `ServiceAccountActor object`

        - `type: optional "service_account_actor"`

          default: service_account_actor

        - `ip_address: string`

        - `service_account_id: string`

        - `user_agent: string`

      - `ScimDirectorySyncActor object`

        - `type: optional "scim_directory_sync_actor"`

          default: scim_directory_sync_actor

        - `directory_id: string`

        - `workos_event_id: string`

        - `idp_connection_type: optional string or null`

      - `FederatedIdentityActor object`

        A federated external workload authenticated via a verified OIDC token.

        Carries the verified issuer, subject, and audience claims from the
        presented JWT.

        - `type: optional "federated_identity_actor"`

          default: federated_identity_actor

        - `issuer: string`

        - `subject: string`

        - `audience: optional array of string`

        - `ip_address: optional string or null`

        - `user_agent: optional string or null`

      - `FederatedActor object`

        An external identity asserted by a trusted provider — a cloud-provider
        gateway or a customer-registered federation issuer — acting without an
        Anthropic-provisioned account or service account.

        - `type: optional "federated_actor"`

          default: federated_actor

        - `provider: Aws or Azure or Gcp or Oidc`

          - `Aws object`

            Asserting party: the AWS account the organization is bound to.

            - `type: optional "aws"`

              default: aws

            - `account_id: string`

            - `signed_principal: string`

              The AWS-signed ARN of the IAM principal that requested the token.

          - `Azure object`

            Asserting party: the Azure subscription the organization is bound to.

            - `type: optional "azure"`

              default: azure

            - `subscription_id: string`

          - `Gcp object`

            Asserting party: the GCP project the organization is bound to.

            - `type: optional "gcp"`

              default: gcp

            - `project_number: string`

          - `Oidc object`

            Asserting party: a customer-registered OIDC federation issuer.

            - `type: optional "oidc"`

              default: oidc

            - `issuer: optional string or null`

              The federation issuer's URL. Null when the presented credential failed verification.

        - `ip_address: optional string or null`

        - `subject: optional string or null`

          The provider's verified identifier for the caller; its form depends on the provider.

        - `user_agent: optional string or null`

      - `AttestedDeviceActor object`

        An attested mobile device authenticated via Apple App Attest.

        - `type: optional "attested_device_actor"`

          default: attested_device_actor

        - `external_client_id: string`

        - `kid_hash: string`

        - `ip_address: optional string or null`

        - `user_agent: optional string or null`

    - `memory_id: string`

      The memory ID of the knowledge document that was deleted, e.g. "mem_...". An empty string when the deletion did not return the document's ID.

    - `scan_project_id: string`

      The scan project the document belonged to, e.g. "spj_...".

    - `workspace_id: string`

      The workspace the scan project belongs to, e.g. "wrkspc_...".

    - `id: optional string`

      Unique identifier for the activity, e.g. "activity_abcd1234".

    - `access_via: optional "member" or "organization_admin" or "organization_capability" or 3 more or null`

      How the actor was authorized to make this change: "owner" (the scan project's owner), "member" (an individually added member), "organization_share" (the project is shared with the actor's organization), "organization_admin" (an administrator of the organization's security scanning), or "organization_capability" (one of the organization's all-projects capabilities, such as "Manage all projects", which apply to every project in their workspace). Absent when no project relationship was involved.

      - `"member"`

      - `"organization_admin"`

      - `"organization_capability"`

      - `"organization_share"`

      - `"owner"`

      - `"unspecified"`

    - `created_at: optional string`

      When this activity occurred.

      format: date-time

    - `organization_id: optional string or null`

      ID of the organization this activity is associated with.

    - `organization_uuid: optional string or null`

      Organization UUID where the activity occurred. Null when the activity is not tied to an organization (for example, login and logout events or calls to the Compliance API).

    - `previous_memory_version_id: optional string or null`

      The version that was current when the document was deleted, e.g. "memver_...". Links this event to the document's version history. Absent when it could not be confirmed which version was deleted.
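
    A deletion event marks unknown values in two ways: `memory_id` is required but can be empty, while `previous_memory_version_id` can be absent or null. A minimal sketch that maps both cases to `null`, so an empty ID is not mistaken for a real document; `DocumentDeleted`, `DeletionRecord`, and `normalizeDeletion` are hypothetical names.

    ```typescript
    // Hypothetical type: only the fields this sketch reads.
    interface DocumentDeleted {
      memory_id: string;
      scan_project_id: string;
      previous_memory_version_id?: string | null;
    }

    // Hypothetical normalized shape: `null` always means "unknown".
    interface DeletionRecord {
      scanProjectId: string;
      memoryId: string | null;
      lastVersionId: string | null;
    }

    function normalizeDeletion(activity: DocumentDeleted): DeletionRecord {
      return {
        scanProjectId: activity.scan_project_id,
        // Empty when the deletion did not return the document's ID.
        memoryId: activity.memory_id === "" ? null : activity.memory_id,
        // Absent or null when the deleted version could not be confirmed.
        lastVersionId: activity.previous_memory_version_id ?? null,
      };
    }
    ```

    Without this step, grouping events by `memory_id` would merge every deletion that has an empty ID into a single group.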

  - `ClaudeSecurityKnowledgeDocumentUpdated object`

    A Claude Security scan project's knowledge document, such as its threat model, was changed.

    - `type: optional "claude_security_knowledge_document_updated"`

      default: claude_security_knowledge_document_updated

    - `actor: APIActor or UserActor or UnauthenticatedUserActor or 9 more`

      - `APIActor object`

        - `type: optional "api_actor"`

          default: api_actor

        - `api_key_id: string`

        - `ip_address: string`

        - `user_agent: string`

      - `UserActor object`

        - `type: optional "user_actor"`

          default: user_actor

        - `email_address: string`

          format: email

        - `ip_address: string`

        - `user_agent: string`

        - `user_id: string`

      - `UnauthenticatedUserActor object`

        - `type: optional "unauthenticated_user_actor"`

          default: unauthenticated_user_actor

        - `ip_address: string`

        - `user_agent: string`

        - `unauthenticated_email_address: optional string or null`

          format: email

      - `AnthropicActor object`

        - `type: optional "anthropic_actor"`

          default: anthropic_actor

        - `email_address: optional string or null`

          format: email

      - `SystemActor object`

        Automated background processing performed by Anthropic systems, acting
        without a user or customer credential.

        - `type: optional "system_actor"`

          default: system_actor

        - `service: optional string or null`

          Name of the automated process that performed the action, when known.

      - `AgentActor object`

        An agent acting under its own identity rather than a user's.

        - `type: optional "agent_actor"`

          default: agent_actor

        - `agent_id: string`

          The agent's ID, such as "cagt_01HX...".

      - `AdminAPIKeyActor object`

        - `type: optional "admin_api_key_actor"`

          default: admin_api_key_actor

        - `admin_api_key_id: string`

        - `ip_address: string`

        - `user_agent: string`

      - `ServiceAccountActor object`

        - `type: optional "service_account_actor"`

          default: service_account_actor

        - `ip_address: string`

        - `service_account_id: string`

        - `user_agent: string`

      - `ScimDirectorySyncActor object`

        - `type: optional "scim_directory_sync_actor"`

          default: scim_directory_sync_actor

        - `directory_id: string`

        - `workos_event_id: string`

        - `idp_connection_type: optional string or null`

      - `FederatedIdentityActor object`

        A federated external workload authenticated via a verified OIDC token.

        Carries the verified issuer, subject, and audience claims from the
        presented JWT.

        - `type: optional "federated_identity_actor"`

          default: federated_identity_actor

        - `issuer: string`

        - `subject: string`

        - `audience: optional array of string`

        - `ip_address: optional string or null`

        - `user_agent: optional string or null`

      - `FederatedActor object`

        An external identity asserted by a trusted provider — a cloud-provider
        gateway or a customer-registered federation issuer — acting without an
        Anthropic-provisioned account or service account.

        - `type: optional "federated_actor"`

          default: federated_actor

        - `provider: Aws or Azure or Gcp or Oidc`

          - `Aws object`

            Asserting party: the AWS account the organization is bound to.

            - `type: optional "aws"`

              default: aws

            - `account_id: string`

            - `signed_principal: string`

              The AWS-signed ARN of the IAM principal that requested the token.

          - `Azure object`

            Asserting party: the Azure subscription the organization is bound to.

            - `type: optional "azure"`

              default: azure

            - `subscription_id: string`

          - `Gcp object`

            Asserting party: the GCP project the organization is bound to.

            - `type: optional "gcp"`

              default: gcp

            - `project_number: string`

          - `Oidc object`

            Asserting party: a customer-registered OIDC federation issuer.

            - `type: optional "oidc"`

              default: oidc

            - `issuer: optional string or null`

              The federation issuer's URL. Null when the presented credential failed verification.

        - `ip_address: optional string or null`

        - `subject: optional string or null`

          The provider's verified identifier for the caller; its form depends on the provider.

        - `user_agent: optional string or null`

      - `AttestedDeviceActor object`

        An attested mobile device authenticated via Apple App Attest.

        - `type: optional "attested_device_actor"`

          default: attested_device_actor

        - `external_client_id: string`

        - `kid_hash: string`

        - `ip_address: optional string or null`

        - `user_agent: optional string or null`

    - `memory_id: string`

      The memory ID of the knowledge document that was changed, e.g. "mem_...".

    - `scan_project_id: string`

      The scan project the document belongs to, e.g. "spj_...".

    - `workspace_id: string`

      The workspace the scan project belongs to, e.g. "wrkspc_...".

    - `id: optional string`

      Unique identifier for the activity, e.g. "activity_abcd1234".

    - `access_via: optional "member" or "organization_admin" or "organization_capability" or 3 more or null`

      How the actor was authorized to make this change: "owner" (the scan project's owner), "member" (an individually added member), "organization_share" (the project is shared with the actor's organization), "organization_admin" (an administrator of the organization's security scanning), or "organization_capability" (one of the organization's all-projects capabilities, such as "Manage all projects", which apply to every project in their workspace). Absent when no project relationship was involved. Events recorded before this field was introduced also omit it.

      - `"member"`

      - `"organization_admin"`

      - `"organization_capability"`

      - `"organization_share"`

      - `"owner"`

      - `"unspecified"`

    - `created_at: optional string`

      When this activity occurred.

      format: date-time

    - `memory_version_id: optional string or null`

      The version of the document this change produced, e.g. "memver_...". Links this event to the document's version history. Absent in the rare case that no version identifier is available for the change.

    - `organization_id: optional string or null`

      ID of the organization this activity is associated with.

    - `organization_uuid: optional string or null`

      Organization UUID where the activity occurred. Null when the activity is not tied to an organization (for example, login and logout events or calls to the Compliance API).

    - `updated_fields: optional array of string`

      The parts of the document that were changed: "content" (its text), "name", or both. Absent or empty on events that did not record which parts were changed.
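
    An absent or empty `updated_fields` means the changed parts were not recorded, not that nothing changed. One way to respect that is a three-valued check, sketched here with the hypothetical names `DocumentUpdated` and `contentChanged`.

    ```typescript
    // Hypothetical type: only the field this sketch reads.
    interface DocumentUpdated {
      updated_fields?: string[];
    }

    // Hypothetical helper: reports whether the document's text changed.
    function contentChanged(activity: DocumentUpdated): "yes" | "no" | "unknown" {
      const fields = activity.updated_fields ?? [];
      if (fields.length === 0) {
        // The event did not record which parts were changed.
        return "unknown";
      }
      return fields.includes("content") ? "yes" : "no";
    }
    ```

    A review workflow that must not miss text changes might treat `"unknown"` the same as `"yes"`.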

  - `ClaudeSecurityKnowledgeDocumentVersionRestored object`

    An earlier version of a Claude Security scan project's knowledge document, such as its threat model, was written back as the document's newest version.

    - `type: optional "claude_security_knowledge_document_version_restored"`

      default: claude_security_knowledge_document_version_restored

    - `actor: APIActor or UserActor or UnauthenticatedUserActor or 9 more`

      - `APIActor object`

        - `type: optional "api_actor"`

          default: api_actor

        - `api_key_id: string`

        - `ip_address: string`

        - `user_agent: string`

      - `UserActor object`

        - `type: optional "user_actor"`

          default: user_actor

        - `email_address: string`

          format: email

        - `ip_address: string`

        - `user_agent: string`

        - `user_id: string`

      - `UnauthenticatedUserActor object`

        - `type: optional "unauthenticated_user_actor"`

          default: unauthenticated_user_actor

        - `ip_address: string`

        - `user_agent: string`

        - `unauthenticated_email_address: optional string or null`

          format: email

      - `AnthropicActor object`

        - `type: optional "anthropic_actor"`

          default: anthropic_actor

        - `email_address: optional string or null`

          format: email

      - `SystemActor object`

        Automated background processing performed by Anthropic systems, acting
        without a user or customer credential.

        - `type: optional "system_actor"`

          default: system_actor

        - `service: optional string or null`

          Name of the automated process that performed the action, when known.

      - `AgentActor object`

        An agent acting under its own identity rather than a user's.

        - `type: optional "agent_actor"`

          default: agent_actor

        - `agent_id: string`

          The agent's ID, such as "cagt_01HX...".

      - `AdminAPIKeyActor object`

        - `type: optional "admin_api_key_actor"`

          default: admin_api_key_actor

        - `admin_api_key_id: string`

        - `ip_address: string`

        - `user_agent: string`

      - `ServiceAccountActor object`

        - `type: optional "service_account_actor"`

          default: service_account_actor

        - `ip_address: string`

        - `service_account_id: string`

        - `user_agent: string`

      - `ScimDirectorySyncActor object`

        - `type: optional "scim_directory_sync_actor"`

          default: scim_directory_sync_actor

        - `directory_id: string`

        - `workos_event_id: string`

        - `idp_connection_type: optional string or null`

      - `FederatedIdentityActor object`

        A federated external workload authenticated via a verified OIDC token.

        Carries the verified issuer, subject, and audience claims from the
        presented JWT.

        - `type: optional "federated_identity_actor"`

          default: federated_identity_actor

        - `issuer: string`

        - `subject: string`

        - `audience: optional array of string`

        - `ip_address: optional string or null`

        - `user_agent: optional string or null`

      - `FederatedActor object`

        An external identity asserted by a trusted provider — a cloud-provider
        gateway or a customer-registered federation issuer — acting without an
        Anthropic-provisioned account or service account.

        - `type: optional "federated_actor"`

          default: federated_actor

        - `provider: Aws or Azure or Gcp or Oidc`

          - `Aws object`

            Asserting party: the AWS account the organization is bound to.

            - `type: optional "aws"`

              default: aws

            - `account_id: string`

            - `signed_principal: string`

              The AWS-signed ARN of the IAM principal that requested the token.

          - `Azure object`

            Asserting party: the Azure subscription the organization is bound to.

            - `type: optional "azure"`

              default: azure

            - `subscription_id: string`

          - `Gcp object`

            Asserting party: the GCP project the organization is bound to.

            - `type: optional "gcp"`

              default: gcp

            - `project_number: string`

          - `Oidc object`

            Asserting party: a customer-registered OIDC federation issuer.

            - `type: optional "oidc"`

              default: oidc

            - `issuer: optional string or null`

              The federation issuer's URL. Null when the presented credential failed verification.

        - `ip_address: optional string or null`

        - `subject: optional string or null`

          The provider's verified identifier for the caller; its form depends on the provider.

        - `user_agent: optional string or null`

      - `AttestedDeviceActor object`

        An attested mobile device authenticated via Apple App Attest.

        - `type: optional "attested_device_actor"`

          default: attested_device_actor

        - `external_client_id: string`

        - `kid_hash: string`

        - `ip_address: optional string or null`

        - `user_agent: optional string or null`

    - `memory_id: string`

      The memory ID of the knowledge document that was restored, e.g. "mem_...".

    - `restored_from_memory_version_id: string`

      The earlier version whose text was written back, e.g. "memver_...".

    - `scan_project_id: string`

      The scan project the document belongs to, e.g. "spj_...".

    - `workspace_id: string`

      The workspace the scan project belongs to, e.g. "wrkspc_...".

    - `id: optional string`

      Unique identifier for the activity, e.g. "activity_abcd1234".

    - `access_via: optional "member" or "organization_admin" or "organization_capability" or 3 more or null`

      How the actor was authorized to make this change: "owner" (the scan project's owner), "member" (an individually added member), "organization_share" (the project is shared with the actor's organization), "organization_admin" (an administrator of the organization's security scanning), or "organization_capability" (one of the organization's all-projects capabilities, such as "Manage all projects", which apply to every project in their workspace). Absent when no project relationship was involved. Events recorded before this field was introduced also omit it.

      - `"member"`

      - `"organization_admin"`

      - `"organization_capability"`

      - `"organization_share"`

      - `"owner"`

      - `"unspecified"`

    - `created_at: optional string`

      When this activity occurred.

      format: date-time

    - `memory_version_id: optional string or null`

      The new version this restore produced, e.g. "memver_...". Links this event to the document's version history. Absent in the rare case that no version identifier is available for the change.

    - `organization_id: optional string or null`

      ID of the organization this activity is associated with.

    - `organization_uuid: optional string or null`

      Organization UUID where the activity occurred. Null when the activity is not tied to an organization (for example, login and logout events or calls to the Compliance API).
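
    The created, updated, restored, and deleted events share `memory_id`, so they can be combined into a per-document timeline. This sketch orders already-fetched activities by `created_at` and reports the version each one refers to. The schema marks `type` optional with a default; `DocumentActivity`, `versionTimeline`, and the line format are hypothetical.

    ```typescript
    interface Common {
      memory_id: string;
      created_at?: string;
    }

    // Hypothetical type: only the fields this sketch reads.
    type DocumentActivity = Common &
      (
        | { type?: "claude_security_knowledge_document_created"; memory_version_id?: string | null }
        | { type?: "claude_security_knowledge_document_updated"; memory_version_id?: string | null }
        | {
            type?: "claude_security_knowledge_document_version_restored";
            restored_from_memory_version_id: string;
            memory_version_id?: string | null;
          }
        | {
            type?: "claude_security_knowledge_document_deleted";
            previous_memory_version_id?: string | null;
          }
      );

    // Activities without `created_at` sort after all dated ones.
    function timestamp(activity: Common): number {
      return activity.created_at ? Date.parse(activity.created_at) : Number.MAX_SAFE_INTEGER;
    }

    // Hypothetical helper: one line per event for a single document, oldest first.
    function versionTimeline(activities: DocumentActivity[], memoryId: string): string[] {
      return activities
        .filter((activity) => activity.memory_id === memoryId)
        .sort((a, b) => timestamp(a) - timestamp(b))
        .map((activity) => {
          switch (activity.type) {
            case "claude_security_knowledge_document_created":
              return `created ${activity.memory_version_id ?? "?"}`;
            case "claude_security_knowledge_document_updated":
              return `updated ${activity.memory_version_id ?? "?"}`;
            case "claude_security_knowledge_document_version_restored":
              // A restore writes old text back as a new version, so show both IDs.
              return `restored ${activity.restored_from_memory_version_id} as ${
                activity.memory_version_id ?? "?"
              }`;
            case "claude_security_knowledge_document_deleted":
              return `deleted ${activity.previous_memory_version_id ?? "?"}`;
            default:
              // Covers a missing `type`.
              return "unknown event";
          }
        });
    }
    ```

    A deletion event whose `memory_id` is empty cannot be matched to a document this way and does not appear in that document's timeline.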

  - `ClaudeSecurityScanProjectAssetAdded object`

    A repository was added to a Claude Security scan project.

    - `type: optional "claude_security_scan_project_asset_added"`

      default: claude_security_scan_project_asset_added

    - `actor: APIActor or UserActor or UnauthenticatedUserActor or 9 more`

      - `APIActor object`

        - `type: optional "api_actor"`

          default: api_actor

        - `api_key_id: string`

        - `ip_address: string`

        - `user_agent: string`

      - `UserActor object`

        - `type: optional "user_actor"`

          default: user_actor

        - `email_address: string`

          format: email

        - `ip_address: string`

        - `user_agent: string`

        - `user_id: string`

      - `UnauthenticatedUserActor object`

        - `type: optional "unauthenticated_user_actor"`

          default: unauthenticated_user_actor

        - `ip_address: string`

        - `user_agent: string`

        - `unauthenticated_email_address: optional string or null`

          format: email

      - `AnthropicActor object`

        - `type: optional "anthropic_actor"`

          default: anthropic_actor

        - `email_address: optional string or null`

          format: email

      - `SystemActor object`

        Automated background processing performed by Anthropic systems, acting
        without a user or customer credential.

        - `type: optional "system_actor"`

          default: system_actor

        - `service: optional string or null`

          Name of the automated process that performed the action, when known.

      - `AgentActor object`

        An agent acting under its own identity rather than a user's.

        - `type: optional "agent_actor"`

          default: agent_actor

        - `agent_id: string`

          The agent's ID, such as "cagt_01HX...".

      - `AdminAPIKeyActor object`

        - `type: optional "admin_api_key_actor"`

          default: admin_api_key_actor

        - `admin_api_key_id: string`

        - `ip_address: string`

        - `user_agent: string`

      - `ServiceAccountActor object`

        - `type: optional "service_account_actor"`

          default: service_account_actor

        - `ip_address: string`

        - `service_account_id: string`

        - `user_agent: string`

      - `ScimDirectorySyncActor object`

        - `type: optional "scim_directory_sync_actor"`

          default: scim_directory_sync_actor

        - `directory_id: string`

        - `workos_event_id: string`

        - `idp_connection_type: optional string or null`

      - `FederatedIdentityActor object`

        A federated external workload authenticated via a verified OIDC token.

        Carries the verified issuer, subject, and audience claims from the
        presented JWT.

        - `type: optional "federated_identity_actor"`

          default: federated_identity_actor

        - `issuer: string`

        - `subject: string`

        - `audience: optional array of string`

        - `ip_address: optional string or null`

        - `user_agent: optional string or null`

      - `FederatedActor object`

        An external identity asserted by a trusted provider (a cloud-provider
        gateway or a customer-registered federation issuer), acting without an
        Anthropic-provisioned account or service account.

        - `type: optional "federated_actor"`

          default: federated_actor

        - `provider: Aws or Azure or Gcp or Oidc`

          - `Aws object`

            Asserting party: the AWS account the organization is bound to.

            - `type: optional "aws"`

              default: aws

            - `account_id: string`

            - `signed_principal: string`

              The AWS-signed ARN of the IAM principal that requested the token.

          - `Azure object`

            Asserting party: the Azure subscription the organization is bound to.

            - `type: optional "azure"`

              default: azure

            - `subscription_id: string`

          - `Gcp object`

            Asserting party: the GCP project the organization is bound to.

            - `type: optional "gcp"`

              default: gcp

            - `project_number: string`

          - `Oidc object`

            Asserting party: a customer-registered OIDC federation issuer.

            - `type: optional "oidc"`

              default: oidc

            - `issuer: optional string or null`

              The federation issuer's URL. Null when the presented credential failed verification.

        - `ip_address: optional string or null`

        - `subject: optional string or null`

          The provider's verified identifier for the caller; its form depends on the provider.

        - `user_agent: optional string or null`

      - `AttestedDeviceActor object`

        An attested mobile device authenticated via Apple App Attest.

        - `type: optional "attested_device_actor"`

          default: attested_device_actor

        - `external_client_id: string`

        - `kid_hash: string`

        - `ip_address: optional string or null`

        - `user_agent: optional string or null`
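
      Each actor variant identifies the caller through a different field, so a consumer typically branches on `type`. A minimal sketch, assuming `type` is present on the object: the `Actor` type is a hand-written subset of the variants above, and `actorLabel` and its label format are hypothetical.

      ```typescript
      // Assumption: hand-written subset of the actor variants, not an SDK type.
      // `type` is modeled as required so the compiler can narrow on it.
      type Actor =
        | { type: "user_actor"; user_id: string; email_address: string }
        | { type: "system_actor"; service?: string | null }
        | { type: "agent_actor"; agent_id: string }
        | { type: "service_account_actor"; service_account_id: string }
        | { type: "federated_identity_actor"; issuer: string; subject: string };

      // Hypothetical helper: builds a short label from the variant's identifier.
      function actorLabel(actor: Actor): string {
        switch (actor.type) {
          case "user_actor":
            return `user:${actor.user_id}`;
          case "system_actor":
            // `service` can be absent or null when the process is not known.
            return `system:${actor.service ?? "unknown"}`;
          case "agent_actor":
            return `agent:${actor.agent_id}`;
          case "service_account_actor":
            return `service_account:${actor.service_account_id}`;
          case "federated_identity_actor":
            return `federated:${actor.issuer}#${actor.subject}`;
          default:
            // Variants outside this subset fall through to a generic label.
            return "other";
        }
      }
      ```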

    - `asset_id: string`

      The asset ID of the repository, e.g. "asst_...".

    - `scan_project_id: string`

      The scan project the repository was added to, e.g. "spj_...".

    - `workspace_id: string`

      The workspace the scan project belongs to, e.g. "wrkspc_...".

    - `id: optional string`

      Unique identifier for the activity, e.g. "activity_abcd1234".

    - `access_via: optional "member" or "organization_admin" or "organization_capability" or 3 more or null`

      How the actor was authorized to make this change: "owner" (the scan project's owner), "member" (an individually added member), "organization_share" (the project is shared with the actor's organization), "organization_admin" (an administrator of the organization's security scanning), or "organization_capability" (one of the organization's all-projects capabilities, such as "Manage all projects", which apply to every project in their workspace). Absent when no project relationship was involved.

      - `"member"`

      - `"organization_admin"`

      - `"organization_capability"`

      - `"organization_share"`

      - `"owner"`

      - `"unspecified"`

    - `created_at: optional string`

      When this activity occurred.

      format: date-time

    - `organization_id: optional string or null`

      ID of the organization this activity is associated with.

    - `organization_uuid: optional string or null`

      Organization UUID where the activity occurred. Null when the activity is not tied to an organization (for example, login and logout events or calls to the Compliance API).
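
    An absent or null `access_via` is not the same as the value `"unspecified"`, so it can help to keep the two apart when auditing changes. A minimal sketch: the `accessBasis` helper and its four categories are assumptions made for illustration, not part of the API.

    ```typescript
    type AccessVia =
      | "member"
      | "organization_admin"
      | "organization_capability"
      | "organization_share"
      | "owner"
      | "unspecified";

    // Assumption: these categories are a hypothetical grouping, not API values.
    type AccessBasis = "project" | "organization" | "unspecified" | "none";

    // Hypothetical helper: groups `access_via` by where the permission came from.
    function accessBasis(accessVia?: AccessVia | null): AccessBasis {
      // Absent or null: treated here as no project relationship.
      if (accessVia == null) return "none";
      switch (accessVia) {
        case "owner":
        case "member":
        case "organization_share":
          // A relationship with this specific scan project.
          return "project";
        case "organization_admin":
        case "organization_capability":
          // A role or capability that is not tied to one project.
          return "organization";
        default:
          return "unspecified";
      }
    }
    ```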

  - `ClaudeSecurityScanProjectAssetRemoved object`

    A repository was removed from a Claude Security scan project.

    - `type: optional "claude_security_scan_project_asset_removed"`

      default: claude_security_scan_project_asset_removed

    - `actor: APIActor or UserActor or UnauthenticatedUserActor or 9 more`

      - `APIActor object`

        - `type: optional "api_actor"`

          default: api_actor

        - `api_key_id: string`

        - `ip_address: string`

        - `user_agent: string`

      - `UserActor object`

        - `type: optional "user_actor"`

          default: user_actor

        - `email_address: string`

          format: email

        - `ip_address: string`

        - `user_agent: string`

        - `user_id: string`

      - `UnauthenticatedUserActor object`

        - `type: optional "unauthenticated_user_actor"`

          default: unauthenticated_user_actor

        - `ip_address: string`

        - `user_agent: string`

        - `unauthenticated_email_address: optional string or null`

          format: email

      - `AnthropicActor object`

        - `type: optional "anthropic_actor"`

          default: anthropic_actor

        - `email_address: optional string or null`

          format: email

      - `SystemActor object`

        Automated background processing performed by Anthropic systems, acting
        without a user or customer credential.

        - `type: optional "system_actor"`

          default: system_actor

        - `service: optional string or null`

          Name of the automated process that performed the action, when known.

      - `AgentActor object`

        An agent acting under its own identity rather than a user's.

        - `type: optional "agent_actor"`

          default: agent_actor

        - `agent_id: string`

          The agent's ID, such as "cagt_01HX...".

      - `AdminAPIKeyActor object`

        - `type: optional "admin_api_key_actor"`

          default: admin_api_key_actor

        - `admin_api_key_id: string`

        - `ip_address: string`

        - `user_agent: string`

      - `ServiceAccountActor object`

        - `type: optional "service_account_actor"`

          default: service_account_actor

        - `ip_address: string`

        - `service_account_id: string`

        - `user_agent: string`

      - `ScimDirectorySyncActor object`

        - `type: optional "scim_directory_sync_actor"`

          default: scim_directory_sync_actor

        - `directory_id: string`

        - `workos_event_id: string`

        - `idp_connection_type: optional string or null`

      - `FederatedIdentityActor object`

        A federated external workload authenticated via a verified OIDC token.

        Carries the verified issuer, subject, and audience claims from the
        presented JWT.

        - `type: optional "federated_identity_actor"`

          default: federated_identity_actor

        - `issuer: string`

        - `subject: string`

        - `audience: optional array of string`

        - `ip_address: optional string or null`

        - `user_agent: optional string or null`

      - `FederatedActor object`

        An external identity asserted by a trusted provider (a cloud-provider
        gateway or a customer-registered federation issuer), acting without an
        Anthropic-provisioned account or service account.

        - `type: optional "federated_actor"`

          default: federated_actor

        - `provider: Aws or Azure or Gcp or Oidc`

          - `Aws object`

            Asserting party: the AWS account the organization is bound to.

            - `type: optional "aws"`

              default: aws

            - `account_id: string`

            - `signed_principal: string`

              The AWS-signed ARN of the IAM principal that requested the token.

          - `Azure object`

            Asserting party: the Azure subscription the organization is bound to.

            - `type: optional "azure"`

              default: azure

            - `subscription_id: string`

          - `Gcp object`

            Asserting party: the GCP project the organization is bound to.

            - `type: optional "gcp"`

              default: gcp

            - `project_number: string`

          - `Oidc object`

            Asserting party: a customer-registered OIDC federation issuer.

            - `type: optional "oidc"`

              default: oidc

            - `issuer: optional string or null`

              The federation issuer's URL. Null when the presented credential failed verification.

        - `ip_address: optional string or null`

        - `subject: optional string or null`

          The provider's verified identifier for the caller; its form depends on the provider.

        - `user_agent: optional string or null`

      - `AttestedDeviceActor object`

        An attested mobile device authenticated via Apple App Attest.

        - `type: optional "attested_device_actor"`

          default: attested_device_actor

        - `external_client_id: string`

        - `kid_hash: string`

        - `ip_address: optional string or null`

        - `user_agent: optional string or null`
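
      The `provider` of a `FederatedActor` is itself a union, and each variant names its asserting party with a different field. A minimal sketch, assuming `type` is present on the object; `FederatedProvider`, `assertingParty`, and the output format are hypothetical.

      ```typescript
      // Assumption: hand-written mirror of the `provider` variants, not an SDK type.
      type FederatedProvider =
        | { type: "aws"; account_id: string; signed_principal: string }
        | { type: "azure"; subscription_id: string }
        | { type: "gcp"; project_number: string }
        | { type: "oidc"; issuer?: string | null };

      // Hypothetical helper: names the party that asserted the identity.
      function assertingParty(provider: FederatedProvider): string {
        switch (provider.type) {
          case "aws":
            return `aws:${provider.account_id}`;
          case "azure":
            return `azure:${provider.subscription_id}`;
          case "gcp":
            return `gcp:${provider.project_number}`;
          case "oidc":
            // A null issuer means the presented credential failed verification.
            if (provider.issuer === null) return "oidc:unverified";
            return `oidc:${provider.issuer ?? "unknown"}`;
        }
      }
      ```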

    - `asset_id: string`

      The asset ID of the repository, e.g. "asst_...".

    - `scan_project_id: string`

      The scan project the repository was removed from, e.g. "spj_...".

    - `workspace_id: string`

      The workspace the scan project belongs to, e.g. "wrkspc_...".

    - `id: optional string`

      Unique identifier for the activity, e.g. "activity_abcd1234".

    - `access_via: optional "member" or "organization_admin" or "organization_capability" or 3 more or null`

      How the actor was authorized to make this change: "owner" (the scan project's owner), "member" (an individually added member), "organization_share" (the project is shared with the actor's organization), "organization_admin" (an administrator of the organization's security scanning), or "organization_capability" (one of the organization's all-projects capabilities, such as "Manage all projects", which apply to every project in their workspace). Absent when no project relationship was involved.

      - `"member"`

      - `"organization_admin"`

      - `"organization_capability"`

      - `"organization_share"`

      - `"owner"`

      - `"unspecified"`

    - `created_at: optional string`

      When this activity occurred.

      format: date-time

    - `organization_id: optional string or null`

      ID of the organization this activity is associated with.

    - `organization_uuid: optional string or null`

      Organization UUID where the activity occurred. Null when the activity is not tied to an organization (for example, login and logout events or calls to the Compliance API).
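
    Because `asset_id` and `scan_project_id` are both required, removals can be grouped per scan project without null checks. A minimal sketch over activities of this type that have already been fetched; `AssetRemoved` and `removalsByProject` are hypothetical names.

    ```typescript
    // Assumption: hand-written subset of the fields above, not an SDK type.
    interface AssetRemoved {
      asset_id: string;
      scan_project_id: string;
      workspace_id: string;
    }

    // Hypothetical helper: lists removed asset IDs per scan project, in input order.
    function removalsByProject(activities: AssetRemoved[]): Record<string, string[]> {
      const grouped: Record<string, string[]> = {};
      for (const activity of activities) {
        const assets = grouped[activity.scan_project_id] ?? [];
        assets.push(activity.asset_id);
        grouped[activity.scan_project_id] = assets;
      }
      return grouped;
    }
    ```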

  - `ClaudeSecurityScanProjectAssetUpdated object`

    A repository's scan settings, such as its branch or directories, were changed in a Claude Security scan project.

    - `type: optional "claude_security_scan_project_asset_updated"`

      default: claude_security_scan_project_asset_updated

    - `actor: APIActor or UserActor or UnauthenticatedUserActor or 9 more`

      - `APIActor object`

        - `type: optional "api_actor"`

          default: api_actor

        - `api_key_id: string`

        - `ip_address: string`

        - `user_agent: string`

      - `UserActor object`

        - `type: optional "user_actor"`

          default: user_actor

        - `email_address: string`

          format: email

        - `ip_address: string`

        - `user_agent: string`

        - `user_id: string`

      - `UnauthenticatedUserActor object`

        - `type: optional "unauthenticated_user_actor"`

          default: unauthenticated_user_actor

        - `ip_address: string`

        - `user_agent: string`

        - `unauthenticated_email_address: optional string or null`

          format: email

      - `AnthropicActor object`

        - `type: optional "anthropic_actor"`

          default: anthropic_actor

        - `email_address: optional string or null`

          format: email

      - `SystemActor object`

        Automated background processing performed by Anthropic systems, acting
        without a user or customer credential.

        - `type: optional "system_actor"`

          default: system_actor

        - `service: optional string or null`

          Name of the automated process that performed the action, when known.

      - `AgentActor object`

        An agent acting under its own identity rather than a user's.

        - `type: optional "agent_actor"`

          default: agent_actor

        - `agent_id: string`

          The agent's ID, such as "cagt_01HX...".

      - `AdminAPIKeyActor object`

        - `type: optional "admin_api_key_actor"`

          default: admin_api_key_actor

        - `admin_api_key_id: string`

        - `ip_address: string`

        - `user_agent: string`

      - `ServiceAccountActor object`

        - `type: optional "service_account_actor"`

          default: service_account_actor

        - `ip_address: string`

        - `service_account_id: string`

        - `user_agent: string`

      - `ScimDirectorySyncActor object`

        - `type: optional "scim_directory_sync_actor"`

          default: scim_directory_sync_actor

        - `directory_id: string`

        - `workos_event_id: string`

        - `idp_connection_type: optional string or null`

      - `FederatedIdentityActor object`

        A federated external workload authenticated via a verified OIDC token.

        Carries the verified issuer, subject, and audience claims from the
        presented JWT.

        - `type: optional "federated_identity_actor"`

          default: federated_identity_actor

        - `issuer: string`

        - `subject: string`

        - `audience: optional array of string`

        - `ip_address: optional string or null`

        - `user_agent: optional string or null`

      - `FederatedActor object`

        An external identity asserted by a trusted provider (a cloud-provider
        gateway or a customer-registered federation issuer), acting without an
        Anthropic-provisioned account or service account.

        - `type: optional "federated_actor"`

          default: federated_actor

        - `provider: Aws or Azure or Gcp or Oidc`

          - `Aws object`

            Asserting party: the AWS account the organization is bound to.

            - `type: optional "aws"`

              default: aws

            - `account_id: string`

            - `signed_principal: string`

              The AWS-signed ARN of the IAM principal that requested the token.

          - `Azure object`

            Asserting party: the Azure subscription the organization is bound to.

            - `type: optional "azure"`

              default: azure

            - `subscription_id: string`

          - `Gcp object`

            Asserting party: the GCP project the organization is bound to.

            - `type: optional "gcp"`

              default: gcp

            - `project_number: string`

          - `Oidc object`

            Asserting party: a customer-registered OIDC federation issuer.

            - `type: optional "oidc"`

              default: oidc

            - `issuer: optional string or null`

              The federation issuer's URL. Null when the presented credential failed verification.

        - `ip_address: optional string or null`

        - `subject: optional string or null`

          The provider's verified identifier for the caller; its form depends on the provider.

        - `user_agent: optional string or null`

      - `AttestedDeviceActor object`

        An attested mobile device authenticated via Apple App Attest.

        - `type: optional "attested_device_actor"`

          default: attested_device_actor

        - `external_client_id: string`

        - `kid_hash: string`

        - `ip_address: optional string or null`

        - `user_agent: optional string or null`

    - `asset_id: string`

      The asset ID of the repository, e.g. "asst_...".

    - `scan_project_id: string`

      The scan project the repository belongs to, e.g. "spj_...".

    - `workspace_id: string`

      The workspace the scan project belongs to, e.g. "wrkspc_...".

    - `id: optional string`

      Unique identifier for the activity, e.g. "activity_abcd1234".

    - `access_via: optional "member" or "organization_admin" or "organization_capability" or 3 more or null`

      How the actor was authorized to make this change: "owner" (the scan project's owner), "member" (an individually added member), "organization_share" (the project is shared with the actor's organization), "organization_admin" (an administrator of the organization's security scanning), or "organization_capability" (one of the organization's all-projects capabilities, such as "Manage all projects", which apply to every project in their workspace). Absent when no project relationship was involved.

      - `"member"`

      - `"organization_admin"`

      - `"organization_capability"`

      - `"organization_share"`

      - `"owner"`

      - `"unspecified"`

    - `created_at: optional string`

      When this activity occurred.

      format: date-time

    - `organization_id: optional string or null`

      ID of the organization this activity is associated with.

    - `organization_uuid: optional string or null`

      Organization UUID where the activity occurred. Null when the activity is not tied to an organization (for example, login and logout events or calls to the Compliance API).

    - `updated_fields: optional array of string`

      The settings whose values changed, e.g. "branch", "base_paths" (directories that are scanned), or "exclude_paths" (directories that are left out). The list can be empty.
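
    Since `updated_fields` can be absent or empty, a check for directory changes has to handle both cases. A minimal sketch, assuming "base_paths" and "exclude_paths" are the only directory settings of interest; `AssetUpdated` and `changedScannedDirectories` are hypothetical names.

    ```typescript
    // Assumption: hand-written subset of the fields above, not an SDK type.
    interface AssetUpdated {
      asset_id: string;
      updated_fields?: string[];
    }

    // Hypothetical helper: true when a directory setting is among the changed fields.
    // Assumption: only these two field names are treated as directory settings.
    function changedScannedDirectories(activity: AssetUpdated): boolean {
      // An absent list is handled the same way as an empty one.
      const fields = activity.updated_fields ?? [];
      return fields.some((field) => field === "base_paths" || field === "exclude_paths");
    }
    ```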

  - `ClaudeSecurityScanProjectOwnershipTransferred object`

    Ownership of a Claude Security scan project was transferred to a member of the organization.

    - `type: optional "claude_security_scan_project_ownership_transferred"`

      default: claude_security_scan_project_ownership_transferred

    - `actor: APIActor or UserActor or UnauthenticatedUserActor or 9 more`

      - `APIActor object`

        - `type: optional "api_actor"`

          default: api_actor

        - `api_key_id: string`

        - `ip_address: string`

        - `user_agent: string`

      - `UserActor object`

        - `type: optional "user_actor"`

          default: user_actor

        - `email_address: string`

          format: email

        - `ip_address: string`

        - `user_agent: string`

        - `user_id: string`

      - `UnauthenticatedUserActor object`

        - `type: optional "unauthenticated_user_actor"`

          default: unauthenticated_user_actor

        - `ip_address: string`

        - `user_agent: string`

        - `unauthenticated_email_address: optional string or null`

          format: email

      - `AnthropicActor object`

        - `type: optional "anthropic_actor"`

          default: anthropic_actor

        - `email_address: optional string or null`

          format: email

      - `SystemActor object`

        Automated background processing performed by Anthropic systems, acting
        without a user or customer credential.

        - `type: optional "system_actor"`

          default: system_actor

        - `service: optional string or null`

          Name of the automated process that performed the action, when known.

      - `AgentActor object`

        An agent acting under its own identity rather than a user's.

        - `type: optional "agent_actor"`

          default: agent_actor

        - `agent_id: string`

          The agent's ID, such as "cagt_01HX...".

      - `AdminAPIKeyActor object`

        - `type: optional "admin_api_key_actor"`

          default: admin_api_key_actor

        - `admin_api_key_id: string`

        - `ip_address: string`

        - `user_agent: string`

      - `ServiceAccountActor object`

        - `type: optional "service_account_actor"`

          default: service_account_actor

        - `ip_address: string`

        - `service_account_id: string`

        - `user_agent: string`

      - `ScimDirectorySyncActor object`

        - `type: optional "scim_directory_sync_actor"`

          default: scim_directory_sync_actor

        - `directory_id: string`

        - `workos_event_id: string`

        - `idp_connection_type: optional string or null`

      - `FederatedIdentityActor object`

        A federated external workload authenticated via a verified OIDC token.

        Carries the verified issuer, subject, and audience claims from the
        presented JWT.

        - `type: optional "federated_identity_actor"`

          default: federated_identity_actor

        - `issuer: string`

        - `subject: string`

        - `audience: optional array of string`

        - `ip_address: optional string or null`

        - `user_agent: optional string or null`

      - `FederatedActor object`

        An external identity asserted by a trusted provider (a cloud-provider
        gateway or a customer-registered federation issuer), acting without an
        Anthropic-provisioned account or service account.

        - `type: optional "federated_actor"`

          default: federated_actor

        - `provider: Aws or Azure or Gcp or Oidc`

          - `Aws object`

            Asserting party: the AWS account the organization is bound to.

            - `type: optional "aws"`

              default: aws

            - `account_id: string`

            - `signed_principal: string`

              The AWS-signed ARN of the IAM principal that requested the token.

          - `Azure object`

            Asserting party: the Azure subscription the organization is bound to.

            - `type: optional "azure"`

              default: azure

            - `subscription_id: string`

          - `Gcp object`

            Asserting party: the GCP project the organization is bound to.

            - `type: optional "gcp"`

              default: gcp

            - `project_number: string`

          - `Oidc object`

            Asserting party: a customer-registered OIDC federation issuer.

            - `type: optional "oidc"`

              default: oidc

            - `issuer: optional string or null`

              The federation issuer's URL. Null when the presented credential failed verification.

        - `ip_address: optional string or null`

        - `subject: optional string or null`

          The provider's verified identifier for the caller; its form depends on the provider.

        - `user_agent: optional string or null`

      - `AttestedDeviceActor object`

        An attested mobile device authenticated via Apple App Attest.

        - `type: optional "attested_device_actor"`

          default: attested_device_actor

        - `external_client_id: string`

        - `kid_hash: string`

        - `ip_address: optional string or null`

        - `user_agent: optional string or null`

    - `new_owner_id: string`

      The person who became the scan project's owner, e.g. "user_...".

    - `scan_project_id: string`

      The scan project whose ownership was transferred, e.g. "spj_...".

    - `workspace_id: string`

      The workspace the scan project belongs to, e.g. "wrkspc_...".

    - `id: optional string`

      Unique identifier for the activity, e.g. "activity_abcd1234".

    - `access_via: optional "organization_admin" or "organization_capability" or "owner" or "unspecified" or null`

      How the actor was authorized to make this change: "owner" (the scan project's owner before the transfer), "organization_admin" (an administrator of the organization's security scanning), or "organization_capability" (one of the organization's all-projects capabilities, such as "Manage all projects", which apply to every project in their workspace). Absent when no project relationship was involved.

      - `"organization_admin"`

      - `"organization_capability"`

      - `"owner"`

      - `"unspecified"`

    - `created_at: optional string`

      When this activity occurred.

      format: date-time

    - `organization_id: optional string or null`

      ID of the organization this activity is associated with.

    - `organization_uuid: optional string or null`

      Organization UUID where the activity occurred. Null when the activity is not tied to an organization (for example, login and logout events or calls to the Compliance API).

    - `previous_owner_id: optional string or null`

      The person who owned the scan project before the transfer, e.g. "user_..."; absent when the scan project had no owner before the transfer.
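
    The `new_owner_id` of the most recent transfer gives the last recorded recipient of each scan project. A minimal sketch that compares `created_at` instead of relying on feed order; `OwnershipTransferred`, `latestOwners`, and the choice to skip undated activities are assumptions made for illustration.

    ```typescript
    // Assumption: hand-written subset of the fields above, not an SDK type.
    interface OwnershipTransferred {
      scan_project_id: string;
      new_owner_id: string;
      created_at?: string;
    }

    // Hypothetical helper: maps each scan project to its most recent new owner.
    function latestOwners(transfers: OwnershipTransferred[]): Record<string, string> {
      const owners: Record<string, string> = {};
      const latestAt: Record<string, number> = {};
      for (const transfer of transfers) {
        // Assumption: activities without a timestamp cannot be ordered, so skip them.
        if (transfer.created_at === undefined) continue;
        const at = Date.parse(transfer.created_at);
        const previousAt = latestAt[transfer.scan_project_id];
        if (previousAt === undefined || at > previousAt) {
          latestAt[transfer.scan_project_id] = at;
          owners[transfer.scan_project_id] = transfer.new_owner_id;
        }
      }
      return owners;
    }
    ```

    Projects with no transfer in the input do not appear in the result.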

  - `ClaudeSkillAutoDisabled object`

    A skill that had been automatically turned on for a member was automatically turned off for them, not by the member. The `reason` field gives the cause.

    - `type: optional "claude_skill_auto_disabled"`

      default: claude_skill_auto_disabled

    - `actor: APIActor or UserActor or UnauthenticatedUserActor or 9 more`

      - `APIActor object`

        - `type: optional "api_actor"`

          default: api_actor

        - `api_key_id: string`

        - `ip_address: string`

        - `user_agent: string`

      - `UserActor object`

        - `type: optional "user_actor"`

          default: user_actor

        - `email_address: string`

          format: email

        - `ip_address: string`

        - `user_agent: string`

        - `user_id: string`

      - `UnauthenticatedUserActor object`

        - `type: optional "unauthenticated_user_actor"`

          default: unauthenticated_user_actor

        - `ip_address: string`

        - `user_agent: string`

        - `unauthenticated_email_address: optional string or null`

          format: email

      - `AnthropicActor object`

        - `type: optional "anthropic_actor"`

          default: anthropic_actor

        - `email_address: optional string or null`

          format: email

      - `SystemActor object`

        Automated background processing performed by Anthropic systems, acting
        without a user or customer credential.

        - `type: optional "system_actor"`

          default: system_actor

        - `service: optional string or null`

          Name of the automated process that performed the action, when known.

      - `AgentActor object`

        An agent acting under its own identity rather than a user's.

        - `type: optional "agent_actor"`

          default: agent_actor

        - `agent_id: string`

          The agent's ID, such as "cagt_01HX...".

      - `AdminAPIKeyActor object`

        - `type: optional "admin_api_key_actor"`

          default: admin_api_key_actor

        - `admin_api_key_id: string`

        - `ip_address: string`

        - `user_agent: string`

      - `ServiceAccountActor object`

        - `type: optional "service_account_actor"`

          default: service_account_actor

        - `ip_address: string`

        - `service_account_id: string`

        - `user_agent: string`

      - `ScimDirectorySyncActor object`

        - `type: optional "scim_directory_sync_actor"`

          default: scim_directory_sync_actor

        - `directory_id: string`

        - `workos_event_id: string`

        - `idp_connection_type: optional string or null`

      - `FederatedIdentityActor object`

        A federated external workload authenticated via a verified OIDC token.

        Carries the verified issuer, subject, and audience claims from the
        presented JWT.

        - `type: optional "federated_identity_actor"`

          default: federated_identity_actor

        - `issuer: string`

        - `subject: string`

        - `audience: optional array of string`

        - `ip_address: optional string or null`

        - `user_agent: optional string or null`

      - `FederatedActor object`

        An external identity asserted by a trusted provider (a cloud-provider
        gateway or a customer-registered federation issuer), acting without an
        Anthropic-provisioned account or service account.

        - `type: optional "federated_actor"`

          default: federated_actor

        - `provider: Aws or Azure or Gcp or Oidc`

          - `Aws object`

            Asserting party: the AWS account the organization is bound to.

            - `type: optional "aws"`

              default: aws

            - `account_id: string`

            - `signed_principal: string`

              The AWS-signed ARN of the IAM principal that requested the token.

          - `Azure object`

            Asserting party: the Azure subscription the organization is bound to.

            - `type: optional "azure"`

              default: azure

            - `subscription_id: string`

          - `Gcp object`

            Asserting party: the GCP project the organization is bound to.

            - `type: optional "gcp"`

              default: gcp

            - `project_number: string`

          - `Oidc object`

            Asserting party: a customer-registered OIDC federation issuer.

            - `type: optional "oidc"`

              default: oidc

            - `issuer: optional string or null`

              The federation issuer's URL. Null when the presented credential failed verification.

        - `ip_address: optional string or null`

        - `subject: optional string or null`

          The provider's verified identifier for the caller; its form depends on the provider.

        - `user_agent: optional string or null`

      - `AttestedDeviceActor object`

        An attested mobile device authenticated via Apple App Attest.

        - `type: optional "attested_device_actor"`

          default: attested_device_actor

        - `external_client_id: string`

        - `kid_hash: string`

        - `ip_address: optional string or null`

        - `user_agent: optional string or null`

    - `reason: "auto_enable_reverted" or "content_changed" or "unspecified"`

      Why the skill was turned off automatically: "content_changed" (a change to the skill was saved or attempted, or the skill was scanned again, and it could not be confirmed as still eligible to be on automatically) or "auto_enable_reverted" (Anthropic turned off skills that had been turned on automatically; not in response to a change to this skill).

      - `"auto_enable_reverted"`

      - `"content_changed"`

      - `"unspecified"`

    - `user_id: string`

      The member the skill was turned off for.

    - `id: optional string`

      Unique identifier for the activity, e.g. "activity_abcd1234".

    - `created_at: optional string`

      When this activity occurred.

      format: date-time

    - `organization_id: optional string or null`

      ID of the organization this activity is associated with.

    - `organization_uuid: optional string or null`

      Organization UUID where the activity occurred. Null when the activity is not tied to an organization (for example, login and logout events or calls to the Compliance API).

    - `shared_by_user_id: optional string or null`

      The member who shared the skill, when the skill had been turned on because it was shared.

    - `skill_id: optional string or null`

      The skill that was turned off.

    - `skill_name: optional string or null`

      The name of the skill that was turned off.

    - `skill_version: optional string or null`

      The version of the skill the member had just before it was turned off. Absent when not known.
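
    `reason` and `user_id` are required, while every skill field can be absent or null, so a summary needs fallbacks. A minimal sketch; `SkillAutoDisabled`, `describeAutoDisable`, and the message format are hypothetical.

    ```typescript
    // Assumption: hand-written subset of the fields above, not an SDK type.
    interface SkillAutoDisabled {
      reason: "auto_enable_reverted" | "content_changed" | "unspecified";
      user_id: string;
      skill_id?: string | null;
      skill_name?: string | null;
      skill_version?: string | null;
    }

    // Hypothetical helper: builds a one-line summary of the activity.
    function describeAutoDisable(activity: SkillAutoDisabled): string {
      // Prefer the name, then the ID, then a placeholder.
      const skill = activity.skill_name ?? activity.skill_id ?? "unknown skill";
      // Mention the version only when it is known.
      const version =
        activity.skill_version == null ? "" : ` (version ${activity.skill_version})`;
      return `${skill}${version} turned off for ${activity.user_id}: ${activity.reason}`;
    }
    ```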

  - `ClaudeSkillAutoEnabled object`

    A skill was automatically turned on for a member, not by the member. The `trigger` field gives the cause, such as another member sharing an eligible skill with them.

    - `type: optional "claude_skill_auto_enabled"`

      default: claude_skill_auto_enabled

    - `actor: APIActor or UserActor or UnauthenticatedUserActor or 9 more`

      - `APIActor object`

        - `type: optional "api_actor"`

          default: api_actor

        - `api_key_id: string`

        - `ip_address: string`

        - `user_agent: string`

      - `UserActor object`

        - `type: optional "user_actor"`

          default: user_actor

        - `email_address: string`

          format: email

        - `ip_address: string`

        - `user_agent: string`

        - `user_id: string`

      - `UnauthenticatedUserActor object`

        - `type: optional "unauthenticated_user_actor"`

          default: unauthenticated_user_actor

        - `ip_address: string`

        - `user_agent: string`

        - `unauthenticated_email_address: optional string or null`

          format: email

      - `AnthropicActor object`

        - `type: optional "anthropic_actor"`

          default: anthropic_actor

        - `email_address: optional string or null`

          format: email

      - `SystemActor object`

        Automated background processing performed by Anthropic systems, acting
        without a user or customer credential.

        - `type: optional "system_actor"`

          default: system_actor

        - `service: optional string or null`

          Name of the automated process that performed the action, when known.

      - `AgentActor object`

        An agent acting under its own identity rather than a user's.

        - `type: optional "agent_actor"`

          default: agent_actor

        - `agent_id: string`

          The agent's ID, such as "cagt_01HX...".

      - `AdminAPIKeyActor object`

        - `type: optional "admin_api_key_actor"`

          default: admin_api_key_actor

        - `admin_api_key_id: string`

        - `ip_address: string`

        - `user_agent: string`

      - `ServiceAccountActor object`

        - `type: optional "service_account_actor"`

          default: service_account_actor

        - `ip_address: string`

        - `service_account_id: string`

        - `user_agent: string`

      - `ScimDirectorySyncActor object`

        - `type: optional "scim_directory_sync_actor"`

          default: scim_directory_sync_actor

        - `directory_id: string`

        - `workos_event_id: string`

        - `idp_connection_type: optional string or null`

      - `FederatedIdentityActor object`

        A federated external workload authenticated via a verified OIDC token.

        Carries the verified issuer, subject, and audience claims from the
        presented JWT.

        - `type: optional "federated_identity_actor"`

          default: federated_identity_actor

        - `issuer: string`

        - `subject: string`

        - `audience: optional array of string`

        - `ip_address: optional string or null`

        - `user_agent: optional string or null`

      - `FederatedActor object`

        An external identity asserted by a trusted provider — a cloud-provider
        gateway or a customer-registered federation issuer — acting without an
        Anthropic-provisioned account or service account.

        - `type: optional "federated_actor"`

          default: federated_actor

        - `provider: Aws or Azure or Gcp or Oidc`

          - `Aws object`

            Asserting party: the AWS account the organization is bound to.

            - `type: optional "aws"`

              default: aws

            - `account_id: string`

            - `signed_principal: string`

              The AWS-signed ARN of the IAM principal that requested the token.

          - `Azure object`

            Asserting party: the Azure subscription the organization is bound to.

            - `type: optional "azure"`

              default: azure

            - `subscription_id: string`

          - `Gcp object`

            Asserting party: the GCP project the organization is bound to.

            - `type: optional "gcp"`

              default: gcp

            - `project_number: string`

          - `Oidc object`

            Asserting party: a customer-registered OIDC federation issuer.

            - `type: optional "oidc"`

              default: oidc

            - `issuer: optional string or null`

              The federation issuer's URL. Null when the presented credential failed verification.

        - `ip_address: optional string or null`

        - `subject: optional string or null`

          The provider's verified identifier for the caller; its form depends on the provider.

        - `user_agent: optional string or null`

      - `AttestedDeviceActor object`

        An attested mobile device authenticated via Apple App Attest.

        - `type: optional "attested_device_actor"`

          default: attested_device_actor

        - `external_client_id: string`

        - `kid_hash: string`

        - `ip_address: optional string or null`

        - `user_agent: optional string or null`
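
      Most actor variants above carry an identifying field, so a consumer can branch on `type` to get one label per actor. A minimal sketch follows; `ACTOR_ID_FIELD` and `actorLabel` are hypothetical names, and the field chosen for each variant is an assumption about what is most useful to display.

      ```typescript
      // The field to display for each actor variant. `anthropic_actor` has no
      // entry because its `email_address` is always null.
      const ACTOR_ID_FIELD: Record<string, string> = {
        api_actor: "api_key_id",
        user_actor: "user_id",
        unauthenticated_user_actor: "unauthenticated_email_address",
        system_actor: "service",
        agent_actor: "agent_id",
        admin_api_key_actor: "admin_api_key_id",
        service_account_actor: "service_account_id",
        scim_directory_sync_actor: "directory_id",
        federated_identity_actor: "subject",
        federated_actor: "subject",
        attested_device_actor: "external_client_id",
      };

      // Hypothetical helper: returns "type:id", or just the type when no ID is present.
      function actorLabel(actor: Record<string, unknown>): string {
        // `type` is optional in the schema, so guard against it being absent.
        const kind = typeof actor.type === "string" ? actor.type : "unknown_actor";
        const field: string | undefined = ACTOR_ID_FIELD[kind];
        const value = field === undefined ? undefined : actor[field];
        // Some identifying fields are nullable (for example, `service`).
        return typeof value === "string" ? `${kind}:${value}` : kind;
      }
      ```

      An OIDC `subject` is only unique within its issuer, so a label used as a lookup key would likely need the `issuer` or `provider` as well.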

    - `trigger: "share" or "unspecified"`

      What caused the skill to be turned on automatically: "share" (another member shared it with this member, directly or through a group).

      - `"share"`

      - `"unspecified"`

    - `user_id: string`

      The member the skill was turned on for.

    - `id: optional string`

      Unique identifier for the activity, e.g. `activity_abcd1234`.

    - `created_at: optional string`

      When this activity occurred.

      format: date-time

    - `organization_id: optional string or null`

      ID of the organization this activity is associated with.

    - `organization_uuid: optional string or null`

      Organization UUID where the activity occurred. Null when the activity is not tied to an organization (for example, login and logout events or calls to the Compliance API).

    - `shared_at: optional string or null`

      For a skill turned on because it was shared: when it was shared with the member or with their group.

      format: date-time

    - `shared_by_user_id: optional string or null`

      For a skill turned on because it was shared: the member who shared it.

    - `shared_via: optional "direct" or "group" or "unspecified" or null`

      For a skill turned on because it was shared: "direct" if it was shared with the member individually, "group" if it was shared with a group the member belongs to.

      - `"direct"`

      - `"group"`

      - `"unspecified"`

    - `skill_id: optional string or null`

      The skill that was turned on.

    - `skill_name: optional string or null`

      The name of the skill that was turned on.

    - `skill_version: optional string or null`

      The version of the skill that was turned on.
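
    For a share-triggered activity, `shared_at` and `created_at` together show how long after the share the skill was turned on. A minimal sketch, assuming both timestamps are date-time strings that `Date.parse` accepts; `SkillAutoEnabled` and `shareLagSeconds` are hypothetical names.

    ```typescript
    // Hypothetical type: only the fields this sketch reads.
    interface SkillAutoEnabled {
      trigger: "share" | "unspecified";
      created_at?: string;
      shared_at?: string | null;
    }

    // Hypothetical helper: seconds from share to enablement, or null if unknown.
    function shareLagSeconds(a: SkillAutoEnabled): number | null {
      // `shared_at` only applies to skills turned on because they were shared.
      if (a.trigger !== "share" || !a.shared_at || !a.created_at) {
        return null;
      }
      const lagMs = Date.parse(a.created_at) - Date.parse(a.shared_at);
      // Date.parse yields NaN for a string it cannot read.
      return Number.isNaN(lagMs) ? null : lagMs / 1000;
    }
    ```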

  - `ClaudeSkillDownloaded object`

    A member explicitly downloaded a skill's files to their device by using the Download action in Claude, saving a single file from the skill viewer, or asking one of their Claude apps to install the skill. Background syncs to the Claude apps, viewing a skill in the app, and services reading a skill on the member's behalf are not recorded.

    - `type: optional "claude_skill_downloaded"`

      default: claude_skill_downloaded

    - `actor: APIActor or UserActor or UnauthenticatedUserActor or 9 more`

      - `APIActor object`

        - `type: optional "api_actor"`

          default: api_actor

        - `api_key_id: string`

        - `ip_address: string`

        - `user_agent: string`

      - `UserActor object`

        - `type: optional "user_actor"`

          default: user_actor

        - `email_address: string`

          format: email

        - `ip_address: string`

        - `user_agent: string`

        - `user_id: string`

      - `UnauthenticatedUserActor object`

        - `type: optional "unauthenticated_user_actor"`

          default: unauthenticated_user_actor

        - `ip_address: string`

        - `user_agent: string`

        - `unauthenticated_email_address: optional string or null`

          format: email

      - `AnthropicActor object`

        - `type: optional "anthropic_actor"`

          default: anthropic_actor

        - `email_address: optional string or null`

          format: email

      - `SystemActor object`

        Automated background processing performed by Anthropic systems, acting
        without a user or customer credential.

        - `type: optional "system_actor"`

          default: system_actor

        - `service: optional string or null`

          Name of the automated process that performed the action, when known.

      - `AgentActor object`

        An agent acting under its own identity rather than a user's.

        - `type: optional "agent_actor"`

          default: agent_actor

        - `agent_id: string`

          The agent's ID, such as "cagt_01HX...".

      - `AdminAPIKeyActor object`

        - `type: optional "admin_api_key_actor"`

          default: admin_api_key_actor

        - `admin_api_key_id: string`

        - `ip_address: string`

        - `user_agent: string`

      - `ServiceAccountActor object`

        - `type: optional "service_account_actor"`

          default: service_account_actor

        - `ip_address: string`

        - `service_account_id: string`

        - `user_agent: string`

      - `ScimDirectorySyncActor object`

        - `type: optional "scim_directory_sync_actor"`

          default: scim_directory_sync_actor

        - `directory_id: string`

        - `workos_event_id: string`

        - `idp_connection_type: optional string or null`

      - `FederatedIdentityActor object`

        A federated external workload authenticated via a verified OIDC token.

        Carries the verified issuer, subject, and audience claims from the
        presented JWT.

        - `type: optional "federated_identity_actor"`

          default: federated_identity_actor

        - `issuer: string`

        - `subject: string`

        - `audience: optional array of string`

        - `ip_address: optional string or null`

        - `user_agent: optional string or null`

      - `FederatedActor object`

        An external identity asserted by a trusted provider — a cloud-provider
        gateway or a customer-registered federation issuer — acting without an
        Anthropic-provisioned account or service account.

        - `type: optional "federated_actor"`

          default: federated_actor

        - `provider: Aws or Azure or Gcp or Oidc`

          - `Aws object`

            Asserting party: the AWS account the organization is bound to.

            - `type: optional "aws"`

              default: aws

            - `account_id: string`

            - `signed_principal: string`

              The AWS-signed ARN of the IAM principal that requested the token.

          - `Azure object`

            Asserting party: the Azure subscription the organization is bound to.

            - `type: optional "azure"`

              default: azure

            - `subscription_id: string`

          - `Gcp object`

            Asserting party: the GCP project the organization is bound to.

            - `type: optional "gcp"`

              default: gcp

            - `project_number: string`

          - `Oidc object`

            Asserting party: a customer-registered OIDC federation issuer.

            - `type: optional "oidc"`

              default: oidc

            - `issuer: optional string or null`

              The federation issuer's URL. Null when the presented credential failed verification.

        - `ip_address: optional string or null`

        - `subject: optional string or null`

          The provider's verified identifier for the caller; its form depends on the provider.

        - `user_agent: optional string or null`

      - `AttestedDeviceActor object`

        An attested mobile device authenticated via Apple App Attest.

        - `type: optional "attested_device_actor"`

          default: attested_device_actor

        - `external_client_id: string`

        - `kid_hash: string`

        - `ip_address: optional string or null`

        - `user_agent: optional string or null`

    - `download_kind: "bundle" or "file" or "instructions" or "unspecified"`

      Whether the whole bundle, one file, or only the instructions were downloaded.

      - `"bundle"`

      - `"file"`

      - `"instructions"`

      - `"unspecified"`

    - `skill_id: string`

      The skill that was downloaded.

    - `id: optional string`

      Unique identifier for the activity, e.g. `activity_abcd1234`.

    - `created_at: optional string`

      When this activity occurred.

      format: date-time

    - `marketplace_id: optional string or null`

      The marketplace of the plugin that carries the skill, if any.

    - `organization_id: optional string or null`

      ID of the organization this activity is associated with.

    - `organization_uuid: optional string or null`

      Organization UUID where the activity occurred. Null when the activity is not tied to an organization (for example, login and logout events or calls to the Compliance API).

    - `owner_user_id: optional string or null`

      The member who owns the skill; unset for an organization-owned skill.

    - `plugin_id: optional string or null`

      The plugin that carries the skill, if any.

    - `scope: optional "organization" or "personal" or "unspecified" or null`

      Whether the skill is a member's own or the organization's.

      - `"organization"`

      - `"personal"`

      - `"unspecified"`

    - `skill_name: optional string or null`

      The name of the skill that was downloaded.

    - `skill_version: optional string or null`

      The version that was downloaded; unset for an unversioned skill.
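
    Because `skill_id` and `download_kind` are always present, these activities can be tallied per skill. A minimal sketch, assuming the activities have already been fetched; `SkillDownloaded` and `tallyDownloads` are hypothetical names.

    ```typescript
    type DownloadKind = "bundle" | "file" | "instructions" | "unspecified";

    // Hypothetical type: only the fields this sketch reads.
    interface SkillDownloaded {
      skill_id: string;
      download_kind: DownloadKind;
    }

    // Hypothetical helper: counts downloads per skill, split by kind.
    function tallyDownloads(
      activities: SkillDownloaded[],
    ): Map<string, Record<DownloadKind, number>> {
      const tally = new Map<string, Record<DownloadKind, number>>();
      for (const a of activities) {
        // Start every kind at zero the first time a skill appears.
        const counts = tally.get(a.skill_id) ?? {
          bundle: 0,
          file: 0,
          instructions: 0,
          unspecified: 0,
        };
        counts[a.download_kind] += 1;
        tally.set(a.skill_id, counts);
      }
      return tally;
    }
    ```

    The totals cover explicit downloads only, so they undercount overall access to a skill's files.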

  - `ClaudeSkillSecurityScanOverrideUpdated object`

    An administrator allowed a skill version despite its security scan's verdict, or that allowance was revoked.

    For a skill that works as a plugin,
    `claude_plugin_security_scan_override_updated` is recorded instead.

    - `type: optional "claude_skill_security_scan_override_updated"`

      default: claude_skill_security_scan_override_updated

    - `action: "allowed" or "revoked" or "unspecified"`

      Whether the allowance was recorded or revoked.

      - `"allowed"`

      - `"revoked"`

      - `"unspecified"`

    - `actor: APIActor or UserActor or UnauthenticatedUserActor or 9 more`

      - `APIActor object`

        - `type: optional "api_actor"`

          default: api_actor

        - `api_key_id: string`

        - `ip_address: string`

        - `user_agent: string`

      - `UserActor object`

        - `type: optional "user_actor"`

          default: user_actor

        - `email_address: string`

          format: email

        - `ip_address: string`

        - `user_agent: string`

        - `user_id: string`

      - `UnauthenticatedUserActor object`

        - `type: optional "unauthenticated_user_actor"`

          default: unauthenticated_user_actor

        - `ip_address: string`

        - `user_agent: string`

        - `unauthenticated_email_address: optional string or null`

          format: email

      - `AnthropicActor object`

        - `type: optional "anthropic_actor"`

          default: anthropic_actor

        - `email_address: optional string or null`

          format: email

      - `SystemActor object`

        Automated background processing performed by Anthropic systems, acting
        without a user or customer credential.

        - `type: optional "system_actor"`

          default: system_actor

        - `service: optional string or null`

          Name of the automated process that performed the action, when known.

      - `AgentActor object`

        An agent acting under its own identity rather than a user's.

        - `type: optional "agent_actor"`

          default: agent_actor

        - `agent_id: string`

          The agent's ID, such as "cagt_01HX...".

      - `AdminAPIKeyActor object`

        - `type: optional "admin_api_key_actor"`

          default: admin_api_key_actor

        - `admin_api_key_id: string`

        - `ip_address: string`

        - `user_agent: string`

      - `ServiceAccountActor object`

        - `type: optional "service_account_actor"`

          default: service_account_actor

        - `ip_address: string`

        - `service_account_id: string`

        - `user_agent: string`

      - `ScimDirectorySyncActor object`

        - `type: optional "scim_directory_sync_actor"`

          default: scim_directory_sync_actor

        - `directory_id: string`

        - `workos_event_id: string`

        - `idp_connection_type: optional string or null`

      - `FederatedIdentityActor object`

        A federated external workload authenticated via a verified OIDC token.

        Carries the verified issuer, subject, and audience claims from the
        presented JWT.

        - `type: optional "federated_identity_actor"`

          default: federated_identity_actor

        - `issuer: string`

        - `subject: string`

        - `audience: optional array of string`

        - `ip_address: optional string or null`

        - `user_agent: optional string or null`

      - `FederatedActor object`

        An external identity asserted by a trusted provider — a cloud-provider
        gateway or a customer-registered federation issuer — acting without an
        Anthropic-provisioned account or service account.

        - `type: optional "federated_actor"`

          default: federated_actor

        - `provider: Aws or Azure or Gcp or Oidc`

          - `Aws object`

            Asserting party: the AWS account the organization is bound to.

            - `type: optional "aws"`

              default: aws

            - `account_id: string`

            - `signed_principal: string`

              The AWS-signed ARN of the IAM principal that requested the token.

          - `Azure object`

            Asserting party: the Azure subscription the organization is bound to.

            - `type: optional "azure"`

              default: azure

            - `subscription_id: string`

          - `Gcp object`

            Asserting party: the GCP project the organization is bound to.

            - `type: optional "gcp"`

              default: gcp

            - `project_number: string`

          - `Oidc object`

            Asserting party: a customer-registered OIDC federation issuer.

            - `type: optional "oidc"`

              default: oidc

            - `issuer: optional string or null`

              The federation issuer's URL. Null when the presented credential failed verification.

        - `ip_address: optional string or null`

        - `subject: optional string or null`

          The provider's verified identifier for the caller; its form depends on the provider.

        - `user_agent: optional string or null`

      - `AttestedDeviceActor object`

        An attested mobile device authenticated via Apple App Attest.

        - `type: optional "attested_device_actor"`

          default: attested_device_actor

        - `external_client_id: string`

        - `kid_hash: string`

        - `ip_address: optional string or null`

        - `user_agent: optional string or null`

    - `revocation_reason: "admin" or "superseded" or "unspecified"`

      Why the allowance was revoked: "admin" when an administrator revoked it; "superseded" when the system revoked it because a newer completed scan replaced the allowed one or the allowed scan was no longer on record; "unspecified" when the activity records an allowance rather than a revocation. The system records a "superseded" revocation only when an administrator next allows the version or revokes its allowance, so the event can arrive long after the allowance stopped applying, or not at all.

      - `"admin"`

      - `"superseded"`

      - `"unspecified"`

    - `scan_id: string`

      Identifier of the security scan whose verdict the decision applies to.

    - `skill_version: string`

      Version of the skill the decision applies to, as the security scan reported it.

    - `id: optional string`

      Unique identifier for the activity, e.g. `activity_abcd1234`.

    - `allowed_at: optional string or null`

      When the allowance was recorded. On a revocation, this is when the revoked allowance was originally recorded.

      format: date-time

    - `allowed_by_user_id: optional string or null`

      On a revocation, the administrator who had recorded the allowance. Null when `action` is "allowed", because the event's `actor` is then the administrator who allowed the version.

    - `created_at: optional string`

      When this activity occurred.

      format: date-time

    - `organization_id: optional string or null`

      ID of the organization this activity is associated with.

    - `organization_uuid: optional string or null`

      Organization UUID where the activity occurred. Null when the activity is not tied to an organization (for example, login and logout events or calls to the Compliance API).

    - `scan: optional object or null`

      A snapshot of the security scan in effect for the version at that moment; null when the version had no scan or the scan's result could not be read.

      - `assessment: "fail" or "pass" or "unknown" or 2 more`

        The Anthropic security scan's own verdict.

        - `"fail"`

        - `"pass"`

        - `"unknown"`

        - `"unspecified"`

        - `"warn"`

      - `combined_assessment: "fail" or "pass" or "unknown" or 2 more`

        The scan's overall verdict; never less strict than `assessment`. From least to most strict: "pass", "warn", "unknown", "fail".

        - `"fail"`

        - `"pass"`

        - `"unknown"`

        - `"unspecified"`

        - `"warn"`

      - `scan_id: string`

        Identifier of the scan described here. It differs from the event's `scan_id` when a newer completed scan had replaced the allowed one, or the allowed scan was no longer on record.

      - `content_hash: optional string or null`

        A fingerprint of the scanned files: scans with the same value scanned the same content. Null when the scan had not completed, or was recorded before fingerprints were kept.

      - `reason: optional string or null`

        The main reason code behind the scan's own warn or fail verdict, for example "covert-record-tampering".

      - `secondary_reasons: optional array of string`

        Further reason codes the scan reported.
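
      The strictness order given for `combined_assessment` can be encoded as ranks to check whether the overall verdict is stricter than the scan's own. A minimal sketch; `STRICTNESS` and `wasEscalated` are hypothetical names, and treating "unspecified" as not comparable is an assumption, since that value has no place in the stated order.

      ```typescript
      type Verdict = "fail" | "pass" | "unknown" | "unspecified" | "warn";

      // Ranks from least to most strict. Assumption: "unspecified" is unranked.
      const STRICTNESS: Partial<Record<Verdict, number>> = {
        pass: 0,
        warn: 1,
        unknown: 2,
        fail: 3,
      };

      // Hypothetical helper: true if the overall verdict is stricter than the
      // scan's own verdict, null if either verdict is unranked.
      function wasEscalated(scan: {
        assessment: Verdict;
        combined_assessment: Verdict;
      }): boolean | null {
        const own = STRICTNESS[scan.assessment];
        const combined = STRICTNESS[scan.combined_assessment];
        if (own === undefined || combined === undefined) {
          return null;
        }
        return combined > own;
      }
      ```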

    - `skill_id: optional string or null`

      Identifier of the skill; null when it could not be looked up.

    - `skill_name: optional string or null`

      Name of the skill (its `SKILL.md` name, as on the other skill activities).
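
    A "superseded" revocation can be recorded late, so its `created_at` is only an upper bound on when the allowance stopped applying. A minimal sketch of that distinction follows; `ScanOverride` and `allowanceEnd` are hypothetical names.

    ```typescript
    // Hypothetical type: only the fields this sketch reads.
    interface ScanOverride {
      action: "allowed" | "revoked" | "unspecified";
      revocation_reason: "admin" | "superseded" | "unspecified";
      created_at?: string;
    }

    interface AllowanceEnd {
      at: string | null;
      mayBeLate: boolean;
    }

    // Hypothetical helper: null when the activity is not a revocation.
    function allowanceEnd(a: ScanOverride): AllowanceEnd | null {
      if (a.action !== "revoked") {
        return null;
      }
      return {
        at: a.created_at ?? null,
        // A superseded revocation can come long after the allowance
        // stopped applying.
        mayBeLate: a.revocation_reason === "superseded",
      };
    }
    ```

    For the same reason, the absence of a revocation in the feed does not show that an allowance still applies.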

  - `ClaudeSkillServedVersionUpdated object`

    A skill's served version (the version that members get) was updated: an administrator or the owner chose a version, a saved version became the served version, or an accepted library submission was published into the skill. A new version that is served as soon as it is saved may appear only as `claude_skill_version_created`.

    For a skill that works as a plugin, `claude_plugin_served_version_updated` is
    recorded instead.

    - `type: optional "claude_skill_served_version_updated"`

      default: claude_skill_served_version_updated

    - `actor: APIActor or UserActor or UnauthenticatedUserActor or 9 more`

      - `APIActor object`

        - `type: optional "api_actor"`

          default: api_actor

        - `api_key_id: string`

        - `ip_address: string`

        - `user_agent: string`

      - `UserActor object`

        - `type: optional "user_actor"`

          default: user_actor

        - `email_address: string`

          format: email

        - `ip_address: string`

        - `user_agent: string`

        - `user_id: string`

      - `UnauthenticatedUserActor object`

        - `type: optional "unauthenticated_user_actor"`

          default: unauthenticated_user_actor

        - `ip_address: string`

        - `user_agent: string`

        - `unauthenticated_email_address: optional string or null`

          format: email

      - `AnthropicActor object`

        - `type: optional "anthropic_actor"`

          default: anthropic_actor

        - `email_address: optional string or null`

          format: email

      - `SystemActor object`

        Automated background processing performed by Anthropic systems, acting
        without a user or customer credential.

        - `type: optional "system_actor"`

          default: system_actor

        - `service: optional string or null`

          Name of the automated process that performed the action, when known.

      - `AgentActor object`

        An agent acting under its own identity rather than a user's.

        - `type: optional "agent_actor"`

          default: agent_actor

        - `agent_id: string`

          The agent's ID, such as "cagt_01HX...".

      - `AdminAPIKeyActor object`

        - `type: optional "admin_api_key_actor"`

          default: admin_api_key_actor

        - `admin_api_key_id: string`

        - `ip_address: string`

        - `user_agent: string`

      - `ServiceAccountActor object`

        - `type: optional "service_account_actor"`

          default: service_account_actor

        - `ip_address: string`

        - `service_account_id: string`

        - `user_agent: string`

      - `ScimDirectorySyncActor object`

        - `type: optional "scim_directory_sync_actor"`

          default: scim_directory_sync_actor

        - `directory_id: string`

        - `workos_event_id: string`

        - `idp_connection_type: optional string or null`

      - `FederatedIdentityActor object`

        A federated external workload authenticated via a verified OIDC token.

        Carries the verified issuer, subject, and audience claims from the
        presented JWT.

        - `type: optional "federated_identity_actor"`

          default: federated_identity_actor

        - `issuer: string`

        - `subject: string`

        - `audience: optional array of string`

        - `ip_address: optional string or null`

        - `user_agent: optional string or null`

      - `FederatedActor object`

        An external identity asserted by a trusted provider — a cloud-provider
        gateway or a customer-registered federation issuer — acting without an
        Anthropic-provisioned account or service account.

        - `type: optional "federated_actor"`

          default: federated_actor

        - `provider: Aws or Azure or Gcp or Oidc`

          - `Aws object`

            Asserting party: the AWS account the organization is bound to.

            - `type: optional "aws"`

              default: aws

            - `account_id: string`

            - `signed_principal: string`

              The AWS-signed ARN of the IAM principal that requested the token.

          - `Azure object`

            Asserting party: the Azure subscription the organization is bound to.

            - `type: optional "azure"`

              default: azure

            - `subscription_id: string`

          - `Gcp object`

            Asserting party: the GCP project the organization is bound to.

            - `type: optional "gcp"`

              default: gcp

            - `project_number: string`

          - `Oidc object`

            Asserting party: a customer-registered OIDC federation issuer.

            - `type: optional "oidc"`

              default: oidc

            - `issuer: optional string or null`

              The federation issuer's URL. Null when the presented credential failed verification.

        - `ip_address: optional string or null`

        - `subject: optional string or null`

          The provider's verified identifier for the caller; its form depends on the provider.

        - `user_agent: optional string or null`

      - `AttestedDeviceActor object`

        An attested mobile device authenticated via Apple App Attest.

        - `type: optional "attested_device_actor"`

          default: attested_device_actor

        - `external_client_id: string`

        - `kid_hash: string`

        - `ip_address: optional string or null`

        - `user_agent: optional string or null`

    - `scope: "organization" or "personal" or "unspecified"`

      Whether the skill is the member's own or the organization's.

      - `"organization"`

      - `"personal"`

      - `"unspecified"`

    - `to_skill_version: string`

      The number of the served version after the update.

    - `trigger: "library_publish" or "manual" or "save" or "unspecified"`

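      What caused the update: "manual" (an administrator or the owner chose a version), "save" (a saved version became the served version), or "library_publish" (an accepted library submission was published into the skill).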

      - `"library_publish"`

      - `"manual"`

      - `"save"`

      - `"unspecified"`

    - `id: optional string`

      Unique identifier for the activity, e.g. `activity_abcd1234`.

    - `created_at: optional string`

      When this activity occurred.

      format: date-time

    - `from_skill_version: optional string or null`

      The number of the served version before the update; the same as `to_skill_version` when that version was already being served. Unset when the skill had no served version or the number could not be read.

    - `organization_id: optional string or null`

      ID of the organization this activity is associated with.

    - `organization_uuid: optional string or null`

      Organization UUID where the activity occurred. Null when the activity is not tied to an organization (for example, login and logout events or calls to the Compliance API).

    - `owner_user_id: optional string or null`

      The member who owns the skill; unset for an organization-owned skill.

    - `skill_id: optional string or null`

      The skill whose served version was updated.

    - `skill_name: optional string or null`

      The name of the skill whose served version was updated.
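
    Comparing `from_skill_version` with `to_skill_version` separates real changes from updates that kept the same version. A minimal sketch; `ServedVersionUpdate`, `classifyServedUpdate`, and the returned labels are hypothetical.

    ```typescript
    // Hypothetical type: only the fields this sketch reads.
    interface ServedVersionUpdate {
      to_skill_version: string;
      from_skill_version?: string | null;
    }

    // Hypothetical labels for the three cases.
    type ServedChange = "changed" | "unchanged" | "previous_unknown";

    function classifyServedUpdate(a: ServedVersionUpdate): ServedChange {
      // Unset means either no served version existed or it could not be read,
      // so it cannot be reported as a first release.
      if (a.from_skill_version === undefined || a.from_skill_version === null) {
        return "previous_unknown";
      }
      // Both fields are strings, so compare for equality only.
      return a.from_skill_version === a.to_skill_version ? "unchanged" : "changed";
    }
    ```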

  - `ClaudeSkillVersionCreated object`

    A new version of a skill was created.

    For a skill that works as a plugin, `claude_plugin_version_created` is
    recorded instead.
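
    A filter on skill activity types alone misses skills that work as plugins, so a request can include each plugin counterpart too. A minimal sketch, assuming `activity_types[]` is sent once per value; `PLUGIN_COUNTERPART` and `skillActivityPath` are hypothetical names, and the map lists only the pairs named for these skill activities.

    ```typescript
    // Skill activity type -> type recorded instead for a skill that works as a plugin.
    const PLUGIN_COUNTERPART: Record<string, string> = {
      claude_skill_version_created: "claude_plugin_version_created",
      claude_skill_served_version_updated: "claude_plugin_served_version_updated",
      claude_skill_security_scan_override_updated:
        "claude_plugin_security_scan_override_updated",
    };

    // Hypothetical helper: builds the request path with both sets of types.
    function skillActivityPath(types: string[]): string {
      const key = encodeURIComponent("activity_types[]");
      const params: string[] = [];
      for (const t of types) {
        // Assumption: the array parameter is repeated once per value.
        params.push(`${key}=${encodeURIComponent(t)}`);
        const counterpart: string | undefined = PLUGIN_COUNTERPART[t];
        if (counterpart !== undefined) {
          params.push(`${key}=${encodeURIComponent(counterpart)}`);
        }
      }
      return `/v1/compliance/activities?${params.join("&")}`;
    }
    ```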

    - `type: optional "claude_skill_version_created"`

      default: claude_skill_version_created

    - `actor: APIActor or UserActor or UnauthenticatedUserActor or 9 more`

      - `APIActor object`

        - `type: optional "api_actor"`

          default: api_actor

        - `api_key_id: string`

        - `ip_address: string`

        - `user_agent: string`

      - `UserActor object`

        - `type: optional "user_actor"`

          default: user_actor

        - `email_address: string`

          format: email

        - `ip_address: string`

        - `user_agent: string`

        - `user_id: string`

      - `UnauthenticatedUserActor object`

        - `type: optional "unauthenticated_user_actor"`

          default: unauthenticated_user_actor

        - `ip_address: string`

        - `user_agent: string`

        - `unauthenticated_email_address: optional string or null`

          format: email

      - `AnthropicActor object`

        - `type: optional "anthropic_actor"`

          default: anthropic_actor

        - `email_address: optional string or null`

          format: email

      - `SystemActor object`

        Automated background processing performed by Anthropic systems, acting
        without a user or customer credential.

        - `type: optional "system_actor"`

          default: system_actor

        - `service: optional string or null`

          Name of the automated process that performed the action, when known.

      - `AgentActor object`

        An agent acting under its own identity rather than a user's.

        - `type: optional "agent_actor"`

          default: agent_actor

        - `agent_id: string`

          The agent's ID, such as "cagt_01HX...".

      - `AdminAPIKeyActor object`

        - `type: optional "admin_api_key_actor"`

          default: admin_api_key_actor

        - `admin_api_key_id: string`

        - `ip_address: string`

        - `user_agent: string`

      - `ServiceAccountActor object`

        - `type: optional "service_account_actor"`

          default: service_account_actor

        - `ip_address: string`

        - `service_account_id: string`

        - `user_agent: string`

      - `ScimDirectorySyncActor object`

        - `type: optional "scim_directory_sync_actor"`

          default: scim_directory_sync_actor

        - `directory_id: string`

        - `workos_event_id: string`

        - `idp_connection_type: optional string or null`

      - `FederatedIdentityActor object`

        A federated external workload authenticated via a verified OIDC token.

        Carries the verified issuer, subject, and audience claims from the
        presented JWT.

        - `type: optional "federated_identity_actor"`

          default: federated_identity_actor

        - `issuer: string`

        - `subject: string`

        - `audience: optional array of string`

        - `ip_address: optional string or null`

        - `user_agent: optional string or null`

      - `FederatedActor object`

        An external identity asserted by a trusted provider (a cloud-provider
        gateway or a customer-registered federation issuer), acting without an
        Anthropic-provisioned account or service account.

        - `type: optional "federated_actor"`

          default: federated_actor

        - `provider: Aws or Azure or Gcp or Oidc`

          - `Aws object`

            Asserting party: the AWS account the organization is bound to.

            - `type: optional "aws"`

              default: aws

            - `account_id: string`

            - `signed_principal: string`

              The AWS-signed ARN of the IAM principal that requested the token.

          - `Azure object`

            Asserting party: the Azure subscription the organization is bound to.

            - `type: optional "azure"`

              default: azure

            - `subscription_id: string`

          - `Gcp object`

            Asserting party: the GCP project the organization is bound to.

            - `type: optional "gcp"`

              default: gcp

            - `project_number: string`

          - `Oidc object`

            Asserting party: a customer-registered OIDC federation issuer.

            - `type: optional "oidc"`

              default: oidc

            - `issuer: optional string or null`

              The federation issuer's URL. Null when the presented credential failed verification.

        - `ip_address: optional string or null`

        - `subject: optional string or null`

          The provider's verified identifier for the caller; its form depends on the provider.

        - `user_agent: optional string or null`
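
        Each `provider` variant names its asserting party in a different field. A minimal sketch of reading that field, which returns `null` when `type` is absent from the provider object (the schema marks it optional); `Provider` and `assertingParty` are hypothetical names, not part of any SDK.

        ```typescript
        // `type` is optional on the provider object.
        type Provider =
          | { type?: "aws"; account_id: string; signed_principal: string }
          | { type?: "azure"; subscription_id: string }
          | { type?: "gcp"; project_number: string }
          | { type?: "oidc"; issuer?: string | null };

        // Hypothetical helper: returns the identifier of the asserting party.
        function assertingParty(provider: Provider): string | null {
          switch (provider.type) {
            case "aws":
              return provider.account_id;
            case "azure":
              return provider.subscription_id;
            case "gcp":
              return provider.project_number;
            case "oidc":
              // `issuer` is null when the credential failed verification.
              return provider.issuer ?? null;
            default:
              return null;
          }
        }
        ```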

      - `AttestedDeviceActor object`

        An attested mobile device authenticated via Apple App Attest.

        - `type: optional "attested_device_actor"`

          default: attested_device_actor

        - `external_client_id: string`

        - `kid_hash: string`

        - `ip_address: optional string or null`

        - `user_agent: optional string or null`
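
      The actor variants share a `type` discriminator but identify the actor through different fields. One way to reduce any actor to a short log label is sketched here. The choice of identifying field per variant, the label format, and the names `ACTOR_ID_FIELD` and `actorLabel` are assumptions for illustration.

      ```typescript
      // Assumption: these fields are the most useful identifier per variant.
      // `anthropic_actor` has no entry because its `email_address` is always null.
      const ACTOR_ID_FIELD: Record<string, string> = {
        api_actor: "api_key_id",
        user_actor: "user_id",
        unauthenticated_user_actor: "unauthenticated_email_address",
        system_actor: "service",
        agent_actor: "agent_id",
        admin_api_key_actor: "admin_api_key_id",
        service_account_actor: "service_account_id",
        scim_directory_sync_actor: "directory_id",
        federated_identity_actor: "subject",
        federated_actor: "subject",
        attested_device_actor: "external_client_id",
      };

      // Hypothetical helper: returns "type:identifier", or just the type when
      // the identifier is missing, null, or the variant is not in the table.
      function actorLabel(actor: Record<string, unknown>): string {
        const type = typeof actor.type === "string" ? actor.type : "unknown_actor";
        const field: string | undefined = ACTOR_ID_FIELD[type];
        const value = field === undefined ? undefined : actor[field];
        return typeof value === "string" ? `${type}:${value}` : type;
      }
      ```

      Falling back to the bare type covers the nullable identifiers, such as `service` on `system_actor`.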

    - `scope: "organization" or "personal" or "unspecified"`

      Whether the skill belongs to a member or to the organization.

      - `"organization"`

      - `"personal"`

      - `"unspecified"`

    - `skill_version: string`

      The number of the new version.

    - `id: optional string`

      Unique identifier for the activity, e.g. "activity_abcd1234".

    - `created_at: optional string`

      When this activity occurred.

      format: date-time

    - `organization_id: optional string or null`

      ID of the organization this activity is associated with.

    - `organization_uuid: optional string or null`

      UUID of the organization where the activity occurred. Null when the activity is not tied to an organization (for example, login and logout events or calls to the Compliance API).

    - `owner_user_id: optional string or null`

      ID of the member who owns the skill; unset for an organization-owned skill.

    - `skill_id: optional string or null`

      ID of the skill that gained a version.

    - `skill_name: optional string or null`

      The name of the skill that gained a version.
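
    Ownership is spread across `scope` and `owner_user_id`, and both skill identifiers are optional. A minimal sketch of summarizing such an activity follows; the fallback strings, the output format, and the name `describeSkillVersion` are assumptions.

    ```typescript
    // Subset of the fields of a claude_skill_version_created activity.
    interface SkillVersionCreated {
      scope: "organization" | "personal" | "unspecified";
      skill_version: string;
      owner_user_id?: string | null;
      skill_id?: string | null;
      skill_name?: string | null;
    }

    // Hypothetical helper: builds a one-line summary with assumed fallbacks.
    function describeSkillVersion(a: SkillVersionCreated): string {
      const skill = a.skill_name ?? a.skill_id ?? "unknown skill";
      // `owner_user_id` is unset for organization-owned skills.
      const owner =
        a.scope === "organization"
          ? "organization"
          : a.owner_user_id ?? "unknown owner";
      return `${skill} version ${a.skill_version} (owner: ${owner})`;
    }
    ```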

  - `ClaudeSurveyClosed object`

    An organization admin closed an in-app survey before its end date, which stopped the collection of responses. No event is recorded when a survey simply reaches its end date.

    - `type: optional "claude_survey_closed"`

      default: claude_survey_closed

    - `actor: APIActor or UserActor or UnauthenticatedUserActor or 9 more`

      - `APIActor object`

        - `type: optional "api_actor"`

          default: api_actor

        - `api_key_id: string`

        - `ip_address: string`

        - `user_agent: string`

      - `UserActor object`

        - `type: optional "user_actor"`

          default: user_actor

        - `email_address: string`

          format: email

        - `ip_address: string`

        - `user_agent: string`

        - `user_id: string`

      - `UnauthenticatedUserActor object`

        - `type: optional "unauthenticated_user_actor"`

          default: unauthenticated_user_actor

        - `ip_address: string`

        - `user_agent: string`

        - `unauthenticated_email_address: optional string or null`

          format: email

      - `AnthropicActor object`

        - `type: optional "anthropic_actor"`

          default: anthropic_actor

        - `email_address: optional string or null`

          format: email

      - `SystemActor object`

        Automated background processing performed by Anthropic systems, acting
        without a user or customer credential.

        - `type: optional "system_actor"`

          default: system_actor

        - `service: optional string or null`

          Name of the automated process that performed the action, when known.

      - `AgentActor object`

        An agent acting under its own identity rather than a user's.

        - `type: optional "agent_actor"`

          default: agent_actor

        - `agent_id: string`

          The agent's ID, such as "cagt_01HX...".

      - `AdminAPIKeyActor object`

        - `type: optional "admin_api_key_actor"`

          default: admin_api_key_actor

        - `admin_api_key_id: string`

        - `ip_address: string`

        - `user_agent: string`

      - `ServiceAccountActor object`

        - `type: optional "service_account_actor"`

          default: service_account_actor

        - `ip_address: string`

        - `service_account_id: string`

        - `user_agent: string`

      - `ScimDirectorySyncActor object`

        - `type: optional "scim_directory_sync_actor"`

          default: scim_directory_sync_actor

        - `directory_id: string`

        - `workos_event_id: string`

        - `idp_connection_type: optional string or null`

      - `FederatedIdentityActor object`

        A federated external workload authenticated via a verified OIDC token.

        Carries the verified issuer, subject, and audience claims from the
        presented JWT.

        - `type: optional "federated_identity_actor"`

          default: federated_identity_actor

        - `issuer: string`

        - `subject: string`

        - `audience: optional array of string`

        - `ip_address: optional string or null`

        - `user_agent: optional string or null`

      - `FederatedActor object`

        An external identity asserted by a trusted provider (a cloud-provider
        gateway or a customer-registered federation issuer), acting without an
        Anthropic-provisioned account or service account.

        - `type: optional "federated_actor"`

          default: federated_actor

        - `provider: Aws or Azure or Gcp or Oidc`

          - `Aws object`

            Asserting party: the AWS account the organization is bound to.

            - `type: optional "aws"`

              default: aws

            - `account_id: string`

            - `signed_principal: string`

              The AWS-signed ARN of the IAM principal that requested the token.

          - `Azure object`

            Asserting party: the Azure subscription the organization is bound to.

            - `type: optional "azure"`

              default: azure

            - `subscription_id: string`

          - `Gcp object`

            Asserting party: the GCP project the organization is bound to.

            - `type: optional "gcp"`

              default: gcp

            - `project_number: string`

          - `Oidc object`

            Asserting party: a customer-registered OIDC federation issuer.

            - `type: optional "oidc"`

              default: oidc

            - `issuer: optional string or null`

              The federation issuer's URL. Null when the presented credential failed verification.

        - `ip_address: optional string or null`

        - `subject: optional string or null`

          The provider's verified identifier for the caller; its form depends on the provider.

        - `user_agent: optional string or null`

      - `AttestedDeviceActor object`

        An attested mobile device authenticated via Apple App Attest.

        - `type: optional "attested_device_actor"`

          default: attested_device_actor

        - `external_client_id: string`

        - `kid_hash: string`

        - `ip_address: optional string or null`

        - `user_agent: optional string or null`

    - `survey_id: string`

      Tagged ID of the closed survey, e.g. "srvy_01HX...".

    - `id: optional string`

      Unique identifier for the activity, e.g. "activity_abcd1234".

    - `created_at: optional string`

      When this activity occurred.

      format: date-time

    - `organization_id: optional string or null`

      ID of the organization this activity is associated with.

    - `organization_uuid: optional string or null`

      UUID of the organization where the activity occurred. Null when the activity is not tied to an organization (for example, login and logout events or calls to the Compliance API).
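
    Because only early closure is recorded, the absence of this activity does not show that a survey is still open. A minimal sketch of what the feed alone can establish, assuming the full activity history for the survey is available; `closureStatus` and its return values are hypothetical.

    ```typescript
    // Minimal activity shape for this sketch.
    interface SurveyActivity {
      type?: string;
      survey_id?: string;
    }

    // Hypothetical helper. Assumption: `activities` holds the survey's full history.
    function closureStatus(
      surveyId: string,
      activities: SurveyActivity[],
    ): "closed_early" | "not_closed_early" {
      const closed = activities.some(
        (a) => a.type === "claude_survey_closed" && a.survey_id === surveyId,
      );
      // "not_closed_early" covers both running surveys and surveys that
      // reached their end date, since neither produces this activity.
      return closed ? "closed_early" : "not_closed_early";
    }
    ```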

  - `ClaudeSurveyCreated object`

    An organization admin launched an in-app survey to its chosen audience, opening it immediately or at a scheduled start time.

    - `type: optional "claude_survey_created"`

      default: claude_survey_created

    - `actor: APIActor or UserActor or UnauthenticatedUserActor or 9 more`

      - `APIActor object`

        - `type: optional "api_actor"`

          default: api_actor

        - `api_key_id: string`

        - `ip_address: string`

        - `user_agent: string`

      - `UserActor object`

        - `type: optional "user_actor"`

          default: user_actor

        - `email_address: string`

          format: email

        - `ip_address: string`

        - `user_agent: string`

        - `user_id: string`

      - `UnauthenticatedUserActor object`

        - `type: optional "unauthenticated_user_actor"`

          default: unauthenticated_user_actor

        - `ip_address: string`

        - `user_agent: string`

        - `unauthenticated_email_address: optional string or null`

          format: email

      - `AnthropicActor object`

        - `type: optional "anthropic_actor"`

          default: anthropic_actor

        - `email_address: optional string or null`

          format: email

      - `SystemActor object`

        Automated background processing performed by Anthropic systems, acting
        without a user or customer credential.

        - `type: optional "system_actor"`

          default: system_actor

        - `service: optional string or null`

          Name of the automated process that performed the action, when known.

      - `AgentActor object`

        An agent acting under its own identity rather than a user's.

        - `type: optional "agent_actor"`

          default: agent_actor

        - `agent_id: string`

          The agent's ID, such as "cagt_01HX...".

      - `AdminAPIKeyActor object`

        - `type: optional "admin_api_key_actor"`

          default: admin_api_key_actor

        - `admin_api_key_id: string`

        - `ip_address: string`

        - `user_agent: string`

      - `ServiceAccountActor object`

        - `type: optional "service_account_actor"`

          default: service_account_actor

        - `ip_address: string`

        - `service_account_id: string`

        - `user_agent: string`

      - `ScimDirectorySyncActor object`

        - `type: optional "scim_directory_sync_actor"`

          default: scim_directory_sync_actor

        - `directory_id: string`

        - `workos_event_id: string`

        - `idp_connection_type: optional string or null`

      - `FederatedIdentityActor object`

        A federated external workload authenticated via a verified OIDC token.

        Carries the verified issuer, subject, and audience claims from the
        presented JWT.

        - `type: optional "federated_identity_actor"`

          default: federated_identity_actor

        - `issuer: string`

        - `subject: string`

        - `audience: optional array of string`

        - `ip_address: optional string or null`

        - `user_agent: optional string or null`

      - `FederatedActor object`

        An external identity asserted by a trusted provider (a cloud-provider
        gateway or a customer-registered federation issuer), acting without an
        Anthropic-provisioned account or service account.

        - `type: optional "federated_actor"`

          default: federated_actor

        - `provider: Aws or Azure or Gcp or Oidc`

          - `Aws object`

            Asserting party: the AWS account the organization is bound to.

            - `type: optional "aws"`

              default: aws

            - `account_id: string`

            - `signed_principal: string`

              The AWS-signed ARN of the IAM principal that requested the token.

          - `Azure object`

            Asserting party: the Azure subscription the organization is bound to.

            - `type: optional "azure"`

              default: azure

            - `subscription_id: string`

          - `Gcp object`

            Asserting party: the GCP project the organization is bound to.

            - `type: optional "gcp"`

              default: gcp

            - `project_number: string`

          - `Oidc object`

            Asserting party: a customer-registered OIDC federation issuer.

            - `type: optional "oidc"`

              default: oidc

            - `issuer: optional string or null`

              The federation issuer's URL. Null when the presented credential failed verification.

        - `ip_address: optional string or null`

        - `subject: optional string or null`

          The provider's verified identifier for the caller; its form depends on the provider.

        - `user_agent: optional string or null`

      - `AttestedDeviceActor object`

        An attested mobile device authenticated via Apple App Attest.

        - `type: optional "attested_device_actor"`

          default: attested_device_actor

        - `external_client_id: string`

        - `kid_hash: string`

        - `ip_address: optional string or null`

        - `user_agent: optional string or null`

    - `all_members: boolean`

      Whether the survey was opened to every member of the organization. When `false`, it was opened to members who, at launch, were in any of the selected groups, departments, or cost centers.

    - `survey_id: string`

      Tagged ID of the created survey, e.g. "srvy_01HX...".

    - `id: optional string`

      Unique identifier for the activity, e.g. "activity_abcd1234".

    - `audience_cost_centers: optional array of string`

      Cost center values the admin selected, exactly as the organization's identity provider sends them through SCIM. Empty when the survey did not target by cost center.

    - `audience_departments: optional array of string`

      Department values the admin selected, exactly as the organization's identity provider sends them through SCIM. Empty when the survey did not target by department.

    - `audience_group_ids: optional array of string`

      Tagged IDs of the groups the survey was opened to, e.g. "rbac_group_01HX...".

    - `created_at: optional string`

      When this activity occurred.

      format: date-time

    - `organization_id: optional string or null`

      ID of the organization this activity is associated with.

    - `organization_uuid: optional string or null`

      UUID of the organization where the activity occurred. Null when the activity is not tied to an organization (for example, login and logout events or calls to the Compliance API).

    - `survey_name: string`

      **Deprecated**

      Always empty: the survey's name is no longer recorded. Use `survey_id` to identify the survey.
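
    The audience fields combine as a union: when `all_members` is `false`, matching any one group, department, or cost center is enough. A minimal sketch of that rule, assuming you keep your own snapshot of each member's attributes at launch; `MemberSnapshot` and `wasInAudience` are hypothetical.

    ```typescript
    // Audience fields of a claude_survey_created activity.
    interface SurveyAudience {
      all_members: boolean;
      audience_group_ids?: string[];
      audience_departments?: string[];
      audience_cost_centers?: string[];
    }

    // Hypothetical: the member's attributes at launch, from your own records.
    interface MemberSnapshot {
      groupIds: string[];
      department?: string;
      costCenter?: string;
    }

    function wasInAudience(s: SurveyAudience, m: MemberSnapshot): boolean {
      if (s.all_members) return true;
      const has = (list: string[] | undefined, value: string | undefined) =>
        value !== undefined && (list ?? []).includes(value);
      return (
        m.groupIds.some((id) => has(s.audience_group_ids, id)) ||
        has(s.audience_departments, m.department) ||
        has(s.audience_cost_centers, m.costCenter)
      );
    }
    ```

    Using attributes from launch time matters, because a member's current department or groups may differ from the ones that determined the audience.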

  - `ClaudeSurveyDeleted object`

    An organization admin permanently deleted a closed in-app survey together with every response collected for it.

    - `type: optional "claude_survey_deleted"`

      default: claude_survey_deleted

    - `actor: APIActor or UserActor or UnauthenticatedUserActor or 9 more`

      - `APIActor object`

        - `type: optional "api_actor"`

          default: api_actor

        - `api_key_id: string`

        - `ip_address: string`

        - `user_agent: string`

      - `UserActor object`

        - `type: optional "user_actor"`

          default: user_actor

        - `email_address: string`

          format: email

        - `ip_address: string`

        - `user_agent: string`

        - `user_id: string`

      - `UnauthenticatedUserActor object`

        - `type: optional "unauthenticated_user_actor"`

          default: unauthenticated_user_actor

        - `ip_address: string`

        - `user_agent: string`

        - `unauthenticated_email_address: optional string or null`

          format: email

      - `AnthropicActor object`

        - `type: optional "anthropic_actor"`

          default: anthropic_actor

        - `email_address: optional string or null`

          format: email

      - `SystemActor object`

        Automated background processing performed by Anthropic systems, acting
        without a user or customer credential.

        - `type: optional "system_actor"`

          default: system_actor

        - `service: optional string or null`

          Name of the automated process that performed the action, when known.

      - `AgentActor object`

        An agent acting under its own identity rather than a user's.

        - `type: optional "agent_actor"`

          default: agent_actor

        - `agent_id: string`

          The agent's ID, such as "cagt_01HX...".

      - `AdminAPIKeyActor object`

        - `type: optional "admin_api_key_actor"`

          default: admin_api_key_actor

        - `admin_api_key_id: string`

        - `ip_address: string`

        - `user_agent: string`

      - `ServiceAccountActor object`

        - `type: optional "service_account_actor"`

          default: service_account_actor

        - `ip_address: string`

        - `service_account_id: string`

        - `user_agent: string`

      - `ScimDirectorySyncActor object`

        - `type: optional "scim_directory_sync_actor"`

          default: scim_directory_sync_actor

        - `directory_id: string`

        - `workos_event_id: string`

        - `idp_connection_type: optional string or null`

      - `FederatedIdentityActor object`

        A federated external workload authenticated via a verified OIDC token.

        Carries the verified issuer, subject, and audience claims from the
        presented JWT.

        - `type: optional "federated_identity_actor"`

          default: federated_identity_actor

        - `issuer: string`

        - `subject: string`

        - `audience: optional array of string`

        - `ip_address: optional string or null`

        - `user_agent: optional string or null`

      - `FederatedActor object`

        An external identity asserted by a trusted provider (a cloud-provider
        gateway or a customer-registered federation issuer), acting without an
        Anthropic-provisioned account or service account.

        - `type: optional "federated_actor"`

          default: federated_actor

        - `provider: Aws or Azure or Gcp or Oidc`

          - `Aws object`

            Asserting party: the AWS account the organization is bound to.

            - `type: optional "aws"`

              default: aws

            - `account_id: string`

            - `signed_principal: string`

              The AWS-signed ARN of the IAM principal that requested the token.

          - `Azure object`

            Asserting party: the Azure subscription the organization is bound to.

            - `type: optional "azure"`

              default: azure

            - `subscription_id: string`

          - `Gcp object`

            Asserting party: the GCP project the organization is bound to.

            - `type: optional "gcp"`

              default: gcp

            - `project_number: string`

          - `Oidc object`

            Asserting party: a customer-registered OIDC federation issuer.

            - `type: optional "oidc"`

              default: oidc

            - `issuer: optional string or null`

              The federation issuer's URL. Null when the presented credential failed verification.

        - `ip_address: optional string or null`

        - `subject: optional string or null`

          The provider's verified identifier for the caller; its form depends on the provider.

        - `user_agent: optional string or null`

      - `AttestedDeviceActor object`

        An attested mobile device authenticated via Apple App Attest.

        - `type: optional "attested_device_actor"`

          default: attested_device_actor

        - `external_client_id: string`

        - `kid_hash: string`

        - `ip_address: optional string or null`

        - `user_agent: optional string or null`

    - `response_count: number`

      The number of submitted responses that were deleted with the survey.

    - `survey_id: string`

      Tagged ID of the deleted survey, e.g. "srvy_01HX...".

    - `id: optional string`

      Unique identifier for the activity, e.g. "activity_abcd1234".

    - `created_at: optional string`

      When this activity occurred.

      format: date-time

    - `organization_id: optional string or null`

      ID of the organization this activity is associated with.

    - `organization_uuid: optional string or null`

      UUID of the organization where the activity occurred. Null when the activity is not tied to an organization (for example, login and logout events or calls to the Compliance API).
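
    Since the responses themselves are gone after deletion, `response_count` records how many were removed. A minimal sketch of totaling it over a list of activities, assuming each deletion appears once in the list; `totalDeletedResponses` is a hypothetical name.

    ```typescript
    // Minimal activity shape for this sketch.
    interface DeletionCandidate {
      type?: string;
      response_count?: number;
    }

    // Hypothetical helper. Assumption: each deletion appears once in the input.
    function totalDeletedResponses(activities: DeletionCandidate[]): number {
      return activities
        .filter((a) => a.type === "claude_survey_deleted")
        .reduce((sum, a) => sum + (a.response_count ?? 0), 0);
    }
    ```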

  - `ClaudeSurveyResponseSubmitted object`

    A member submitted a response to an in-app survey run by their organization. The record omits the response content. A retried submission can produce more than one record for the same response.

    - `type: optional "claude_survey_response_submitted"`

      default: claude_survey_response_submitted

    - `actor: APIActor or UserActor or UnauthenticatedUserActor or 9 more`

      - `APIActor object`

        - `type: optional "api_actor"`

          default: api_actor

        - `api_key_id: string`

        - `ip_address: string`

        - `user_agent: string`

      - `UserActor object`

        - `type: optional "user_actor"`

          default: user_actor

        - `email_address: string`

          format: email

        - `ip_address: string`

        - `user_agent: string`

        - `user_id: string`

      - `UnauthenticatedUserActor object`

        - `type: optional "unauthenticated_user_actor"`

          default: unauthenticated_user_actor

        - `ip_address: string`

        - `user_agent: string`

        - `unauthenticated_email_address: optional string or null`

          format: email

      - `AnthropicActor object`

        - `type: optional "anthropic_actor"`

          default: anthropic_actor

        - `email_address: optional string or null`

          format: email

      - `SystemActor object`

        Automated background processing performed by Anthropic systems, acting
        without a user or customer credential.

        - `type: optional "system_actor"`

          default: system_actor

        - `service: optional string or null`

          Name of the automated process that performed the action, when known.

      - `AgentActor object`

        An agent acting under its own identity rather than a user's.

        - `type: optional "agent_actor"`

          default: agent_actor

        - `agent_id: string`

          The agent's ID, such as "cagt_01HX...".

      - `AdminAPIKeyActor object`

        - `type: optional "admin_api_key_actor"`

          default: admin_api_key_actor

        - `admin_api_key_id: string`

        - `ip_address: string`

        - `user_agent: string`

      - `ServiceAccountActor object`

        - `type: optional "service_account_actor"`

          default: service_account_actor

        - `ip_address: string`

        - `service_account_id: string`

        - `user_agent: string`

      - `ScimDirectorySyncActor object`

        - `type: optional "scim_directory_sync_actor"`

          default: scim_directory_sync_actor

        - `directory_id: string`

        - `workos_event_id: string`

        - `idp_connection_type: optional string or null`

      - `FederatedIdentityActor object`

        A federated external workload authenticated via a verified OIDC token.

        Carries the verified issuer, subject, and audience claims from the
        presented JWT.

        - `type: optional "federated_identity_actor"`

          default: federated_identity_actor

        - `issuer: string`

        - `subject: string`

        - `audience: optional array of string`

        - `ip_address: optional string or null`

        - `user_agent: optional string or null`

      - `FederatedActor object`

        An external identity asserted by a trusted provider (a cloud-provider
        gateway or a customer-registered federation issuer), acting without an
        Anthropic-provisioned account or service account.

        - `type: optional "federated_actor"`

          default: federated_actor

        - `provider: Aws or Azure or Gcp or Oidc`

          - `Aws object`

            Asserting party: the AWS account the organization is bound to.

            - `type: optional "aws"`

              default: aws

            - `account_id: string`

            - `signed_principal: string`

              The AWS-signed ARN of the IAM principal that requested the token.

          - `Azure object`

            Asserting party: the Azure subscription the organization is bound to.

            - `type: optional "azure"`

              default: azure

            - `subscription_id: string`

          - `Gcp object`

            Asserting party: the GCP project the organization is bound to.

            - `type: optional "gcp"`

              default: gcp

            - `project_number: string`

          - `Oidc object`

            Asserting party: a customer-registered OIDC federation issuer.

            - `type: optional "oidc"`

              default: oidc

            - `issuer: optional string or null`

              The federation issuer's URL. Null when the presented credential failed verification.

        - `ip_address: optional string or null`

        - `subject: optional string or null`

          The provider's verified identifier for the caller; its form depends on the provider.

        - `user_agent: optional string or null`

      - `AttestedDeviceActor object`

        An attested mobile device authenticated via Apple App Attest.

        - `type: optional "attested_device_actor"`

          default: attested_device_actor

        - `external_client_id: string`

        - `kid_hash: string`

        - `ip_address: optional string or null`

        - `user_agent: optional string or null`

    - `survey_id: string`

      Tagged ID of the survey that was answered, e.g. "srvy_01HX...".

    - `id: optional string`

      Unique identifier for the activity, e.g. "activity_abcd1234".

    - `created_at: optional string`

      When this activity occurred.

      format: date-time

    - `organization_id: optional string or null`

      ID of the organization this activity is associated with.

    - `organization_uuid: optional string or null`

      UUID of the organization where the activity occurred. Null when the activity is not tied to an organization (for example, login and logout events or calls to the Compliance API).
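
    Because retries can record the same response more than once, counting records can overstate participation. A minimal sketch that counts distinct respondents per survey instead, reading only records whose actor is a `user_actor`; `countRespondents` is a hypothetical name.

    ```typescript
    // Subset of a claude_survey_response_submitted activity.
    interface ResponseSubmitted {
      survey_id: string;
      actor: { type?: string; user_id?: string };
    }

    // Hypothetical helper: counts each (survey_id, user_id) pair once.
    function countRespondents(activities: ResponseSubmitted[]): Map<string, number> {
      const usersBySurvey = new Map<string, Set<string>>();
      for (const a of activities) {
        // Skip records that cannot be attributed to a member.
        if (a.actor.type !== "user_actor" || a.actor.user_id === undefined) continue;
        const users = usersBySurvey.get(a.survey_id) ?? new Set<string>();
        users.add(a.actor.user_id);
        usersBySurvey.set(a.survey_id, users);
      }
      const counts = new Map<string, number>();
      usersBySurvey.forEach((users, surveyId) => counts.set(surveyId, users.size));
      return counts;
    }
    ```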

  - `ClaudeSurveyResponsesExported object`

    An organization admin downloaded a survey's responses as a CSV file with one row per response. Each row contains the member's email address; the groups, department, and cost center they were invited through; the product they answered in; the submission time; and their answers. The email address is blank if it is no longer available, for example because the member left the organization.
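
    Exports contain member email addresses and answers, so they may be worth reviewing separately. A minimal sketch of building a request path filtered to this activity type with `activity_types[]`, assuming array parameters are sent by repeating the key; `activitiesPath` is a hypothetical name, and the host and authentication are omitted.

    ```typescript
    // Hypothetical helper. Assumption: arrays are encoded as repeated keys.
    function activitiesPath(activityTypes: string[]): string {
      const params = new URLSearchParams();
      for (const activityType of activityTypes) {
        params.append("activity_types[]", activityType);
      }
      // URLSearchParams percent-encodes the brackets in the key.
      return `/v1/compliance/activities?${params.toString()}`;
    }

    const exportsPath = activitiesPath(["claude_survey_responses_exported"]);
    ```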

    - `type: optional "claude_survey_responses_exported"`

      default: claude_survey_responses_exported

    - `actor: APIActor or UserActor or UnauthenticatedUserActor or 9 more`

      - `APIActor object`

        - `type: optional "api_actor"`

          default: api_actor

        - `api_key_id: string`

        - `ip_address: string`

        - `user_agent: string`

      - `UserActor object`

        - `type: optional "user_actor"`

          default: user_actor

        - `email_address: string`

          format: email

        - `ip_address: string`

        - `user_agent: string`

        - `user_id: string`

      - `UnauthenticatedUserActor object`

        - `type: optional "unauthenticated_user_actor"`

          default: unauthenticated_user_actor

        - `ip_address: string`

        - `user_agent: string`

        - `unauthenticated_email_address: optional string or null`

          format: email

      - `AnthropicActor object`

        - `type: optional "anthropic_actor"`

          default: anthropic_actor

        - `email_address: optional string or null`

          format: email

      - `SystemActor object`

        Automated background processing performed by Anthropic systems, acting
        without a user or customer credential.

        - `type: optional "system_actor"`

          default: system_actor

        - `service: optional string or null`

          Name of the automated process that performed the action, when known.

      - `AgentActor object`

        An agent acting under its own identity rather than a user's.

        - `type: optional "agent_actor"`

          default: agent_actor

        - `agent_id: string`

          The agent's ID, such as "cagt_01HX...".

      - `AdminAPIKeyActor object`

        - `type: optional "admin_api_key_actor"`

          default: admin_api_key_actor

        - `admin_api_key_id: string`

        - `ip_address: string`

        - `user_agent: string`

      - `ServiceAccountActor object`

        - `type: optional "service_account_actor"`

          default: service_account_actor

        - `ip_address: string`

        - `service_account_id: string`

        - `user_agent: string`

      - `ScimDirectorySyncActor object`

        - `type: optional "scim_directory_sync_actor"`

          default: scim_directory_sync_actor

        - `directory_id: string`

        - `workos_event_id: string`

        - `idp_connection_type: optional string or null`

      - `FederatedIdentityActor object`

        A federated external workload authenticated via a verified OIDC token.

        Carries the verified issuer, subject, and audience claims from the
        presented JWT.

        - `type: optional "federated_identity_actor"`

          default: federated_identity_actor

        - `issuer: string`

        - `subject: string`

        - `audience: optional array of string`

        - `ip_address: optional string or null`

        - `user_agent: optional string or null`

      - `FederatedActor object`

        An external identity asserted by a trusted provider — a cloud-provider
        gateway or a customer-registered federation issuer — acting without an
        Anthropic-provisioned account or service account.

        - `type: optional "federated_actor"`

          default: federated_actor

        - `provider: Aws or Azure or Gcp or Oidc`

          - `Aws object`

            Asserting party: the AWS account the organization is bound to.

            - `type: optional "aws"`

              default: aws

            - `account_id: string`

            - `signed_principal: string`

              The AWS-signed ARN of the IAM principal that requested the token.

          - `Azure object`

            Asserting party: the Azure subscription the organization is bound to.

            - `type: optional "azure"`

              default: azure

            - `subscription_id: string`

          - `Gcp object`

            Asserting party: the GCP project the organization is bound to.

            - `type: optional "gcp"`

              default: gcp

            - `project_number: string`

          - `Oidc object`

            Asserting party: a customer-registered OIDC federation issuer.

            - `type: optional "oidc"`

              default: oidc

            - `issuer: optional string or null`

              The federation issuer's URL. Null when the presented credential failed verification.

        - `ip_address: optional string or null`

        - `subject: optional string or null`

          The provider's verified identifier for the caller; its form depends on the provider.

        - `user_agent: optional string or null`

      - `AttestedDeviceActor object`

        An attested mobile device authenticated via Apple App Attest.

        - `type: optional "attested_device_actor"`

          default: attested_device_actor

        - `external_client_id: string`

        - `kid_hash: string`

        - `ip_address: optional string or null`

        - `user_agent: optional string or null`
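
      The `provider` field of `FederatedActor` is itself a union keyed on `type`, and each variant names its asserting party with a different field. A minimal sketch of reading it, with a fallback because the schema marks `type` optional. The `Provider` type and the `assertingParty` helper are hypothetical names, not part of any SDK.

      ```typescript
      // Hypothetical type transcribed from the `provider` schema.
      // `type` is optional on every provider object.
      type Provider =
        | { type?: "aws"; account_id: string; signed_principal: string }
        | { type?: "azure"; subscription_id: string }
        | { type?: "gcp"; project_number: string }
        | { type?: "oidc"; issuer?: string | null };

      // Hypothetical helper: describe the party that asserted the identity.
      function assertingParty(p: Provider): string {
        switch (p.type) {
          case "aws":
            return `AWS account ${p.account_id}`;
          case "azure":
            return `Azure subscription ${p.subscription_id}`;
          case "gcp":
            return `GCP project ${p.project_number}`;
          case "oidc":
            // A null issuer means the credential failed verification.
            if (p.issuer === null) return "OIDC issuer (verification failed)";
            // An omitted issuer is reported separately from an explicit null.
            if (p.issuer === undefined) return "OIDC issuer (not reported)";
            return `OIDC issuer ${p.issuer}`;
          default:
            return "provider type not reported";
        }
      }
      ```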

    - `response_count: number`

      The number of submitted responses included in the export.

    - `survey_id: string`

      Tagged ID of the exported survey, e.g. "srvy_01HX...".

    - `id: optional string`

      Unique identifier for the activity, e.g. "activity_abcd1234".

    - `created_at: optional string`

      When this activity occurred.

      format: date-time

    - `organization_id: optional string or null`

      ID of the organization this activity is associated with.

    - `organization_uuid: optional string or null`

      UUID of the organization where the activity occurred. Null when the activity is not tied to an organization (for example, login and logout events or calls to the Compliance API).

  - `ClaudeUserSeatTierUpdated object`

    An organization member's seat tier was changed. A null `previous_seat_tier` means the member previously had no seat assigned; a null `current_seat_tier` means the seat was removed.

    - `type: optional "claude_user_seat_tier_updated"`

      default: claude_user_seat_tier_updated

    - `actor: APIActor or UserActor or UnauthenticatedUserActor or 9 more`

      - `APIActor object`

        - `type: optional "api_actor"`

          default: api_actor

        - `api_key_id: string`

        - `ip_address: string`

        - `user_agent: string`

      - `UserActor object`

        - `type: optional "user_actor"`

          default: user_actor

        - `email_address: string`

          format: email

        - `ip_address: string`

        - `user_agent: string`

        - `user_id: string`

      - `UnauthenticatedUserActor object`

        - `type: optional "unauthenticated_user_actor"`

          default: unauthenticated_user_actor

        - `ip_address: string`

        - `user_agent: string`

        - `unauthenticated_email_address: optional string or null`

          format: email

      - `AnthropicActor object`

        - `type: optional "anthropic_actor"`

          default: anthropic_actor

        - `email_address: optional string or null`

          format: email

      - `SystemActor object`

        Automated background processing performed by Anthropic systems, acting
        without a user or customer credential.

        - `type: optional "system_actor"`

          default: system_actor

        - `service: optional string or null`

          Name of the automated process that performed the action, when known.

      - `AgentActor object`

        An agent acting under its own identity rather than a user's.

        - `type: optional "agent_actor"`

          default: agent_actor

        - `agent_id: string`

          The agent's ID, such as "cagt_01HX...".

      - `AdminAPIKeyActor object`

        - `type: optional "admin_api_key_actor"`

          default: admin_api_key_actor

        - `admin_api_key_id: string`

        - `ip_address: string`

        - `user_agent: string`

      - `ServiceAccountActor object`

        - `type: optional "service_account_actor"`

          default: service_account_actor

        - `ip_address: string`

        - `service_account_id: string`

        - `user_agent: string`

      - `ScimDirectorySyncActor object`

        - `type: optional "scim_directory_sync_actor"`

          default: scim_directory_sync_actor

        - `directory_id: string`

        - `workos_event_id: string`

        - `idp_connection_type: optional string or null`

      - `FederatedIdentityActor object`

        A federated external workload authenticated via a verified OIDC token.

        Carries the verified issuer, subject, and audience claims from the
        presented JWT.

        - `type: optional "federated_identity_actor"`

          default: federated_identity_actor

        - `issuer: string`

        - `subject: string`

        - `audience: optional array of string`

        - `ip_address: optional string or null`

        - `user_agent: optional string or null`

      - `FederatedActor object`

        An external identity asserted by a trusted provider — a cloud-provider
        gateway or a customer-registered federation issuer — acting without an
        Anthropic-provisioned account or service account.

        - `type: optional "federated_actor"`

          default: federated_actor

        - `provider: Aws or Azure or Gcp or Oidc`

          - `Aws object`

            Asserting party: the AWS account the organization is bound to.

            - `type: optional "aws"`

              default: aws

            - `account_id: string`

            - `signed_principal: string`

              The AWS-signed ARN of the IAM principal that requested the token.

          - `Azure object`

            Asserting party: the Azure subscription the organization is bound to.

            - `type: optional "azure"`

              default: azure

            - `subscription_id: string`

          - `Gcp object`

            Asserting party: the GCP project the organization is bound to.

            - `type: optional "gcp"`

              default: gcp

            - `project_number: string`

          - `Oidc object`

            Asserting party: a customer-registered OIDC federation issuer.

            - `type: optional "oidc"`

              default: oidc

            - `issuer: optional string or null`

              The federation issuer's URL. Null when the presented credential failed verification.

        - `ip_address: optional string or null`

        - `subject: optional string or null`

          The provider's verified identifier for the caller; its form depends on the provider.

        - `user_agent: optional string or null`

      - `AttestedDeviceActor object`

        An attested mobile device authenticated via Apple App Attest.

        - `type: optional "attested_device_actor"`

          default: attested_device_actor

        - `external_client_id: string`

        - `kid_hash: string`

        - `ip_address: optional string or null`

        - `user_agent: optional string or null`
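
      The actor variants share no common identifier field, so a client that wants one label per actor has to branch on `type`. One possible approach is sketched here. The field chosen for each variant is an assumption about what is most useful to display, and `Actor`, `LABEL_FIELD`, and `actorLabel` are hypothetical names.

      ```typescript
      // Hypothetical loose shape covering every actor variant.
      type Actor = { type?: string; [field: string]: unknown };

      // Assumption: the field picked per variant is a display choice, not an API rule.
      const LABEL_FIELD: Record<string, string> = {
        api_actor: "api_key_id",
        user_actor: "user_id",
        unauthenticated_user_actor: "unauthenticated_email_address",
        anthropic_actor: "email_address",
        system_actor: "service",
        agent_actor: "agent_id",
        admin_api_key_actor: "admin_api_key_id",
        service_account_actor: "service_account_id",
        scim_directory_sync_actor: "directory_id",
        federated_identity_actor: "subject",
        federated_actor: "subject",
        attested_device_actor: "external_client_id",
      };

      // Hypothetical helper: "<type>:<value>", or just the type when the
      // chosen field is null, omitted, or the type is unrecognized.
      function actorLabel(actor: Actor): string {
        const kind = actor.type ?? "unknown_actor";
        const field: string | undefined = LABEL_FIELD[kind];
        const value = field === undefined ? undefined : actor[field];
        return typeof value === "string" ? `${kind}:${value}` : kind;
      }
      ```

      Falling back to the bare type keeps the label usable for variants whose identifying field is nullable, such as `SystemActor.service`.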

    - `user_email: string`

      Email address of the member at the time of the change.

    - `user_id: string`

      Tagged ID of the member whose seat tier changed.

    - `id: optional string`

      Unique identifier for the activity, e.g. "activity_abcd1234".

    - `created_at: optional string`

      When this activity occurred.

      format: date-time

    - `current_seat_tier: optional string or null`

      The member's seat tier after this change, or null if the seat was removed.

    - `organization_id: optional string or null`

      ID of the organization this activity is associated with.

    - `organization_uuid: optional string or null`

      UUID of the organization where the activity occurred. Null when the activity is not tied to an organization (for example, login and logout events or calls to the Compliance API).

    - `previous_seat_tier: optional string or null`

      The member's seat tier before this change, or null if no seat was assigned.
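
    The null rules for `previous_seat_tier` and `current_seat_tier` determine whether a seat was assigned, removed, or changed. A minimal sketch that keeps an omitted field apart from null; `SeatTierUpdate` and `classifySeatChange` are hypothetical names.

    ```typescript
    // Hypothetical subset of the ClaudeUserSeatTierUpdated fields.
    interface SeatTierUpdate {
      previous_seat_tier?: string | null;
      current_seat_tier?: string | null;
    }

    type SeatChange = "assigned" | "removed" | "changed" | "unknown";

    // Hypothetical helper. An omitted tier is reported as "unknown".
    function classifySeatChange(a: SeatTierUpdate): SeatChange {
      if (a.previous_seat_tier === undefined || a.current_seat_tier === undefined) {
        return "unknown";
      }
      const hadSeat = a.previous_seat_tier !== null;
      const hasSeat = a.current_seat_tier !== null;
      if (!hadSeat && hasSeat) return "assigned";
      if (hadSeat && !hasSeat) return "removed";
      if (hadSeat && hasSeat) return "changed";
      return "unknown"; // both tiers are null
    }
    ```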

  - `CliPluginExecPolicyUpdated object`

    An admin set or cleared the per-operation permission ceiling for a plugin CLI.

    - `type: optional "cli_plugin_exec_policy_updated"`

      default: cli_plugin_exec_policy_updated

    - `actor: APIActor or UserActor or UnauthenticatedUserActor or 9 more`

      - `APIActor object`

        - `type: optional "api_actor"`

          default: api_actor

        - `api_key_id: string`

        - `ip_address: string`

        - `user_agent: string`

      - `UserActor object`

        - `type: optional "user_actor"`

          default: user_actor

        - `email_address: string`

          format: email

        - `ip_address: string`

        - `user_agent: string`

        - `user_id: string`

      - `UnauthenticatedUserActor object`

        - `type: optional "unauthenticated_user_actor"`

          default: unauthenticated_user_actor

        - `ip_address: string`

        - `user_agent: string`

        - `unauthenticated_email_address: optional string or null`

          format: email

      - `AnthropicActor object`

        - `type: optional "anthropic_actor"`

          default: anthropic_actor

        - `email_address: optional string or null`

          format: email

      - `SystemActor object`

        Automated background processing performed by Anthropic systems, acting
        without a user or customer credential.

        - `type: optional "system_actor"`

          default: system_actor

        - `service: optional string or null`

          Name of the automated process that performed the action, when known.

      - `AgentActor object`

        An agent acting under its own identity rather than a user's.

        - `type: optional "agent_actor"`

          default: agent_actor

        - `agent_id: string`

          The agent's ID, such as "cagt_01HX...".

      - `AdminAPIKeyActor object`

        - `type: optional "admin_api_key_actor"`

          default: admin_api_key_actor

        - `admin_api_key_id: string`

        - `ip_address: string`

        - `user_agent: string`

      - `ServiceAccountActor object`

        - `type: optional "service_account_actor"`

          default: service_account_actor

        - `ip_address: string`

        - `service_account_id: string`

        - `user_agent: string`

      - `ScimDirectorySyncActor object`

        - `type: optional "scim_directory_sync_actor"`

          default: scim_directory_sync_actor

        - `directory_id: string`

        - `workos_event_id: string`

        - `idp_connection_type: optional string or null`

      - `FederatedIdentityActor object`

        A federated external workload authenticated via a verified OIDC token.

        Carries the verified issuer, subject, and audience claims from the
        presented JWT.

        - `type: optional "federated_identity_actor"`

          default: federated_identity_actor

        - `issuer: string`

        - `subject: string`

        - `audience: optional array of string`

        - `ip_address: optional string or null`

        - `user_agent: optional string or null`

      - `FederatedActor object`

        An external identity asserted by a trusted provider — a cloud-provider
        gateway or a customer-registered federation issuer — acting without an
        Anthropic-provisioned account or service account.

        - `type: optional "federated_actor"`

          default: federated_actor

        - `provider: Aws or Azure or Gcp or Oidc`

          - `Aws object`

            Asserting party: the AWS account the organization is bound to.

            - `type: optional "aws"`

              default: aws

            - `account_id: string`

            - `signed_principal: string`

              The AWS-signed ARN of the IAM principal that requested the token.

          - `Azure object`

            Asserting party: the Azure subscription the organization is bound to.

            - `type: optional "azure"`

              default: azure

            - `subscription_id: string`

          - `Gcp object`

            Asserting party: the GCP project the organization is bound to.

            - `type: optional "gcp"`

              default: gcp

            - `project_number: string`

          - `Oidc object`

            Asserting party: a customer-registered OIDC federation issuer.

            - `type: optional "oidc"`

              default: oidc

            - `issuer: optional string or null`

              The federation issuer's URL. Null when the presented credential failed verification.

        - `ip_address: optional string or null`

        - `subject: optional string or null`

          The provider's verified identifier for the caller; its form depends on the provider.

        - `user_agent: optional string or null`

      - `AttestedDeviceActor object`

        An attested mobile device authenticated via Apple App Attest.

        - `type: optional "attested_device_actor"`

          default: attested_device_actor

        - `external_client_id: string`

        - `kid_hash: string`

        - `ip_address: optional string or null`

        - `user_agent: optional string or null`

    - `cli_name: string`

      CLI name as declared by the plugin manifest.

    - `marketplace_id: string`

      ID of the marketplace that owns the plugin.

    - `op_name: string`

      Operation name, or `*` for the per-CLI default.

    - `plugin_id: string`

      Plugin ID resolved from the URL.

    - `plugin_name: string`

      Plugin name within its marketplace.

    - `id: optional string`

      Unique identifier for the activity, e.g. "activity_abcd1234".

    - `created_at: optional string`

      When this activity occurred.

      format: date-time

    - `max_permission: optional string or null`

      New max_permission value ('allow' | 'ask' | 'blocked'), or null when cleared

    - `organization_id: optional string or null`

      ID of the organization this activity is associated with.

    - `organization_uuid: optional string or null`

      UUID of the organization where the activity occurred. Null when the activity is not tied to an organization (for example, login and logout events or calls to the Compliance API).

    - `previous_max_permission: optional string or null`

      Maximum permission the operation had before this change (`allow`, `ask`, or `blocked`), or null when no policy existed for the operation.
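
    Null carries a different meaning on each side of this change: no earlier policy for `previous_max_permission`, a cleared policy for `max_permission`. A sketch of rendering one change as an audit line, keeping an omitted field apart from null; the type names, the `describePolicyChange` helper, and the output format are hypothetical.

    ```typescript
    type MaxPermission = "allow" | "ask" | "blocked";

    // Hypothetical subset of the CliPluginExecPolicyUpdated fields.
    interface ExecPolicyUpdate {
      plugin_name: string;
      cli_name: string;
      op_name: string;
      previous_max_permission?: MaxPermission | null;
      max_permission?: MaxPermission | null;
    }

    // Hypothetical helper. An omitted value is shown as "not reported".
    function describePolicyChange(a: ExecPolicyUpdate): string {
      // "*" targets the per-CLI default rather than a single operation.
      const target =
        a.op_name === "*" ? `${a.cli_name} (default)` : `${a.cli_name} ${a.op_name}`;
      const label = (value: MaxPermission | null | undefined, whenNull: string) =>
        value === undefined ? "not reported" : value ?? whenNull;
      const before = label(a.previous_max_permission, "no policy");
      const after = label(a.max_permission, "cleared");
      return `${a.plugin_name}: ${target}: ${before} -> ${after}`;
    }
    ```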

  - `ClaudeCommandCreated object`

    A command was created.

    - `type: optional "claude_command_created"`

      default: claude_command_created

    - `actor: APIActor or UserActor or UnauthenticatedUserActor or 9 more`

      - `APIActor object`

        - `type: optional "api_actor"`

          default: api_actor

        - `api_key_id: string`

        - `ip_address: string`

        - `user_agent: string`

      - `UserActor object`

        - `type: optional "user_actor"`

          default: user_actor

        - `email_address: string`

          format: email

        - `ip_address: string`

        - `user_agent: string`

        - `user_id: string`

      - `UnauthenticatedUserActor object`

        - `type: optional "unauthenticated_user_actor"`

          default: unauthenticated_user_actor

        - `ip_address: string`

        - `user_agent: string`

        - `unauthenticated_email_address: optional string or null`

          format: email

      - `AnthropicActor object`

        - `type: optional "anthropic_actor"`

          default: anthropic_actor

        - `email_address: optional string or null`

          format: email

      - `SystemActor object`

        Automated background processing performed by Anthropic systems, acting
        without a user or customer credential.

        - `type: optional "system_actor"`

          default: system_actor

        - `service: optional string or null`

          Name of the automated process that performed the action, when known.

      - `AgentActor object`

        An agent acting under its own identity rather than a user's.

        - `type: optional "agent_actor"`

          default: agent_actor

        - `agent_id: string`

          The agent's ID, such as "cagt_01HX...".

      - `AdminAPIKeyActor object`

        - `type: optional "admin_api_key_actor"`

          default: admin_api_key_actor

        - `admin_api_key_id: string`

        - `ip_address: string`

        - `user_agent: string`

      - `ServiceAccountActor object`

        - `type: optional "service_account_actor"`

          default: service_account_actor

        - `ip_address: string`

        - `service_account_id: string`

        - `user_agent: string`

      - `ScimDirectorySyncActor object`

        - `type: optional "scim_directory_sync_actor"`

          default: scim_directory_sync_actor

        - `directory_id: string`

        - `workos_event_id: string`

        - `idp_connection_type: optional string or null`

      - `FederatedIdentityActor object`

        A federated external workload authenticated via a verified OIDC token.

        Carries the verified issuer, subject, and audience claims from the
        presented JWT.

        - `type: optional "federated_identity_actor"`

          default: federated_identity_actor

        - `issuer: string`

        - `subject: string`

        - `audience: optional array of string`

        - `ip_address: optional string or null`

        - `user_agent: optional string or null`

      - `FederatedActor object`

        An external identity asserted by a trusted provider — a cloud-provider
        gateway or a customer-registered federation issuer — acting without an
        Anthropic-provisioned account or service account.

        - `type: optional "federated_actor"`

          default: federated_actor

        - `provider: Aws or Azure or Gcp or Oidc`

          - `Aws object`

            Asserting party: the AWS account the organization is bound to.

            - `type: optional "aws"`

              default: aws

            - `account_id: string`

            - `signed_principal: string`

              The AWS-signed ARN of the IAM principal that requested the token.

          - `Azure object`

            Asserting party: the Azure subscription the organization is bound to.

            - `type: optional "azure"`

              default: azure

            - `subscription_id: string`

          - `Gcp object`

            Asserting party: the GCP project the organization is bound to.

            - `type: optional "gcp"`

              default: gcp

            - `project_number: string`

          - `Oidc object`

            Asserting party: a customer-registered OIDC federation issuer.

            - `type: optional "oidc"`

              default: oidc

            - `issuer: optional string or null`

              The federation issuer's URL. Null when the presented credential failed verification.

        - `ip_address: optional string or null`

        - `subject: optional string or null`

          The provider's verified identifier for the caller; its form depends on the provider.

        - `user_agent: optional string or null`

      - `AttestedDeviceActor object`

        An attested mobile device authenticated via Apple App Attest.

        - `type: optional "attested_device_actor"`

          default: attested_device_actor

        - `external_client_id: string`

        - `kid_hash: string`

        - `ip_address: optional string or null`

        - `user_agent: optional string or null`

    - `id: optional string`

      Unique identifier for the activity, e.g. "activity_abcd1234".

    - `command_id: optional string or null`

    - `command_name: optional string or null`

    - `created_at: optional string`

      When this activity occurred.

      format: date-time

    - `organization_id: optional string or null`

      ID of the organization this activity is associated with.

    - `organization_uuid: optional string or null`

      UUID of the organization where the activity occurred. Null when the activity is not tied to an organization (for example, login and logout events or calls to the Compliance API).

  - `ClaudeCommandDeleted object`

    A command was deleted.

    - `type: optional "claude_command_deleted"`

      default: claude_command_deleted

    - `actor: APIActor or UserActor or UnauthenticatedUserActor or 9 more`

      - `APIActor object`

        - `type: optional "api_actor"`

          default: api_actor

        - `api_key_id: string`

        - `ip_address: string`

        - `user_agent: string`

      - `UserActor object`

        - `type: optional "user_actor"`

          default: user_actor

        - `email_address: string`

          format: email

        - `ip_address: string`

        - `user_agent: string`

        - `user_id: string`

      - `UnauthenticatedUserActor object`

        - `type: optional "unauthenticated_user_actor"`

          default: unauthenticated_user_actor

        - `ip_address: string`

        - `user_agent: string`

        - `unauthenticated_email_address: optional string or null`

          format: email

      - `AnthropicActor object`

        - `type: optional "anthropic_actor"`

          default: anthropic_actor

        - `email_address: optional string or null`

          format: email

      - `SystemActor object`

        Automated background processing performed by Anthropic systems, acting
        without a user or customer credential.

        - `type: optional "system_actor"`

          default: system_actor

        - `service: optional string or null`

          Name of the automated process that performed the action, when known.

      - `AgentActor object`

        An agent acting under its own identity rather than a user's.

        - `type: optional "agent_actor"`

          default: agent_actor

        - `agent_id: string`

          The agent's ID, such as "cagt_01HX...".

      - `AdminAPIKeyActor object`

        - `type: optional "admin_api_key_actor"`

          default: admin_api_key_actor

        - `admin_api_key_id: string`

        - `ip_address: string`

        - `user_agent: string`

      - `ServiceAccountActor object`

        - `type: optional "service_account_actor"`

          default: service_account_actor

        - `ip_address: string`

        - `service_account_id: string`

        - `user_agent: string`

      - `ScimDirectorySyncActor object`

        - `type: optional "scim_directory_sync_actor"`

          default: scim_directory_sync_actor

        - `directory_id: string`

        - `workos_event_id: string`

        - `idp_connection_type: optional string or null`

      - `FederatedIdentityActor object`

        A federated external workload authenticated via a verified OIDC token.

        Carries the verified issuer, subject, and audience claims from the
        presented JWT.

        - `type: optional "federated_identity_actor"`

          default: federated_identity_actor

        - `issuer: string`

        - `subject: string`

        - `audience: optional array of string`

        - `ip_address: optional string or null`

        - `user_agent: optional string or null`

      - `FederatedActor object`

        An external identity asserted by a trusted provider — a cloud-provider
        gateway or a customer-registered federation issuer — acting without an
        Anthropic-provisioned account or service account.

        - `type: optional "federated_actor"`

          default: federated_actor

        - `provider: Aws or Azure or Gcp or Oidc`

          - `Aws object`

            Asserting party: the AWS account the organization is bound to.

            - `type: optional "aws"`

              default: aws

            - `account_id: string`

            - `signed_principal: string`

              The AWS-signed ARN of the IAM principal that requested the token.

          - `Azure object`

            Asserting party: the Azure subscription the organization is bound to.

            - `type: optional "azure"`

              default: azure

            - `subscription_id: string`

          - `Gcp object`

            Asserting party: the GCP project the organization is bound to.

            - `type: optional "gcp"`

              default: gcp

            - `project_number: string`

          - `Oidc object`

            Asserting party: a customer-registered OIDC federation issuer.

            - `type: optional "oidc"`

              default: oidc

            - `issuer: optional string or null`

              The federation issuer's URL. Null when the presented credential failed verification.

        - `ip_address: optional string or null`

        - `subject: optional string or null`

          The provider's verified identifier for the caller; its form depends on the provider.

        - `user_agent: optional string or null`

      - `AttestedDeviceActor object`

        An attested mobile device authenticated via Apple App Attest.

        - `type: optional "attested_device_actor"`

          default: attested_device_actor

        - `external_client_id: string`

        - `kid_hash: string`

        - `ip_address: optional string or null`

        - `user_agent: optional string or null`

    - `id: optional string`

      Unique identifier for the activity, e.g. "activity_abcd1234".

    - `command_id: optional string or null`

    - `command_name: optional string or null`

    - `created_at: optional string`

      When this activity occurred.

      format: date-time

    - `organization_id: optional string or null`

      ID of the organization this activity is associated with.

    - `organization_uuid: optional string or null`

      UUID of the organization where the activity occurred. Null when the activity is not tied to an organization (for example, login and logout events or calls to the Compliance API).

  - `ClaudeCommandReplaced object`

    A command was replaced.

    - `type: optional "claude_command_replaced"`

      default: claude_command_replaced

    - `actor: APIActor or UserActor or UnauthenticatedUserActor or 9 more`

      - `APIActor object`

        - `type: optional "api_actor"`

          default: api_actor

        - `api_key_id: string`

        - `ip_address: string`

        - `user_agent: string`

      - `UserActor object`

        - `type: optional "user_actor"`

          default: user_actor

        - `email_address: string`

          format: email

        - `ip_address: string`

        - `user_agent: string`

        - `user_id: string`

      - `UnauthenticatedUserActor object`

        - `type: optional "unauthenticated_user_actor"`

          default: unauthenticated_user_actor

        - `ip_address: string`

        - `user_agent: string`

        - `unauthenticated_email_address: optional string or null`

          format: email

      - `AnthropicActor object`

        - `type: optional "anthropic_actor"`

          default: anthropic_actor

        - `email_address: optional string or null`

          format: email

      - `SystemActor object`

        Automated background processing performed by Anthropic systems, acting
        without a user or customer credential.

        - `type: optional "system_actor"`

          default: system_actor

        - `service: optional string or null`

          Name of the automated process that performed the action, when known.

      - `AgentActor object`

        An agent acting under its own identity rather than a user's.

        - `type: optional "agent_actor"`

          default: agent_actor

        - `agent_id: string`

          The agent's ID, such as "cagt_01HX...".

      - `AdminAPIKeyActor object`

        - `type: optional "admin_api_key_actor"`

          default: admin_api_key_actor

        - `admin_api_key_id: string`

        - `ip_address: string`

        - `user_agent: string`

      - `ServiceAccountActor object`

        - `type: optional "service_account_actor"`

          default: service_account_actor

        - `ip_address: string`

        - `service_account_id: string`

        - `user_agent: string`

      - `ScimDirectorySyncActor object`

        - `type: optional "scim_directory_sync_actor"`

          default: scim_directory_sync_actor

        - `directory_id: string`

        - `workos_event_id: string`

        - `idp_connection_type: optional string or null`

      - `FederatedIdentityActor object`

        A federated external workload authenticated via a verified OIDC token.

        Carries the verified issuer, subject, and audience claims from the
        presented JWT.

        - `type: optional "federated_identity_actor"`

          default: federated_identity_actor

        - `issuer: string`

        - `subject: string`

        - `audience: optional array of string`

        - `ip_address: optional string or null`

        - `user_agent: optional string or null`

      - `FederatedActor object`

        An external identity asserted by a trusted provider — a cloud-provider
        gateway or a customer-registered federation issuer — acting without an
        Anthropic-provisioned account or service account.

        - `type: optional "federated_actor"`

          default: federated_actor

        - `provider: Aws or Azure or Gcp or Oidc`

          - `Aws object`

            Asserting party: the AWS account the organization is bound to.

            - `type: optional "aws"`

              default: aws

            - `account_id: string`

            - `signed_principal: string`

              The AWS-signed ARN of the IAM principal that requested the token.

          - `Azure object`

            Asserting party: the Azure subscription the organization is bound to.

            - `type: optional "azure"`

              default: azure

            - `subscription_id: string`

          - `Gcp object`

            Asserting party: the GCP project the organization is bound to.

            - `type: optional "gcp"`

              default: gcp

            - `project_number: string`

          - `Oidc object`

            Asserting party: a customer-registered OIDC federation issuer.

            - `type: optional "oidc"`

              default: oidc

            - `issuer: optional string or null`

              The federation issuer's URL. Null when the presented credential failed verification.

        - `ip_address: optional string or null`

        - `subject: optional string or null`

          The provider's verified identifier for the caller; its form depends on the provider.

        - `user_agent: optional string or null`

      - `AttestedDeviceActor object`

        An attested mobile device authenticated via Apple App Attest.

        - `type: optional "attested_device_actor"`

          default: attested_device_actor

        - `external_client_id: string`

        - `kid_hash: string`

        - `ip_address: optional string or null`

        - `user_agent: optional string or null`

    - `id: optional string`

      Unique identifier for the activity, e.g. "activity_abcd1234".

    - `command_id: optional string or null`

    - `command_name: optional string or null`

    - `created_at: optional string`

      When this activity occurred.

      format: date-time

    - `organization_id: optional string or null`

      ID of the organization this activity is associated with.

    - `organization_uuid: optional string or null`

      UUID of the organization where the activity occurred. Null when the activity is not tied to an organization (for example, login and logout events or calls to the Compliance API).
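
Each `provider` variant of a `FederatedActor` names its asserting party in a different field. A minimal sketch for reading that field uniformly, assuming the actor has already been parsed from JSON into a dict; `asserting_party`, `PARTY_FIELD`, the fallback for a missing `type`, and the sample values are hypothetical.

```python
from typing import Optional, Tuple

# Field that identifies the asserting party for each provider variant.
PARTY_FIELD = {
    "aws": "account_id",
    "azure": "subscription_id",
    "gcp": "project_number",
    "oidc": "issuer",
}


def asserting_party(actor: dict) -> Tuple[str, Optional[str]]:
    """Hypothetical helper: return (provider type, asserting party identifier)."""
    provider = actor["provider"]
    kind = provider.get("type")
    if kind is None:
        # Assumption: `type` is optional, so infer it from the field present.
        # OIDC is the fallback because its `issuer` may be missing.
        kind = next((k for k, f in PARTY_FIELD.items() if f in provider), "oidc")
    field = PARTY_FIELD.get(kind)
    return kind, (provider.get(field) if field else None)


# Placeholder values for illustration only.
actor = {
    "type": "federated_actor",
    "provider": {
        "type": "aws",
        "account_id": "123456789012",
        "signed_principal": "arn:aws:iam::123456789012:role/example",
    },
}
print(asserting_party(actor))  # ('aws', '123456789012')
```

For `oidc`, a `None` identifier can mean the presented credential failed verification, so it is worth handling separately from a known issuer.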

  - `ComplianceAPIAccessed object`

    Logged automatically for each Compliance API request.

    - `type: optional "compliance_api_accessed"`

      default: compliance_api_accessed

    - `actor: APIActor or UserActor or UnauthenticatedUserActor or 9 more`

      - `APIActor object`

        - `type: optional "api_actor"`

          default: api_actor

        - `api_key_id: string`

        - `ip_address: string`

        - `user_agent: string`

      - `UserActor object`

        - `type: optional "user_actor"`

          default: user_actor

        - `email_address: string`

          format: email

        - `ip_address: string`

        - `user_agent: string`

        - `user_id: string`

      - `UnauthenticatedUserActor object`

        - `type: optional "unauthenticated_user_actor"`

          default: unauthenticated_user_actor

        - `ip_address: string`

        - `user_agent: string`

        - `unauthenticated_email_address: optional string or null`

          format: email

      - `AnthropicActor object`

        - `type: optional "anthropic_actor"`

          default: anthropic_actor

        - `email_address: optional string or null`

          format: email

      - `SystemActor object`

        Automated background processing performed by Anthropic systems, acting
        without a user or customer credential.

        - `type: optional "system_actor"`

          default: system_actor

        - `service: optional string or null`

          Name of the automated process that performed the action, when known.

      - `AgentActor object`

        An agent acting under its own identity rather than a user's.

        - `type: optional "agent_actor"`

          default: agent_actor

        - `agent_id: string`

          The agent's ID, such as "cagt_01HX...".

      - `AdminAPIKeyActor object`

        - `type: optional "admin_api_key_actor"`

          default: admin_api_key_actor

        - `admin_api_key_id: string`

        - `ip_address: string`

        - `user_agent: string`

      - `ServiceAccountActor object`

        - `type: optional "service_account_actor"`

          default: service_account_actor

        - `ip_address: string`

        - `service_account_id: string`

        - `user_agent: string`

      - `ScimDirectorySyncActor object`

        - `type: optional "scim_directory_sync_actor"`

          default: scim_directory_sync_actor

        - `directory_id: string`

        - `workos_event_id: string`

        - `idp_connection_type: optional string or null`

      - `FederatedIdentityActor object`

        A federated external workload authenticated via a verified OIDC token.

        Carries the verified issuer, subject, and audience claims from the
        presented JWT.

        - `type: optional "federated_identity_actor"`

          default: federated_identity_actor

        - `issuer: string`

        - `subject: string`

        - `audience: optional array of string`

        - `ip_address: optional string or null`

        - `user_agent: optional string or null`

      - `FederatedActor object`

        An external identity asserted by a trusted provider (a cloud-provider
        gateway or a customer-registered federation issuer) that acts without an
        Anthropic-provisioned account or service account.

        - `type: optional "federated_actor"`

          default: federated_actor

        - `provider: Aws or Azure or Gcp or Oidc`

          - `Aws object`

            Asserting party: the AWS account the organization is bound to.

            - `type: optional "aws"`

              default: aws

            - `account_id: string`

            - `signed_principal: string`

              The AWS-signed ARN of the IAM principal that requested the token.

          - `Azure object`

            Asserting party: the Azure subscription the organization is bound to.

            - `type: optional "azure"`

              default: azure

            - `subscription_id: string`

          - `Gcp object`

            Asserting party: the GCP project the organization is bound to.

            - `type: optional "gcp"`

              default: gcp

            - `project_number: string`

          - `Oidc object`

            Asserting party: a customer-registered OIDC federation issuer.

            - `type: optional "oidc"`

              default: oidc

            - `issuer: optional string or null`

              The federation issuer's URL. Null when the presented credential failed verification.

        - `ip_address: optional string or null`

        - `subject: optional string or null`

          The provider's verified identifier for the caller; its form depends on the provider.

        - `user_agent: optional string or null`

      - `AttestedDeviceActor object`

        An attested mobile device authenticated via Apple App Attest.

        - `type: optional "attested_device_actor"`

          default: attested_device_actor

        - `external_client_id: string`

        - `kid_hash: string`

        - `ip_address: optional string or null`

        - `user_agent: optional string or null`

    - `request_id: string`

      Identifier of the request, as returned in the response's `request-id` header.

    - `request_method: "DELETE" or "GET" or "POST" or 2 more`

      HTTP method of the request.

      - `"DELETE"`

      - `"GET"`

      - `"POST"`

      - `"PUT"`

      - `"unspecified"`

    - `status_code: number`

      HTTP status code of the response.

    - `url: string`

      Full URL that was requested, including any query string. A generated file's ID is replaced with `claude_gen_file_redacted.{chat ID}.{hash}`, where the hash is the hex SHA-256 of the whole `claude_gen_file_` ID. The hash alone, or both the chat ID and the hash, are omitted when they cannot be read from the ID that was sent.

    - `id: optional string`

      Unique identifier for the activity, e.g. "activity_abcd1234".

    - `created_at: optional string`

      When this activity occurred.

      format: date-time

    - `organization_id: optional string or null`

      ID of the organization this activity is associated with.

    - `organization_uuid: optional string or null`

      UUID of the organization where the activity occurred. Null when the activity is not tied to an organization (for example, login and logout events or calls to the Compliance API).

    - `request_body: optional string or null`

      The request body, serialized as a JSON string.
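
Because the logged `url` carries only a hash of a generated file's ID, one way to check whether a request touched a file you already know is to hash that ID and compare. A minimal sketch; `url_refers_to_file`, the file ID, the chat ID, and the URL are hypothetical.

```python
import hashlib
import re
from typing import Optional

# Matches `claude_gen_file_redacted.{chat ID}.{hash}` and captures the hex hash.
REDACTED_HASH = re.compile(r"claude_gen_file_redacted\.[^/?&#]+?\.([0-9a-fA-F]{64})")


def url_refers_to_file(url: str, file_id: str) -> Optional[bool]:
    """Hypothetical helper: True/False on a hash comparison, None if no hash is logged."""
    hashes = [h.lower() for h in REDACTED_HASH.findall(url)]
    if not hashes:
        return None  # No hash in the URL, so no comparison is possible.
    # Hash the whole ID, including the `claude_gen_file_` prefix.
    return hashlib.sha256(file_id.encode()).hexdigest() in hashes


# Placeholder values for illustration only.
file_id = "claude_gen_file_example"
digest = hashlib.sha256(file_id.encode()).hexdigest()
url = f"https://example.com/files/claude_gen_file_redacted.chat123.{digest}"
print(url_refers_to_file(url, file_id))  # True
```

Returning `None` rather than `False` keeps "the hash was omitted" distinct from "a different file was requested".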

  - `ComplianceReviewCaseResponded object`

    A customer's response closed a review case through the Compliance API.

    - `type: optional "compliance_review_case_responded"`

      default: compliance_review_case_responded

    - `actor: APIActor or UserActor or UnauthenticatedUserActor or 9 more`

      - `APIActor object`

        - `type: optional "api_actor"`

          default: api_actor

        - `api_key_id: string`

        - `ip_address: string`

        - `user_agent: string`

      - `UserActor object`

        - `type: optional "user_actor"`

          default: user_actor

        - `email_address: string`

          format: email

        - `ip_address: string`

        - `user_agent: string`

        - `user_id: string`

      - `UnauthenticatedUserActor object`

        - `type: optional "unauthenticated_user_actor"`

          default: unauthenticated_user_actor

        - `ip_address: string`

        - `user_agent: string`

        - `unauthenticated_email_address: optional string or null`

          format: email

      - `AnthropicActor object`

        - `type: optional "anthropic_actor"`

          default: anthropic_actor

        - `email_address: optional string or null`

          format: email

      - `SystemActor object`

        Automated background processing performed by Anthropic systems, acting
        without a user or customer credential.

        - `type: optional "system_actor"`

          default: system_actor

        - `service: optional string or null`

          Name of the automated process that performed the action, when known.

      - `AgentActor object`

        An agent acting under its own identity rather than a user's.

        - `type: optional "agent_actor"`

          default: agent_actor

        - `agent_id: string`

          The agent's ID, such as "cagt_01HX...".

      - `AdminAPIKeyActor object`

        - `type: optional "admin_api_key_actor"`

          default: admin_api_key_actor

        - `admin_api_key_id: string`

        - `ip_address: string`

        - `user_agent: string`

      - `ServiceAccountActor object`

        - `type: optional "service_account_actor"`

          default: service_account_actor

        - `ip_address: string`

        - `service_account_id: string`

        - `user_agent: string`

      - `ScimDirectorySyncActor object`

        - `type: optional "scim_directory_sync_actor"`

          default: scim_directory_sync_actor

        - `directory_id: string`

        - `workos_event_id: string`

        - `idp_connection_type: optional string or null`

      - `FederatedIdentityActor object`

        A federated external workload authenticated via a verified OIDC token.

        Carries the verified issuer, subject, and audience claims from the
        presented JWT.

        - `type: optional "federated_identity_actor"`

          default: federated_identity_actor

        - `issuer: string`

        - `subject: string`

        - `audience: optional array of string`

        - `ip_address: optional string or null`

        - `user_agent: optional string or null`

      - `FederatedActor object`

        An external identity asserted by a trusted provider (a cloud-provider
        gateway or a customer-registered federation issuer) that acts without an
        Anthropic-provisioned account or service account.

        - `type: optional "federated_actor"`

          default: federated_actor

        - `provider: Aws or Azure or Gcp or Oidc`

          - `Aws object`

            Asserting party: the AWS account the organization is bound to.

            - `type: optional "aws"`

              default: aws

            - `account_id: string`

            - `signed_principal: string`

              The AWS-signed ARN of the IAM principal that requested the token.

          - `Azure object`

            Asserting party: the Azure subscription the organization is bound to.

            - `type: optional "azure"`

              default: azure

            - `subscription_id: string`

          - `Gcp object`

            Asserting party: the GCP project the organization is bound to.

            - `type: optional "gcp"`

              default: gcp

            - `project_number: string`

          - `Oidc object`

            Asserting party: a customer-registered OIDC federation issuer.

            - `type: optional "oidc"`

              default: oidc

            - `issuer: optional string or null`

              The federation issuer's URL. Null when the presented credential failed verification.

        - `ip_address: optional string or null`

        - `subject: optional string or null`

          The provider's verified identifier for the caller; its form depends on the provider.

        - `user_agent: optional string or null`

      - `AttestedDeviceActor object`

        An attested mobile device authenticated via Apple App Attest.

        - `type: optional "attested_device_actor"`

          default: attested_device_actor

        - `external_client_id: string`

        - `kid_hash: string`

        - `ip_address: optional string or null`

        - `user_agent: optional string or null`

    - `case_id: string`

      ID of the review case that the response closed, prefixed `rvc_`.

    - `id: optional string`

      Unique identifier for the activity, e.g. "activity_abcd1234".

    - `created_at: optional string`

      When this activity occurred.

      format: date-time

    - `determination: optional "no_violation" or "unspecified" or "violation" or null`

      The customer's conclusion on the case as a whole, or null when the response has none.

      - `"no_violation"`

      - `"unspecified"`

      - `"violation"`

    - `organization_id: optional string or null`

      ID of the organization this activity is associated with.

    - `organization_uuid: optional string or null`

      UUID of the organization where the activity occurred. Null when the activity is not tied to an organization (for example, login and logout events or calls to the Compliance API).
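
A null `determination` (the response has no conclusion) is a different value from `"unspecified"`. A minimal sketch that tallies closed review cases while keeping the two apart, taking activities as parsed dicts; `count_determinations` and the sample records are hypothetical.

```python
from collections import Counter
from typing import Iterable


def count_determinations(activities: Iterable[dict]) -> Counter:
    """Hypothetical helper: count review case responses by `determination`."""
    return Counter(
        activity.get("determination")  # None when null or absent
        for activity in activities
        # `type` is optional; records without it are skipped.
        if activity.get("type") == "compliance_review_case_responded"
    )


# Placeholder records for illustration only.
activities = [
    {"type": "compliance_review_case_responded", "case_id": "rvc_1", "determination": "violation"},
    {"type": "compliance_review_case_responded", "case_id": "rvc_2", "determination": None},
    {"type": "compliance_review_case_responded", "case_id": "rvc_3", "determination": "unspecified"},
    {"type": "compliance_api_accessed"},
]
counts = count_determinations(activities)
print(counts["violation"], counts["unspecified"], counts[None])  # 1 1 1
```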

  - `CoworkSessionUpdated object`

    A Cowork session was updated.

    - `type: optional "cowork_session_updated"`

      default: cowork_session_updated

    - `actor: APIActor or UserActor or UnauthenticatedUserActor or 9 more`

      - `APIActor object`

        - `type: optional "api_actor"`

          default: api_actor

        - `api_key_id: string`

        - `ip_address: string`

        - `user_agent: string`

      - `UserActor object`

        - `type: optional "user_actor"`

          default: user_actor

        - `email_address: string`

          format: email

        - `ip_address: string`

        - `user_agent: string`

        - `user_id: string`

      - `UnauthenticatedUserActor object`

        - `type: optional "unauthenticated_user_actor"`

          default: unauthenticated_user_actor

        - `ip_address: string`

        - `user_agent: string`

        - `unauthenticated_email_address: optional string or null`

          format: email

      - `AnthropicActor object`

        - `type: optional "anthropic_actor"`

          default: anthropic_actor

        - `email_address: optional string or null`

          format: email

      - `SystemActor object`

        Automated background processing performed by Anthropic systems, acting
        without a user or customer credential.

        - `type: optional "system_actor"`

          default: system_actor

        - `service: optional string or null`

          Name of the automated process that performed the action, when known.

      - `AgentActor object`

        An agent acting under its own identity rather than a user's.

        - `type: optional "agent_actor"`

          default: agent_actor

        - `agent_id: string`

          The agent's ID, such as "cagt_01HX...".

      - `AdminAPIKeyActor object`

        - `type: optional "admin_api_key_actor"`

          default: admin_api_key_actor

        - `admin_api_key_id: string`

        - `ip_address: string`

        - `user_agent: string`

      - `ServiceAccountActor object`

        - `type: optional "service_account_actor"`

          default: service_account_actor

        - `ip_address: string`

        - `service_account_id: string`

        - `user_agent: string`

      - `ScimDirectorySyncActor object`

        - `type: optional "scim_directory_sync_actor"`

          default: scim_directory_sync_actor

        - `directory_id: string`

        - `workos_event_id: string`

        - `idp_connection_type: optional string or null`

      - `FederatedIdentityActor object`

        A federated external workload authenticated via a verified OIDC token.

        Carries the verified issuer, subject, and audience claims from the
        presented JWT.

        - `type: optional "federated_identity_actor"`

          default: federated_identity_actor

        - `issuer: string`

        - `subject: string`

        - `audience: optional array of string`

        - `ip_address: optional string or null`

        - `user_agent: optional string or null`

      - `FederatedActor object`

        An external identity asserted by a trusted provider (a cloud-provider
        gateway or a customer-registered federation issuer) that acts without an
        Anthropic-provisioned account or service account.

        - `type: optional "federated_actor"`

          default: federated_actor

        - `provider: Aws or Azure or Gcp or Oidc`

          - `Aws object`

            Asserting party: the AWS account the organization is bound to.

            - `type: optional "aws"`

              default: aws

            - `account_id: string`

            - `signed_principal: string`

              The AWS-signed ARN of the IAM principal that requested the token.

          - `Azure object`

            Asserting party: the Azure subscription the organization is bound to.

            - `type: optional "azure"`

              default: azure

            - `subscription_id: string`

          - `Gcp object`

            Asserting party: the GCP project the organization is bound to.

            - `type: optional "gcp"`

              default: gcp

            - `project_number: string`

          - `Oidc object`

            Asserting party: a customer-registered OIDC federation issuer.

            - `type: optional "oidc"`

              default: oidc

            - `issuer: optional string or null`

              The federation issuer's URL. Null when the presented credential failed verification.

        - `ip_address: optional string or null`

        - `subject: optional string or null`

          The provider's verified identifier for the caller; its form depends on the provider.

        - `user_agent: optional string or null`

      - `AttestedDeviceActor object`

        An attested mobile device authenticated via Apple App Attest.

        - `type: optional "attested_device_actor"`

          default: attested_device_actor

        - `external_client_id: string`

        - `kid_hash: string`

        - `ip_address: optional string or null`

        - `user_agent: optional string or null`

    - `cowork_session_id: string`

      Tagged ID of the updated session, e.g. "sess_01HX...".

    - `id: optional string`

      Unique identifier for the activity, e.g. "activity_abcd1234".

    - `claude_project_id: optional string or null`

      Tagged ID of the project the session was moved to, if any, e.g. "claude_proj_01HX...". Absent when the session was removed from its project.

    - `created_at: optional string`

      When this activity occurred.

      format: date-time

    - `organization_id: optional string or null`

      ID of the organization this activity is associated with.

    - `organization_uuid: optional string or null`

      UUID of the organization where the activity occurred. Null when the activity is not tied to an organization (for example, login and logout events or calls to the Compliance API).
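
Replaying these activities in time order gives an estimate of which project each session was last moved to. A minimal sketch that skips records without `type` or `created_at` and reports `None` when the latest update names no project (`claude_project_id` is absent when the session was removed from its project); `latest_project_by_session` and the sample records are hypothetical.

```python
from datetime import datetime
from typing import Dict, Iterable, Optional


def latest_project_by_session(activities: Iterable[dict]) -> Dict[str, Optional[str]]:
    """Hypothetical helper: map each session ID to its most recent project ID."""
    # `type` and `created_at` are optional; records without them are skipped.
    updates = [
        a for a in activities
        if a.get("type") == "cowork_session_updated" and a.get("created_at")
    ]
    # "Z" is rewritten for Python < 3.11.
    updates.sort(key=lambda a: datetime.fromisoformat(a["created_at"].replace("Z", "+00:00")))
    latest: Dict[str, Optional[str]] = {}
    for update in updates:
        # None when the update names no project, as when the session was removed from its project.
        latest[update["cowork_session_id"]] = update.get("claude_project_id")
    return latest


# Placeholder records for illustration only, deliberately out of order.
activities = [
    {"type": "cowork_session_updated", "cowork_session_id": "sess_a",
     "created_at": "2025-01-02T00:00:00Z"},
    {"type": "cowork_session_updated", "cowork_session_id": "sess_a",
     "claude_project_id": "claude_proj_1", "created_at": "2025-01-01T00:00:00Z"},
    {"type": "cowork_session_updated", "cowork_session_id": "sess_b",
     "claude_project_id": "claude_proj_2", "created_at": "2025-01-03T00:00:00Z"},
]
print(latest_project_by_session(activities))  # {'sess_a': None, 'sess_b': 'claude_proj_2'}
```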

  - `DesignProjectArtifactPublished object`

    A Claude Design project's content was published as a claude.ai artifact, making a snapshot of one of its files viewable outside the project's sharing settings.

    - `type: optional "design_project_artifact_published"`

      default: design_project_artifact_published

    - `actor: APIActor or UserActor or UnauthenticatedUserActor or 9 more`

      - `APIActor object`

        - `type: optional "api_actor"`

          default: api_actor

        - `api_key_id: string`

        - `ip_address: string`

        - `user_agent: string`

      - `UserActor object`

        - `type: optional "user_actor"`

          default: user_actor

        - `email_address: string`

          format: email

        - `ip_address: string`

        - `user_agent: string`

        - `user_id: string`

      - `UnauthenticatedUserActor object`

        - `type: optional "unauthenticated_user_actor"`

          default: unauthenticated_user_actor

        - `ip_address: string`

        - `user_agent: string`

        - `unauthenticated_email_address: optional string or null`

          format: email

      - `AnthropicActor object`

        - `type: optional "anthropic_actor"`

          default: anthropic_actor

        - `email_address: optional string or null`

          format: email

      - `SystemActor object`

        Automated background processing performed by Anthropic systems, acting
        without a user or customer credential.

        - `type: optional "system_actor"`

          default: system_actor

        - `service: optional string or null`

          Name of the automated process that performed the action, when known.

      - `AgentActor object`

        An agent acting under its own identity rather than a user's.

        - `type: optional "agent_actor"`

          default: agent_actor

        - `agent_id: string`

          The agent's ID, such as "cagt_01HX...".

      - `AdminAPIKeyActor object`

        - `type: optional "admin_api_key_actor"`

          default: admin_api_key_actor

        - `admin_api_key_id: string`

        - `ip_address: string`

        - `user_agent: string`

      - `ServiceAccountActor object`

        - `type: optional "service_account_actor"`

          default: service_account_actor

        - `ip_address: string`

        - `service_account_id: string`

        - `user_agent: string`

      - `ScimDirectorySyncActor object`

        - `type: optional "scim_directory_sync_actor"`

          default: scim_directory_sync_actor

        - `directory_id: string`

        - `workos_event_id: string`

        - `idp_connection_type: optional string or null`

      - `FederatedIdentityActor object`

        A federated external workload authenticated via a verified OIDC token.

        Carries the verified issuer, subject, and audience claims from the
        presented JWT.

        - `type: optional "federated_identity_actor"`

          default: federated_identity_actor

        - `issuer: string`

        - `subject: string`

        - `audience: optional array of string`

        - `ip_address: optional string or null`

        - `user_agent: optional string or null`

      - `FederatedActor object`

        An external identity asserted by a trusted provider (a cloud-provider
        gateway or a customer-registered federation issuer) that acts without an
        Anthropic-provisioned account or service account.

        - `type: optional "federated_actor"`

          default: federated_actor

        - `provider: Aws or Azure or Gcp or Oidc`

          - `Aws object`

            Asserting party: the AWS account the organization is bound to.

            - `type: optional "aws"`

              default: aws

            - `account_id: string`

            - `signed_principal: string`

              The AWS-signed ARN of the IAM principal that requested the token.

          - `Azure object`

            Asserting party: the Azure subscription the organization is bound to.

            - `type: optional "azure"`

              default: azure

            - `subscription_id: string`

          - `Gcp object`

            Asserting party: the GCP project the organization is bound to.

            - `type: optional "gcp"`

              default: gcp

            - `project_number: string`

          - `Oidc object`

            Asserting party: a customer-registered OIDC federation issuer.

            - `type: optional "oidc"`

              default: oidc

            - `issuer: optional string or null`

              The federation issuer's URL. Null when the presented credential failed verification.

        - `ip_address: optional string or null`

        - `subject: optional string or null`

          The provider's verified identifier for the caller; its form depends on the provider.

        - `user_agent: optional string or null`

      - `AttestedDeviceActor object`

        An attested mobile device authenticated via Apple App Attest.

        - `type: optional "attested_device_actor"`

          default: attested_device_actor

        - `external_client_id: string`

        - `kid_hash: string`

        - `ip_address: optional string or null`

        - `user_agent: optional string or null`

    - `design_project_id: string`

      The Design project whose content was published, e.g. "design_proj_01HX...".

    - `id: optional string`

      Unique identifier for the activity, e.g. "activity_abcd1234".

    - `created_at: optional string`

      When this activity occurred.

      format: date-time

    - `design_systems_migration_id: optional string or null`

      The migration run that published the artifact, e.g. "dsmg_01HX...". When set, the actor is the member who started the run, who is not necessarily the project's owner. Omitted when no migration run published the artifact.

    - `is_public: optional boolean or null`

      True when the published artifact is publicly viewable (by anyone with the link) after this call. False when it is not; by default, a newly published artifact is visible only to the person who published it.

    - `organization_id: optional string or null`

      ID of the organization this activity is associated with.

    - `organization_uuid: optional string or null`

      UUID of the organization where the activity occurred. Null when the activity is not tied to an organization (for example, login and logout events or calls to the Compliance API).

    - `project_type: optional string or null`

      The project's type: "project", "template", or "design_system".
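
Since `is_public` can be true, false, or null, a review of published artifacts may want three buckets rather than two. A minimal sketch, assuming parsed dicts with `type` present and treating a null or absent `is_public` as unknown; `group_by_visibility`, the bucket names, and the sample records are hypothetical.

```python
from typing import Dict, Iterable, List


def group_by_visibility(activities: Iterable[dict]) -> Dict[str, List[str]]:
    """Hypothetical helper: group Design project IDs by published visibility."""
    groups: Dict[str, List[str]] = {"public": [], "not_public": [], "unknown": []}
    for activity in activities:
        if activity.get("type") != "design_project_artifact_published":
            continue
        is_public = activity.get("is_public")
        if is_public is None:
            bucket = "unknown"  # Assumption: null or absent means visibility is unknown.
        else:
            bucket = "public" if is_public else "not_public"
        groups[bucket].append(activity["design_project_id"])
    return groups


# Placeholder records for illustration only.
published = "design_project_artifact_published"
activities = [
    {"type": published, "design_project_id": "design_proj_1", "is_public": True},
    {"type": published, "design_project_id": "design_proj_2", "is_public": False},
    {"type": published, "design_project_id": "design_proj_3"},
]
groups = group_by_visibility(activities)
print(groups["public"])  # ['design_proj_1']
```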

  - `DesignProjectCreated object`

    A Claude Design project was created.

    - `type: optional "design_project_created"`

      default: design_project_created

    - `actor: APIActor or UserActor or UnauthenticatedUserActor or 9 more`

      - `APIActor object`

        - `type: optional "api_actor"`

          default: api_actor

        - `api_key_id: string`

        - `ip_address: string`

        - `user_agent: string`

      - `UserActor object`

        - `type: optional "user_actor"`

          default: user_actor

        - `email_address: string`

          format: email

        - `ip_address: string`

        - `user_agent: string`

        - `user_id: string`

      - `UnauthenticatedUserActor object`

        - `type: optional "unauthenticated_user_actor"`

          default: unauthenticated_user_actor

        - `ip_address: string`

        - `user_agent: string`

        - `unauthenticated_email_address: optional string or null`

          format: email

      - `AnthropicActor object`

        - `type: optional "anthropic_actor"`

          default: anthropic_actor

        - `email_address: optional string or null`

          format: email

      - `SystemActor object`

        Automated background processing performed by Anthropic systems, acting
        without a user or customer credential.

        - `type: optional "system_actor"`

          default: system_actor

        - `service: optional string or null`

          Name of the automated process that performed the action, when known.

      - `AgentActor object`

        An agent acting under its own identity rather than a user's.

        - `type: optional "agent_actor"`

          default: agent_actor

        - `agent_id: string`

          The agent's ID, such as "cagt_01HX...".

      - `AdminAPIKeyActor object`

        - `type: optional "admin_api_key_actor"`

          default: admin_api_key_actor

        - `admin_api_key_id: string`

        - `ip_address: string`

        - `user_agent: string`

      - `ServiceAccountActor object`

        - `type: optional "service_account_actor"`

          default: service_account_actor

        - `ip_address: string`

        - `service_account_id: string`

        - `user_agent: string`

      - `ScimDirectorySyncActor object`

        - `type: optional "scim_directory_sync_actor"`

          default: scim_directory_sync_actor

        - `directory_id: string`

        - `workos_event_id: string`

        - `idp_connection_type: optional string or null`

      - `FederatedIdentityActor object`

        A federated external workload authenticated via a verified OIDC token.

        Carries the verified issuer, subject, and audience claims from the
        presented JWT.

        - `type: optional "federated_identity_actor"`

          default: federated_identity_actor

        - `issuer: string`

        - `subject: string`

        - `audience: optional array of string`

        - `ip_address: optional string or null`

        - `user_agent: optional string or null`

      - `FederatedActor object`

        An external identity asserted by a trusted provider (a cloud-provider
        gateway or a customer-registered federation issuer) that acts without an
        Anthropic-provisioned account or service account.

        - `type: optional "federated_actor"`

          default: federated_actor

        - `provider: Aws or Azure or Gcp or Oidc`

          - `Aws object`

            Asserting party: the AWS account the organization is bound to.

            - `type: optional "aws"`

              default: aws

            - `account_id: string`

            - `signed_principal: string`

              The AWS-signed ARN of the IAM principal that requested the token.

          - `Azure object`

            Asserting party: the Azure subscription the organization is bound to.

            - `type: optional "azure"`

              default: azure

            - `subscription_id: string`

          - `Gcp object`

            Asserting party: the GCP project the organization is bound to.

            - `type: optional "gcp"`

              default: gcp

            - `project_number: string`

          - `Oidc object`

            Asserting party: a customer-registered OIDC federation issuer.

            - `type: optional "oidc"`

              default: oidc

            - `issuer: optional string or null`

              The federation issuer's URL. Null when the presented credential failed verification.

        - `ip_address: optional string or null`

        - `subject: optional string or null`

          The provider's verified identifier for the caller; its form depends on the provider.

        - `user_agent: optional string or null`

      - `AttestedDeviceActor object`

        An attested mobile device authenticated via Apple App Attest.

        - `type: optional "attested_device_actor"`

          default: attested_device_actor

        - `external_client_id: string`

        - `kid_hash: string`

        - `ip_address: optional string or null`

        - `user_agent: optional string or null`

    - `creation_method: string`

      How the project was created: "direct", "duplicate", "remix", or "template_from_project".

    - `design_project_id: string`

      The Design project that was created, e.g. "design_proj_01HX...".

    - `id: optional string`

      Unique identifier for the activity, e.g. "activity_abcd1234".

    - `created_at: optional string`

      When this activity occurred.

      format: date-time

    - `organization_id: optional string or null`

      ID of the organization this activity is associated with.

    - `organization_uuid: optional string or null`

      UUID of the organization where the activity occurred. Null when the activity is not tied to an organization (for example, login and logout events or calls to the Compliance API).

    - `project_type: optional string or null`

      The project type: "project", "template", or "design_system".

    - `source_project_id: optional string or null`

      The project this one was created from, when `creation_method` is "duplicate", "remix", or "template_from_project". Unset for direct creation.
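
Following `source_project_id` from one creation activity to the next traces where a project came from. A minimal sketch, assuming parsed dicts with `type` present; the chain stops early if an ancestor's creation activity is not in the input. `project_lineage` and the sample records are hypothetical.

```python
from typing import Iterable, List


def project_lineage(activities: Iterable[dict], project_id: str) -> List[str]:
    """Hypothetical helper: list `project_id` followed by its known ancestors."""
    # Map each created project to its source (None for direct creation).
    source_of = {
        a["design_project_id"]: a.get("source_project_id")
        for a in activities
        if a.get("type") == "design_project_created"  # Assumption: `type` is present.
    }
    lineage = [project_id]
    parent = source_of.get(project_id)
    # The membership check guards against looping on unexpected cyclic data.
    while parent is not None and parent not in lineage:
        lineage.append(parent)
        parent = source_of.get(parent)
    return lineage


# Placeholder records for illustration only.
created = "design_project_created"
activities = [
    {"type": created, "design_project_id": "design_proj_a", "creation_method": "direct"},
    {"type": created, "design_project_id": "design_proj_b", "creation_method": "duplicate",
     "source_project_id": "design_proj_a"},
    {"type": created, "design_project_id": "design_proj_c", "creation_method": "remix",
     "source_project_id": "design_proj_b"},
]
print(project_lineage(activities, "design_proj_c"))
# ['design_proj_c', 'design_proj_b', 'design_proj_a']
```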

  - `DesignProjectDeleted object`

    A Claude Design project was deleted.

    - `type: optional "design_project_deleted"`

      default: design_project_deleted

    - `actor: APIActor or UserActor or UnauthenticatedUserActor or 9 more`

      - `APIActor object`

        - `type: optional "api_actor"`

          default: api_actor

        - `api_key_id: string`

        - `ip_address: string`

        - `user_agent: string`

      - `UserActor object`

        - `type: optional "user_actor"`

          default: user_actor

        - `email_address: string`

          format: email

        - `ip_address: string`

        - `user_agent: string`

        - `user_id: string`

      - `UnauthenticatedUserActor object`

        - `type: optional "unauthenticated_user_actor"`

          default: unauthenticated_user_actor

        - `ip_address: string`

        - `user_agent: string`

        - `unauthenticated_email_address: optional string or null`

          format: email

      - `AnthropicActor object`

        - `type: optional "anthropic_actor"`

          default: anthropic_actor

        - `email_address: optional string or null`

          format: email

      - `SystemActor object`

        Automated background processing performed by Anthropic systems, acting
        without a user or customer credential.

        - `type: optional "system_actor"`

          default: system_actor

        - `service: optional string or null`

          Name of the automated process that performed the action, when known.

      - `AgentActor object`

        An agent acting under its own identity rather than a user's.

        - `type: optional "agent_actor"`

          default: agent_actor

        - `agent_id: string`

          The agent's ID, such as "cagt_01HX...".

      - `AdminAPIKeyActor object`

        - `type: optional "admin_api_key_actor"`

          default: admin_api_key_actor

        - `admin_api_key_id: string`

        - `ip_address: string`

        - `user_agent: string`

      - `ServiceAccountActor object`

        - `type: optional "service_account_actor"`

          default: service_account_actor

        - `ip_address: string`

        - `service_account_id: string`

        - `user_agent: string`

      - `ScimDirectorySyncActor object`

        - `type: optional "scim_directory_sync_actor"`

          default: scim_directory_sync_actor

        - `directory_id: string`

        - `workos_event_id: string`

        - `idp_connection_type: optional string or null`

      - `FederatedIdentityActor object`

        A federated external workload authenticated via a verified OIDC token.

        Carries the verified issuer, subject, and audience claims from the
        presented JWT.

        - `type: optional "federated_identity_actor"`

          default: federated_identity_actor

        - `issuer: string`

        - `subject: string`

        - `audience: optional array of string`

        - `ip_address: optional string or null`

        - `user_agent: optional string or null`

      - `FederatedActor object`

        An external identity asserted by a trusted provider — a cloud-provider
        gateway or a customer-registered federation issuer — acting without an
        Anthropic-provisioned account or service account.

        - `type: optional "federated_actor"`

          default: federated_actor

        - `provider: Aws or Azure or Gcp or Oidc`

          - `Aws object`

            Asserting party: the AWS account the organization is bound to.

            - `type: optional "aws"`

              default: aws

            - `account_id: string`

            - `signed_principal: string`

              The AWS-signed ARN of the IAM principal that requested the token.

          - `Azure object`

            Asserting party: the Azure subscription the organization is bound to.

            - `type: optional "azure"`

              default: azure

            - `subscription_id: string`

          - `Gcp object`

            Asserting party: the GCP project the organization is bound to.

            - `type: optional "gcp"`

              default: gcp

            - `project_number: string`

          - `Oidc object`

            Asserting party: a customer-registered OIDC federation issuer.

            - `type: optional "oidc"`

              default: oidc

            - `issuer: optional string or null`

              The federation issuer's URL. Null when the presented credential failed verification.

        - `ip_address: optional string or null`

        - `subject: optional string or null`

          The provider's verified identifier for the caller; its form depends on the provider.

        - `user_agent: optional string or null`
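
        Each `provider` variant names its asserting party in a different field, so a consumer would typically branch on `type`. A minimal sketch, assuming `type` is present on the provider even though the schema marks it optional; the `assertingParty` helper and its label format are hypothetical:

        ```typescript
        // Assumption: `type` is always populated on the provider object.
        type FederationProvider =
          | { type: "aws"; account_id: string; signed_principal: string }
          | { type: "azure"; subscription_id: string }
          | { type: "gcp"; project_number: string }
          | { type: "oidc"; issuer?: string | null };

        // Hypothetical helper: returns a short label for the asserting party.
        function assertingParty(provider: FederationProvider): string {
          switch (provider.type) {
            case "aws":
              return `aws:${provider.account_id}`;
            case "azure":
              return `azure:${provider.subscription_id}`;
            case "gcp":
              return `gcp:${provider.project_number}`;
            case "oidc":
              // A null issuer means the presented credential failed verification.
              if (provider.issuer === null) return "oidc:unverified";
              // An omitted issuer is reported separately as unknown.
              return `oidc:${provider.issuer ?? "unknown"}`;
          }
        }

        const failedOidc = assertingParty({ type: "oidc", issuer: null }); // "oidc:unverified"
        ```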

      - `AttestedDeviceActor object`

        An attested mobile device authenticated via Apple App Attest.

        - `type: optional "attested_device_actor"`

          default: attested_device_actor

        - `external_client_id: string`

        - `kid_hash: string`

        - `ip_address: optional string or null`

        - `user_agent: optional string or null`
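
      The twelve actor variants above identify the caller through different fields. One way to reduce them to a single value for an audit report is sketched here, assuming `type` is present on every actor. The `actorIdentifier` helper and the choice of identifying field per variant are illustrative assumptions, and the types list only the fields the helper reads.

      ```typescript
      // Assumption: `type` is always populated. Unused fields are omitted.
      type ActivityActor =
        | { type: "api_actor"; api_key_id: string }
        | { type: "user_actor"; user_id: string }
        | { type: "unauthenticated_user_actor"; unauthenticated_email_address?: string | null }
        | { type: "anthropic_actor"; email_address?: string | null }
        | { type: "system_actor"; service?: string | null }
        | { type: "agent_actor"; agent_id: string }
        | { type: "admin_api_key_actor"; admin_api_key_id: string }
        | { type: "service_account_actor"; service_account_id: string }
        | { type: "scim_directory_sync_actor"; directory_id: string }
        | { type: "federated_identity_actor"; issuer: string; subject: string }
        | { type: "federated_actor"; subject?: string | null }
        | { type: "attested_device_actor"; external_client_id: string };

      // Hypothetical helper: returns an identifying value, or null when the
      // variant's identifying field is optional and was not provided.
      function actorIdentifier(actor: ActivityActor): string | null {
        switch (actor.type) {
          case "api_actor": return actor.api_key_id;
          case "user_actor": return actor.user_id;
          case "unauthenticated_user_actor": return actor.unauthenticated_email_address ?? null;
          case "anthropic_actor": return actor.email_address ?? null;
          case "system_actor": return actor.service ?? null;
          case "agent_actor": return actor.agent_id;
          case "admin_api_key_actor": return actor.admin_api_key_id;
          case "service_account_actor": return actor.service_account_id;
          case "scim_directory_sync_actor": return actor.directory_id;
          // An OIDC subject is unique only within its issuer, so keep both.
          case "federated_identity_actor": return `${actor.issuer}#${actor.subject}`;
          case "federated_actor": return actor.subject ?? null;
          case "attested_device_actor": return actor.external_client_id;
        }
      }

      const unnamedSystem = actorIdentifier({ type: "system_actor" }); // null
      ```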

    - `design_project_id: string`

      The Design project that was deleted, e.g. "design_proj_01HX...".

    - `id: optional string`

      Unique identifier for the activity, e.g. "activity_abcd1234".

    - `created_at: optional string`

      When this activity occurred.

      format: date-time

    - `organization_id: optional string or null`

      ID of the organization this activity is associated with.

    - `organization_uuid: optional string or null`

      UUID of the organization where the activity occurred. Null when the activity is not tied to an organization (for example, login and logout events or calls to the Compliance API).
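
    To retrieve only deletions, pass this activity's `type` value in the `activity_types[]` query parameter. A minimal sketch that builds the request path, assuming the array parameter is sent as one repeated, percent-encoded key per value; the `activitiesPath` helper is hypothetical, and host and authentication are left out:

    ```typescript
    // Hypothetical helper: builds the list path filtered to the given types.
    function activitiesPath(activityTypes: string[]): string {
      const key = encodeURIComponent("activity_types[]");
      // Assumption: the key is repeated once per value.
      const query = activityTypes
        .map((t) => `${key}=${encodeURIComponent(t)}`)
        .join("&");
      const base = "/v1/compliance/activities";
      return query === "" ? base : `${base}?${query}`;
    }

    const deletionsPath = activitiesPath(["design_project_deleted"]);
    // "/v1/compliance/activities?activity_types%5B%5D=design_project_deleted"
    ```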

  - `DesignProjectMemberAdded object`

    A member was granted access to a Claude Design project.

    - `type: optional "design_project_member_added"`

      default: design_project_member_added

    - `actor: APIActor or UserActor or UnauthenticatedUserActor or 9 more`

      - `APIActor object`

        - `type: optional "api_actor"`

          default: api_actor

        - `api_key_id: string`

        - `ip_address: string`

        - `user_agent: string`

      - `UserActor object`

        - `type: optional "user_actor"`

          default: user_actor

        - `email_address: string`

          format: email

        - `ip_address: string`

        - `user_agent: string`

        - `user_id: string`

      - `UnauthenticatedUserActor object`

        - `type: optional "unauthenticated_user_actor"`

          default: unauthenticated_user_actor

        - `ip_address: string`

        - `user_agent: string`

        - `unauthenticated_email_address: optional string or null`

          format: email

      - `AnthropicActor object`

        - `type: optional "anthropic_actor"`

          default: anthropic_actor

        - `email_address: optional string or null`

          format: email

      - `SystemActor object`

        Automated background processing performed by Anthropic systems, acting
        without a user or customer credential.

        - `type: optional "system_actor"`

          default: system_actor

        - `service: optional string or null`

          Name of the automated process that performed the action, when known.

      - `AgentActor object`

        An agent acting under its own identity rather than a user's.

        - `type: optional "agent_actor"`

          default: agent_actor

        - `agent_id: string`

          The agent's ID, such as "cagt_01HX...".

      - `AdminAPIKeyActor object`

        - `type: optional "admin_api_key_actor"`

          default: admin_api_key_actor

        - `admin_api_key_id: string`

        - `ip_address: string`

        - `user_agent: string`

      - `ServiceAccountActor object`

        - `type: optional "service_account_actor"`

          default: service_account_actor

        - `ip_address: string`

        - `service_account_id: string`

        - `user_agent: string`

      - `ScimDirectorySyncActor object`

        - `type: optional "scim_directory_sync_actor"`

          default: scim_directory_sync_actor

        - `directory_id: string`

        - `workos_event_id: string`

        - `idp_connection_type: optional string or null`

      - `FederatedIdentityActor object`

        A federated external workload authenticated via a verified OIDC token.

        Carries the verified issuer, subject, and audience claims from the
        presented JWT.

        - `type: optional "federated_identity_actor"`

          default: federated_identity_actor

        - `issuer: string`

        - `subject: string`

        - `audience: optional array of string`

        - `ip_address: optional string or null`

        - `user_agent: optional string or null`

      - `FederatedActor object`

        An external identity asserted by a trusted provider — a cloud-provider
        gateway or a customer-registered federation issuer — acting without an
        Anthropic-provisioned account or service account.

        - `type: optional "federated_actor"`

          default: federated_actor

        - `provider: Aws or Azure or Gcp or Oidc`

          - `Aws object`

            Asserting party: the AWS account the organization is bound to.

            - `type: optional "aws"`

              default: aws

            - `account_id: string`

            - `signed_principal: string`

              The AWS-signed ARN of the IAM principal that requested the token.

          - `Azure object`

            Asserting party: the Azure subscription the organization is bound to.

            - `type: optional "azure"`

              default: azure

            - `subscription_id: string`

          - `Gcp object`

            Asserting party: the GCP project the organization is bound to.

            - `type: optional "gcp"`

              default: gcp

            - `project_number: string`

          - `Oidc object`

            Asserting party: a customer-registered OIDC federation issuer.

            - `type: optional "oidc"`

              default: oidc

            - `issuer: optional string or null`

              The federation issuer's URL. Null when the presented credential failed verification.

        - `ip_address: optional string or null`

        - `subject: optional string or null`

          The provider's verified identifier for the caller; its form depends on the provider.

        - `user_agent: optional string or null`

      - `AttestedDeviceActor object`

        An attested mobile device authenticated via Apple App Attest.

        - `type: optional "attested_device_actor"`

          default: attested_device_actor

        - `external_client_id: string`

        - `kid_hash: string`

        - `ip_address: optional string or null`

        - `user_agent: optional string or null`

    - `design_project_id: string`

      The Design project the member was added to, e.g. "design_proj_01HX...".

    - `principal_id: string`

      The member's identifier: a tagged user ID (e.g. "user_01HX...") for "account", the group's identifier for "compartment", or the service's identifier for "trusted_service".

    - `principal_type: string`

      The kind of member that was added: "account" (a user), "compartment" (a named access group), or "trusted_service" (an authorized agent).

    - `role: string`

      The role the member was granted: "viewer", "commenter", or "editor". Access-group ("compartment") members are always view-only.

    - `id: optional string`

      Unique identifier for the activity, e.g. "activity_abcd1234".

    - `created_at: optional string`

      When this activity occurred.

      format: date-time

    - `organization_id: optional string or null`

      ID of the organization this activity is associated with.

    - `organization_uuid: optional string or null`

      UUID of the organization where the activity occurred. Null when the activity is not tied to an organization (for example, login and logout events or calls to the Compliance API).

    - `project_type: optional string or null`

      The project's type: "project", "template", or "design_system".
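
    The meaning of `principal_id` depends on `principal_type`, so the two fields are best read together. A minimal sketch that turns a grant into a readable line; the `MemberGrant` type, the `describeGrant` helper, its wording, and the sample ID are hypothetical:

    ```typescript
    // Hypothetical subset of the fields documented above.
    interface MemberGrant {
      principal_id: string;
      principal_type: string;
      role: string;
    }

    // Labels for the documented principal types.
    const PRINCIPAL_LABELS: Record<string, string> = {
      account: "user",
      compartment: "access group",
      trusted_service: "authorized agent",
    };

    // Hypothetical helper: summarizes who was granted what.
    function describeGrant(grant: MemberGrant): string {
      // The field is a plain string, so fall back to the raw value if unrecognized.
      const kind = PRINCIPAL_LABELS[grant.principal_type] ?? grant.principal_type;
      // Access-group members are documented as always view-only.
      const access = grant.principal_type === "compartment" ? "view-only" : grant.role;
      return `${kind} ${grant.principal_id}: ${access}`;
    }

    // Placeholder ID for illustration only.
    const grantLine = describeGrant({ principal_id: "user_A", principal_type: "account", role: "editor" });
    // "user user_A: editor"
    ```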

  - `DesignProjectMemberRemoved object`

    A member's access to a Claude Design project was revoked.

    - `type: optional "design_project_member_removed"`

      default: design_project_member_removed

    - `actor: APIActor or UserActor or UnauthenticatedUserActor or 9 more`

      - `APIActor object`

        - `type: optional "api_actor"`

          default: api_actor

        - `api_key_id: string`

        - `ip_address: string`

        - `user_agent: string`

      - `UserActor object`

        - `type: optional "user_actor"`

          default: user_actor

        - `email_address: string`

          format: email

        - `ip_address: string`

        - `user_agent: string`

        - `user_id: string`

      - `UnauthenticatedUserActor object`

        - `type: optional "unauthenticated_user_actor"`

          default: unauthenticated_user_actor

        - `ip_address: string`

        - `user_agent: string`

        - `unauthenticated_email_address: optional string or null`

          format: email

      - `AnthropicActor object`

        - `type: optional "anthropic_actor"`

          default: anthropic_actor

        - `email_address: optional string or null`

          format: email

      - `SystemActor object`

        Automated background processing performed by Anthropic systems, acting
        without a user or customer credential.

        - `type: optional "system_actor"`

          default: system_actor

        - `service: optional string or null`

          Name of the automated process that performed the action, when known.

      - `AgentActor object`

        An agent acting under its own identity rather than a user's.

        - `type: optional "agent_actor"`

          default: agent_actor

        - `agent_id: string`

          The agent's ID, such as "cagt_01HX...".

      - `AdminAPIKeyActor object`

        - `type: optional "admin_api_key_actor"`

          default: admin_api_key_actor

        - `admin_api_key_id: string`

        - `ip_address: string`

        - `user_agent: string`

      - `ServiceAccountActor object`

        - `type: optional "service_account_actor"`

          default: service_account_actor

        - `ip_address: string`

        - `service_account_id: string`

        - `user_agent: string`

      - `ScimDirectorySyncActor object`

        - `type: optional "scim_directory_sync_actor"`

          default: scim_directory_sync_actor

        - `directory_id: string`

        - `workos_event_id: string`

        - `idp_connection_type: optional string or null`

      - `FederatedIdentityActor object`

        A federated external workload authenticated via a verified OIDC token.

        Carries the verified issuer, subject, and audience claims from the
        presented JWT.

        - `type: optional "federated_identity_actor"`

          default: federated_identity_actor

        - `issuer: string`

        - `subject: string`

        - `audience: optional array of string`

        - `ip_address: optional string or null`

        - `user_agent: optional string or null`

      - `FederatedActor object`

        An external identity asserted by a trusted provider — a cloud-provider
        gateway or a customer-registered federation issuer — acting without an
        Anthropic-provisioned account or service account.

        - `type: optional "federated_actor"`

          default: federated_actor

        - `provider: Aws or Azure or Gcp or Oidc`

          - `Aws object`

            Asserting party: the AWS account the organization is bound to.

            - `type: optional "aws"`

              default: aws

            - `account_id: string`

            - `signed_principal: string`

              The AWS-signed ARN of the IAM principal that requested the token.

          - `Azure object`

            Asserting party: the Azure subscription the organization is bound to.

            - `type: optional "azure"`

              default: azure

            - `subscription_id: string`

          - `Gcp object`

            Asserting party: the GCP project the organization is bound to.

            - `type: optional "gcp"`

              default: gcp

            - `project_number: string`

          - `Oidc object`

            Asserting party: a customer-registered OIDC federation issuer.

            - `type: optional "oidc"`

              default: oidc

            - `issuer: optional string or null`

              The federation issuer's URL. Null when the presented credential failed verification.

        - `ip_address: optional string or null`

        - `subject: optional string or null`

          The provider's verified identifier for the caller; its form depends on the provider.

        - `user_agent: optional string or null`

      - `AttestedDeviceActor object`

        An attested mobile device authenticated via Apple App Attest.

        - `type: optional "attested_device_actor"`

          default: attested_device_actor

        - `external_client_id: string`

        - `kid_hash: string`

        - `ip_address: optional string or null`

        - `user_agent: optional string or null`

    - `design_project_id: string`

      The Design project the member was removed from, e.g. "design_proj_01HX...".

    - `principal_id: string`

      The member's identifier: a tagged user ID (e.g. "user_01HX...") for "account", the group's identifier for "compartment", or the service's identifier for "trusted_service".

    - `principal_type: string`

      The kind of member that was removed: "account" (a user), "compartment" (a named access group), or "trusted_service" (an authorized agent).

    - `id: optional string`

      Unique identifier for the activity, e.g. "activity_abcd1234".

    - `created_at: optional string`

      When this activity occurred.

      format: date-time

    - `organization_id: optional string or null`

      ID of the organization this activity is associated with.

    - `organization_uuid: optional string or null`

      UUID of the organization where the activity occurred. Null when the activity is not tied to an organization (for example, login and logout events or calls to the Compliance API).

    - `project_type: optional string or null`

      The project's type: "project", "template", or "design_system".
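
    Added and removed activities share `design_project_id`, `principal_type`, and `principal_id`, so replaying them approximates a project's member list. A minimal sketch, assuming `type` is present, the caller has sorted the activities oldest first, and the input covers the project's full history; the `replayMembers` helper and sample IDs are hypothetical:

    ```typescript
    // Hypothetical subset of the fields shared by both activity types.
    interface MembershipChange {
      type: "design_project_member_added" | "design_project_member_removed";
      design_project_id: string;
      principal_type: string;
      principal_id: string;
    }

    // Hypothetical helper. Assumption: `changes` is sorted oldest first.
    function replayMembers(projectId: string, changes: MembershipChange[]): string[] {
      const members: Record<string, boolean> = {};
      for (const change of changes) {
        if (change.design_project_id !== projectId) continue;
        // Key on both fields, since the ID's meaning depends on the type.
        const key = `${change.principal_type}:${change.principal_id}`;
        if (change.type === "design_project_member_added") {
          members[key] = true;
        } else {
          delete members[key];
        }
      }
      return Object.keys(members).sort();
    }

    // Placeholder IDs for illustration only.
    const changes: MembershipChange[] = [
      { type: "design_project_member_added", design_project_id: "design_proj_A", principal_type: "account", principal_id: "user_A" },
      { type: "design_project_member_added", design_project_id: "design_proj_A", principal_type: "compartment", principal_id: "group_B" },
      { type: "design_project_member_removed", design_project_id: "design_proj_A", principal_type: "account", principal_id: "user_A" },
    ];
    const remaining = replayMembers("design_proj_A", changes); // ["compartment:group_B"]
    ```

    The result covers member grants only; access through the project's link is reported by `design_project_sharing_updated`.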

  - `DesignProjectMemberRoleUpdated object`

    A Claude Design project member's role was changed.

    - `type: optional "design_project_member_role_updated"`

      default: design_project_member_role_updated

    - `actor: APIActor or UserActor or UnauthenticatedUserActor or 9 more`

      - `APIActor object`

        - `type: optional "api_actor"`

          default: api_actor

        - `api_key_id: string`

        - `ip_address: string`

        - `user_agent: string`

      - `UserActor object`

        - `type: optional "user_actor"`

          default: user_actor

        - `email_address: string`

          format: email

        - `ip_address: string`

        - `user_agent: string`

        - `user_id: string`

      - `UnauthenticatedUserActor object`

        - `type: optional "unauthenticated_user_actor"`

          default: unauthenticated_user_actor

        - `ip_address: string`

        - `user_agent: string`

        - `unauthenticated_email_address: optional string or null`

          format: email

      - `AnthropicActor object`

        - `type: optional "anthropic_actor"`

          default: anthropic_actor

        - `email_address: optional string or null`

          format: email

      - `SystemActor object`

        Automated background processing performed by Anthropic systems, acting
        without a user or customer credential.

        - `type: optional "system_actor"`

          default: system_actor

        - `service: optional string or null`

          Name of the automated process that performed the action, when known.

      - `AgentActor object`

        An agent acting under its own identity rather than a user's.

        - `type: optional "agent_actor"`

          default: agent_actor

        - `agent_id: string`

          The agent's ID, such as "cagt_01HX...".

      - `AdminAPIKeyActor object`

        - `type: optional "admin_api_key_actor"`

          default: admin_api_key_actor

        - `admin_api_key_id: string`

        - `ip_address: string`

        - `user_agent: string`

      - `ServiceAccountActor object`

        - `type: optional "service_account_actor"`

          default: service_account_actor

        - `ip_address: string`

        - `service_account_id: string`

        - `user_agent: string`

      - `ScimDirectorySyncActor object`

        - `type: optional "scim_directory_sync_actor"`

          default: scim_directory_sync_actor

        - `directory_id: string`

        - `workos_event_id: string`

        - `idp_connection_type: optional string or null`

      - `FederatedIdentityActor object`

        A federated external workload authenticated via a verified OIDC token.

        Carries the verified issuer, subject, and audience claims from the
        presented JWT.

        - `type: optional "federated_identity_actor"`

          default: federated_identity_actor

        - `issuer: string`

        - `subject: string`

        - `audience: optional array of string`

        - `ip_address: optional string or null`

        - `user_agent: optional string or null`

      - `FederatedActor object`

        An external identity asserted by a trusted provider — a cloud-provider
        gateway or a customer-registered federation issuer — acting without an
        Anthropic-provisioned account or service account.

        - `type: optional "federated_actor"`

          default: federated_actor

        - `provider: Aws or Azure or Gcp or Oidc`

          - `Aws object`

            Asserting party: the AWS account the organization is bound to.

            - `type: optional "aws"`

              default: aws

            - `account_id: string`

            - `signed_principal: string`

              The AWS-signed ARN of the IAM principal that requested the token.

          - `Azure object`

            Asserting party: the Azure subscription the organization is bound to.

            - `type: optional "azure"`

              default: azure

            - `subscription_id: string`

          - `Gcp object`

            Asserting party: the GCP project the organization is bound to.

            - `type: optional "gcp"`

              default: gcp

            - `project_number: string`

          - `Oidc object`

            Asserting party: a customer-registered OIDC federation issuer.

            - `type: optional "oidc"`

              default: oidc

            - `issuer: optional string or null`

              The federation issuer's URL. Null when the presented credential failed verification.

        - `ip_address: optional string or null`

        - `subject: optional string or null`

          The provider's verified identifier for the caller; its form depends on the provider.

        - `user_agent: optional string or null`

      - `AttestedDeviceActor object`

        An attested mobile device authenticated via Apple App Attest.

        - `type: optional "attested_device_actor"`

          default: attested_device_actor

        - `external_client_id: string`

        - `kid_hash: string`

        - `ip_address: optional string or null`

        - `user_agent: optional string or null`

    - `design_project_id: string`

      The Design project the member belongs to, e.g. "design_proj_01HX...".

    - `principal_id: string`

      The member's identifier: a tagged user ID (e.g. "user_01HX...") for "account", the group's identifier for "compartment", or the service's identifier for "trusted_service".

    - `principal_type: string`

      The kind of member whose role was changed: "account" (a user), "compartment" (a named access group), or "trusted_service" (an authorized agent).

    - `role: string`

      The member's role after the change: "viewer", "commenter", or "editor".

    - `id: optional string`

      Unique identifier for the activity, e.g. "activity_abcd1234".

    - `created_at: optional string`

      When this activity occurred.

      format: date-time

    - `organization_id: optional string or null`

      ID of the organization this activity is associated with.

    - `organization_uuid: optional string or null`

      UUID of the organization where the activity occurred. Null when the activity is not tied to an organization (for example, login and logout events or calls to the Compliance API).

    - `previous_role: optional string or null`

      The member's role before the change.

    - `project_type: optional string or null`

      The project's type: "project", "template", or "design_system".
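
    Comparing `previous_role` with `role` shows whether a change widened or narrowed access. A minimal sketch, assuming the roles rank "viewer" < "commenter" < "editor" (the schema does not state an order); the `classifyRoleChange` helper and its result labels are hypothetical:

    ```typescript
    // Assumption: access increases in this order.
    const ROLE_ORDER = ["viewer", "commenter", "editor"];

    type RoleChange = "upgrade" | "downgrade" | "unchanged" | "unknown";

    // Hypothetical helper: compares the roles before and after the change.
    function classifyRoleChange(role: string, previousRole?: string | null): RoleChange {
      // `previous_role` is optional and nullable, so there may be nothing to compare.
      if (previousRole === null || previousRole === undefined) return "unknown";
      const before = ROLE_ORDER.indexOf(previousRole);
      const after = ROLE_ORDER.indexOf(role);
      // indexOf returns -1 for a role outside the documented values.
      if (before === -1 || after === -1) return "unknown";
      if (after > before) return "upgrade";
      return after < before ? "downgrade" : "unchanged";
    }

    const promoted = classifyRoleChange("editor", "viewer"); // "upgrade"
    ```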

  - `DesignProjectPublished object`

    A Claude Design template or design system was published, making it discoverable by everyone in its organization.

    - `type: optional "design_project_published"`

      default: design_project_published

    - `actor: APIActor or UserActor or UnauthenticatedUserActor or 9 more`

      - `APIActor object`

        - `type: optional "api_actor"`

          default: api_actor

        - `api_key_id: string`

        - `ip_address: string`

        - `user_agent: string`

      - `UserActor object`

        - `type: optional "user_actor"`

          default: user_actor

        - `email_address: string`

          format: email

        - `ip_address: string`

        - `user_agent: string`

        - `user_id: string`

      - `UnauthenticatedUserActor object`

        - `type: optional "unauthenticated_user_actor"`

          default: unauthenticated_user_actor

        - `ip_address: string`

        - `user_agent: string`

        - `unauthenticated_email_address: optional string or null`

          format: email

      - `AnthropicActor object`

        - `type: optional "anthropic_actor"`

          default: anthropic_actor

        - `email_address: optional string or null`

          format: email

      - `SystemActor object`

        Automated background processing performed by Anthropic systems, acting
        without a user or customer credential.

        - `type: optional "system_actor"`

          default: system_actor

        - `service: optional string or null`

          Name of the automated process that performed the action, when known.

      - `AgentActor object`

        An agent acting under its own identity rather than a user's.

        - `type: optional "agent_actor"`

          default: agent_actor

        - `agent_id: string`

          The agent's ID, such as "cagt_01HX...".

      - `AdminAPIKeyActor object`

        - `type: optional "admin_api_key_actor"`

          default: admin_api_key_actor

        - `admin_api_key_id: string`

        - `ip_address: string`

        - `user_agent: string`

      - `ServiceAccountActor object`

        - `type: optional "service_account_actor"`

          default: service_account_actor

        - `ip_address: string`

        - `service_account_id: string`

        - `user_agent: string`

      - `ScimDirectorySyncActor object`

        - `type: optional "scim_directory_sync_actor"`

          default: scim_directory_sync_actor

        - `directory_id: string`

        - `workos_event_id: string`

        - `idp_connection_type: optional string or null`

      - `FederatedIdentityActor object`

        A federated external workload authenticated via a verified OIDC token.

        Carries the verified issuer, subject, and audience claims from the
        presented JWT.

        - `type: optional "federated_identity_actor"`

          default: federated_identity_actor

        - `issuer: string`

        - `subject: string`

        - `audience: optional array of string`

        - `ip_address: optional string or null`

        - `user_agent: optional string or null`

      - `FederatedActor object`

        An external identity asserted by a trusted provider — a cloud-provider
        gateway or a customer-registered federation issuer — acting without an
        Anthropic-provisioned account or service account.

        - `type: optional "federated_actor"`

          default: federated_actor

        - `provider: Aws or Azure or Gcp or Oidc`

          - `Aws object`

            Asserting party: the AWS account the organization is bound to.

            - `type: optional "aws"`

              default: aws

            - `account_id: string`

            - `signed_principal: string`

              The AWS-signed ARN of the IAM principal that requested the token.

          - `Azure object`

            Asserting party: the Azure subscription the organization is bound to.

            - `type: optional "azure"`

              default: azure

            - `subscription_id: string`

          - `Gcp object`

            Asserting party: the GCP project the organization is bound to.

            - `type: optional "gcp"`

              default: gcp

            - `project_number: string`

          - `Oidc object`

            Asserting party: a customer-registered OIDC federation issuer.

            - `type: optional "oidc"`

              default: oidc

            - `issuer: optional string or null`

              The federation issuer's URL. Null when the presented credential failed verification.

        - `ip_address: optional string or null`

        - `subject: optional string or null`

          The provider's verified identifier for the caller; its form depends on the provider.

        - `user_agent: optional string or null`

      - `AttestedDeviceActor object`

        An attested mobile device authenticated via Apple App Attest.

        - `type: optional "attested_device_actor"`

          default: attested_device_actor

        - `external_client_id: string`

        - `kid_hash: string`

        - `ip_address: optional string or null`

        - `user_agent: optional string or null`

    - `design_project_id: string`

      The Design project that was published, e.g. "design_proj_01HX...".

    - `id: optional string`

      Unique identifier for the activity, e.g. "activity_abcd1234".

    - `created_at: optional string`

      When this activity occurred.

      format: date-time

    - `organization_id: optional string or null`

      ID of the organization this activity is associated with.

    - `organization_uuid: optional string or null`

      UUID of the organization where the activity occurred. Null when the activity is not tied to an organization (for example, login and logout events or calls to the Compliance API).

    - `project_type: optional string or null`

      The project's type: "template" or "design_system".
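
    Since publishing makes a project discoverable across its organization, a review might list published projects by `project_type`. A minimal sketch, in which the `groupPublished` helper, the "unknown" bucket for a missing type, and the sample IDs are hypothetical:

    ```typescript
    // Hypothetical subset of the fields documented above.
    interface PublishedProject {
      design_project_id: string;
      project_type?: string | null;
    }

    // Hypothetical helper: groups project IDs by project type.
    function groupPublished(items: PublishedProject[]): Record<string, string[]> {
      const groups: Record<string, string[]> = {};
      for (const item of items) {
        // Assumption: a missing or null type goes into an "unknown" bucket.
        const key = item.project_type ?? "unknown";
        if (groups[key] === undefined) groups[key] = [];
        groups[key].push(item.design_project_id);
      }
      return groups;
    }

    // Placeholder IDs for illustration only.
    const publishedByType = groupPublished([
      { design_project_id: "design_proj_A", project_type: "template" },
      { design_project_id: "design_proj_B", project_type: "design_system" },
      { design_project_id: "design_proj_C", project_type: null },
    ]);
    // publishedByType["unknown"] is ["design_proj_C"]
    ```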

  - `DesignProjectSharingUpdated object`

    A Claude Design project's link-sharing settings were changed. These settings control who the project's link works for and what people who open the project through the link may do. Access granted to individual members is reported separately (see `design_project_member_added`).

    - `type: optional "design_project_sharing_updated"`

      default: design_project_sharing_updated

    - `actor: APIActor or UserActor or UnauthenticatedUserActor or 9 more`

      - `APIActor object`

        - `type: optional "api_actor"`

          default: api_actor

        - `api_key_id: string`

        - `ip_address: string`

        - `user_agent: string`

      - `UserActor object`

        - `type: optional "user_actor"`

          default: user_actor

        - `email_address: string`

          format: email

        - `ip_address: string`

        - `user_agent: string`

        - `user_id: string`

      - `UnauthenticatedUserActor object`

        - `type: optional "unauthenticated_user_actor"`

          default: unauthenticated_user_actor

        - `ip_address: string`

        - `user_agent: string`

        - `unauthenticated_email_address: optional string or null`

          format: email

      - `AnthropicActor object`

        - `type: optional "anthropic_actor"`

          default: anthropic_actor

        - `email_address: optional string or null`

          format: email

      - `SystemActor object`

        Automated background processing performed by Anthropic systems, acting
        without a user or customer credential.

        - `type: optional "system_actor"`

          default: system_actor

        - `service: optional string or null`

          Name of the automated process that performed the action, when known.

      - `AgentActor object`

        An agent acting under its own identity rather than a user's.

        - `type: optional "agent_actor"`

          default: agent_actor

        - `agent_id: string`

          The agent's ID, such as "cagt_01HX...".

      - `AdminAPIKeyActor object`

        - `type: optional "admin_api_key_actor"`

          default: admin_api_key_actor

        - `admin_api_key_id: string`

        - `ip_address: string`

        - `user_agent: string`

      - `ServiceAccountActor object`

        - `type: optional "service_account_actor"`

          default: service_account_actor

        - `ip_address: string`

        - `service_account_id: string`

        - `user_agent: string`

      - `ScimDirectorySyncActor object`

        - `type: optional "scim_directory_sync_actor"`

          default: scim_directory_sync_actor

        - `directory_id: string`

        - `workos_event_id: string`

        - `idp_connection_type: optional string or null`

      - `FederatedIdentityActor object`

        A federated external workload authenticated via a verified OIDC token.

        Carries the verified issuer, subject, and audience claims from the
        presented JWT.

        - `type: optional "federated_identity_actor"`

          default: federated_identity_actor

        - `issuer: string`

        - `subject: string`

        - `audience: optional array of string`

        - `ip_address: optional string or null`

        - `user_agent: optional string or null`

      - `FederatedActor object`

        An external identity asserted by a trusted provider — a cloud-provider
        gateway or a customer-registered federation issuer — acting without an
        Anthropic-provisioned account or service account.

        - `type: optional "federated_actor"`

          default: federated_actor

        - `provider: Aws or Azure or Gcp or Oidc`

          - `Aws object`

            Asserting party: the AWS account the organization is bound to.

            - `type: optional "aws"`

              default: aws

            - `account_id: string`

            - `signed_principal: string`

              The AWS-signed ARN of the IAM principal that requested the token.

          - `Azure object`

            Asserting party: the Azure subscription the organization is bound to.

            - `type: optional "azure"`

              default: azure

            - `subscription_id: string`

          - `Gcp object`

            Asserting party: the GCP project the organization is bound to.

            - `type: optional "gcp"`

              default: gcp

            - `project_number: string`

          - `Oidc object`

            Asserting party: a customer-registered OIDC federation issuer.

            - `type: optional "oidc"`

              default: oidc

            - `issuer: optional string or null`

              The federation issuer's URL. Null when the presented credential failed verification.

        - `ip_address: optional string or null`

        - `subject: optional string or null`

          The provider's verified identifier for the caller; its form depends on the provider.

        - `user_agent: optional string or null`

      - `AttestedDeviceActor object`

        An attested mobile device authenticated via Apple App Attest.

        - `type: optional "attested_device_actor"`

          default: attested_device_actor

        - `external_client_id: string`

        - `kid_hash: string`

        - `ip_address: optional string or null`

        - `user_agent: optional string or null`

    - `design_project_id: string`

      The Design project whose sharing settings changed, e.g. "design_proj_01HX...".

    - `new_link_permission: string`

      What people opening the project through its link may do after the change: "view", "comment", or "edit".

    - `new_scope: string`

      Who the project link is set to work for after the change: "invited" (only the owner and individually invited members) or "org" (anyone in the project's organization, provided the organization's own sharing settings allow org-wide visibility). This is the project's stored setting as changed by the actor. Organization-level settings can further restrict who the link actually admits, and changes to those settings are not recorded as project events. Projects created before link sharing was restricted may also report a legacy "public" value.

    - `id: optional string`

      Unique identifier for the activity, e.g. "activity_abcd1234".

    - `created_at: optional string`

      When this activity occurred.

      format: date-time

    - `organization_id: optional string or null`

      ID of the organization this activity is associated with.

    - `organization_uuid: optional string or null`

      Organization UUID where the activity occurred. Null when the activity is not tied to an organization (for example, login and logout events or calls to the Compliance API).

    - `previous_link_permission: optional string or null`

      What people opening the project through its link could do before the change.

    - `previous_scope: optional string or null`

      Who the project link was set to work for before the change. This is the stored setting, with the same organization-level caveat as `new_scope`. May be the legacy "public" value.

    - `project_type: optional string or null`

      The project's type: "project", "template", or "design_system".
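
    As a minimal sketch, the previous and new values can be compared to flag changes that loosen a project's stored link settings. The narrowest-to-broadest ordering of scopes and permissions is an assumption inferred from the descriptions, and the helper names and sample IDs are hypothetical.

    ```typescript
    // Subset of the fields documented for design_project_sharing_updated.
    interface SharingUpdated {
      design_project_id: string;
      new_scope: string;
      new_link_permission: string;
      previous_scope?: string | null;
      previous_link_permission?: string | null;
    }

    // Assumption: values are listed from narrowest to broadest access.
    const SCOPE_ORDER = ["invited", "org", "public"];
    const PERMISSION_ORDER = ["view", "comment", "edit"];

    // Hypothetical helper. Returns null when the previous value is missing
    // or either value is not in the assumed ordering.
    function widened(
      order: string[],
      before: string | null | undefined,
      after: string
    ): boolean | null {
      if (before == null) return null;
      const from = order.indexOf(before);
      const to = order.indexOf(after);
      if (from === -1 || to === -1) return null;
      return to > from;
    }

    // Hypothetical helper. Checks scope and permission independently.
    function summarizeSharingChange(activity: SharingUpdated) {
      return {
        scopeWidened: widened(SCOPE_ORDER, activity.previous_scope, activity.new_scope),
        permissionWidened: widened(
          PERMISSION_ORDER,
          activity.previous_link_permission,
          activity.new_link_permission
        ),
      };
    }

    // Hypothetical activity: opened to the organization, reduced to view-only.
    const sharingExample = summarizeSharingChange({
      design_project_id: "design_proj_example",
      previous_scope: "invited",
      new_scope: "org",
      previous_link_permission: "edit",
      new_link_permission: "view",
    });
    // sharingExample is { scopeWidened: true, permissionWidened: false }
    ```

    A widened scope reflects only the stored setting; organization-level settings may still limit who the link admits.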

  - `DesignProjectStatementAccepted object`

    A member at a HIPAA organization chose to move Claude Design projects to claude.ai artifacts after being shown a statement about the move.

    - `type: optional "design_project_statement_accepted"`

      default: design_project_statement_accepted

    - `action: "move" or "unspecified"`

      What the member chose to do.

      - `"move"`

      - `"unspecified"`

    - `actor: APIActor or UserActor or UnauthenticatedUserActor or 9 more`

      - `APIActor object`

        - `type: optional "api_actor"`

          default: api_actor

        - `api_key_id: string`

        - `ip_address: string`

        - `user_agent: string`

      - `UserActor object`

        - `type: optional "user_actor"`

          default: user_actor

        - `email_address: string`

          format: email

        - `ip_address: string`

        - `user_agent: string`

        - `user_id: string`

      - `UnauthenticatedUserActor object`

        - `type: optional "unauthenticated_user_actor"`

          default: unauthenticated_user_actor

        - `ip_address: string`

        - `user_agent: string`

        - `unauthenticated_email_address: optional string or null`

          format: email

      - `AnthropicActor object`

        - `type: optional "anthropic_actor"`

          default: anthropic_actor

        - `email_address: optional string or null`

          format: email

      - `SystemActor object`

        Automated background processing performed by Anthropic systems, acting
        without a user or customer credential.

        - `type: optional "system_actor"`

          default: system_actor

        - `service: optional string or null`

          Name of the automated process that performed the action, when known.

      - `AgentActor object`

        An agent acting under its own identity rather than a user's.

        - `type: optional "agent_actor"`

          default: agent_actor

        - `agent_id: string`

          The agent's ID, such as "cagt_01HX...".

      - `AdminAPIKeyActor object`

        - `type: optional "admin_api_key_actor"`

          default: admin_api_key_actor

        - `admin_api_key_id: string`

        - `ip_address: string`

        - `user_agent: string`

      - `ServiceAccountActor object`

        - `type: optional "service_account_actor"`

          default: service_account_actor

        - `ip_address: string`

        - `service_account_id: string`

        - `user_agent: string`

      - `ScimDirectorySyncActor object`

        - `type: optional "scim_directory_sync_actor"`

          default: scim_directory_sync_actor

        - `directory_id: string`

        - `workos_event_id: string`

        - `idp_connection_type: optional string or null`

      - `FederatedIdentityActor object`

        A federated external workload authenticated via a verified OIDC token.

        Carries the verified issuer, subject, and audience claims from the
        presented JWT.

        - `type: optional "federated_identity_actor"`

          default: federated_identity_actor

        - `issuer: string`

        - `subject: string`

        - `audience: optional array of string`

        - `ip_address: optional string or null`

        - `user_agent: optional string or null`

      - `FederatedActor object`

        An external identity asserted by a trusted provider — a cloud-provider
        gateway or a customer-registered federation issuer — acting without an
        Anthropic-provisioned account or service account.

        - `type: optional "federated_actor"`

          default: federated_actor

        - `provider: Aws or Azure or Gcp or Oidc`

          - `Aws object`

            Asserting party: the AWS account the organization is bound to.

            - `type: optional "aws"`

              default: aws

            - `account_id: string`

            - `signed_principal: string`

              The AWS-signed ARN of the IAM principal that requested the token.

          - `Azure object`

            Asserting party: the Azure subscription the organization is bound to.

            - `type: optional "azure"`

              default: azure

            - `subscription_id: string`

          - `Gcp object`

            Asserting party: the GCP project the organization is bound to.

            - `type: optional "gcp"`

              default: gcp

            - `project_number: string`

          - `Oidc object`

            Asserting party: a customer-registered OIDC federation issuer.

            - `type: optional "oidc"`

              default: oidc

            - `issuer: optional string or null`

              The federation issuer's URL. Null when the presented credential failed verification.

        - `ip_address: optional string or null`

        - `subject: optional string or null`

          The provider's verified identifier for the caller; its form depends on the provider.

        - `user_agent: optional string or null`

      - `AttestedDeviceActor object`

        An attested mobile device authenticated via Apple App Attest.

        - `type: optional "attested_device_actor"`

          default: attested_device_actor

        - `external_client_id: string`

        - `kid_hash: string`

        - `ip_address: optional string or null`

        - `user_agent: optional string or null`

    - `statement_id: string`

      Identifier of the statement the member was shown, e.g. "one-2026-11". Each change in wording gets a new value.

    - `id: optional string`

      Unique identifier for the activity, e.g. "activity_abcd1234".

    - `created_at: optional string`

      When this activity occurred.

      format: date-time

    - `design_project_id: optional string or null`

      The project that was moved, when the member moved a single project, e.g. "design_proj_01HX...". Absent otherwise.

    - `design_systems_migration_id: optional string or null`

      The migration the member started or joined, as named by its `design_systems_migration_started` activity, e.g. "dsmg_01HX...". A migration that never began has no such activity. Absent when the member did not start or join a migration.

    - `organization_id: optional string or null`

      ID of the organization this activity is associated with.

    - `organization_uuid: optional string or null`

      Organization UUID where the activity occurred. Null when the activity is not tied to an organization (for example, login and logout events or calls to the Compliance API).

    - `project_count: optional number or null`

      How many projects were on the migration's list when the member made the choice. The member's page may have shown more. Absent when there was no list.
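
    The optional fields can be combined into one audit line, as in this sketch. It assumes the caller has already collected the migration IDs named by `design_systems_migration_started` activities; the function name, its second parameter, and the sample IDs are hypothetical.

    ```typescript
    // Subset of the fields documented for design_project_statement_accepted.
    interface StatementAccepted {
      action: "move" | "unspecified";
      statement_id: string;
      design_project_id?: string | null;
      design_systems_migration_id?: string | null;
      project_count?: number | null;
    }

    // Hypothetical helper. startedMigrationIds is assumed to hold the IDs
    // named by design_systems_migration_started activities.
    function describeAcceptance(
      activity: StatementAccepted,
      startedMigrationIds: string[]
    ): string {
      const parts = [`statement ${activity.statement_id}: ${activity.action}`];

      if (activity.design_project_id != null) {
        parts.push(`project ${activity.design_project_id}`);
      }

      const migrationId = activity.design_systems_migration_id;
      if (migrationId != null) {
        const began = startedMigrationIds.indexOf(migrationId) !== -1;
        parts.push(`migration ${migrationId} (${began ? "started" : "no start seen"})`);
      }

      // Compare with null rather than truthiness so a count of 0 is kept.
      if (activity.project_count != null) {
        parts.push(`${activity.project_count} listed`);
      }

      return parts.join(", ");
    }

    // Hypothetical activity referencing a migration with a recorded start.
    const acceptanceLine = describeAcceptance(
      {
        action: "move",
        statement_id: "one-2026-11",
        design_systems_migration_id: "dsmg_example",
        project_count: 3,
      },
      ["dsmg_example"]
    );
    // "statement one-2026-11: move, migration dsmg_example (started), 3 listed"
    ```

    A missing start activity suggests the migration never began only once every page of the feed has been read.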

  - `DesignProjectUnpublished object`

    A Claude Design template or design system was unpublished, removing it from its organization's shared gallery.

    - `type: optional "design_project_unpublished"`

      default: design_project_unpublished

    - `actor: APIActor or UserActor or UnauthenticatedUserActor or 9 more`

      - `APIActor object`

        - `type: optional "api_actor"`

          default: api_actor

        - `api_key_id: string`

        - `ip_address: string`

        - `user_agent: string`

      - `UserActor object`

        - `type: optional "user_actor"`

          default: user_actor

        - `email_address: string`

          format: email

        - `ip_address: string`

        - `user_agent: string`

        - `user_id: string`

      - `UnauthenticatedUserActor object`

        - `type: optional "unauthenticated_user_actor"`

          default: unauthenticated_user_actor

        - `ip_address: string`

        - `user_agent: string`

        - `unauthenticated_email_address: optional string or null`

          format: email

      - `AnthropicActor object`

        - `type: optional "anthropic_actor"`

          default: anthropic_actor

        - `email_address: optional string or null`

          format: email

      - `SystemActor object`

        Automated background processing performed by Anthropic systems, acting
        without a user or customer credential.

        - `type: optional "system_actor"`

          default: system_actor

        - `service: optional string or null`

          Name of the automated process that performed the action, when known.

      - `AgentActor object`

        An agent acting under its own identity rather than a user's.

        - `type: optional "agent_actor"`

          default: agent_actor

        - `agent_id: string`

          The agent's ID, such as "cagt_01HX...".

      - `AdminAPIKeyActor object`

        - `type: optional "admin_api_key_actor"`

          default: admin_api_key_actor

        - `admin_api_key_id: string`

        - `ip_address: string`

        - `user_agent: string`

      - `ServiceAccountActor object`

        - `type: optional "service_account_actor"`

          default: service_account_actor

        - `ip_address: string`

        - `service_account_id: string`

        - `user_agent: string`

      - `ScimDirectorySyncActor object`

        - `type: optional "scim_directory_sync_actor"`

          default: scim_directory_sync_actor

        - `directory_id: string`

        - `workos_event_id: string`

        - `idp_connection_type: optional string or null`

      - `FederatedIdentityActor object`

        A federated external workload authenticated via a verified OIDC token.

        Carries the verified issuer, subject, and audience claims from the
        presented JWT.

        - `type: optional "federated_identity_actor"`

          default: federated_identity_actor

        - `issuer: string`

        - `subject: string`

        - `audience: optional array of string`

        - `ip_address: optional string or null`

        - `user_agent: optional string or null`

      - `FederatedActor object`

        An external identity asserted by a trusted provider — a cloud-provider
        gateway or a customer-registered federation issuer — acting without an
        Anthropic-provisioned account or service account.

        - `type: optional "federated_actor"`

          default: federated_actor

        - `provider: Aws or Azure or Gcp or Oidc`

          - `Aws object`

            Asserting party: the AWS account the organization is bound to.

            - `type: optional "aws"`

              default: aws

            - `account_id: string`

            - `signed_principal: string`

              The AWS-signed ARN of the IAM principal that requested the token.

          - `Azure object`

            Asserting party: the Azure subscription the organization is bound to.

            - `type: optional "azure"`

              default: azure

            - `subscription_id: string`

          - `Gcp object`

            Asserting party: the GCP project the organization is bound to.

            - `type: optional "gcp"`

              default: gcp

            - `project_number: string`

          - `Oidc object`

            Asserting party: a customer-registered OIDC federation issuer.

            - `type: optional "oidc"`

              default: oidc

            - `issuer: optional string or null`

              The federation issuer's URL. Null when the presented credential failed verification.

        - `ip_address: optional string or null`

        - `subject: optional string or null`

          The provider's verified identifier for the caller; its form depends on the provider.

        - `user_agent: optional string or null`

      - `AttestedDeviceActor object`

        An attested mobile device authenticated via Apple App Attest.

        - `type: optional "attested_device_actor"`

          default: attested_device_actor

        - `external_client_id: string`

        - `kid_hash: string`

        - `ip_address: optional string or null`

        - `user_agent: optional string or null`

    - `design_project_id: string`

      The Design project that was unpublished, e.g. "design_proj_01HX...".

    - `id: optional string`

      Unique identifier for the activity, e.g. "activity_abcd1234".

    - `created_at: optional string`

      When this activity occurred.

      format: date-time

    - `organization_id: optional string or null`

      ID of the organization this activity is associated with.

    - `organization_uuid: optional string or null`

      Organization UUID where the activity occurred. Null when the activity is not tied to an organization (for example, login and logout events or calls to the Compliance API).

    - `project_type: optional string or null`

      The project's type: "template" or "design_system".
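
    Replaying publish and unpublish activities in time order gives an approximate view of the shared gallery. This sketch assumes the publish activity's type is `design_project_published` and that `created_at` is present on every activity; the function name and sample IDs are hypothetical.

    ```typescript
    // Assumptions: the publish type is "design_project_published", and
    // created_at (optional in the schema) is always present here.
    interface GalleryActivity {
      type: "design_project_published" | "design_project_unpublished";
      design_project_id: string;
      created_at: string;
    }

    // Hypothetical helper. The latest activity for each project wins.
    function projectsInGallery(activities: GalleryActivity[]): string[] {
      // Copy before sorting so the caller's array is left unchanged.
      const ordered = activities
        .slice()
        .sort((a, b) => Date.parse(a.created_at) - Date.parse(b.created_at));

      const published: Record<string, boolean> = {};
      for (const activity of ordered) {
        published[activity.design_project_id] =
          activity.type === "design_project_published";
      }

      return Object.keys(published)
        .filter((id) => published[id])
        .sort();
    }

    // Hypothetical activities, deliberately out of order.
    const galleryIds = projectsInGallery([
      { type: "design_project_unpublished", design_project_id: "proj_a", created_at: "2025-01-03T00:00:00Z" },
      { type: "design_project_published", design_project_id: "proj_a", created_at: "2025-01-01T00:00:00Z" },
      { type: "design_project_published", design_project_id: "proj_b", created_at: "2025-01-02T00:00:00Z" },
    ]);
    // galleryIds is ["proj_b"]
    ```

    The result covers only the activities passed in, so projects published before that window do not appear.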

  - `DesignProjectUpdated object`

    A Claude Design project's metadata was updated.

    - `type: optional "design_project_updated"`

      default: design_project_updated

    - `actor: APIActor or UserActor or UnauthenticatedUserActor or 9 more`

      - `APIActor object`

        - `type: optional "api_actor"`

          default: api_actor

        - `api_key_id: string`

        - `ip_address: string`

        - `user_agent: string`

      - `UserActor object`

        - `type: optional "user_actor"`

          default: user_actor

        - `email_address: string`

          format: email

        - `ip_address: string`

        - `user_agent: string`

        - `user_id: string`

      - `UnauthenticatedUserActor object`

        - `type: optional "unauthenticated_user_actor"`

          default: unauthenticated_user_actor

        - `ip_address: string`

        - `user_agent: string`

        - `unauthenticated_email_address: optional string or null`

          format: email

      - `AnthropicActor object`

        - `type: optional "anthropic_actor"`

          default: anthropic_actor

        - `email_address: optional string or null`

          format: email

      - `SystemActor object`

        Automated background processing performed by Anthropic systems, acting
        without a user or customer credential.

        - `type: optional "system_actor"`

          default: system_actor

        - `service: optional string or null`

          Name of the automated process that performed the action, when known.

      - `AgentActor object`

        An agent acting under its own identity rather than a user's.

        - `type: optional "agent_actor"`

          default: agent_actor

        - `agent_id: string`

          The agent's ID, such as "cagt_01HX...".

      - `AdminAPIKeyActor object`

        - `type: optional "admin_api_key_actor"`

          default: admin_api_key_actor

        - `admin_api_key_id: string`

        - `ip_address: string`

        - `user_agent: string`

      - `ServiceAccountActor object`

        - `type: optional "service_account_actor"`

          default: service_account_actor

        - `ip_address: string`

        - `service_account_id: string`

        - `user_agent: string`

      - `ScimDirectorySyncActor object`

        - `type: optional "scim_directory_sync_actor"`

          default: scim_directory_sync_actor

        - `directory_id: string`

        - `workos_event_id: string`

        - `idp_connection_type: optional string or null`

      - `FederatedIdentityActor object`

        A federated external workload authenticated via a verified OIDC token.

        Carries the verified issuer, subject, and audience claims from the
        presented JWT.

        - `type: optional "federated_identity_actor"`

          default: federated_identity_actor

        - `issuer: string`

        - `subject: string`

        - `audience: optional array of string`

        - `ip_address: optional string or null`

        - `user_agent: optional string or null`

      - `FederatedActor object`

        An external identity asserted by a trusted provider — a cloud-provider
        gateway or a customer-registered federation issuer — acting without an
        Anthropic-provisioned account or service account.

        - `type: optional "federated_actor"`

          default: federated_actor

        - `provider: Aws or Azure or Gcp or Oidc`

          - `Aws object`

            Asserting party: the AWS account the organization is bound to.

            - `type: optional "aws"`

              default: aws

            - `account_id: string`

            - `signed_principal: string`

              The AWS-signed ARN of the IAM principal that requested the token.

          - `Azure object`

            Asserting party: the Azure subscription the organization is bound to.

            - `type: optional "azure"`

              default: azure

            - `subscription_id: string`

          - `Gcp object`

            Asserting party: the GCP project the organization is bound to.

            - `type: optional "gcp"`

              default: gcp

            - `project_number: string`

          - `Oidc object`

            Asserting party: a customer-registered OIDC federation issuer.

            - `type: optional "oidc"`

              default: oidc

            - `issuer: optional string or null`

              The federation issuer's URL. Null when the presented credential failed verification.

        - `ip_address: optional string or null`

        - `subject: optional string or null`

          The provider's verified identifier for the caller; its form depends on the provider.

        - `user_agent: optional string or null`

      - `AttestedDeviceActor object`

        An attested mobile device authenticated via Apple App Attest.

        - `type: optional "attested_device_actor"`

          default: attested_device_actor

        - `external_client_id: string`

        - `kid_hash: string`

        - `ip_address: optional string or null`

        - `user_agent: optional string or null`

    - `design_project_id: string`

      The Design project that was updated, e.g. "design_proj_01HX...".

    - `id: optional string`

      Unique identifier for the activity, e.g. "activity_abcd1234".

    - `created_at: optional string`

      When this activity occurred.

      format: date-time

    - `organization_id: optional string or null`

      ID of the organization this activity is associated with.

    - `organization_uuid: optional string or null`

      Organization UUID where the activity occurred. Null when the activity is not tied to an organization (for example, login and logout events or calls to the Compliance API).

    - `project_type: optional string or null`

      The project's type after the update: "project", "template", or "design_system". Present only when the update changed it.

    - `updated_fields: optional array of string`

      Names of the fields changed by this update, e.g. "name", "description", "project_type", "design_systems".
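
    Because `project_type` is present only when the update changed it, a consumer tracking a project's type would keep its last known value otherwise. A minimal sketch of that rule follows; the helper names and sample ID are hypothetical.

    ```typescript
    // Subset of the fields documented for design_project_updated.
    interface ProjectUpdated {
      design_project_id: string;
      project_type?: string | null;
      updated_fields?: string[];
    }

    // Hypothetical helper. Uses the new type when reported, else the known one.
    function nextProjectType(
      knownType: string | undefined,
      activity: ProjectUpdated
    ): string | undefined {
      return activity.project_type ?? knownType;
    }

    // Hypothetical helper. A missing updated_fields list is treated as empty.
    function changedField(activity: ProjectUpdated, field: string): boolean {
      return (activity.updated_fields ?? []).indexOf(field) !== -1;
    }

    // Hypothetical activity that renames a project without changing its type.
    const rename: ProjectUpdated = {
      design_project_id: "design_proj_example",
      updated_fields: ["name"],
    };

    const typeAfterRename = nextProjectType("template", rename); // "template"
    const wasRenamed = changedField(rename, "name"); // true
    ```

    `updated_fields` lists field names only; apart from `project_type`, the new values are not among this activity's fields.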

  - `DesignProjectVersionRestored object`

    A Claude Design project's working tree was rolled back to a previously saved version, replacing its current files with that version's files.

    - `type: optional "design_project_version_restored"`

      default: design_project_version_restored

    - `actor: APIActor or UserActor or UnauthenticatedUserActor or 9 more`

      - `APIActor object`

        - `type: optional "api_actor"`

          default: api_actor

        - `api_key_id: string`

        - `ip_address: string`

        - `user_agent: string`

      - `UserActor object`

        - `type: optional "user_actor"`

          default: user_actor

        - `email_address: string`

          format: email

        - `ip_address: string`

        - `user_agent: string`

        - `user_id: string`

      - `UnauthenticatedUserActor object`

        - `type: optional "unauthenticated_user_actor"`

          default: unauthenticated_user_actor

        - `ip_address: string`

        - `user_agent: string`

        - `unauthenticated_email_address: optional string or null`

          format: email

      - `AnthropicActor object`

        - `type: optional "anthropic_actor"`

          default: anthropic_actor

        - `email_address: optional string or null`

          format: email

      - `SystemActor object`

        Automated background processing performed by Anthropic systems, acting
        without a user or customer credential.

        - `type: optional "system_actor"`

          default: system_actor

        - `service: optional string or null`

          Name of the automated process that performed the action, when known.

      - `AgentActor object`

        An agent acting under its own identity rather than a user's.

        - `type: optional "agent_actor"`

          default: agent_actor

        - `agent_id: string`

          The agent's ID, such as "cagt_01HX...".

      - `AdminAPIKeyActor object`

        - `type: optional "admin_api_key_actor"`

          default: admin_api_key_actor

        - `admin_api_key_id: string`

        - `ip_address: string`

        - `user_agent: string`

      - `ServiceAccountActor object`

        - `type: optional "service_account_actor"`

          default: service_account_actor

        - `ip_address: string`

        - `service_account_id: string`

        - `user_agent: string`

      - `ScimDirectorySyncActor object`

        - `type: optional "scim_directory_sync_actor"`

          default: scim_directory_sync_actor

        - `directory_id: string`

        - `workos_event_id: string`

        - `idp_connection_type: optional string or null`

      - `FederatedIdentityActor object`

        A federated external workload authenticated via a verified OIDC token.

        Carries the verified issuer, subject, and audience claims from the
        presented JWT.

        - `type: optional "federated_identity_actor"`

          default: federated_identity_actor

        - `issuer: string`

        - `subject: string`

        - `audience: optional array of string`

        - `ip_address: optional string or null`

        - `user_agent: optional string or null`

      - `FederatedActor object`

        An external identity asserted by a trusted provider — a cloud-provider
        gateway or a customer-registered federation issuer — acting without an
        Anthropic-provisioned account or service account.

        - `type: optional "federated_actor"`

          default: federated_actor

        - `provider: Aws or Azure or Gcp or Oidc`

          - `Aws object`

            Asserting party: the AWS account the organization is bound to.

            - `type: optional "aws"`

              default: aws

            - `account_id: string`

            - `signed_principal: string`

              The AWS-signed ARN of the IAM principal that requested the token.

          - `Azure object`

            Asserting party: the Azure subscription the organization is bound to.

            - `type: optional "azure"`

              default: azure

            - `subscription_id: string`

          - `Gcp object`

            Asserting party: the GCP project the organization is bound to.

            - `type: optional "gcp"`

              default: gcp

            - `project_number: string`

          - `Oidc object`

            Asserting party: a customer-registered OIDC federation issuer.

            - `type: optional "oidc"`

              default: oidc

            - `issuer: optional string or null`

              The federation issuer's URL. Null when the presented credential failed verification.

        - `ip_address: optional string or null`

        - `subject: optional string or null`

          The provider's verified identifier for the caller; its form depends on the provider.

        - `user_agent: optional string or null`

      - `AttestedDeviceActor object`

        An attested mobile device authenticated via Apple App Attest.

        - `type: optional "attested_device_actor"`

          default: attested_device_actor

        - `external_client_id: string`

        - `kid_hash: string`

        - `ip_address: optional string or null`

        - `user_agent: optional string or null`

    - `design_project_id: string`

      The Design project that was restored, e.g. "design_proj_01HX...".

    - `id: optional string`

      Unique identifier for the activity, e.g. "activity_abcd1234".

    - `created_at: optional string`

      When this activity occurred.

      format: date-time

    - `organization_id: optional string or null`

      ID of the organization this activity is associated with.

    - `organization_uuid: optional string or null`

      Organization UUID where the activity occurred. Null when the activity is not tied to an organization (for example, login and logout events or calls to the Compliance API).

    - `project_type: optional string or null`

      The project's type: "project", "template", or "design_system".
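
    Each `actor` variant carries a different identifying field, so attributing a restore means branching on the actor's `type`. The schema marks `type` optional on the actor and provider, so this sketch falls back to "unknown" when it is missing, and models only the fields it reads; the label format, helper names, and sample values are hypothetical.

    ```typescript
    // `type` is optional in the schema. Only identifying fields are modeled.
    type Provider =
      | { type?: "aws"; account_id: string }
      | { type?: "azure"; subscription_id: string }
      | { type?: "gcp"; project_number: string }
      | { type?: "oidc"; issuer?: string | null };

    type Actor =
      | { type?: "api_actor"; api_key_id: string }
      | { type?: "user_actor"; email_address: string }
      | { type?: "unauthenticated_user_actor"; ip_address: string }
      | { type?: "anthropic_actor"; email_address?: string | null }
      | { type?: "system_actor"; service?: string | null }
      | { type?: "agent_actor"; agent_id: string }
      | { type?: "admin_api_key_actor"; admin_api_key_id: string }
      | { type?: "service_account_actor"; service_account_id: string }
      | { type?: "scim_directory_sync_actor"; directory_id: string }
      | { type?: "federated_identity_actor"; issuer: string; subject: string }
      | { type?: "federated_actor"; provider: Provider }
      | { type?: "attested_device_actor"; external_client_id: string };

    // Hypothetical helper. Names the party that asserted a federated identity.
    function providerId(provider: Provider): string {
      switch (provider.type) {
        case "aws": return provider.account_id;
        case "azure": return provider.subscription_id;
        case "gcp": return provider.project_number;
        case "oidc": return provider.issuer ?? "unverified issuer";
        default: return "unknown";
      }
    }

    // Hypothetical helper. Picks one identifier per actor variant.
    function actorId(actor: Actor): string {
      switch (actor.type) {
        case "api_actor": return actor.api_key_id;
        case "user_actor": return actor.email_address;
        case "unauthenticated_user_actor": return actor.ip_address;
        case "anthropic_actor": return actor.email_address ?? "unknown";
        case "system_actor": return actor.service ?? "unknown";
        case "agent_actor": return actor.agent_id;
        case "admin_api_key_actor": return actor.admin_api_key_id;
        case "service_account_actor": return actor.service_account_id;
        case "scim_directory_sync_actor": return actor.directory_id;
        case "federated_identity_actor": return `${actor.issuer} ${actor.subject}`;
        case "federated_actor": return providerId(actor.provider);
        case "attested_device_actor": return actor.external_client_id;
        default: return "unknown";
      }
    }

    // Hypothetical helper. Builds one audit line for a version restore.
    function describeRestore(actor: Actor, designProjectId: string): string {
      return `${actor.type ?? "unknown"} ${actorId(actor)} restored ${designProjectId}`;
    }

    const restoreLine = describeRestore(
      { type: "user_actor", email_address: "member@example.com" },
      "design_proj_example"
    );
    // "user_actor member@example.com restored design_proj_example"
    ```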

  - `DesignProjectViewed object`

    A Claude Design project's content was read. The `surface` field records the kind of read: a project open, a full-content read, a single-file read, a saved-version read, or an export request. The actor is the reader.

    This activity type is retired: project content reads are no longer
    recorded. Events of this type may still appear in feeds for reads that
    occurred while it was active.

    - `type: optional "design_project_viewed"`

      default: design_project_viewed

    - `actor: APIActor or UserActor or UnauthenticatedUserActor or 9 more`

      - `APIActor object`

        - `type: optional "api_actor"`

          default: api_actor

        - `api_key_id: string`

        - `ip_address: string`

        - `user_agent: string`

      - `UserActor object`

        - `type: optional "user_actor"`

          default: user_actor

        - `email_address: string`

          format: email

        - `ip_address: string`

        - `user_agent: string`

        - `user_id: string`

      - `UnauthenticatedUserActor object`

        - `type: optional "unauthenticated_user_actor"`

          default: unauthenticated_user_actor

        - `ip_address: string`

        - `user_agent: string`

        - `unauthenticated_email_address: optional string or null`

          format: email

      - `AnthropicActor object`

        - `type: optional "anthropic_actor"`

          default: anthropic_actor

        - `email_address: optional string or null`

          format: email

      - `SystemActor object`

        Automated background processing performed by Anthropic systems, acting
        without a user or customer credential.

        - `type: optional "system_actor"`

          default: system_actor

        - `service: optional string or null`

          Name of the automated process that performed the action, when known.

      - `AgentActor object`

        An agent acting under its own identity rather than a user's.

        - `type: optional "agent_actor"`

          default: agent_actor

        - `agent_id: string`

          The agent's ID, such as "cagt_01HX...".

      - `AdminAPIKeyActor object`

        - `type: optional "admin_api_key_actor"`

          default: admin_api_key_actor

        - `admin_api_key_id: string`

        - `ip_address: string`

        - `user_agent: string`

      - `ServiceAccountActor object`

        - `type: optional "service_account_actor"`

          default: service_account_actor

        - `ip_address: string`

        - `service_account_id: string`

        - `user_agent: string`

      - `ScimDirectorySyncActor object`

        - `type: optional "scim_directory_sync_actor"`

          default: scim_directory_sync_actor

        - `directory_id: string`

        - `workos_event_id: string`

        - `idp_connection_type: optional string or null`

      - `FederatedIdentityActor object`

        A federated external workload authenticated via a verified OIDC token.

        Carries the verified issuer, subject, and audience claims from the
        presented JWT.

        - `type: optional "federated_identity_actor"`

          default: federated_identity_actor

        - `issuer: string`

        - `subject: string`

        - `audience: optional array of string`

        - `ip_address: optional string or null`

        - `user_agent: optional string or null`

      - `FederatedActor object`

        An external identity asserted by a trusted provider — a cloud-provider
        gateway or a customer-registered federation issuer — acting without an
        Anthropic-provisioned account or service account.

        - `type: optional "federated_actor"`

          default: federated_actor

        - `provider: Aws or Azure or Gcp or Oidc`

          - `Aws object`

            Asserting party: the AWS account the organization is bound to.

            - `type: optional "aws"`

              default: aws

            - `account_id: string`

            - `signed_principal: string`

              The AWS-signed ARN of the IAM principal that requested the token.

          - `Azure object`

            Asserting party: the Azure subscription the organization is bound to.

            - `type: optional "azure"`

              default: azure

            - `subscription_id: string`

          - `Gcp object`

            Asserting party: the GCP project the organization is bound to.

            - `type: optional "gcp"`

              default: gcp

            - `project_number: string`

          - `Oidc object`

            Asserting party: a customer-registered OIDC federation issuer.

            - `type: optional "oidc"`

              default: oidc

            - `issuer: optional string or null`

              The federation issuer's URL. Null when the presented credential failed verification.

        - `ip_address: optional string or null`

        - `subject: optional string or null`

          The provider's verified identifier for the caller; its form depends on the provider.

        - `user_agent: optional string or null`

      - `AttestedDeviceActor object`

        An attested mobile device authenticated via Apple App Attest.

        - `type: optional "attested_device_actor"`

          default: attested_device_actor

        - `external_client_id: string`

        - `kid_hash: string`

        - `ip_address: optional string or null`

        - `user_agent: optional string or null`
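
      Each actor variant keeps its identifier in a different field, so a consumer typically branches on `type`. A minimal sketch follows; the schema marks `type` optional, so the helper returns null when it is missing. The `Actor` type and the `actorId` helper are hypothetical, and the choice of which field best identifies each variant is an assumption.

      ```typescript
      // Hypothetical subset of the actor union: only the fields read below are typed.
      // `type` is optional in the schema.
      type Actor =
        | { type?: "api_actor"; api_key_id: string }
        | { type?: "user_actor"; user_id: string }
        | { type?: "unauthenticated_user_actor"; unauthenticated_email_address?: string | null }
        | { type?: "anthropic_actor"; email_address?: string | null }
        | { type?: "system_actor"; service?: string | null }
        | { type?: "agent_actor"; agent_id: string }
        | { type?: "admin_api_key_actor"; admin_api_key_id: string }
        | { type?: "service_account_actor"; service_account_id: string }
        | { type?: "scim_directory_sync_actor"; directory_id: string }
        | { type?: "federated_identity_actor"; issuer: string; subject: string }
        | { type?: "federated_actor"; subject?: string | null }
        | { type?: "attested_device_actor"; external_client_id: string };

      // Hypothetical helper: returns one identifier per actor, or null when none is available.
      function actorId(actor: Actor): string | null {
        switch (actor.type) {
          case "api_actor":
            return actor.api_key_id;
          case "user_actor":
            return actor.user_id;
          case "unauthenticated_user_actor":
            return actor.unauthenticated_email_address ?? null;
          case "anthropic_actor":
            return actor.email_address ?? null;
          case "system_actor":
            return actor.service ?? null;
          case "agent_actor":
            return actor.agent_id;
          case "admin_api_key_actor":
            return actor.admin_api_key_id;
          case "service_account_actor":
            return actor.service_account_id;
          case "scim_directory_sync_actor":
            return actor.directory_id;
          case "federated_identity_actor":
            // An OIDC subject is only unique within its issuer, so keep both.
            return `${actor.issuer}|${actor.subject}`;
          case "federated_actor":
            return actor.subject ?? null;
          case "attested_device_actor":
            return actor.external_client_id;
          default:
            // Tolerate a missing `type` and actor types this sketch does not know about.
            return null;
        }
      }
      ```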

    - `design_project_id: string`

      The Design project whose content was read, e.g. "design_proj_01HX...".

    - `surface: string`

      Which read surface recorded this open.

      - `"project"`

        The project was opened.

      - `"project_data"`

        The project's full contents were read or made readable, through either a direct data read or a render-token request. A direct data read also includes the project's conversations when the reader's access extends to them. A render-token request exposes the project's files for the token's lifetime. The two share this value and are not distinguished.

      - `"file"`

        One of the project's files was read.

      - `"version"`

        A saved version of the project's files, including their contents, was read. Version-history browsing that lists names without contents is not recorded.

      - `"export"`

        An authenticated export of the project's contents was requested.

    - `id: optional string`

      Unique identifier for the activity, e.g. "activity_abcd1234".

    - `access_via: optional string or null`

      How the viewer was authorized to open the project.

      - `"owner"`

        The project's owner.

      - `"member_grant"`

        An individually invited member.

      - `"org_link"`

        Org-wide link sharing.

      - `"trusted_service"`

        An authorized agent.

      - `"design_system_reference"`

        An indirect read of a design system through a project that uses it.

    - `created_at: optional string`

      When this activity occurred.

      format: date-time

    - `organization_id: optional string or null`

      ID of the organization this activity is associated with.

    - `organization_uuid: optional string or null`

      Organization UUID where the activity occurred. Null when the activity is not tied to an organization (for example, login and logout events or calls to the Compliance API).

    - `project_type: optional string or null`

      The project's type: "project", "template", or "design_system".
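
    Together, `surface` and `access_via` describe what kind of read happened and how it was authorized. A minimal sketch that tallies one project's historical reads by that pair follows; the `countReads` helper and the `"unknown"` placeholder for a missing `access_via` are hypothetical.

    ```typescript
    // Only the fields this sketch reads are typed.
    interface DesignProjectViewed {
      design_project_id: string;
      surface: string;
      access_via?: string | null;
    }

    // Hypothetical helper: counts one project's reads per "surface/access_via" pair.
    function countReads(
      activities: DesignProjectViewed[],
      projectId: string
    ): Record<string, number> {
      const counts: Record<string, number> = {};
      for (const activity of activities) {
        if (activity.design_project_id !== projectId) continue;
        // "unknown" is a placeholder chosen here for an absent or null access_via.
        const key = `${activity.surface}/${activity.access_via ?? "unknown"}`;
        counts[key] = (counts[key] ?? 0) + 1;
      }
      return counts;
    }
    ```

    Because this activity type is retired, such a tally covers only reads that occurred while it was active.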

  - `DesignSystemsMigrationStarted object`

    A member started a migration run that publishes Claude Design projects of the types listed in `project_types` as claude.ai artifacts.

    - `type: optional "design_systems_migration_started"`

      default: design_systems_migration_started

    - `actor: APIActor or UserActor or UnauthenticatedUserActor or 9 more`

      - `APIActor object`

        - `type: optional "api_actor"`

          default: api_actor

        - `api_key_id: string`

        - `ip_address: string`

        - `user_agent: string`

      - `UserActor object`

        - `type: optional "user_actor"`

          default: user_actor

        - `email_address: string`

          format: email

        - `ip_address: string`

        - `user_agent: string`

        - `user_id: string`

      - `UnauthenticatedUserActor object`

        - `type: optional "unauthenticated_user_actor"`

          default: unauthenticated_user_actor

        - `ip_address: string`

        - `user_agent: string`

        - `unauthenticated_email_address: optional string or null`

          format: email

      - `AnthropicActor object`

        - `type: optional "anthropic_actor"`

          default: anthropic_actor

        - `email_address: optional string or null`

          format: email

      - `SystemActor object`

        Automated background processing performed by Anthropic systems, acting
        without a user or customer credential.

        - `type: optional "system_actor"`

          default: system_actor

        - `service: optional string or null`

          Name of the automated process that performed the action, when known.

      - `AgentActor object`

        An agent acting under its own identity rather than a user's.

        - `type: optional "agent_actor"`

          default: agent_actor

        - `agent_id: string`

          The agent's ID, such as "cagt_01HX...".

      - `AdminAPIKeyActor object`

        - `type: optional "admin_api_key_actor"`

          default: admin_api_key_actor

        - `admin_api_key_id: string`

        - `ip_address: string`

        - `user_agent: string`

      - `ServiceAccountActor object`

        - `type: optional "service_account_actor"`

          default: service_account_actor

        - `ip_address: string`

        - `service_account_id: string`

        - `user_agent: string`

      - `ScimDirectorySyncActor object`

        - `type: optional "scim_directory_sync_actor"`

          default: scim_directory_sync_actor

        - `directory_id: string`

        - `workos_event_id: string`

        - `idp_connection_type: optional string or null`

      - `FederatedIdentityActor object`

        A federated external workload authenticated via a verified OIDC token.

        Carries the verified issuer, subject, and audience claims from the
        presented JWT.

        - `type: optional "federated_identity_actor"`

          default: federated_identity_actor

        - `issuer: string`

        - `subject: string`

        - `audience: optional array of string`

        - `ip_address: optional string or null`

        - `user_agent: optional string or null`

      - `FederatedActor object`

        An external identity asserted by a trusted provider — a cloud-provider
        gateway or a customer-registered federation issuer — acting without an
        Anthropic-provisioned account or service account.

        - `type: optional "federated_actor"`

          default: federated_actor

        - `provider: Aws or Azure or Gcp or Oidc`

          - `Aws object`

            Asserting party: the AWS account the organization is bound to.

            - `type: optional "aws"`

              default: aws

            - `account_id: string`

            - `signed_principal: string`

              The AWS-signed ARN of the IAM principal that requested the token.

          - `Azure object`

            Asserting party: the Azure subscription the organization is bound to.

            - `type: optional "azure"`

              default: azure

            - `subscription_id: string`

          - `Gcp object`

            Asserting party: the GCP project the organization is bound to.

            - `type: optional "gcp"`

              default: gcp

            - `project_number: string`

          - `Oidc object`

            Asserting party: a customer-registered OIDC federation issuer.

            - `type: optional "oidc"`

              default: oidc

            - `issuer: optional string or null`

              The federation issuer's URL. Null when the presented credential failed verification.

        - `ip_address: optional string or null`

        - `subject: optional string or null`

          The provider's verified identifier for the caller; its form depends on the provider.

        - `user_agent: optional string or null`

      - `AttestedDeviceActor object`

        An attested mobile device authenticated via Apple App Attest.

        - `type: optional "attested_device_actor"`

          default: attested_device_actor

        - `external_client_id: string`

        - `kid_hash: string`

        - `ip_address: optional string or null`

        - `user_agent: optional string or null`

    - `design_systems_migration_id: string`

      The migration that was started, e.g. "dsmg_01HX...". Each `design_project_artifact_published` activity the migration causes carries the same value.

    - `id: optional string`

      Unique identifier for the activity, e.g. "activity_abcd1234".

    - `created_at: optional string`

      When this activity occurred.

      format: date-time

    - `omits_unsupported_files: optional boolean or null`

      True when the member who started an organization-wide migration chose to publish projects without the files a claude.ai artifact cannot hold, in cases where those files were the only thing keeping a project from being published whole. Absent otherwise, including on activities recorded before this field existed. A migration can also leave files out in other ways that this field does not record.

    - `organization_id: optional string or null`

      ID of the organization this activity is associated with.

    - `organization_uuid: optional string or null`

      Organization UUID where the activity occurred. Null when the activity is not tied to an organization (for example, login and logout events or calls to the Compliance API).

    - `project_types: optional array of string`

      The types of Claude Design project the migration covers: any of "design_system", "template", and "project". Empty on activities recorded before this field existed.
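
    The shared migration ID lets a consumer link a run to the artifacts it published. A minimal sketch follows, assuming `design_project_artifact_published` activities carry the value under the same field name, `design_systems_migration_id`; the `summarizeMigration` helper and its result fields are hypothetical.

    ```typescript
    interface MigrationStarted {
      design_systems_migration_id: string;
      omits_unsupported_files?: boolean | null;
      project_types?: string[];
    }

    // Assumption: published activities use the same field name for the migration ID.
    interface FeedActivity {
      type?: string;
      design_systems_migration_id?: string | null;
    }

    // Hypothetical helper: summarizes one migration run from a list of activities.
    function summarizeMigration(started: MigrationStarted, feed: FeedActivity[]) {
      const published = feed.filter(
        (a) =>
          a.type === "design_project_artifact_published" &&
          a.design_systems_migration_id === started.design_systems_migration_id
      );
      const types = started.project_types ?? [];
      return {
        publishedCount: published.length,
        // An empty list can mean the activity predates the field, so report it as unknown.
        projectTypes: types.length > 0 ? types : null,
        // Only an explicit true records the member's choice to omit files.
        omittedFilesByChoice: started.omits_unsupported_files === true,
      };
    }
    ```

    A false `omittedFilesByChoice` does not prove that every file was published, since a migration can leave files out in ways the field does not record.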

  - `DesignSystemsMigrationStopRequested object`

    A member asked to stop a migration of Claude Design projects to claude.ai artifacts before it ended. From then on, the migration starts publishing no further projects, but it does not interrupt those it is already publishing. Only accepted requests are recorded, at most one per migration.

    - `type: optional "design_systems_migration_stop_requested"`

      default: design_systems_migration_stop_requested

    - `actor: APIActor or UserActor or UnauthenticatedUserActor or 9 more`

      - `APIActor object`

        - `type: optional "api_actor"`

          default: api_actor

        - `api_key_id: string`

        - `ip_address: string`

        - `user_agent: string`

      - `UserActor object`

        - `type: optional "user_actor"`

          default: user_actor

        - `email_address: string`

          format: email

        - `ip_address: string`

        - `user_agent: string`

        - `user_id: string`

      - `UnauthenticatedUserActor object`

        - `type: optional "unauthenticated_user_actor"`

          default: unauthenticated_user_actor

        - `ip_address: string`

        - `user_agent: string`

        - `unauthenticated_email_address: optional string or null`

          format: email

      - `AnthropicActor object`

        - `type: optional "anthropic_actor"`

          default: anthropic_actor

        - `email_address: optional string or null`

          format: email

      - `SystemActor object`

        Automated background processing performed by Anthropic systems, acting
        without a user or customer credential.

        - `type: optional "system_actor"`

          default: system_actor

        - `service: optional string or null`

          Name of the automated process that performed the action, when known.

      - `AgentActor object`

        An agent acting under its own identity rather than a user's.

        - `type: optional "agent_actor"`

          default: agent_actor

        - `agent_id: string`

          The agent's ID, such as "cagt_01HX...".

      - `AdminAPIKeyActor object`

        - `type: optional "admin_api_key_actor"`

          default: admin_api_key_actor

        - `admin_api_key_id: string`

        - `ip_address: string`

        - `user_agent: string`

      - `ServiceAccountActor object`

        - `type: optional "service_account_actor"`

          default: service_account_actor

        - `ip_address: string`

        - `service_account_id: string`

        - `user_agent: string`

      - `ScimDirectorySyncActor object`

        - `type: optional "scim_directory_sync_actor"`

          default: scim_directory_sync_actor

        - `directory_id: string`

        - `workos_event_id: string`

        - `idp_connection_type: optional string or null`

      - `FederatedIdentityActor object`

        A federated external workload authenticated via a verified OIDC token.

        Carries the verified issuer, subject, and audience claims from the
        presented JWT.

        - `type: optional "federated_identity_actor"`

          default: federated_identity_actor

        - `issuer: string`

        - `subject: string`

        - `audience: optional array of string`

        - `ip_address: optional string or null`

        - `user_agent: optional string or null`

      - `FederatedActor object`

        An external identity asserted by a trusted provider — a cloud-provider
        gateway or a customer-registered federation issuer — acting without an
        Anthropic-provisioned account or service account.

        - `type: optional "federated_actor"`

          default: federated_actor

        - `provider: Aws or Azure or Gcp or Oidc`

          - `Aws object`

            Asserting party: the AWS account the organization is bound to.

            - `type: optional "aws"`

              default: aws

            - `account_id: string`

            - `signed_principal: string`

              The AWS-signed ARN of the IAM principal that requested the token.

          - `Azure object`

            Asserting party: the Azure subscription the organization is bound to.

            - `type: optional "azure"`

              default: azure

            - `subscription_id: string`

          - `Gcp object`

            Asserting party: the GCP project the organization is bound to.

            - `type: optional "gcp"`

              default: gcp

            - `project_number: string`

          - `Oidc object`

            Asserting party: a customer-registered OIDC federation issuer.

            - `type: optional "oidc"`

              default: oidc

            - `issuer: optional string or null`

              The federation issuer's URL. Null when the presented credential failed verification.

        - `ip_address: optional string or null`

        - `subject: optional string or null`

          The provider's verified identifier for the caller; its form depends on the provider.

        - `user_agent: optional string or null`

      - `AttestedDeviceActor object`

        An attested mobile device authenticated via Apple App Attest.

        - `type: optional "attested_device_actor"`

          default: attested_device_actor

        - `external_client_id: string`

        - `kid_hash: string`

        - `ip_address: optional string or null`

        - `user_agent: optional string or null`

    - `design_systems_migration_id: string`

      The migration that the member asked to stop, as named by its `design_systems_migration_started` activity, e.g. "dsmg_01HX...".

    - `id: optional string`

      Unique identifier for the activity, e.g. "activity_abcd1234".

    - `created_at: optional string`

      When this activity occurred.

      format: date-time

    - `organization_id: optional string or null`

      ID of the organization this activity is associated with.

    - `organization_uuid: optional string or null`

      Organization UUID where the activity occurred. Null when the activity is not tied to an organization (for example, login and logout events or calls to the Compliance API).
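
    Start and stop activities share `design_systems_migration_id`, so they can be paired on that field. A minimal sketch follows that makes no assumption about feed order; the `stopRequested` helper is hypothetical.

    ```typescript
    interface MigrationActivity {
      type?: string;
      design_systems_migration_id: string;
    }

    // Hypothetical helper: maps each migration ID to whether a stop request was recorded.
    function stopRequested(feed: MigrationActivity[]): Record<string, boolean> {
      const result: Record<string, boolean> = {};
      for (const activity of feed) {
        const id = activity.design_systems_migration_id;
        if (activity.type === "design_systems_migration_stop_requested") {
          result[id] = true;
        } else if (activity.type === "design_systems_migration_started" && !(id in result)) {
          // Do not overwrite a stop request that appeared earlier in the list.
          result[id] = false;
        }
      }
      return result;
    }
    ```

    A `true` value means a stop was accepted, not that publishing ended at that moment: projects already being published are not interrupted.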

  - `DesktopExtensionAllowlisted object`

    A desktop extension was added to an organization's allowlist.

    - `type: optional "desktop_extension_allowlisted"`

      default: desktop_extension_allowlisted

    - `actor: APIActor or UserActor or UnauthenticatedUserActor or 9 more`

      - `APIActor object`

        - `type: optional "api_actor"`

          default: api_actor

        - `api_key_id: string`

        - `ip_address: string`

        - `user_agent: string`

      - `UserActor object`

        - `type: optional "user_actor"`

          default: user_actor

        - `email_address: string`

          format: email

        - `ip_address: string`

        - `user_agent: string`

        - `user_id: string`

      - `UnauthenticatedUserActor object`

        - `type: optional "unauthenticated_user_actor"`

          default: unauthenticated_user_actor

        - `ip_address: string`

        - `user_agent: string`

        - `unauthenticated_email_address: optional string or null`

          format: email

      - `AnthropicActor object`

        - `type: optional "anthropic_actor"`

          default: anthropic_actor

        - `email_address: optional string or null`

          format: email

      - `SystemActor object`

        Automated background processing performed by Anthropic systems, acting
        without a user or customer credential.

        - `type: optional "system_actor"`

          default: system_actor

        - `service: optional string or null`

          Name of the automated process that performed the action, when known.

      - `AgentActor object`

        An agent acting under its own identity rather than a user's.

        - `type: optional "agent_actor"`

          default: agent_actor

        - `agent_id: string`

          The agent's ID, such as "cagt_01HX...".

      - `AdminAPIKeyActor object`

        - `type: optional "admin_api_key_actor"`

          default: admin_api_key_actor

        - `admin_api_key_id: string`

        - `ip_address: string`

        - `user_agent: string`

      - `ServiceAccountActor object`

        - `type: optional "service_account_actor"`

          default: service_account_actor

        - `ip_address: string`

        - `service_account_id: string`

        - `user_agent: string`

      - `ScimDirectorySyncActor object`

        - `type: optional "scim_directory_sync_actor"`

          default: scim_directory_sync_actor

        - `directory_id: string`

        - `workos_event_id: string`

        - `idp_connection_type: optional string or null`

      - `FederatedIdentityActor object`

        A federated external workload authenticated via a verified OIDC token.

        Carries the verified issuer, subject, and audience claims from the
        presented JWT.

        - `type: optional "federated_identity_actor"`

          default: federated_identity_actor

        - `issuer: string`

        - `subject: string`

        - `audience: optional array of string`

        - `ip_address: optional string or null`

        - `user_agent: optional string or null`

      - `FederatedActor object`

        An external identity asserted by a trusted provider — a cloud-provider
        gateway or a customer-registered federation issuer — acting without an
        Anthropic-provisioned account or service account.

        - `type: optional "federated_actor"`

          default: federated_actor

        - `provider: Aws or Azure or Gcp or Oidc`

          - `Aws object`

            Asserting party: the AWS account the organization is bound to.

            - `type: optional "aws"`

              default: aws

            - `account_id: string`

            - `signed_principal: string`

              The AWS-signed ARN of the IAM principal that requested the token.

          - `Azure object`

            Asserting party: the Azure subscription the organization is bound to.

            - `type: optional "azure"`

              default: azure

            - `subscription_id: string`

          - `Gcp object`

            Asserting party: the GCP project the organization is bound to.

            - `type: optional "gcp"`

              default: gcp

            - `project_number: string`

          - `Oidc object`

            Asserting party: a customer-registered OIDC federation issuer.

            - `type: optional "oidc"`

              default: oidc

            - `issuer: optional string or null`

              The federation issuer's URL. Null when the presented credential failed verification.

        - `ip_address: optional string or null`

        - `subject: optional string or null`

          The provider's verified identifier for the caller; its form depends on the provider.

        - `user_agent: optional string or null`

      - `AttestedDeviceActor object`

        An attested mobile device authenticated via Apple App Attest.

        - `type: optional "attested_device_actor"`

          default: attested_device_actor

        - `external_client_id: string`

        - `kid_hash: string`

        - `ip_address: optional string or null`

        - `user_agent: optional string or null`

    - `extension_id: string`

      ID of the allowlisted DXT extension.

    - `id: optional string`

      Unique identifier for the activity, e.g. "activity_abcd1234".

    - `attestations: optional array of object`

      Legal attestations given with this change, such as "safe_for_phi"; empty when the request carried none.

      - `type: string`

        Attestation type, such as "safe_for_phi" (acceptance of the HIPAA notice shown for the change).

      - `content_hash: string`

        Digest that identifies the version of the legal text that was accepted. The value is reported by the actor's client and is not verified against a known document.

    - `created_at: optional string`

      When this activity occurred.

      format: date-time

    - `organization_id: optional string or null`

      ID of the organization this activity is associated with.

    - `organization_uuid: optional string or null`

      Organization UUID where the activity occurred. Null when the activity is not tied to an organization (for example, login and logout events or calls to the Compliance API).
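
    The `attestations` array can be used to find allowlist changes made without a given attestation. A minimal sketch follows, which skips activities that have no `attestations` field; the `missingAttestation` helper is hypothetical.

    ```typescript
    interface DesktopExtensionAllowlisted {
      extension_id: string;
      attestations?: { type: string; content_hash: string }[];
    }

    // Hypothetical helper: returns the extension IDs of changes that lack the given attestation.
    function missingAttestation(
      activities: DesktopExtensionAllowlisted[],
      attestationType: string
    ): string[] {
      return activities
        // An empty array means the request carried none; activities without the field are skipped.
        .filter((a) => a.attestations !== undefined && !a.attestations.some((t) => t.type === attestationType))
        .map((a) => a.extension_id);
    }
    ```

    For example, `missingAttestation(activities, "safe_for_phi")` lists extensions allowlisted without acceptance of the HIPAA notice. The check ignores `content_hash`, which is client-reported.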

  - `DesktopExtensionBlocklisted object`

    A desktop extension was added to the global blocklist.

    - `type: optional "desktop_extension_blocklisted"`

      default: desktop_extension_blocklisted

    - `actor: APIActor or UserActor or UnauthenticatedUserActor or 9 more`

      - `APIActor object`

        - `type: optional "api_actor"`

          default: api_actor

        - `api_key_id: string`

        - `ip_address: string`

        - `user_agent: string`

      - `UserActor object`

        - `type: optional "user_actor"`

          default: user_actor

        - `email_address: string`

          format: email

        - `ip_address: string`

        - `user_agent: string`

        - `user_id: string`

      - `UnauthenticatedUserActor object`

        - `type: optional "unauthenticated_user_actor"`

          default: unauthenticated_user_actor

        - `ip_address: string`

        - `user_agent: string`

        - `unauthenticated_email_address: optional string or null`

          format: email

      - `AnthropicActor object`

        - `type: optional "anthropic_actor"`

          default: anthropic_actor

        - `email_address: optional string or null`

          format: email

      - `SystemActor object`

        Automated background processing performed by Anthropic systems, acting
        without a user or customer credential.

        - `type: optional "system_actor"`

          default: system_actor

        - `service: optional string or null`

          Name of the automated process that performed the action, when known.

      - `AgentActor object`

        An agent acting under its own identity rather than a user's.

        - `type: optional "agent_actor"`

          default: agent_actor

        - `agent_id: string`

          The agent's ID, such as "cagt_01HX...".

      - `AdminAPIKeyActor object`

        - `type: optional "admin_api_key_actor"`

          default: admin_api_key_actor

        - `admin_api_key_id: string`

        - `ip_address: string`

        - `user_agent: string`

      - `ServiceAccountActor object`

        - `type: optional "service_account_actor"`

          default: service_account_actor

        - `ip_address: string`

        - `service_account_id: string`

        - `user_agent: string`

      - `ScimDirectorySyncActor object`

        - `type: optional "scim_directory_sync_actor"`

          default: scim_directory_sync_actor

        - `directory_id: string`

        - `workos_event_id: string`

        - `idp_connection_type: optional string or null`

      - `FederatedIdentityActor object`

        A federated external workload authenticated via a verified OIDC token.

        Carries the verified issuer, subject, and audience claims from the
        presented JWT.

        - `type: optional "federated_identity_actor"`

          default: federated_identity_actor

        - `issuer: string`

        - `subject: string`

        - `audience: optional array of string`

        - `ip_address: optional string or null`

        - `user_agent: optional string or null`

      - `FederatedActor object`

        An external identity asserted by a trusted provider — a cloud-provider
        gateway or a customer-registered federation issuer — acting without an
        Anthropic-provisioned account or service account.

        - `type: optional "federated_actor"`

          default: federated_actor

        - `provider: Aws or Azure or Gcp or Oidc`

          - `Aws object`

            Asserting party: the AWS account the organization is bound to.

            - `type: optional "aws"`

              default: aws

            - `account_id: string`

            - `signed_principal: string`

              The AWS-signed ARN of the IAM principal that requested the token.

          - `Azure object`

            Asserting party: the Azure subscription the organization is bound to.

            - `type: optional "azure"`

              default: azure

            - `subscription_id: string`

          - `Gcp object`

            Asserting party: the GCP project the organization is bound to.

            - `type: optional "gcp"`

              default: gcp

            - `project_number: string`

          - `Oidc object`

            Asserting party: a customer-registered OIDC federation issuer.

            - `type: optional "oidc"`

              default: oidc

            - `issuer: optional string or null`

              The federation issuer's URL. Null when the presented credential failed verification.

        - `ip_address: optional string or null`

        - `subject: optional string or null`

          The provider's verified identifier for the caller; its form depends on the provider.

        - `user_agent: optional string or null`

      - `AttestedDeviceActor object`

        An attested mobile device authenticated via Apple App Attest.

        - `type: optional "attested_device_actor"`

          default: attested_device_actor

        - `external_client_id: string`

        - `kid_hash: string`

        - `ip_address: optional string or null`

        - `user_agent: optional string or null`

    - `extension_id: string`

      ID of the blocklisted DXT extension.

    - `id: optional string`

      Unique identifier for the activity, e.g. "activity_abcd1234".

    - `created_at: optional string`

      When this activity occurred.

      format: date-time

    - `organization_id: optional string or null`

      ID of the organization this activity is associated with.

    - `organization_uuid: optional string or null`

      Organization UUID where the activity occurred. Null when the activity is not tied to an organization (for example, login and logout events or calls to the Compliance API).
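
    Allowlist and blocklist activities both carry `extension_id`, so one filtered query can reveal extensions that appear in both. A minimal sketch follows, assuming `activity_types[]` is sent as a repeated query parameter and that the caller's key can see both activity types; `activitiesPath` and `inBothLists` are hypothetical helpers.

    ```typescript
    interface ExtensionActivity {
      type?: string;
      extension_id: string;
    }

    // Hypothetical helper. Assumption: the array filter is a repeated query parameter.
    function activitiesPath(types: string[]): string {
      const key = encodeURIComponent("activity_types[]");
      const query = types.map((t) => `${key}=${encodeURIComponent(t)}`).join("&");
      return `/v1/compliance/activities?${query}`;
    }

    // Hypothetical helper: distinct extension IDs that were both allowlisted and blocklisted.
    function inBothLists(feed: ExtensionActivity[]): string[] {
      const idsOf = (type: string) =>
        feed.filter((a) => a.type === type).map((a) => a.extension_id);
      const blocked = idsOf("desktop_extension_blocklisted");
      return idsOf("desktop_extension_allowlisted").filter(
        // Keep the first occurrence of each ID that also appears in the blocklist events.
        (id, index, all) => blocked.indexOf(id) !== -1 && all.indexOf(id) === index
      );
    }
    ```

    The result reflects recorded events only, not the current state of either list.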

  - `DesktopExtensionDeleted object`

    A desktop extension was deleted, either globally by an admin or within a single organization by an organization owner.

    - `type: optional "desktop_extension_deleted"`

      default: desktop_extension_deleted

    - `actor: APIActor or UserActor or UnauthenticatedUserActor or 9 more`

      - `APIActor object`

        - `type: optional "api_actor"`

          default: api_actor

        - `api_key_id: string`

        - `ip_address: string`

        - `user_agent: string`

      - `UserActor object`

        - `type: optional "user_actor"`

          default: user_actor

        - `email_address: string`

          format: email

        - `ip_address: string`

        - `user_agent: string`

        - `user_id: string`

      - `UnauthenticatedUserActor object`

        - `type: optional "unauthenticated_user_actor"`

          default: unauthenticated_user_actor

        - `ip_address: string`

        - `user_agent: string`

        - `unauthenticated_email_address: optional string or null`

          format: email

      - `AnthropicActor object`

        - `type: optional "anthropic_actor"`

          default: anthropic_actor

        - `email_address: optional string or null`

          format: email

      - `SystemActor object`

        Automated background processing performed by Anthropic systems, acting
        without a user or customer credential.

        - `type: optional "system_actor"`

          default: system_actor

        - `service: optional string or null`

          Name of the automated process that performed the action, when known.

      - `AgentActor object`

        An agent acting under its own identity rather than a user's.

        - `type: optional "agent_actor"`

          default: agent_actor

        - `agent_id: string`

          The agent's ID, such as "cagt_01HX...".

      - `AdminAPIKeyActor object`

        - `type: optional "admin_api_key_actor"`

          default: admin_api_key_actor

        - `admin_api_key_id: string`

        - `ip_address: string`

        - `user_agent: string`

      - `ServiceAccountActor object`

        - `type: optional "service_account_actor"`

          default: service_account_actor

        - `ip_address: string`

        - `service_account_id: string`

        - `user_agent: string`

      - `ScimDirectorySyncActor object`

        - `type: optional "scim_directory_sync_actor"`

          default: scim_directory_sync_actor

        - `directory_id: string`

        - `workos_event_id: string`

        - `idp_connection_type: optional string or null`

      - `FederatedIdentityActor object`

        A federated external workload authenticated via a verified OIDC token.

        Carries the verified issuer, subject, and audience claims from the
        presented JWT.

        - `type: optional "federated_identity_actor"`

          default: federated_identity_actor

        - `issuer: string`

        - `subject: string`

        - `audience: optional array of string`

        - `ip_address: optional string or null`

        - `user_agent: optional string or null`

      - `FederatedActor object`

        An external identity asserted by a trusted provider — a cloud-provider
        gateway or a customer-registered federation issuer — acting without an
        Anthropic-provisioned account or service account.

        - `type: optional "federated_actor"`

          default: federated_actor

        - `provider: Aws or Azure or Gcp or Oidc`

          - `Aws object`

            Asserting party: the AWS account the organization is bound to.

            - `type: optional "aws"`

              default: aws

            - `account_id: string`

            - `signed_principal: string`

              The AWS-signed ARN of the IAM principal that requested the token.

          - `Azure object`

            Asserting party: the Azure subscription the organization is bound to.

            - `type: optional "azure"`

              default: azure

            - `subscription_id: string`

          - `Gcp object`

            Asserting party: the GCP project the organization is bound to.

            - `type: optional "gcp"`

              default: gcp

            - `project_number: string`

          - `Oidc object`

            Asserting party: a customer-registered OIDC federation issuer.

            - `type: optional "oidc"`

              default: oidc

            - `issuer: optional string or null`

              The federation issuer's URL. Null when the presented credential failed verification.

        - `ip_address: optional string or null`

        - `subject: optional string or null`

          The provider's verified identifier for the caller; its form depends on the provider.

        - `user_agent: optional string or null`

      - `AttestedDeviceActor object`

        An attested mobile device authenticated via Apple App Attest.

        - `type: optional "attested_device_actor"`

          default: attested_device_actor

        - `external_client_id: string`

        - `kid_hash: string`

        - `ip_address: optional string or null`

        - `user_agent: optional string or null`

    - `extension_id: string`

      ID of the deleted DXT extension.

    - `id: optional string`

      Unique identifier for the activity, e.g. `activity_abcd1234`.

    - `created_at: optional string`

      When this activity occurred.

      format: date-time

    - `organization_id: optional string or null`

      ID of the organization this activity is associated with.

    - `organization_uuid: optional string or null`

      Organization UUID where the activity occurred. Null when the activity is not tied to an organization (for example, login and logout events or calls to the Compliance API).

    - `version: optional string or null`

      The specific version that was deleted. Null when all versions were deleted.
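
    Because a null `version` means that every version was deleted, a consumer should not read it as "unknown". A minimal sketch of that distinction, using only a subset of this activity's fields. The helper name `describeDeletion` and its output strings are hypothetical, and treating an omitted `version` separately from `null` is an assumption of the sketch.

    ```typescript
    // Subset of the DesktopExtensionDeleted fields; the rest are omitted.
    interface DesktopExtensionDeleted {
      type?: "desktop_extension_deleted";
      extension_id: string;
      version?: string | null;
    }

    // Hypothetical helper: summarizes the scope of a deletion.
    function describeDeletion(activity: DesktopExtensionDeleted): string {
      if (activity.version === null) {
        // Null marks a deletion of all versions.
        return `${activity.extension_id}: all versions deleted`;
      }
      if (activity.version === undefined) {
        // Assumption: an omitted field is reported as such, not as "all versions".
        return `${activity.extension_id}: version not reported`;
      }
      return `${activity.extension_id}: version ${activity.version} deleted`;
    }
    ```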

  - `DesktopExtensionRemovedFromAllowlist object`

    A desktop extension was removed from an organization's allowlist.

    - `type: optional "desktop_extension_removed_from_allowlist"`

      default: desktop_extension_removed_from_allowlist

    - `actor: APIActor or UserActor or UnauthenticatedUserActor or 9 more`

      - `APIActor object`

        - `type: optional "api_actor"`

          default: api_actor

        - `api_key_id: string`

        - `ip_address: string`

        - `user_agent: string`

      - `UserActor object`

        - `type: optional "user_actor"`

          default: user_actor

        - `email_address: string`

          format: email

        - `ip_address: string`

        - `user_agent: string`

        - `user_id: string`

      - `UnauthenticatedUserActor object`

        - `type: optional "unauthenticated_user_actor"`

          default: unauthenticated_user_actor

        - `ip_address: string`

        - `user_agent: string`

        - `unauthenticated_email_address: optional string or null`

          format: email

      - `AnthropicActor object`

        - `type: optional "anthropic_actor"`

          default: anthropic_actor

        - `email_address: optional string or null`

          format: email

      - `SystemActor object`

        Automated background processing performed by Anthropic systems, acting
        without a user or customer credential.

        - `type: optional "system_actor"`

          default: system_actor

        - `service: optional string or null`

          Name of the automated process that performed the action, when known.

      - `AgentActor object`

        An agent acting under its own identity rather than a user's.

        - `type: optional "agent_actor"`

          default: agent_actor

        - `agent_id: string`

          The agent's ID, such as "cagt_01HX...".

      - `AdminAPIKeyActor object`

        - `type: optional "admin_api_key_actor"`

          default: admin_api_key_actor

        - `admin_api_key_id: string`

        - `ip_address: string`

        - `user_agent: string`

      - `ServiceAccountActor object`

        - `type: optional "service_account_actor"`

          default: service_account_actor

        - `ip_address: string`

        - `service_account_id: string`

        - `user_agent: string`

      - `ScimDirectorySyncActor object`

        - `type: optional "scim_directory_sync_actor"`

          default: scim_directory_sync_actor

        - `directory_id: string`

        - `workos_event_id: string`

        - `idp_connection_type: optional string or null`

      - `FederatedIdentityActor object`

        A federated external workload authenticated via a verified OIDC token.

        Carries the verified issuer, subject, and audience claims from the
        presented JWT.

        - `type: optional "federated_identity_actor"`

          default: federated_identity_actor

        - `issuer: string`

        - `subject: string`

        - `audience: optional array of string`

        - `ip_address: optional string or null`

        - `user_agent: optional string or null`

      - `FederatedActor object`

        An external identity asserted by a trusted provider — a cloud-provider
        gateway or a customer-registered federation issuer — acting without an
        Anthropic-provisioned account or service account.

        - `type: optional "federated_actor"`

          default: federated_actor

        - `provider: Aws or Azure or Gcp or Oidc`

          - `Aws object`

            Asserting party: the AWS account the organization is bound to.

            - `type: optional "aws"`

              default: aws

            - `account_id: string`

            - `signed_principal: string`

              The AWS-signed ARN of the IAM principal that requested the token.

          - `Azure object`

            Asserting party: the Azure subscription the organization is bound to.

            - `type: optional "azure"`

              default: azure

            - `subscription_id: string`

          - `Gcp object`

            Asserting party: the GCP project the organization is bound to.

            - `type: optional "gcp"`

              default: gcp

            - `project_number: string`

          - `Oidc object`

            Asserting party: a customer-registered OIDC federation issuer.

            - `type: optional "oidc"`

              default: oidc

            - `issuer: optional string or null`

              The federation issuer's URL. Null when the presented credential failed verification.

        - `ip_address: optional string or null`

        - `subject: optional string or null`

          The provider's verified identifier for the caller; its form depends on the provider.

        - `user_agent: optional string or null`

      - `AttestedDeviceActor object`

        An attested mobile device authenticated via Apple App Attest.

        - `type: optional "attested_device_actor"`

          default: attested_device_actor

        - `external_client_id: string`

        - `kid_hash: string`

        - `ip_address: optional string or null`

        - `user_agent: optional string or null`

    - `extension_id: string`

      ID of the DXT extension that was removed from the allowlist.

    - `id: optional string`

      Unique identifier for the activity, e.g. `activity_abcd1234`.

    - `created_at: optional string`

      When this activity occurred.

      format: date-time

    - `organization_id: optional string or null`

      ID of the organization this activity is associated with.

    - `organization_uuid: optional string or null`

      Organization UUID where the activity occurred. Null when the activity is not tied to an organization (for example, login and logout events or calls to the Compliance API).
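
    The `actor` field is a union of 12 object shapes, each with its own `type` value and its own identifying field. One way to reduce an actor to a single identifier is sketched here, keeping only the fields it reads. It assumes `type` is present, although the schema marks it optional; the helper name `actorIdentifier` and the choice of field for each actor are hypothetical.

    ```typescript
    // Assumption: `type` is present on every actor (the schema marks it optional).
    type Actor =
      | { type: "api_actor"; api_key_id: string }
      | { type: "user_actor"; user_id: string }
      | { type: "unauthenticated_user_actor"; unauthenticated_email_address?: string | null }
      | { type: "anthropic_actor"; email_address?: string | null }
      | { type: "system_actor"; service?: string | null }
      | { type: "agent_actor"; agent_id: string }
      | { type: "admin_api_key_actor"; admin_api_key_id: string }
      | { type: "service_account_actor"; service_account_id: string }
      | { type: "scim_directory_sync_actor"; directory_id: string }
      | { type: "federated_identity_actor"; issuer: string; subject: string }
      | { type: "federated_actor"; subject?: string | null }
      | { type: "attested_device_actor"; external_client_id: string };

    // Hypothetical helper: returns one identifier per actor, or null when the
    // chosen field is optional and was not supplied.
    function actorIdentifier(actor: Actor): string | null {
      switch (actor.type) {
        case "api_actor":
          return actor.api_key_id;
        case "user_actor":
          return actor.user_id;
        case "unauthenticated_user_actor":
          return actor.unauthenticated_email_address ?? null;
        case "anthropic_actor":
          return actor.email_address ?? null;
        case "system_actor":
          return actor.service ?? null;
        case "agent_actor":
          return actor.agent_id;
        case "admin_api_key_actor":
          return actor.admin_api_key_id;
        case "service_account_actor":
          return actor.service_account_id;
        case "scim_directory_sync_actor":
          return actor.directory_id;
        case "federated_identity_actor":
          // An OIDC subject is only unique within its issuer, so keep both.
          return `${actor.issuer} ${actor.subject}`;
        case "federated_actor":
          return actor.subject ?? null;
        case "attested_device_actor":
          return actor.external_client_id;
      }
    }
    ```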

  - `DesktopExtensionUnblocked object`

    A desktop extension was removed from the global blocklist.

    - `type: optional "desktop_extension_unblocked"`

      default: desktop_extension_unblocked

    - `actor: APIActor or UserActor or UnauthenticatedUserActor or 9 more`

      - `APIActor object`

        - `type: optional "api_actor"`

          default: api_actor

        - `api_key_id: string`

        - `ip_address: string`

        - `user_agent: string`

      - `UserActor object`

        - `type: optional "user_actor"`

          default: user_actor

        - `email_address: string`

          format: email

        - `ip_address: string`

        - `user_agent: string`

        - `user_id: string`

      - `UnauthenticatedUserActor object`

        - `type: optional "unauthenticated_user_actor"`

          default: unauthenticated_user_actor

        - `ip_address: string`

        - `user_agent: string`

        - `unauthenticated_email_address: optional string or null`

          format: email

      - `AnthropicActor object`

        - `type: optional "anthropic_actor"`

          default: anthropic_actor

        - `email_address: optional string or null`

          format: email

      - `SystemActor object`

        Automated background processing performed by Anthropic systems, acting
        without a user or customer credential.

        - `type: optional "system_actor"`

          default: system_actor

        - `service: optional string or null`

          Name of the automated process that performed the action, when known.

      - `AgentActor object`

        An agent acting under its own identity rather than a user's.

        - `type: optional "agent_actor"`

          default: agent_actor

        - `agent_id: string`

          The agent's ID, such as "cagt_01HX...".

      - `AdminAPIKeyActor object`

        - `type: optional "admin_api_key_actor"`

          default: admin_api_key_actor

        - `admin_api_key_id: string`

        - `ip_address: string`

        - `user_agent: string`

      - `ServiceAccountActor object`

        - `type: optional "service_account_actor"`

          default: service_account_actor

        - `ip_address: string`

        - `service_account_id: string`

        - `user_agent: string`

      - `ScimDirectorySyncActor object`

        - `type: optional "scim_directory_sync_actor"`

          default: scim_directory_sync_actor

        - `directory_id: string`

        - `workos_event_id: string`

        - `idp_connection_type: optional string or null`

      - `FederatedIdentityActor object`

        A federated external workload authenticated via a verified OIDC token.

        Carries the verified issuer, subject, and audience claims from the
        presented JWT.

        - `type: optional "federated_identity_actor"`

          default: federated_identity_actor

        - `issuer: string`

        - `subject: string`

        - `audience: optional array of string`

        - `ip_address: optional string or null`

        - `user_agent: optional string or null`

      - `FederatedActor object`

        An external identity asserted by a trusted provider — a cloud-provider
        gateway or a customer-registered federation issuer — acting without an
        Anthropic-provisioned account or service account.

        - `type: optional "federated_actor"`

          default: federated_actor

        - `provider: Aws or Azure or Gcp or Oidc`

          - `Aws object`

            Asserting party: the AWS account the organization is bound to.

            - `type: optional "aws"`

              default: aws

            - `account_id: string`

            - `signed_principal: string`

              The AWS-signed ARN of the IAM principal that requested the token.

          - `Azure object`

            Asserting party: the Azure subscription the organization is bound to.

            - `type: optional "azure"`

              default: azure

            - `subscription_id: string`

          - `Gcp object`

            Asserting party: the GCP project the organization is bound to.

            - `type: optional "gcp"`

              default: gcp

            - `project_number: string`

          - `Oidc object`

            Asserting party: a customer-registered OIDC federation issuer.

            - `type: optional "oidc"`

              default: oidc

            - `issuer: optional string or null`

              The federation issuer's URL. Null when the presented credential failed verification.

        - `ip_address: optional string or null`

        - `subject: optional string or null`

          The provider's verified identifier for the caller; its form depends on the provider.

        - `user_agent: optional string or null`

      - `AttestedDeviceActor object`

        An attested mobile device authenticated via Apple App Attest.

        - `type: optional "attested_device_actor"`

          default: attested_device_actor

        - `external_client_id: string`

        - `kid_hash: string`

        - `ip_address: optional string or null`

        - `user_agent: optional string or null`

    - `extension_id: string`

      ID of the unblocked DXT extension.

    - `id: optional string`

      Unique identifier for the activity, e.g. `activity_abcd1234`.

    - `created_at: optional string`

      When this activity occurred.

      format: date-time

    - `organization_id: optional string or null`

      ID of the organization this activity is associated with.

    - `organization_uuid: optional string or null`

      Organization UUID where the activity occurred. Null when the activity is not tied to an organization (for example, login and logout events or calls to the Compliance API).
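
    When `actor` is a `FederatedActor`, its `provider` names the asserting party through a different field for each provider. A minimal sketch of labeling that party, with a fallback for a missing `type`; the helper name `assertingParty` and the label format are hypothetical.

    ```typescript
    // The schema marks `type` optional on the provider.
    type FederatedProvider =
      | { type?: "aws"; account_id: string; signed_principal: string }
      | { type?: "azure"; subscription_id: string }
      | { type?: "gcp"; project_number: string }
      | { type?: "oidc"; issuer?: string | null };

    // Hypothetical helper: labels the party that asserted the identity.
    function assertingParty(provider: FederatedProvider): string {
      switch (provider.type) {
        case "aws":
          return `aws account ${provider.account_id}`;
        case "azure":
          return `azure subscription ${provider.subscription_id}`;
        case "gcp":
          return `gcp project ${provider.project_number}`;
        case "oidc":
          // A null issuer means the presented credential failed verification.
          if (provider.issuer === null) return "oidc (verification failed)";
          // The schema also marks `issuer` optional.
          return `oidc issuer ${provider.issuer ?? "(not reported)"}`;
        default:
          return "unknown provider";
      }
    }
    ```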

  - `DesktopExtensionUploaded object`

    A desktop extension was uploaded, either globally by an admin or within a single organization by an organization owner.

    - `type: optional "desktop_extension_uploaded"`

      default: desktop_extension_uploaded

    - `actor: APIActor or UserActor or UnauthenticatedUserActor or 9 more`

      - `APIActor object`

        - `type: optional "api_actor"`

          default: api_actor

        - `api_key_id: string`

        - `ip_address: string`

        - `user_agent: string`

      - `UserActor object`

        - `type: optional "user_actor"`

          default: user_actor

        - `email_address: string`

          format: email

        - `ip_address: string`

        - `user_agent: string`

        - `user_id: string`

      - `UnauthenticatedUserActor object`

        - `type: optional "unauthenticated_user_actor"`

          default: unauthenticated_user_actor

        - `ip_address: string`

        - `user_agent: string`

        - `unauthenticated_email_address: optional string or null`

          format: email

      - `AnthropicActor object`

        - `type: optional "anthropic_actor"`

          default: anthropic_actor

        - `email_address: optional string or null`

          format: email

      - `SystemActor object`

        Automated background processing performed by Anthropic systems, acting
        without a user or customer credential.

        - `type: optional "system_actor"`

          default: system_actor

        - `service: optional string or null`

          Name of the automated process that performed the action, when known.

      - `AgentActor object`

        An agent acting under its own identity rather than a user's.

        - `type: optional "agent_actor"`

          default: agent_actor

        - `agent_id: string`

          The agent's ID, such as "cagt_01HX...".

      - `AdminAPIKeyActor object`

        - `type: optional "admin_api_key_actor"`

          default: admin_api_key_actor

        - `admin_api_key_id: string`

        - `ip_address: string`

        - `user_agent: string`

      - `ServiceAccountActor object`

        - `type: optional "service_account_actor"`

          default: service_account_actor

        - `ip_address: string`

        - `service_account_id: string`

        - `user_agent: string`

      - `ScimDirectorySyncActor object`

        - `type: optional "scim_directory_sync_actor"`

          default: scim_directory_sync_actor

        - `directory_id: string`

        - `workos_event_id: string`

        - `idp_connection_type: optional string or null`

      - `FederatedIdentityActor object`

        A federated external workload authenticated via a verified OIDC token.

        Carries the verified issuer, subject, and audience claims from the
        presented JWT.

        - `type: optional "federated_identity_actor"`

          default: federated_identity_actor

        - `issuer: string`

        - `subject: string`

        - `audience: optional array of string`

        - `ip_address: optional string or null`

        - `user_agent: optional string or null`

      - `FederatedActor object`

        An external identity asserted by a trusted provider — a cloud-provider
        gateway or a customer-registered federation issuer — acting without an
        Anthropic-provisioned account or service account.

        - `type: optional "federated_actor"`

          default: federated_actor

        - `provider: Aws or Azure or Gcp or Oidc`

          - `Aws object`

            Asserting party: the AWS account the organization is bound to.

            - `type: optional "aws"`

              default: aws

            - `account_id: string`

            - `signed_principal: string`

              The AWS-signed ARN of the IAM principal that requested the token.

          - `Azure object`

            Asserting party: the Azure subscription the organization is bound to.

            - `type: optional "azure"`

              default: azure

            - `subscription_id: string`

          - `Gcp object`

            Asserting party: the GCP project the organization is bound to.

            - `type: optional "gcp"`

              default: gcp

            - `project_number: string`

          - `Oidc object`

            Asserting party: a customer-registered OIDC federation issuer.

            - `type: optional "oidc"`

              default: oidc

            - `issuer: optional string or null`

              The federation issuer's URL. Null when the presented credential failed verification.

        - `ip_address: optional string or null`

        - `subject: optional string or null`

          The provider's verified identifier for the caller; its form depends on the provider.

        - `user_agent: optional string or null`

      - `AttestedDeviceActor object`

        An attested mobile device authenticated via Apple App Attest.

        - `type: optional "attested_device_actor"`

          default: attested_device_actor

        - `external_client_id: string`

        - `kid_hash: string`

        - `ip_address: optional string or null`

        - `user_agent: optional string or null`

    - `extension_id: string`

      ID of the uploaded DXT extension.

    - `version: string`

      Version string from the extension's manifest.

    - `id: optional string`

      Unique identifier for the activity, e.g. `activity_abcd1234`.

    - `attestations: optional array of object`

      Legal attestations given with this change, such as "safe_for_phi"; empty when the request carried none.

      - `type: string`

        Attestation type, such as "safe_for_phi" (acceptance of the HIPAA notice shown for the change).

      - `content_hash: string`

        Digest of the accepted legal text, which identifies its version. The value is reported by the actor's client and is not verified against a known document.

    - `created_at: optional string`

      When this activity occurred.

      format: date-time

    - `organization_id: optional string or null`

      ID of the organization this activity is associated with.

    - `organization_uuid: optional string or null`

      Organization UUID where the activity occurred. Null when the activity is not tied to an organization (for example, login and logout events or calls to the Compliance API).
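
    Since `content_hash` is client-reported and unverified, an auditor may want to compare it with digests recorded elsewhere. A minimal sketch, assuming you keep such a list yourself (`knownHashes`, hypothetical) and compare the values as opaque strings, because the digest algorithm is not specified here. The helper name `phiAttestationStatus` and its result values are also hypothetical.

    ```typescript
    interface Attestation {
      type: string;
      content_hash: string;
    }

    type PhiStatus = "absent" | "known_text" | "unknown_text";

    // Hypothetical helper: classifies the "safe_for_phi" attestation on an upload.
    // Assumption: `knownHashes` is a list maintained by the caller, and hashes
    // are compared as opaque strings.
    function phiAttestationStatus(
      attestations: Attestation[] | undefined,
      knownHashes: string[],
    ): PhiStatus {
      // The field is optional, and empty when the request carried none.
      const phi = (attestations ?? []).filter((a) => a.type === "safe_for_phi");
      if (phi.length === 0) return "absent";
      const matched = phi.some((a) => knownHashes.indexOf(a.content_hash) !== -1);
      return matched ? "known_text" : "unknown_text";
    }
    ```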

  - `DesktopExtensionVersionUploaded object`

    A new version of an existing organization-owned desktop extension was uploaded.

    - `type: optional "desktop_extension_version_uploaded"`

      default: desktop_extension_version_uploaded

    - `actor: APIActor or UserActor or UnauthenticatedUserActor or 9 more`

      - `APIActor object`

        - `type: optional "api_actor"`

          default: api_actor

        - `api_key_id: string`

        - `ip_address: string`

        - `user_agent: string`

      - `UserActor object`

        - `type: optional "user_actor"`

          default: user_actor

        - `email_address: string`

          format: email

        - `ip_address: string`

        - `user_agent: string`

        - `user_id: string`

      - `UnauthenticatedUserActor object`

        - `type: optional "unauthenticated_user_actor"`

          default: unauthenticated_user_actor

        - `ip_address: string`

        - `user_agent: string`

        - `unauthenticated_email_address: optional string or null`

          format: email

      - `AnthropicActor object`

        - `type: optional "anthropic_actor"`

          default: anthropic_actor

        - `email_address: optional string or null`

          format: email

      - `SystemActor object`

        Automated background processing performed by Anthropic systems, acting
        without a user or customer credential.

        - `type: optional "system_actor"`

          default: system_actor

        - `service: optional string or null`

          Name of the automated process that performed the action, when known.

      - `AgentActor object`

        An agent acting under its own identity rather than a user's.

        - `type: optional "agent_actor"`

          default: agent_actor

        - `agent_id: string`

          The agent's ID, such as "cagt_01HX...".

      - `AdminAPIKeyActor object`

        - `type: optional "admin_api_key_actor"`

          default: admin_api_key_actor

        - `admin_api_key_id: string`

        - `ip_address: string`

        - `user_agent: string`

      - `ServiceAccountActor object`

        - `type: optional "service_account_actor"`

          default: service_account_actor

        - `ip_address: string`

        - `service_account_id: string`

        - `user_agent: string`

      - `ScimDirectorySyncActor object`

        - `type: optional "scim_directory_sync_actor"`

          default: scim_directory_sync_actor

        - `directory_id: string`

        - `workos_event_id: string`

        - `idp_connection_type: optional string or null`

      - `FederatedIdentityActor object`

        A federated external workload authenticated via a verified OIDC token.

        Carries the verified issuer, subject, and audience claims from the
        presented JWT.

        - `type: optional "federated_identity_actor"`

          default: federated_identity_actor

        - `issuer: string`

        - `subject: string`

        - `audience: optional array of string`

        - `ip_address: optional string or null`

        - `user_agent: optional string or null`

      - `FederatedActor object`

        An external identity asserted by a trusted provider — a cloud-provider
        gateway or a customer-registered federation issuer — acting without an
        Anthropic-provisioned account or service account.

        - `type: optional "federated_actor"`

          default: federated_actor

        - `provider: Aws or Azure or Gcp or Oidc`

          - `Aws object`

            Asserting party: the AWS account the organization is bound to.

            - `type: optional "aws"`

              default: aws

            - `account_id: string`

            - `signed_principal: string`

              The AWS-signed ARN of the IAM principal that requested the token.

          - `Azure object`

            Asserting party: the Azure subscription the organization is bound to.

            - `type: optional "azure"`

              default: azure

            - `subscription_id: string`

          - `Gcp object`

            Asserting party: the GCP project the organization is bound to.

            - `type: optional "gcp"`

              default: gcp

            - `project_number: string`

          - `Oidc object`

            Asserting party: a customer-registered OIDC federation issuer.

            - `type: optional "oidc"`

              default: oidc

            - `issuer: optional string or null`

              The federation issuer's URL. Null when the presented credential failed verification.

        - `ip_address: optional string or null`

        - `subject: optional string or null`

          The provider's verified identifier for the caller; its form depends on the provider.

        - `user_agent: optional string or null`

      - `AttestedDeviceActor object`

        An attested mobile device authenticated via Apple App Attest.

        - `type: optional "attested_device_actor"`

          default: attested_device_actor

        - `external_client_id: string`

        - `kid_hash: string`

        - `ip_address: optional string or null`

        - `user_agent: optional string or null`

    - `extension_id: string`

      ID of the DXT extension that received the new version.

    - `version: string`

      Version string from the extension's manifest.

    - `id: optional string`

      Unique identifier for the activity, e.g. `activity_abcd1234`.

    - `attestations: optional array of object`

      Legal attestations given with this change, such as "safe_for_phi"; empty when the request carried none.

      - `type: string`

        Attestation type, such as "safe_for_phi" (acceptance of the HIPAA notice shown for the change).

      - `content_hash: string`

        Digest of the accepted legal text, which identifies its version. The value is reported by the actor's client and is not verified against a known document.

    - `created_at: optional string`

      When this activity occurred.

      format: date-time

    - `organization_id: optional string or null`

      ID of the organization this activity is associated with.

    - `organization_uuid: optional string or null`

      Organization UUID where the activity occurred. Null when the activity is not tied to an organization (for example, login and logout events or calls to the Compliance API).
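
    `desktop_extension_uploaded` and `desktop_extension_version_uploaded` activities both carry `extension_id` and `version`, so they can be combined to find the most recently uploaded version of each extension. A minimal sketch, assuming `created_at` is parseable by `Date.parse`; it skips activities without a timestamp and ignores deletions. The helper name `latestUploads` is hypothetical.

    ```typescript
    // Subset of the fields shared by both upload activity types.
    interface ExtensionUpload {
      type?: "desktop_extension_uploaded" | "desktop_extension_version_uploaded";
      extension_id: string;
      version: string;
      created_at?: string;
    }

    interface LatestUpload {
      version: string;
      uploadedAtMs: number;
    }

    // Hypothetical helper: keeps the newest upload per extension_id.
    function latestUploads(uploads: ExtensionUpload[]): Map<string, LatestUpload> {
      const latest = new Map<string, LatestUpload>();
      for (const upload of uploads) {
        // Assumption: uploads without a timestamp cannot be ordered, so skip them.
        if (upload.created_at === undefined) continue;
        const uploadedAtMs = Date.parse(upload.created_at);
        const current = latest.get(upload.extension_id);
        if (current === undefined || uploadedAtMs > current.uploadedAtMs) {
          latest.set(upload.extension_id, { version: upload.version, uploadedAtMs });
        }
      }
      return latest;
    }
    ```

    The sketch orders by `created_at` rather than by `version` because the format of the manifest's version string is not specified here.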

  - `InferenceHooksConfigDeleted object`

    The organization's inference hooks configuration was removed.

    - `type: optional "inference_hooks_config_deleted"`

      default: inference_hooks_config_deleted

    - `actor: APIActor or UserActor or UnauthenticatedUserActor or 9 more`

      - `APIActor object`

        - `type: optional "api_actor"`

          default: api_actor

        - `api_key_id: string`

        - `ip_address: string`

        - `user_agent: string`

      - `UserActor object`

        - `type: optional "user_actor"`

          default: user_actor

        - `email_address: string`

          format: email

        - `ip_address: string`

        - `user_agent: string`

        - `user_id: string`

      - `UnauthenticatedUserActor object`

        - `type: optional "unauthenticated_user_actor"`

          default: unauthenticated_user_actor

        - `ip_address: string`

        - `user_agent: string`

        - `unauthenticated_email_address: optional string or null`

          format: email

      - `AnthropicActor object`

        - `type: optional "anthropic_actor"`

          default: anthropic_actor

        - `email_address: optional string or null`

          format: email

      - `SystemActor object`

        Automated background processing performed by Anthropic systems, acting
        without a user or customer credential.

        - `type: optional "system_actor"`

          default: system_actor

        - `service: optional string or null`

          Name of the automated process that performed the action, when known.

      - `AgentActor object`

        An agent acting under its own identity rather than a user's.

        - `type: optional "agent_actor"`

          default: agent_actor

        - `agent_id: string`

          The agent's ID, such as "cagt_01HX...".

      - `AdminAPIKeyActor object`

        - `type: optional "admin_api_key_actor"`

          default: admin_api_key_actor

        - `admin_api_key_id: string`

        - `ip_address: string`

        - `user_agent: string`

      - `ServiceAccountActor object`

        - `type: optional "service_account_actor"`

          default: service_account_actor

        - `ip_address: string`

        - `service_account_id: string`

        - `user_agent: string`

      - `ScimDirectorySyncActor object`

        - `type: optional "scim_directory_sync_actor"`

          default: scim_directory_sync_actor

        - `directory_id: string`

        - `workos_event_id: string`

        - `idp_connection_type: optional string or null`

      - `FederatedIdentityActor object`

        A federated external workload authenticated via a verified OIDC token.

        Carries the verified issuer, subject, and audience claims from the
        presented JWT.

        - `type: optional "federated_identity_actor"`

          default: federated_identity_actor

        - `issuer: string`

        - `subject: string`

        - `audience: optional array of string`

        - `ip_address: optional string or null`

        - `user_agent: optional string or null`

      - `FederatedActor object`

        An external identity asserted by a trusted provider — a cloud-provider
        gateway or a customer-registered federation issuer — acting without an
        Anthropic-provisioned account or service account.

        - `type: optional "federated_actor"`

          default: federated_actor

        - `provider: Aws or Azure or Gcp or Oidc`

          - `Aws object`

            Asserting party: the AWS account the organization is bound to.

            - `type: optional "aws"`

              default: aws

            - `account_id: string`

            - `signed_principal: string`

              The AWS-signed ARN of the IAM principal that requested the token.

          - `Azure object`

            Asserting party: the Azure subscription the organization is bound to.

            - `type: optional "azure"`

              default: azure

            - `subscription_id: string`

          - `Gcp object`

            Asserting party: the GCP project the organization is bound to.

            - `type: optional "gcp"`

              default: gcp

            - `project_number: string`

          - `Oidc object`

            Asserting party: a customer-registered OIDC federation issuer.

            - `type: optional "oidc"`

              default: oidc

            - `issuer: optional string or null`

              The federation issuer's URL. Null when the presented credential failed verification.

        - `ip_address: optional string or null`

        - `subject: optional string or null`

          The provider's verified identifier for the caller; its form depends on the provider.

        - `user_agent: optional string or null`
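
        Because `provider` can take four shapes, a consumer usually branches on `provider.type` to name the asserting party. A minimal sketch follows, assuming the field names listed for each provider; the `Provider` type and `assertingParty` helper are hypothetical names, not part of the API or an SDK.

        ```typescript
        // Hypothetical type mirroring the four provider shapes in this schema.
        type Provider =
          | { type?: "aws"; account_id: string; signed_principal: string }
          | { type?: "azure"; subscription_id: string }
          | { type?: "gcp"; project_number: string }
          | { type?: "oidc"; issuer?: string | null };

        // Hypothetical helper: returns a readable label for the asserting party.
        function assertingParty(p: Provider): string {
          switch (p.type) {
            case "aws":
              return `AWS account ${p.account_id}`;
            case "azure":
              return `Azure subscription ${p.subscription_id}`;
            case "gcp":
              return `GCP project ${p.project_number}`;
            case "oidc":
              // A null issuer means the presented credential failed verification.
              if (p.issuer === null) return "OIDC issuer (verification failed)";
              return `OIDC issuer ${p.issuer ?? "(not reported)"}`;
            default:
              // `type` is optional, so it may be missing.
              return "unknown provider";
          }
        }
        ```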

      - `AttestedDeviceActor object`

        An attested mobile device authenticated via Apple App Attest.

        - `type: optional "attested_device_actor"`

          default: attested_device_actor

        - `external_client_id: string`

        - `kid_hash: string`

        - `ip_address: optional string or null`

        - `user_agent: optional string or null`

    - `id: optional string`

      Unique identifier for the activity, e.g. `activity_abcd1234`.

    - `created_at: optional string`

      When this activity occurred.

      format: date-time

    - `organization_id: optional string or null`

      ID of the organization this activity is associated with.

    - `organization_uuid: optional string or null`

      UUID of the organization where the activity occurred. Null when the activity is not tied to an organization (for example, login and logout events or calls to the Compliance API).
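
    Since `organization_uuid` can be null or absent, code that groups activities by organization needs a bucket for activities with no organization. A small sketch, assuming absent and null can be treated alike; `groupByOrganization` and the `"(none)"` key are hypothetical.

    ```typescript
    // Hypothetical subset of the fields shared by activity objects.
    interface ActivityMeta {
      id?: string;
      organization_uuid?: string | null;
    }

    // Hypothetical helper: buckets activities by organization UUID.
    function groupByOrganization(items: ActivityMeta[]): Record<string, ActivityMeta[]> {
      const groups: Record<string, ActivityMeta[]> = {};
      for (const item of items) {
        // Assumption: a null or absent UUID goes under the "(none)" key.
        const key = item.organization_uuid ?? "(none)";
        if (!groups[key]) groups[key] = [];
        groups[key].push(item);
      }
      return groups;
    }
    ```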

  - `InferenceHooksConfigUpdated object`

    Inference hooks configuration was created or updated for the organization.
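
    To list only these activities, pass the type value in the `activity_types[]` query parameter. A minimal sketch of building the request path, assuming the parameter is repeated once per value; `activitiesPath` is a hypothetical helper, and the host and authentication headers are left out.

    ```typescript
    // Hypothetical helper: builds the request path for a set of activity types.
    function activitiesPath(types: string[]): string {
      const params = new URLSearchParams();
      for (const t of types) {
        // Assumption: array parameters are sent as one repeated key per value.
        params.append("activity_types[]", t);
      }
      return `/v1/compliance/activities?${params.toString()}`;
    }

    const configPath = activitiesPath(["inference_hooks_config_updated"]);
    ```

    `URLSearchParams` percent-encodes the square brackets in the parameter name.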

    - `type: optional "inference_hooks_config_updated"`

      default: inference_hooks_config_updated

    - `actor: APIActor or UserActor or UnauthenticatedUserActor or 9 more`

      - `APIActor object`

        - `type: optional "api_actor"`

          default: api_actor

        - `api_key_id: string`

        - `ip_address: string`

        - `user_agent: string`

      - `UserActor object`

        - `type: optional "user_actor"`

          default: user_actor

        - `email_address: string`

          format: email

        - `ip_address: string`

        - `user_agent: string`

        - `user_id: string`

      - `UnauthenticatedUserActor object`

        - `type: optional "unauthenticated_user_actor"`

          default: unauthenticated_user_actor

        - `ip_address: string`

        - `user_agent: string`

        - `unauthenticated_email_address: optional string or null`

          format: email

      - `AnthropicActor object`

        - `type: optional "anthropic_actor"`

          default: anthropic_actor

        - `email_address: optional string or null`

          format: email

      - `SystemActor object`

        Automated background processing performed by Anthropic systems, acting
        without a user or customer credential.

        - `type: optional "system_actor"`

          default: system_actor

        - `service: optional string or null`

          Name of the automated process that performed the action, when known.

      - `AgentActor object`

        An agent acting under its own identity rather than a user's.

        - `type: optional "agent_actor"`

          default: agent_actor

        - `agent_id: string`

          The agent's ID, such as "cagt_01HX...".

      - `AdminAPIKeyActor object`

        - `type: optional "admin_api_key_actor"`

          default: admin_api_key_actor

        - `admin_api_key_id: string`

        - `ip_address: string`

        - `user_agent: string`

      - `ServiceAccountActor object`

        - `type: optional "service_account_actor"`

          default: service_account_actor

        - `ip_address: string`

        - `service_account_id: string`

        - `user_agent: string`

      - `ScimDirectorySyncActor object`

        - `type: optional "scim_directory_sync_actor"`

          default: scim_directory_sync_actor

        - `directory_id: string`

        - `workos_event_id: string`

        - `idp_connection_type: optional string or null`

      - `FederatedIdentityActor object`

        A federated external workload authenticated via a verified OIDC token.

        Carries the verified issuer, subject, and audience claims from the
        presented JWT.

        - `type: optional "federated_identity_actor"`

          default: federated_identity_actor

        - `issuer: string`

        - `subject: string`

        - `audience: optional array of string`

        - `ip_address: optional string or null`

        - `user_agent: optional string or null`

      - `FederatedActor object`

        An external identity asserted by a trusted provider — a cloud-provider
        gateway or a customer-registered federation issuer — acting without an
        Anthropic-provisioned account or service account.

        - `type: optional "federated_actor"`

          default: federated_actor

        - `provider: Aws or Azure or Gcp or Oidc`

          - `Aws object`

            Asserting party: the AWS account the organization is bound to.

            - `type: optional "aws"`

              default: aws

            - `account_id: string`

            - `signed_principal: string`

              The AWS-signed ARN of the IAM principal that requested the token.

          - `Azure object`

            Asserting party: the Azure subscription the organization is bound to.

            - `type: optional "azure"`

              default: azure

            - `subscription_id: string`

          - `Gcp object`

            Asserting party: the GCP project the organization is bound to.

            - `type: optional "gcp"`

              default: gcp

            - `project_number: string`

          - `Oidc object`

            Asserting party: a customer-registered OIDC federation issuer.

            - `type: optional "oidc"`

              default: oidc

            - `issuer: optional string or null`

              The federation issuer's URL. Null when the presented credential failed verification.

        - `ip_address: optional string or null`

        - `subject: optional string or null`

          The provider's verified identifier for the caller; its form depends on the provider.

        - `user_agent: optional string or null`

      - `AttestedDeviceActor object`

        An attested mobile device authenticated via Apple App Attest.

        - `type: optional "attested_device_actor"`

          default: attested_device_actor

        - `external_client_id: string`

        - `kid_hash: string`

        - `ip_address: optional string or null`

        - `user_agent: optional string or null`
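
      Each actor variant carries a different identifying field, so an audit view typically picks one per `type`. The sketch below shows one possible mapping, using only a subset of each variant's fields; the `Actor` type, the `actorLabel` helper, and the choice of field per variant are assumptions made for illustration.

      ```typescript
      // Hypothetical type: each variant keeps only the fields used for the label.
      type Actor =
        | { type?: "api_actor"; api_key_id: string }
        | { type?: "user_actor"; email_address: string }
        | { type?: "unauthenticated_user_actor"; ip_address: string }
        | { type?: "anthropic_actor"; email_address?: string | null }
        | { type?: "system_actor"; service?: string | null }
        | { type?: "agent_actor"; agent_id: string }
        | { type?: "admin_api_key_actor"; admin_api_key_id: string }
        | { type?: "service_account_actor"; service_account_id: string }
        | { type?: "scim_directory_sync_actor"; directory_id: string }
        | { type?: "federated_identity_actor"; issuer: string; subject: string }
        | { type?: "federated_actor"; subject?: string | null }
        | { type?: "attested_device_actor"; external_client_id: string };

      // Hypothetical helper: returns a short label for who performed the activity.
      function actorLabel(a: Actor): string {
        switch (a.type) {
          case "api_actor":
            return `API key ${a.api_key_id}`;
          case "user_actor":
            return `user ${a.email_address}`;
          case "unauthenticated_user_actor":
            return `unauthenticated user at ${a.ip_address}`;
          case "anthropic_actor":
            return `Anthropic ${a.email_address ?? "(no email)"}`;
          case "system_actor":
            return `system ${a.service ?? "(unknown service)"}`;
          case "agent_actor":
            return `agent ${a.agent_id}`;
          case "admin_api_key_actor":
            return `admin API key ${a.admin_api_key_id}`;
          case "service_account_actor":
            return `service account ${a.service_account_id}`;
          case "scim_directory_sync_actor":
            return `SCIM directory ${a.directory_id}`;
          case "federated_identity_actor":
            return `${a.subject} via ${a.issuer}`;
          case "federated_actor":
            return `federated ${a.subject ?? "(no subject)"}`;
          case "attested_device_actor":
            return `device client ${a.external_client_id}`;
          default:
            // Covers a missing `type` or a variant this code does not know.
            return "unknown actor";
        }
      }
      ```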

    - `enabled: boolean`

      Whether Inference hooks enforcement is enabled after this change.

    - `enforcement_mode: string`

      Whether Inference hooks inspect both prompts and responses (`prompt_and_response`) or prompts only (`prompt_only`).

    - `fail_mode: string`

      Whether requests are allowed (`fail_open`) or blocked (`fail_closed`) when the Inference hooks endpoint cannot be reached.

    - `final_verdict_timeout_ms: number`

      How long, in milliseconds, inference waits for the Inference hooks verdict on the response.

    - `prompt_verdict_timeout_ms: number`

      How long, in milliseconds, inference waits for the Inference hooks verdict on the prompt.

    - `webhook_url: string`

      Scheme and host of the endpoint to which Inference hooks send prompts, responses, and files (or their details) after this change, for example `https://hooks.example.com`. The port, path, and query are never included. Empty when the address cannot be shown safely, and on activities recorded before this field was limited to scheme and host.

    - `id: optional string`

      Unique identifier for the activity, e.g. `activity_abcd1234`.

    - `allow_files_over_limit: optional boolean or null`

      Whether a file over the size limit is accepted without file validation, as configured after this change. When these settings are saved, null or absent if the save omitted this setting and the setting is not available to the organization. On the record written when the organization's Inference hooks setting was turned on (which sets `enabled` to false), null or absent unless file validation was on.

    - `created_at: optional string`

      When this activity occurred.

      format: date-time

    - `deny_message: optional string or null`

      Administrator-written text shown to users at the end of the error message when a request is blocked by the organization's Inference hooks policy, as configured after this change. Null when the built-in default message is in effect; an empty string when the administrator configured an empty message, in which case no text is appended.

    - `deny_message_enabled: optional boolean or null`

      Whether the organization has the appended deny message turned on, as configured after this change. When on, the administrator-written message (or the built-in default, when none is configured) is appended to the error users see when the organization's Inference hooks policy blocks a request. No text is appended when this setting is off or when the administrator-written message is empty.

    - `extra_header_names: optional array of string or null`

      Names of the custom HTTP headers attached to every Inference hooks request after this change, or null when this update did not change headers. Header values are write-only and are not recorded.

    - `file_upload_max_bytes: optional number or null`

      File size limit for file validation, in bytes, as configured after this change. When these settings are saved, null or absent if the save omitted this setting and the setting is not available to the organization. On the record written when the organization's Inference hooks setting was turned on (which sets `enabled` to false), null or absent unless file validation was on.

    - `file_upload_verdict_timeout_ms: optional number or null`

      How long, in milliseconds, a file upload waits for the Inference hooks verdict, as configured after this change. When these settings are saved, null or absent if the save omitted this setting and the setting is not available to the organization. On the record written when the organization's Inference hooks setting was turned on (which sets `enabled` to false), null or absent unless file validation was on.

    - `organization_id: optional string or null`

      ID of the organization this activity is associated with.

    - `organization_uuid: optional string or null`

      UUID of the organization where the activity occurred. Null when the activity is not tied to an organization (for example, login and logout events or calls to the Compliance API).

    - `rbac_inclusion_enabled: optional boolean or null`

      Whether Inference hooks apply only to members whose role grants the Inference hooks inspection permission, as configured after this change. Null means the setting is off: either nothing has been saved for it, or it is not available to the organization. When on, requests from members whose roles do not grant that permission are not sent to the organization's endpoint. Only a custom role that this permission was added to grants it; setting a role's "Capability access" to "All capabilities" or "All generally available" does not grant it. Members on one of the organization's built-in roles (such as User, Admin, or Owner) rather than a custom role never have this permission. Requests not tied to a member, such as those made with an API key, are not sent either, and neither are requests from Claude in Slack conversations.

    - `reset_circuit_breaker: optional boolean or null`

      Whether this update carried an explicit request to clear the circuit breaker. A tripped breaker otherwise survives configuration updates; it also clears whenever an update enables enforcement.

    - `rollout_percentage: optional number or null`

      Percentage (0-100) of requests and uploads inspected by Inference hooks after this change, or null when this update did not change it. A value of 0 disables inspection.

    - `send_file_content: optional boolean or null`

      Whether the organization's endpoint receives file content as well as metadata, as configured after this change. When these settings are saved, null or absent if the save omitted this setting and the setting is not available to the organization. On the record written when the organization's Inference hooks setting was turned on (which sets `enabled` to false), null or absent unless file validation was on.

    - `shadow_mode: optional boolean or null`

      Whether the organization's Inference hooks run in shadow mode after this change, or null when this update did not change it. In shadow mode, prompts and files (or their details) are still sent to the organization's endpoint, but no verdict blocks a request or an upload.

    - `validate_file_uploads: optional boolean or null`

      Whether Inference hooks validate file uploads, as configured after this change. When these settings are saved, null or absent if the save omitted this setting and the setting is not available to the organization. On the record written when the organization's Inference hooks setting was turned on (which sets `enabled` to false), null or absent unless file validation was on.

    - `validate_prompts: optional boolean or null`

      Whether Inference hooks validate prompts and tool calls, as configured after this change. When off, prompts and tool calls are not sent to the organization's endpoint. When these settings are saved, null or absent if all of the following hold: the save omitted this setting, prompt validation is on, and the setting is not available to the organization. On the record written when the organization's Inference hooks setting was turned on (which sets `enabled` to false), null or absent unless prompt validation was off or file validation was on.

    - `validate_tool_calls: optional boolean or null`

      Whether Inference hooks validate tool calls, as configured after this change. Null means tool calls are not validated: either nothing has been saved for this setting, as in a configuration created before the setting became available, or the setting is not yet available to the organization. A configuration created once the setting is available starts with it on by default. When on, tool calls the model requests are also sent to the organization's endpoint before they run, and its verdict is applied as it is for prompts.

    - `webhook_url_changed: optional boolean or null`

      Whether this update changed the endpoint address, including a port, path, or query that `webhook_url` does not show. Null or absent in two cases: on the record written when the organization's Inference hooks setting was turned on (which sets `enabled` to false and changes no address), and on activities recorded before this field was set on every save.
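
    Null does not mean the same thing for every field on this activity. For `extra_header_names`, `rollout_percentage`, and `shadow_mode` it means the update did not change the value; for `rbac_inclusion_enabled` and `validate_tool_calls` it means the setting is off; for `deny_message` it means the built-in default is in effect. A minimal sketch of replaying updates in chronological order under those rules; `KnownState`, `applyUpdate`, and `denySuffix` are hypothetical names.

    ```typescript
    // Subset of InferenceHooksConfigUpdated fields used in this sketch.
    interface ConfigUpdate {
      extra_header_names?: string[] | null;
      rollout_percentage?: number | null;
      shadow_mode?: boolean | null;
      rbac_inclusion_enabled?: boolean | null;
      validate_tool_calls?: boolean | null;
      deny_message?: string | null;
      deny_message_enabled?: boolean | null;
    }

    // Hypothetical view of the configuration; undefined means "not seen yet".
    interface KnownState {
      headerNames?: string[];
      rolloutPercentage?: number;
      shadowMode?: boolean;
      rbacInclusion: boolean;
      validateToolCalls: boolean;
    }

    function applyUpdate(prev: KnownState, u: ConfigUpdate): KnownState {
      return {
        // Null means "unchanged": carry the previous value forward.
        // `??` (not `||`) keeps a real 0 or false from being discarded.
        headerNames: u.extra_header_names ?? prev.headerNames,
        rolloutPercentage: u.rollout_percentage ?? prev.rolloutPercentage,
        shadowMode: u.shadow_mode ?? prev.shadowMode,
        // Null means "off".
        rbacInclusion: u.rbac_inclusion_enabled ?? false,
        validateToolCalls: u.validate_tool_calls ?? false,
      };
    }

    // Classifies which text is appended to the error for a blocked request.
    function denySuffix(u: ConfigUpdate): "none" | "default" | "custom" | "unknown" {
      // The field description gives no meaning for null, so report unknown.
      if (u.deny_message_enabled == null) return "unknown";
      if (!u.deny_message_enabled || u.deny_message === "") return "none";
      return u.deny_message == null ? "default" : "custom";
    }
    ```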

  - `InferenceHooksSigningSecretGenerated object`

    A request signing secret was generated for the organization's Inference hooks configuration.

    - `type: optional "inference_hooks_signing_secret_generated"`

      default: inference_hooks_signing_secret_generated

    - `actor: APIActor or UserActor or UnauthenticatedUserActor or 9 more`

      - `APIActor object`

        - `type: optional "api_actor"`

          default: api_actor

        - `api_key_id: string`

        - `ip_address: string`

        - `user_agent: string`

      - `UserActor object`

        - `type: optional "user_actor"`

          default: user_actor

        - `email_address: string`

          format: email

        - `ip_address: string`

        - `user_agent: string`

        - `user_id: string`

      - `UnauthenticatedUserActor object`

        - `type: optional "unauthenticated_user_actor"`

          default: unauthenticated_user_actor

        - `ip_address: string`

        - `user_agent: string`

        - `unauthenticated_email_address: optional string or null`

          format: email

      - `AnthropicActor object`

        - `type: optional "anthropic_actor"`

          default: anthropic_actor

        - `email_address: optional string or null`

          format: email

      - `SystemActor object`

        Automated background processing performed by Anthropic systems, acting
        without a user or customer credential.

        - `type: optional "system_actor"`

          default: system_actor

        - `service: optional string or null`

          Name of the automated process that performed the action, when known.

      - `AgentActor object`

        An agent acting under its own identity rather than a user's.

        - `type: optional "agent_actor"`

          default: agent_actor

        - `agent_id: string`

          The agent's ID, such as "cagt_01HX...".

      - `AdminAPIKeyActor object`

        - `type: optional "admin_api_key_actor"`

          default: admin_api_key_actor

        - `admin_api_key_id: string`

        - `ip_address: string`

        - `user_agent: string`

      - `ServiceAccountActor object`

        - `type: optional "service_account_actor"`

          default: service_account_actor

        - `ip_address: string`

        - `service_account_id: string`

        - `user_agent: string`

      - `ScimDirectorySyncActor object`

        - `type: optional "scim_directory_sync_actor"`

          default: scim_directory_sync_actor

        - `directory_id: string`

        - `workos_event_id: string`

        - `idp_connection_type: optional string or null`

      - `FederatedIdentityActor object`

        A federated external workload authenticated via a verified OIDC token.

        Carries the verified issuer, subject, and audience claims from the
        presented JWT.

        - `type: optional "federated_identity_actor"`

          default: federated_identity_actor

        - `issuer: string`

        - `subject: string`

        - `audience: optional array of string`

        - `ip_address: optional string or null`

        - `user_agent: optional string or null`

      - `FederatedActor object`

        An external identity asserted by a trusted provider — a cloud-provider
        gateway or a customer-registered federation issuer — acting without an
        Anthropic-provisioned account or service account.

        - `type: optional "federated_actor"`

          default: federated_actor

        - `provider: Aws or Azure or Gcp or Oidc`

          - `Aws object`

            Asserting party: the AWS account the organization is bound to.

            - `type: optional "aws"`

              default: aws

            - `account_id: string`

            - `signed_principal: string`

              The AWS-signed ARN of the IAM principal that requested the token.

          - `Azure object`

            Asserting party: the Azure subscription the organization is bound to.

            - `type: optional "azure"`

              default: azure

            - `subscription_id: string`

          - `Gcp object`

            Asserting party: the GCP project the organization is bound to.

            - `type: optional "gcp"`

              default: gcp

            - `project_number: string`

          - `Oidc object`

            Asserting party: a customer-registered OIDC federation issuer.

            - `type: optional "oidc"`

              default: oidc

            - `issuer: optional string or null`

              The federation issuer's URL. Null when the presented credential failed verification.

        - `ip_address: optional string or null`

        - `subject: optional string or null`

          The provider's verified identifier for the caller; its form depends on the provider.

        - `user_agent: optional string or null`

      - `AttestedDeviceActor object`

        An attested mobile device authenticated via Apple App Attest.

        - `type: optional "attested_device_actor"`

          default: attested_device_actor

        - `external_client_id: string`

        - `kid_hash: string`

        - `ip_address: optional string or null`

        - `user_agent: optional string or null`

    - `rotated: boolean`

      Whether this generation replaced an existing signing secret (`true`) or created the organization's first one (`false`). Replacing a secret invalidates the previous one immediately.

    - `id: optional string`

      Unique identifier for the activity, e.g. `activity_abcd1234`.

    - `created_at: optional string`

      When this activity occurred.

      format: date-time

    - `organization_id: optional string or null`

      ID of the organization this activity is associated with.

    - `organization_uuid: optional string or null`

      UUID of the organization where the activity occurred. Null when the activity is not tied to an organization (for example, login and logout events or calls to the Compliance API).
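
    Because replacing a secret invalidates the previous one immediately, the most recent activity with `rotated` set to true indicates when the prior secret stopped being valid. A short sketch, assuming all activities belong to one organization; `lastRotation` is a hypothetical helper.

    ```typescript
    // Subset of InferenceHooksSigningSecretGenerated fields used here.
    interface SecretGenerated {
      rotated: boolean;
      created_at?: string;
    }

    // Hypothetical helper: returns the timestamp of the latest rotation, if any.
    // Assumption: every activity passed in belongs to the same organization.
    function lastRotation(items: SecretGenerated[]): string | undefined {
      let latest: string | undefined;
      for (const item of items) {
        // Skip first-time creation and records without a timestamp.
        if (!item.rotated || !item.created_at) continue;
        if (latest === undefined || Date.parse(item.created_at) > Date.parse(latest)) {
          latest = item.created_at;
        }
      }
      return latest;
    }
    ```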

  - `DomainClaimCancelled object`

    A pending domain claim was cancelled before it took effect, so the personal accounts on the claimed domains will no longer be migrated or deactivated at the claim's deadline.

    - `type: optional "domain_claim_cancelled"`

      default: domain_claim_cancelled

    - `actor: APIActor or UserActor or UnauthenticatedUserActor or 9 more`

      - `APIActor object`

        - `type: optional "api_actor"`

          default: api_actor

        - `api_key_id: string`

        - `ip_address: string`

        - `user_agent: string`

      - `UserActor object`

        - `type: optional "user_actor"`

          default: user_actor

        - `email_address: string`

          format: email

        - `ip_address: string`

        - `user_agent: string`

        - `user_id: string`

      - `UnauthenticatedUserActor object`

        - `type: optional "unauthenticated_user_actor"`

          default: unauthenticated_user_actor

        - `ip_address: string`

        - `user_agent: string`

        - `unauthenticated_email_address: optional string or null`

          format: email

      - `AnthropicActor object`

        - `type: optional "anthropic_actor"`

          default: anthropic_actor

        - `email_address: optional string or null`

          format: email

      - `SystemActor object`

        Automated background processing performed by Anthropic systems, acting
        without a user or customer credential.

        - `type: optional "system_actor"`

          default: system_actor

        - `service: optional string or null`

          Name of the automated process that performed the action, when known.

      - `AgentActor object`

        An agent acting under its own identity rather than a user's.

        - `type: optional "agent_actor"`

          default: agent_actor

        - `agent_id: string`

          The agent's ID, such as "cagt_01HX...".

      - `AdminAPIKeyActor object`

        - `type: optional "admin_api_key_actor"`

          default: admin_api_key_actor

        - `admin_api_key_id: string`

        - `ip_address: string`

        - `user_agent: string`

      - `ServiceAccountActor object`

        - `type: optional "service_account_actor"`

          default: service_account_actor

        - `ip_address: string`

        - `service_account_id: string`

        - `user_agent: string`

      - `ScimDirectorySyncActor object`

        - `type: optional "scim_directory_sync_actor"`

          default: scim_directory_sync_actor

        - `directory_id: string`

        - `workos_event_id: string`

        - `idp_connection_type: optional string or null`

      - `FederatedIdentityActor object`

        A federated external workload authenticated via a verified OIDC token.

        Carries the verified issuer, subject, and audience claims from the
        presented JWT.

        - `type: optional "federated_identity_actor"`

          default: federated_identity_actor

        - `issuer: string`

        - `subject: string`

        - `audience: optional array of string`

        - `ip_address: optional string or null`

        - `user_agent: optional string or null`

      - `FederatedActor object`

        An external identity asserted by a trusted provider — a cloud-provider
        gateway or a customer-registered federation issuer — acting without an
        Anthropic-provisioned account or service account.

        - `type: optional "federated_actor"`

          default: federated_actor

        - `provider: Aws or Azure or Gcp or Oidc`

          - `Aws object`

            Asserting party: the AWS account the organization is bound to.

            - `type: optional "aws"`

              default: aws

            - `account_id: string`

            - `signed_principal: string`

              The AWS-signed ARN of the IAM principal that requested the token.

          - `Azure object`

            Asserting party: the Azure subscription the organization is bound to.

            - `type: optional "azure"`

              default: azure

            - `subscription_id: string`

          - `Gcp object`

            Asserting party: the GCP project the organization is bound to.

            - `type: optional "gcp"`

              default: gcp

            - `project_number: string`

          - `Oidc object`

            Asserting party: a customer-registered OIDC federation issuer.

            - `type: optional "oidc"`

              default: oidc

            - `issuer: optional string or null`

              The federation issuer's URL. Null when the presented credential failed verification.

        - `ip_address: optional string or null`

        - `subject: optional string or null`

          The provider's verified identifier for the caller; its form depends on the provider.

        - `user_agent: optional string or null`

      - `AttestedDeviceActor object`

        An attested mobile device authenticated via Apple App Attest.

        - `type: optional "attested_device_actor"`

          default: attested_device_actor

        - `external_client_id: string`

        - `kid_hash: string`

        - `ip_address: optional string or null`

        - `user_agent: optional string or null`

    - `domain_claim_id: string`

      The domain claim that was cancelled, e.g. "dclm_01Ab...".

    - `id: optional string`

      Unique identifier for the activity, e.g. `activity_abcd1234`.

    - `created_at: optional string`

      When this activity occurred.

      format: date-time

    - `organization_id: optional string or null`

      ID of the organization this activity is associated with.

    - `organization_uuid: optional string or null`

      UUID of the organization where the activity occurred. Null when the activity is not tied to an organization (for example, login and logout events or calls to the Compliance API).

  - `DomainClaimDeadlineUpdated object`

    The migration deadline of a pending domain claim was moved to a later or an earlier date by Anthropic staff or an automated process.
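
    Deadline updates and `domain_claim_cancelled` activities share `domain_claim_id`, so they can be combined to find the latest recorded deadline for each claim that was not cancelled. A minimal sketch, for records that include `type`; `ClaimActivity` and `latestDeadlines` are hypothetical names.

    ```typescript
    // Hypothetical union of the two domain claim activities (subset of fields).
    type ClaimActivity =
      | { type: "domain_claim_cancelled"; domain_claim_id: string; created_at?: string }
      | {
          type: "domain_claim_deadline_updated";
          domain_claim_id: string;
          created_at?: string;
          deadline_at?: string | null;
        };

    function latestDeadlines(items: ClaimActivity[]): Record<string, string | null> {
      const cancelled: Record<string, boolean> = {};
      for (const item of items) {
        if (item.type === "domain_claim_cancelled") cancelled[item.domain_claim_id] = true;
      }

      // Sort oldest first so later updates overwrite earlier ones.
      // Records without created_at sort first.
      const time = (a: ClaimActivity) => (a.created_at ? Date.parse(a.created_at) : 0);
      const ordered = items.slice().sort((a, b) => time(a) - time(b));

      const deadlines: Record<string, string | null> = {};
      for (const item of ordered) {
        if (item.type === "domain_claim_deadline_updated" && !cancelled[item.domain_claim_id]) {
          deadlines[item.domain_claim_id] = item.deadline_at ?? null;
        }
      }
      return deadlines;
    }
    ```

    Claims whose deadline was never moved produce no such activity, so they do not appear in the result.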

    - `type: optional "domain_claim_deadline_updated"`

      default: domain_claim_deadline_updated

    - `action: "extended" or "shortened" or "unspecified"`

      Whether the deadline was extended (moved later) or shortened (moved earlier).

      - `"extended"`

      - `"shortened"`

      - `"unspecified"`

    - `actor: APIActor or UserActor or UnauthenticatedUserActor or 9 more`

      - `APIActor object`

        - `type: optional "api_actor"`

          default: api_actor

        - `api_key_id: string`

        - `ip_address: string`

        - `user_agent: string`

      - `UserActor object`

        - `type: optional "user_actor"`

          default: user_actor

        - `email_address: string`

          format: email

        - `ip_address: string`

        - `user_agent: string`

        - `user_id: string`

      - `UnauthenticatedUserActor object`

        - `type: optional "unauthenticated_user_actor"`

          default: unauthenticated_user_actor

        - `ip_address: string`

        - `user_agent: string`

        - `unauthenticated_email_address: optional string or null`

          format: email

      - `AnthropicActor object`

        - `type: optional "anthropic_actor"`

          default: anthropic_actor

        - `email_address: optional string or null`

          format: email

      - `SystemActor object`

        Automated background processing performed by Anthropic systems, acting
        without a user or customer credential.

        - `type: optional "system_actor"`

          default: system_actor

        - `service: optional string or null`

          Name of the automated process that performed the action, when known.

      - `AgentActor object`

        An agent acting under its own identity rather than a user's.

        - `type: optional "agent_actor"`

          default: agent_actor

        - `agent_id: string`

          The agent's ID, such as "cagt_01HX...".

      - `AdminAPIKeyActor object`

        - `type: optional "admin_api_key_actor"`

          default: admin_api_key_actor

        - `admin_api_key_id: string`

        - `ip_address: string`

        - `user_agent: string`

      - `ServiceAccountActor object`

        - `type: optional "service_account_actor"`

          default: service_account_actor

        - `ip_address: string`

        - `service_account_id: string`

        - `user_agent: string`

      - `ScimDirectorySyncActor object`

        - `type: optional "scim_directory_sync_actor"`

          default: scim_directory_sync_actor

        - `directory_id: string`

        - `workos_event_id: string`

        - `idp_connection_type: optional string or null`

      - `FederatedIdentityActor object`

        A federated external workload authenticated via a verified OIDC token.

        Carries the verified issuer, subject, and audience claims from the
        presented JWT.

        - `type: optional "federated_identity_actor"`

          default: federated_identity_actor

        - `issuer: string`

        - `subject: string`

        - `audience: optional array of string`

        - `ip_address: optional string or null`

        - `user_agent: optional string or null`

      - `FederatedActor object`

        An external identity asserted by a trusted provider — a cloud-provider
        gateway or a customer-registered federation issuer — acting without an
        Anthropic-provisioned account or service account.

        - `type: optional "federated_actor"`

          default: federated_actor

        - `provider: Aws or Azure or Gcp or Oidc`

          - `Aws object`

            Asserting party: the AWS account the organization is bound to.

            - `type: optional "aws"`

              default: aws

            - `account_id: string`

            - `signed_principal: string`

              The AWS-signed ARN of the IAM principal that requested the token.

          - `Azure object`

            Asserting party: the Azure subscription the organization is bound to.

            - `type: optional "azure"`

              default: azure

            - `subscription_id: string`

          - `Gcp object`

            Asserting party: the GCP project the organization is bound to.

            - `type: optional "gcp"`

              default: gcp

            - `project_number: string`

          - `Oidc object`

            Asserting party: a customer-registered OIDC federation issuer.

            - `type: optional "oidc"`

              default: oidc

            - `issuer: optional string or null`

              The federation issuer's URL. Null when the presented credential failed verification.

        - `ip_address: optional string or null`

        - `subject: optional string or null`

          The provider's verified identifier for the caller; its form depends on the provider.

        - `user_agent: optional string or null`

      - `AttestedDeviceActor object`

        An attested mobile device authenticated via Apple App Attest.

        - `type: optional "attested_device_actor"`

          default: attested_device_actor

        - `external_client_id: string`

        - `kid_hash: string`

        - `ip_address: optional string or null`

        - `user_agent: optional string or null`

    - `domain_claim_id: string`

      The ID of the domain claim whose deadline was moved, such as "dclm_01Ab...".

    - `id: optional string`

      Unique identifier for the activity, such as "activity_abcd1234".

    - `created_at: optional string`

      When this activity occurred.

      format: date-time

    - `deadline_at: optional string or null`

      The deadline after the change.

      format: date-time

    - `organization_id: optional string or null`

      ID of the organization this activity is associated with.

    - `organization_uuid: optional string or null`

      UUID of the organization where the activity occurred. Null when the activity is not tied to an organization (for example, login and logout events or calls to the Compliance API).

    - `previous_deadline_at: optional string or null`

      The deadline before the change.

      format: date-time
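
As a minimal sketch of how `previous_deadline_at` and `deadline_at` can be used together, the code below computes how far a domain claim's deadline moved. It assumes the activity is already decoded into a `dict` and that `date-time` values are ISO 8601 strings with an offset. The helper names and sample values are hypothetical.

```python
from datetime import datetime, timedelta
from typing import Optional


def parse_timestamp(value: str) -> datetime:
    # Before Python 3.11, fromisoformat does not accept a trailing "Z".
    return datetime.fromisoformat(value.replace("Z", "+00:00"))


def deadline_shift(activity: dict) -> Optional[timedelta]:
    """Hypothetical helper: positive if the deadline moved later, negative if earlier."""
    before = activity.get("previous_deadline_at")
    after = activity.get("deadline_at")
    # Both fields are optional and nullable, so the shift may be unknown.
    if before is None or after is None:
        return None
    return parse_timestamp(after) - parse_timestamp(before)


# Hypothetical sample values.
example = {
    "previous_deadline_at": "2025-01-01T00:00:00Z",
    "deadline_at": "2025-01-08T00:00:00Z",
}
print(deadline_shift(example))  # 7 days, 0:00:00
```

Returning `None` keeps an unknown shift distinct from a shift of zero.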

  - `DomainClaimInitiated object`

    A domain capture claim was initiated over personal accounts on verified domains.

    - `type: optional "domain_claim_initiated"`

      default: domain_claim_initiated

    - `actor: APIActor or UserActor or UnauthenticatedUserActor or 9 more`

      - `APIActor object`

        - `type: optional "api_actor"`

          default: api_actor

        - `api_key_id: string`

        - `ip_address: string`

        - `user_agent: string`

      - `UserActor object`

        - `type: optional "user_actor"`

          default: user_actor

        - `email_address: string`

          format: email

        - `ip_address: string`

        - `user_agent: string`

        - `user_id: string`

      - `UnauthenticatedUserActor object`

        - `type: optional "unauthenticated_user_actor"`

          default: unauthenticated_user_actor

        - `ip_address: string`

        - `user_agent: string`

        - `unauthenticated_email_address: optional string or null`

          format: email

      - `AnthropicActor object`

        - `type: optional "anthropic_actor"`

          default: anthropic_actor

        - `email_address: optional string or null`

          format: email

      - `SystemActor object`

        Automated background processing performed by Anthropic systems, acting
        without a user or customer credential.

        - `type: optional "system_actor"`

          default: system_actor

        - `service: optional string or null`

          Name of the automated process that performed the action, when known.

      - `AgentActor object`

        An agent acting under its own identity rather than a user's.

        - `type: optional "agent_actor"`

          default: agent_actor

        - `agent_id: string`

          The agent's ID, such as "cagt_01HX...".

      - `AdminAPIKeyActor object`

        - `type: optional "admin_api_key_actor"`

          default: admin_api_key_actor

        - `admin_api_key_id: string`

        - `ip_address: string`

        - `user_agent: string`

      - `ServiceAccountActor object`

        - `type: optional "service_account_actor"`

          default: service_account_actor

        - `ip_address: string`

        - `service_account_id: string`

        - `user_agent: string`

      - `ScimDirectorySyncActor object`

        - `type: optional "scim_directory_sync_actor"`

          default: scim_directory_sync_actor

        - `directory_id: string`

        - `workos_event_id: string`

        - `idp_connection_type: optional string or null`

      - `FederatedIdentityActor object`

        A federated external workload authenticated via a verified OIDC token.

        Carries the verified issuer, subject, and audience claims from the
        presented JWT.

        - `type: optional "federated_identity_actor"`

          default: federated_identity_actor

        - `issuer: string`

        - `subject: string`

        - `audience: optional array of string`

        - `ip_address: optional string or null`

        - `user_agent: optional string or null`

      - `FederatedActor object`

        An external identity asserted by a trusted provider (a cloud-provider
        gateway or a customer-registered federation issuer) that acts without an
        Anthropic-provisioned account or service account.

        - `type: optional "federated_actor"`

          default: federated_actor

        - `provider: Aws or Azure or Gcp or Oidc`

          - `Aws object`

            Asserting party: the AWS account the organization is bound to.

            - `type: optional "aws"`

              default: aws

            - `account_id: string`

            - `signed_principal: string`

              The AWS-signed ARN of the IAM principal that requested the token.

          - `Azure object`

            Asserting party: the Azure subscription the organization is bound to.

            - `type: optional "azure"`

              default: azure

            - `subscription_id: string`

          - `Gcp object`

            Asserting party: the GCP project the organization is bound to.

            - `type: optional "gcp"`

              default: gcp

            - `project_number: string`

          - `Oidc object`

            Asserting party: a customer-registered OIDC federation issuer.

            - `type: optional "oidc"`

              default: oidc

            - `issuer: optional string or null`

              The federation issuer's URL. Null when the presented credential failed verification.

        - `ip_address: optional string or null`

        - `subject: optional string or null`

          The provider's verified identifier for the caller; its form depends on the provider.

        - `user_agent: optional string or null`

      - `AttestedDeviceActor object`

        An attested mobile device authenticated via Apple App Attest.

        - `type: optional "attested_device_actor"`

          default: attested_device_actor

        - `external_client_id: string`

        - `kid_hash: string`

        - `ip_address: optional string or null`

        - `user_agent: optional string or null`

    - `id: optional string`

      Unique identifier for the activity, such as "activity_abcd1234".

    - `created_at: optional string`

      When this activity occurred.

      format: date-time

    - `organization_id: optional string or null`

      ID of the organization this activity is associated with.

    - `organization_uuid: optional string or null`

      UUID of the organization where the activity occurred. Null when the activity is not tied to an organization (for example, login and logout events or calls to the Compliance API).
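
The `actor` field is a union of object shapes that can be told apart by `type`. The sketch below shows one way to reduce any of them to a short label for a report. The `type` values and field names come from the schema; the choice of which field identifies each actor, the label format, and the helper name are assumptions made for illustration.

```python
# Assumption: one identifying field chosen per actor type for display purposes.
ID_FIELDS = {
    "api_actor": "api_key_id",
    "user_actor": "user_id",
    "unauthenticated_user_actor": "unauthenticated_email_address",
    "anthropic_actor": "email_address",
    "system_actor": "service",
    "agent_actor": "agent_id",
    "admin_api_key_actor": "admin_api_key_id",
    "service_account_actor": "service_account_id",
    "scim_directory_sync_actor": "directory_id",
    "federated_identity_actor": "subject",
    "attested_device_actor": "external_client_id",
}


def describe_actor(actor: dict) -> str:
    """Hypothetical helper: return a "<type>:<identifier>" label."""
    # `type` is optional in the schema, so fall back instead of raising.
    kind = actor.get("type", "unknown")
    if kind == "federated_actor":
        # The form of `subject` depends on the provider, so include its type.
        provider = actor["provider"].get("type", "unknown")
        kind = f"{kind}/{provider}"
        value = actor.get("subject")
    else:
        field = ID_FIELDS.get(kind)
        value = actor.get(field) if field else None
    # Several identifying fields are nullable.
    return f"{kind}:{value or 'unknown'}"


print(describe_actor({"type": "system_actor", "service": None}))  # system_actor:unknown
```

Falling back to `unknown` also lets the code tolerate actor types it does not recognize.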

  - `EndUserInviteRequested object`

    A non-admin member submitted an invite request for a new organization member.

    - `type: optional "end_user_invite_requested"`

      default: end_user_invite_requested

    - `actor: APIActor or UserActor or UnauthenticatedUserActor or 9 more`

      - `APIActor object`

        - `type: optional "api_actor"`

          default: api_actor

        - `api_key_id: string`

        - `ip_address: string`

        - `user_agent: string`

      - `UserActor object`

        - `type: optional "user_actor"`

          default: user_actor

        - `email_address: string`

          format: email

        - `ip_address: string`

        - `user_agent: string`

        - `user_id: string`

      - `UnauthenticatedUserActor object`

        - `type: optional "unauthenticated_user_actor"`

          default: unauthenticated_user_actor

        - `ip_address: string`

        - `user_agent: string`

        - `unauthenticated_email_address: optional string or null`

          format: email

      - `AnthropicActor object`

        - `type: optional "anthropic_actor"`

          default: anthropic_actor

        - `email_address: optional string or null`

          format: email

      - `SystemActor object`

        Automated background processing performed by Anthropic systems, acting
        without a user or customer credential.

        - `type: optional "system_actor"`

          default: system_actor

        - `service: optional string or null`

          Name of the automated process that performed the action, when known.

      - `AgentActor object`

        An agent acting under its own identity rather than a user's.

        - `type: optional "agent_actor"`

          default: agent_actor

        - `agent_id: string`

          The agent's ID, such as "cagt_01HX...".

      - `AdminAPIKeyActor object`

        - `type: optional "admin_api_key_actor"`

          default: admin_api_key_actor

        - `admin_api_key_id: string`

        - `ip_address: string`

        - `user_agent: string`

      - `ServiceAccountActor object`

        - `type: optional "service_account_actor"`

          default: service_account_actor

        - `ip_address: string`

        - `service_account_id: string`

        - `user_agent: string`

      - `ScimDirectorySyncActor object`

        - `type: optional "scim_directory_sync_actor"`

          default: scim_directory_sync_actor

        - `directory_id: string`

        - `workos_event_id: string`

        - `idp_connection_type: optional string or null`

      - `FederatedIdentityActor object`

        A federated external workload authenticated via a verified OIDC token.

        Carries the verified issuer, subject, and audience claims from the
        presented JWT.

        - `type: optional "federated_identity_actor"`

          default: federated_identity_actor

        - `issuer: string`

        - `subject: string`

        - `audience: optional array of string`

        - `ip_address: optional string or null`

        - `user_agent: optional string or null`

      - `FederatedActor object`

        An external identity asserted by a trusted provider (a cloud-provider
        gateway or a customer-registered federation issuer) that acts without an
        Anthropic-provisioned account or service account.

        - `type: optional "federated_actor"`

          default: federated_actor

        - `provider: Aws or Azure or Gcp or Oidc`

          - `Aws object`

            Asserting party: the AWS account the organization is bound to.

            - `type: optional "aws"`

              default: aws

            - `account_id: string`

            - `signed_principal: string`

              The AWS-signed ARN of the IAM principal that requested the token.

          - `Azure object`

            Asserting party: the Azure subscription the organization is bound to.

            - `type: optional "azure"`

              default: azure

            - `subscription_id: string`

          - `Gcp object`

            Asserting party: the GCP project the organization is bound to.

            - `type: optional "gcp"`

              default: gcp

            - `project_number: string`

          - `Oidc object`

            Asserting party: a customer-registered OIDC federation issuer.

            - `type: optional "oidc"`

              default: oidc

            - `issuer: optional string or null`

              The federation issuer's URL. Null when the presented credential failed verification.

        - `ip_address: optional string or null`

        - `subject: optional string or null`

          The provider's verified identifier for the caller; its form depends on the provider.

        - `user_agent: optional string or null`

      - `AttestedDeviceActor object`

        An attested mobile device authenticated via Apple App Attest.

        - `type: optional "attested_device_actor"`

          default: attested_device_actor

        - `external_client_id: string`

        - `kid_hash: string`

        - `ip_address: optional string or null`

        - `user_agent: optional string or null`

    - `invitee_email: string`

    - `id: optional string`

      Unique identifier for the activity, such as "activity_abcd1234".

    - `created_at: optional string`

      When this activity occurred.

      format: date-time

    - `organization_id: optional string or null`

      ID of the organization this activity is associated with.

    - `organization_uuid: optional string or null`

      UUID of the organization where the activity occurred. Null when the activity is not tied to an organization (for example, login and logout events or calls to the Compliance API).
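
To review who is asking for new members, a client could filter the feed to this activity type and group the results by requester. This is a minimal sketch, assuming the object's `type` value is accepted by the `activity_types[]` query parameter and that the activities are already decoded into `dict` values. It builds only the request path (no host, authentication, or paging); the helper names and email addresses are hypothetical.

```python
from collections import defaultdict
from urllib.parse import urlencode


def invite_requests_path() -> str:
    # Assumption: the `type` value doubles as the filter value.
    query = urlencode([("activity_types[]", "end_user_invite_requested")])
    return f"/v1/compliance/activities?{query}"


def invites_by_requester(activities: list) -> dict:
    """Hypothetical helper: map requester email to requested invitee emails."""
    grouped = defaultdict(list)
    for activity in activities:
        if activity.get("type") != "end_user_invite_requested":
            continue
        # Not every actor shape has `email_address`, and it can be null.
        requester = activity["actor"].get("email_address") or "unknown"
        grouped[requester].append(activity["invitee_email"])
    return dict(grouped)


# Hypothetical sample activity, trimmed to the fields used above.
sample = [{
    "type": "end_user_invite_requested",
    "actor": {"type": "user_actor", "email_address": "member@example.com"},
    "invitee_email": "new@example.com",
}]
print(invites_by_requester(sample))  # {'member@example.com': ['new@example.com']}
```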

  - `EnvironmentArchived object`

    An environment was archived.

    - `type: optional "environment_archived"`

      default: environment_archived

    - `actor: APIActor or UserActor or UnauthenticatedUserActor or 9 more`

      - `APIActor object`

        - `type: optional "api_actor"`

          default: api_actor

        - `api_key_id: string`

        - `ip_address: string`

        - `user_agent: string`

      - `UserActor object`

        - `type: optional "user_actor"`

          default: user_actor

        - `email_address: string`

          format: email

        - `ip_address: string`

        - `user_agent: string`

        - `user_id: string`

      - `UnauthenticatedUserActor object`

        - `type: optional "unauthenticated_user_actor"`

          default: unauthenticated_user_actor

        - `ip_address: string`

        - `user_agent: string`

        - `unauthenticated_email_address: optional string or null`

          format: email

      - `AnthropicActor object`

        - `type: optional "anthropic_actor"`

          default: anthropic_actor

        - `email_address: optional string or null`

          format: email

      - `SystemActor object`

        Automated background processing performed by Anthropic systems, acting
        without a user or customer credential.

        - `type: optional "system_actor"`

          default: system_actor

        - `service: optional string or null`

          Name of the automated process that performed the action, when known.

      - `AgentActor object`

        An agent acting under its own identity rather than a user's.

        - `type: optional "agent_actor"`

          default: agent_actor

        - `agent_id: string`

          The agent's ID, such as "cagt_01HX...".

      - `AdminAPIKeyActor object`

        - `type: optional "admin_api_key_actor"`

          default: admin_api_key_actor

        - `admin_api_key_id: string`

        - `ip_address: string`

        - `user_agent: string`

      - `ServiceAccountActor object`

        - `type: optional "service_account_actor"`

          default: service_account_actor

        - `ip_address: string`

        - `service_account_id: string`

        - `user_agent: string`

      - `ScimDirectorySyncActor object`

        - `type: optional "scim_directory_sync_actor"`

          default: scim_directory_sync_actor

        - `directory_id: string`

        - `workos_event_id: string`

        - `idp_connection_type: optional string or null`

      - `FederatedIdentityActor object`

        A federated external workload authenticated via a verified OIDC token.

        Carries the verified issuer, subject, and audience claims from the
        presented JWT.

        - `type: optional "federated_identity_actor"`

          default: federated_identity_actor

        - `issuer: string`

        - `subject: string`

        - `audience: optional array of string`

        - `ip_address: optional string or null`

        - `user_agent: optional string or null`

      - `FederatedActor object`

        An external identity asserted by a trusted provider (a cloud-provider
        gateway or a customer-registered federation issuer) that acts without an
        Anthropic-provisioned account or service account.

        - `type: optional "federated_actor"`

          default: federated_actor

        - `provider: Aws or Azure or Gcp or Oidc`

          - `Aws object`

            Asserting party: the AWS account the organization is bound to.

            - `type: optional "aws"`

              default: aws

            - `account_id: string`

            - `signed_principal: string`

              The AWS-signed ARN of the IAM principal that requested the token.

          - `Azure object`

            Asserting party: the Azure subscription the organization is bound to.

            - `type: optional "azure"`

              default: azure

            - `subscription_id: string`

          - `Gcp object`

            Asserting party: the GCP project the organization is bound to.

            - `type: optional "gcp"`

              default: gcp

            - `project_number: string`

          - `Oidc object`

            Asserting party: a customer-registered OIDC federation issuer.

            - `type: optional "oidc"`

              default: oidc

            - `issuer: optional string or null`

              The federation issuer's URL. Null when the presented credential failed verification.

        - `ip_address: optional string or null`

        - `subject: optional string or null`

          The provider's verified identifier for the caller; its form depends on the provider.

        - `user_agent: optional string or null`

      - `AttestedDeviceActor object`

        An attested mobile device authenticated via Apple App Attest.

        - `type: optional "attested_device_actor"`

          default: attested_device_actor

        - `external_client_id: string`

        - `kid_hash: string`

        - `ip_address: optional string or null`

        - `user_agent: optional string or null`

    - `environment_id: string`

      Tagged ID of the archived environment.

    - `id: optional string`

      Unique identifier for the activity, such as "activity_abcd1234".

    - `created_at: optional string`

      When this activity occurred.

      format: date-time

    - `organization_id: optional string or null`

      ID of the organization this activity is associated with.

    - `organization_uuid: optional string or null`

      UUID of the organization where the activity occurred. Null when the activity is not tied to an organization (for example, login and logout events or calls to the Compliance API).
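
An `environment_id` can be used to correlate lifecycle events for the same environment. The sketch below keeps the most recent created, archived, or deleted event per environment, ordering by `created_at` rather than by feed position. It assumes all three activity types carry `environment_id` and that timestamps are ISO 8601 strings with an offset; the helper name and sample IDs are hypothetical.

```python
from datetime import datetime

LIFECYCLE_TYPES = {"environment_created", "environment_archived", "environment_deleted"}


def latest_environment_events(activities: list) -> dict:
    """Hypothetical helper: map environment_id to its latest lifecycle type."""
    latest = {}  # environment_id -> (timestamp, type)
    for activity in activities:
        kind = activity.get("type")
        stamp = activity.get("created_at")
        # `created_at` is optional; undated events cannot be ordered.
        if kind not in LIFECYCLE_TYPES or stamp is None:
            continue
        when = datetime.fromisoformat(stamp.replace("Z", "+00:00"))
        env_id = activity["environment_id"]  # assumed present on all three types
        if env_id not in latest or when > latest[env_id][0]:
            latest[env_id] = (when, kind)
    return {env_id: kind for env_id, (_, kind) in latest.items()}


# Hypothetical events, newest first.
events = [
    {"type": "environment_archived", "environment_id": "env_a", "created_at": "2025-02-01T00:00:00Z"},
    {"type": "environment_created", "environment_id": "env_a", "created_at": "2025-01-01T00:00:00Z"},
]
print(latest_environment_events(events))  # {'env_a': 'environment_archived'}
```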

  - `EnvironmentCreated object`

    An environment was created.

    - `type: optional "environment_created"`

      default: environment_created

    - `actor: APIActor or UserActor or UnauthenticatedUserActor or 9 more`

      - `APIActor object`

        - `type: optional "api_actor"`

          default: api_actor

        - `api_key_id: string`

        - `ip_address: string`

        - `user_agent: string`

      - `UserActor object`

        - `type: optional "user_actor"`

          default: user_actor

        - `email_address: string`

          format: email

        - `ip_address: string`

        - `user_agent: string`

        - `user_id: string`

      - `UnauthenticatedUserActor object`

        - `type: optional "unauthenticated_user_actor"`

          default: unauthenticated_user_actor

        - `ip_address: string`

        - `user_agent: string`

        - `unauthenticated_email_address: optional string or null`

          format: email

      - `AnthropicActor object`

        - `type: optional "anthropic_actor"`

          default: anthropic_actor

        - `email_address: optional string or null`

          format: email

      - `SystemActor object`

        Automated background processing performed by Anthropic systems, acting
        without a user or customer credential.

        - `type: optional "system_actor"`

          default: system_actor

        - `service: optional string or null`

          Name of the automated process that performed the action, when known.

      - `AgentActor object`

        An agent acting under its own identity rather than a user's.

        - `type: optional "agent_actor"`

          default: agent_actor

        - `agent_id: string`

          The agent's ID, such as "cagt_01HX...".

      - `AdminAPIKeyActor object`

        - `type: optional "admin_api_key_actor"`

          default: admin_api_key_actor

        - `admin_api_key_id: string`

        - `ip_address: string`

        - `user_agent: string`

      - `ServiceAccountActor object`

        - `type: optional "service_account_actor"`

          default: service_account_actor

        - `ip_address: string`

        - `service_account_id: string`

        - `user_agent: string`

      - `ScimDirectorySyncActor object`

        - `type: optional "scim_directory_sync_actor"`

          default: scim_directory_sync_actor

        - `directory_id: string`

        - `workos_event_id: string`

        - `idp_connection_type: optional string or null`

      - `FederatedIdentityActor object`

        A federated external workload authenticated via a verified OIDC token.

        Carries the verified issuer, subject, and audience claims from the
        presented JWT.

        - `type: optional "federated_identity_actor"`

          default: federated_identity_actor

        - `issuer: string`

        - `subject: string`

        - `audience: optional array of string`

        - `ip_address: optional string or null`

        - `user_agent: optional string or null`

      - `FederatedActor object`

        An external identity asserted by a trusted provider (a cloud-provider
        gateway or a customer-registered federation issuer) that acts without an
        Anthropic-provisioned account or service account.

        - `type: optional "federated_actor"`

          default: federated_actor

        - `provider: Aws or Azure or Gcp or Oidc`

          - `Aws object`

            Asserting party: the AWS account the organization is bound to.

            - `type: optional "aws"`

              default: aws

            - `account_id: string`

            - `signed_principal: string`

              The AWS-signed ARN of the IAM principal that requested the token.

          - `Azure object`

            Asserting party: the Azure subscription the organization is bound to.

            - `type: optional "azure"`

              default: azure

            - `subscription_id: string`

          - `Gcp object`

            Asserting party: the GCP project the organization is bound to.

            - `type: optional "gcp"`

              default: gcp

            - `project_number: string`

          - `Oidc object`

            Asserting party: a customer-registered OIDC federation issuer.

            - `type: optional "oidc"`

              default: oidc

            - `issuer: optional string or null`

              The federation issuer's URL. Null when the presented credential failed verification.

        - `ip_address: optional string or null`

        - `subject: optional string or null`

          The provider's verified identifier for the caller; its form depends on the provider.

        - `user_agent: optional string or null`

      - `AttestedDeviceActor object`

        An attested mobile device authenticated via Apple App Attest.

        - `type: optional "attested_device_actor"`

          default: attested_device_actor

        - `external_client_id: string`

        - `kid_hash: string`

        - `ip_address: optional string or null`

        - `user_agent: optional string or null`

    - `config: AnthropicCloud or Byoc or Bridge`

      Summary of the configuration the environment was created with.

      - `AnthropicCloud object`

        An environment hosted by Anthropic (type `cloud` in the Claude API, a cloud environment in Claude Code). The summary records its networking mode, the size of its host allowlist, the size and SHA-256 digest of its init script, and how many environment variables and packages it sets.

        - `type: optional "anthropic_cloud"`

          default: anthropic_cloud

        - `networking_type: "custom_only" or "limited" or "package_managers_and_custom" or 2 more`

          Networking mode. Older records may use `package_managers_and_custom` or `custom_only`, which are earlier forms of `limited`.

          - `"custom_only"`

          - `"limited"`

          - `"package_managers_and_custom"`

          - `"unrestricted"`

          - `"unspecified"`

        - `init_script_sha256: optional string or null`

          SHA-256 digest (lowercase hex) of the init script's UTF-8 bytes, or the digest of the empty string when no script is set. Lets an auditor match the event to the live script; the script itself is never recorded. May be absent on activities recorded before this field was introduced.

        - `init_script_size_bytes: optional number or null`

          Size of the init script (the setup script in Claude Code) in bytes; 0 when no script is set. May be absent on activities recorded before this field was introduced.

        - `num_allowed_hosts: optional number or null`

          Number of hosts on the environment's allowlist; unset when the networking mode carries no allowlist.

        - `num_environment_variables: optional number or null`

          Number of environment variables set. Variable names and values are never recorded. May be absent on activities recorded before this field was introduced.

        - `num_packages: optional number or null`

          Number of distinct package specs to install, counted across every package manager. Package specs are never recorded. May be absent on activities recorded before this field was introduced.

      - `Byoc object`

        A self-hosted environment, run on the customer's own infrastructure (type `self_hosted` in the Claude API).

        - `type: optional "byoc"`

          default: byoc

      - `Bridge object`

        An environment that represents a machine the customer runs, such as a laptop.

        - `type: optional "bridge"`

          default: bridge

    - `environment_id: string`

      Tagged ID of the created environment.

    - `id: optional string`

      Unique identifier for the activity, such as "activity_abcd1234".

    - `created_at: optional string`

      When this activity occurred.

      format: date-time

    - `organization_id: optional string or null`

      ID of the organization this activity is associated with.

    - `organization_uuid: optional string or null`

      UUID of the organization where the activity occurred. Null when the activity is not tied to an organization (for example, login and logout events or calls to the Compliance API).
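
The `config` summary never contains the init script, only its size and digest, so an auditor has to hash the live script and compare. The sketch below does that comparison and also folds the older networking values into `limited`. It assumes the auditor obtains the live script text separately and passes an empty string when no script is set; the helper names and sample script are hypothetical.

```python
import hashlib
from typing import Optional

# Earlier forms of `limited` that older records may use.
LEGACY_LIMITED = {"package_managers_and_custom", "custom_only"}


def normalized_networking(config: dict) -> Optional[str]:
    """Hypothetical helper: None for configs without `networking_type`."""
    mode = config.get("networking_type")
    return "limited" if mode in LEGACY_LIMITED else mode


def init_script_matches(config: dict, live_script: str) -> Optional[bool]:
    """Hypothetical helper: True or False, or None when no digest was recorded."""
    recorded = config.get("init_script_sha256")
    if recorded is None:
        # Older activities may omit the digest; `byoc` and `bridge` configs list no such field.
        return None
    # hexdigest() returns lowercase hex, the format the field uses.
    actual = hashlib.sha256(live_script.encode("utf-8")).hexdigest()
    return actual == recorded


# Hypothetical config for an environment created with no init script.
config = {
    "type": "anthropic_cloud",
    "networking_type": "custom_only",
    "init_script_sha256": hashlib.sha256(b"").hexdigest(),
}
print(normalized_networking(config))            # limited
print(init_script_matches(config, ""))          # True
print(init_script_matches(config, "echo hi\n"))  # False
```

Because the digest covers exact bytes, a changed line ending or trailing newline is enough to produce a mismatch.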

  - `EnvironmentDeleted object`

    An environment was deleted.

    - `type: optional "environment_deleted"`

      default: environment_deleted

    - `actor: APIActor or UserActor or UnauthenticatedUserActor or 9 more`

      - `APIActor object`

        - `type: optional "api_actor"`

          default: api_actor

        - `api_key_id: string`

        - `ip_address: string`

        - `user_agent: string`

      - `UserActor object`

        - `type: optional "user_actor"`

          default: user_actor

        - `email_address: string`

          format: email

        - `ip_address: string`

        - `user_agent: string`

        - `user_id: string`

      - `UnauthenticatedUserActor object`

        - `type: optional "unauthenticated_user_actor"`

          default: unauthenticated_user_actor

        - `ip_address: string`

        - `user_agent: string`

        - `unauthenticated_email_address: optional string or null`

          format: email

      - `AnthropicActor object`

        - `type: optional "anthropic_actor"`

          default: anthropic_actor

        - `email_address: optional string or null`

          format: email

      - `SystemActor object`

        Automated background processing performed by Anthropic systems, acting
        without a user or customer credential.

        - `type: optional "system_actor"`

          default: system_actor

        - `service: optional string or null`

          Name of the automated process that performed the action, when known.

      - `AgentActor object`

        An agent acting under its own identity rather than a user's.

        - `type: optional "agent_actor"`

          default: agent_actor

        - `agent_id: string`

          The agent's ID, such as "cagt_01HX...".

      - `AdminAPIKeyActor object`

        - `type: optional "admin_api_key_actor"`

          default: admin_api_key_actor

        - `admin_api_key_id: string`

        - `ip_address: string`

        - `user_agent: string`

      - `ServiceAccountActor object`

        - `type: optional "service_account_actor"`

          default: service_account_actor

        - `ip_address: string`

        - `service_account_id: string`

        - `user_agent: string`

      - `ScimDirectorySyncActor object`

        - `type: optional "scim_directory_sync_actor"`

          default: scim_directory_sync_actor

        - `directory_id: string`

        - `workos_event_id: string`

        - `idp_connection_type: optional string or null`

      - `FederatedIdentityActor object`

        A federated external workload authenticated via a verified OIDC token.

        Carries the verified issuer, subject, and audience claims from the
        presented JWT.

        - `type: optional "federated_identity_actor"`

          default: federated_identity_actor

        - `issuer: string`

        - `subject: string`

        - `audience: optional array of string`

        - `ip_address: optional string or null`

        - `user_agent: optional string or null`

      - `FederatedActor object`

        An external identity asserted by a trusted provider (a cloud-provider
        gateway or a customer-registered federation issuer) that acts without an
        Anthropic-provisioned account or service account.

        - `type: optional "federated_actor"`

          default: federated_actor

        - `provider: Aws or Azure or Gcp or Oidc`

          - `Aws object`

            Asserting party: the AWS account the organization is bound to.

            - `type: optional "aws"`

              default: aws

            - `account_id: string`

            - `signed_principal: string`

              The AWS-signed ARN of the IAM principal that requested the token.

          - `Azure object`

            Asserting party: the Azure subscription the organization is bound to.

            - `type: optional "azure"`

              default: azure

            - `subscription_id: string`

          - `Gcp object`

            Asserting party: the GCP project the organization is bound to.

            - `type: optional "gcp"`

              default: gcp

            - `project_number: string`

          - `Oidc object`

            Asserting party: a customer-registered OIDC federation issuer.

            - `type: optional "oidc"`

              default: oidc

            - `issuer: optional string or null`

              The federation issuer's URL. Null when the presented credential failed verification.

        - `ip_address: optional string or null`

        - `subject: optional string or null`

          The provider's verified identifier for the caller; its form depends on the provider.

        - `user_agent: optional string or null`

      - `AttestedDeviceActor object`

        An attested mobile device authenticated via Apple App Attest.

        - `type: optional "attested_device_actor"`

          default: attested_device_actor

        - `external_client_id: string`

        - `kid_hash: string`

        - `ip_address: optional string or null`

        - `user_agent: optional string or null`

    - `config: AnthropicCloud or Byoc or Bridge`

      Summary of the environment's configuration at the time it was deleted.

      - `AnthropicCloud object`

        An environment hosted by Anthropic (type `cloud` in the Claude API, a cloud environment in Claude Code). The summary records its networking mode, the size of its host allowlist, the size and SHA-256 digest of its init script, and how many environment variables and packages it sets.

        - `type: optional "anthropic_cloud"`

          default: anthropic_cloud

        - `networking_type: "custom_only" or "limited" or "package_managers_and_custom" or 2 more`

          Networking mode. Older records may contain `package_managers_and_custom` or `custom_only`, which are earlier forms of `limited`.

          - `"custom_only"`

          - `"limited"`

          - `"package_managers_and_custom"`

          - `"unrestricted"`

          - `"unspecified"`

        - `init_script_sha256: optional string or null`

          SHA-256 digest (lowercase hex) of the init script's UTF-8 bytes; the digest of the empty string when no script is set. Lets an auditor match the event to the live script; the script itself is never recorded. May be absent on activities recorded before this field was introduced.

        - `init_script_size_bytes: optional number or null`

          Size of the init script (the setup script in Claude Code) in bytes; 0 when no script is set. May be absent on activities recorded before this field was introduced.

        - `num_allowed_hosts: optional number or null`

          Number of hosts on the environment's allowlist; unset when the networking mode carries no allowlist.

        - `num_environment_variables: optional number or null`

          Number of environment variables set. Variable names and values are never recorded. May be absent on activities recorded before this field was introduced.

        - `num_packages: optional number or null`

          Number of distinct package specs to install, counted across every package manager. Package specs are never recorded. May be absent on activities recorded before this field was introduced.

      - `Byoc object`

        A self-hosted environment, run on the customer's own infrastructure (type `self_hosted` in the Claude API).

        - `type: optional "byoc"`

          default: byoc

      - `Bridge object`

        An environment that represents a machine the customer runs, such as a laptop.

        - `type: optional "bridge"`

          default: bridge

    - `environment_id: string`

      Tagged ID of the deleted environment.

    - `id: optional string`

      Unique identifier for the activity, e.g. `activity_abcd1234`.

    - `created_at: optional string`

      When this activity occurred.

      format: date-time

    - `organization_id: optional string or null`

      ID of the organization this activity is associated with.

    - `organization_uuid: optional string or null`

      Organization UUID where the activity occurred. Null when the activity is not tied to an organization (for example, login and logout events or calls to the Compliance API).
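
The `init_script_sha256` field lets an auditor check a saved copy of a script against the deleted environment's `config`. The following is a minimal sketch, assuming the activity JSON has been parsed into a `dict`. The helper name `init_script_matches` is hypothetical.

```python
import hashlib
from typing import Optional


def init_script_matches(config: dict, script: str) -> Optional[bool]:
    """Hypothetical helper: compare a script with an `anthropic_cloud` config.

    Returns None when the activity carries no digest to compare against.
    """
    recorded = config.get("init_script_sha256")
    if recorded is None:
        # Activities recorded before the field was introduced may omit it.
        return None

    data = script.encode("utf-8")

    # hexdigest() returns lowercase hex, the format the field uses.
    return hashlib.sha256(data).hexdigest() == recorded


# An environment with no init script records the digest of the empty string.
no_script = {
    "type": "anthropic_cloud",
    "networking_type": "limited",
    "init_script_sha256": hashlib.sha256(b"").hexdigest(),
    "init_script_size_bytes": 0,
}
print(init_script_matches(no_script, ""))  # True
```

Returning `None` instead of `False` keeps an older record with no digest distinct from a script that does not match.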

  - `EnvironmentTokenMinted object`

    An environment access token, which the Claude Console calls an environment key, was generated.

    - `type: optional "environment_token_minted"`

      default: environment_token_minted

    - `actor: APIActor or UserActor or UnauthenticatedUserActor or 9 more`

      - `APIActor object`

        - `type: optional "api_actor"`

          default: api_actor

        - `api_key_id: string`

        - `ip_address: string`

        - `user_agent: string`

      - `UserActor object`

        - `type: optional "user_actor"`

          default: user_actor

        - `email_address: string`

          format: email

        - `ip_address: string`

        - `user_agent: string`

        - `user_id: string`

      - `UnauthenticatedUserActor object`

        - `type: optional "unauthenticated_user_actor"`

          default: unauthenticated_user_actor

        - `ip_address: string`

        - `user_agent: string`

        - `unauthenticated_email_address: optional string or null`

          format: email

      - `AnthropicActor object`

        - `type: optional "anthropic_actor"`

          default: anthropic_actor

        - `email_address: optional string or null`

          format: email

      - `SystemActor object`

        Automated background processing performed by Anthropic systems, acting
        without a user or customer credential.

        - `type: optional "system_actor"`

          default: system_actor

        - `service: optional string or null`

          Name of the automated process that performed the action, when known.

      - `AgentActor object`

        An agent acting under its own identity rather than a user's.

        - `type: optional "agent_actor"`

          default: agent_actor

        - `agent_id: string`

          The agent's ID, such as "cagt_01HX...".

      - `AdminAPIKeyActor object`

        - `type: optional "admin_api_key_actor"`

          default: admin_api_key_actor

        - `admin_api_key_id: string`

        - `ip_address: string`

        - `user_agent: string`

      - `ServiceAccountActor object`

        - `type: optional "service_account_actor"`

          default: service_account_actor

        - `ip_address: string`

        - `service_account_id: string`

        - `user_agent: string`

      - `ScimDirectorySyncActor object`

        - `type: optional "scim_directory_sync_actor"`

          default: scim_directory_sync_actor

        - `directory_id: string`

        - `workos_event_id: string`

        - `idp_connection_type: optional string or null`

      - `FederatedIdentityActor object`

        A federated external workload authenticated via a verified OIDC token.

        Carries the verified issuer, subject, and audience claims from the
        presented JWT.

        - `type: optional "federated_identity_actor"`

          default: federated_identity_actor

        - `issuer: string`

        - `subject: string`

        - `audience: optional array of string`

        - `ip_address: optional string or null`

        - `user_agent: optional string or null`

      - `FederatedActor object`

        An external identity asserted by a trusted provider — a cloud-provider
        gateway or a customer-registered federation issuer — acting without an
        Anthropic-provisioned account or service account.

        - `type: optional "federated_actor"`

          default: federated_actor

        - `provider: Aws or Azure or Gcp or Oidc`

          - `Aws object`

            Asserting party: the AWS account the organization is bound to.

            - `type: optional "aws"`

              default: aws

            - `account_id: string`

            - `signed_principal: string`

              The AWS-signed ARN of the IAM principal that requested the token.

          - `Azure object`

            Asserting party: the Azure subscription the organization is bound to.

            - `type: optional "azure"`

              default: azure

            - `subscription_id: string`

          - `Gcp object`

            Asserting party: the GCP project the organization is bound to.

            - `type: optional "gcp"`

              default: gcp

            - `project_number: string`

          - `Oidc object`

            Asserting party: a customer-registered OIDC federation issuer.

            - `type: optional "oidc"`

              default: oidc

            - `issuer: optional string or null`

              The federation issuer's URL. Null when the presented credential failed verification.

        - `ip_address: optional string or null`

        - `subject: optional string or null`

          The provider's verified identifier for the caller; its form depends on the provider.

        - `user_agent: optional string or null`

      - `AttestedDeviceActor object`

        An attested mobile device authenticated via Apple App Attest.

        - `type: optional "attested_device_actor"`

          default: attested_device_actor

        - `external_client_id: string`

        - `kid_hash: string`

        - `ip_address: optional string or null`

        - `user_agent: optional string or null`

    - `environment_id: string`

      Tagged ID of the environment the token grants access to.

    - `token_id: string`

      Tagged ID of the generated token.

    - `id: optional string`

      Unique identifier for the activity, e.g. `activity_abcd1234`.

    - `created_at: optional string`

      When this activity occurred.

      format: date-time

    - `organization_id: optional string or null`

      ID of the organization this activity is associated with.

    - `organization_uuid: optional string or null`

      Organization UUID where the activity occurred. Null when the activity is not tied to an organization (for example, login and logout events or calls to the Compliance API).

    - `token_name: optional string or null`

      Name given to the token when it was generated, if any.

    - `workspace_id: optional string or null`

      Tagged ID of the workspace specified when the token was generated. Unset when no workspace was specified, which means the organization's default workspace, if it has one.
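
Each `actor` variant identifies the caller with a different field, so a consumer usually branches on `actor.type`. One way to turn an `environment_token_minted` activity into a single audit line is sketched here, assuming `type` is present on the actor. The choice of one identifying field per variant, the helper names, and the sample IDs are illustrative assumptions.

```python
# Assumption: one identifying field per actor type, picked from the schemas.
ACTOR_ID_FIELD = {
    "api_actor": "api_key_id",
    "user_actor": "user_id",
    "unauthenticated_user_actor": "unauthenticated_email_address",
    "anthropic_actor": "email_address",
    "system_actor": "service",
    "agent_actor": "agent_id",
    "admin_api_key_actor": "admin_api_key_id",
    "service_account_actor": "service_account_id",
    "scim_directory_sync_actor": "directory_id",
    "federated_identity_actor": "subject",
    "federated_actor": "subject",
    "attested_device_actor": "external_client_id",
}


def describe_actor(actor: dict) -> str:
    """Hypothetical helper: render an actor as `type:identifier`."""
    kind = actor.get("type", "unknown")
    field = ACTOR_ID_FIELD.get(kind)
    # Several identifying fields are optional or nullable.
    identifier = actor.get(field) if field else None
    return f"{kind}:{identifier or 'unidentified'}"


def describe_mint(activity: dict) -> str:
    """Hypothetical helper: one audit line for a minted token."""
    # An unset workspace_id stands for the default workspace, if one exists.
    workspace = activity.get("workspace_id") or "default"
    return (
        f"{activity['token_id']} -> {activity['environment_id']} "
        f"by {describe_actor(activity['actor'])} (workspace: {workspace})"
    )


# Placeholder IDs; real tagged IDs look different.
minted = {
    "type": "environment_token_minted",
    "actor": {
        "type": "api_actor",
        "api_key_id": "key_example",
        "ip_address": "203.0.113.7",
        "user_agent": "example-client/1.0",
    },
    "environment_id": "env_example",
    "token_id": "token_example",
}
print(describe_mint(minted))
# token_example -> env_example by api_actor:key_example (workspace: default)
```

An actor type missing from the lookup table is rendered as `unidentified` rather than raising an error.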

  - `EnvironmentTokenRevoked object`

    An environment access token, which the Claude Console calls an environment key, was revoked.

    - `type: optional "environment_token_revoked"`

      default: environment_token_revoked

    - `actor: APIActor or UserActor or UnauthenticatedUserActor or 9 more`

      - `APIActor object`

        - `type: optional "api_actor"`

          default: api_actor

        - `api_key_id: string`

        - `ip_address: string`

        - `user_agent: string`

      - `UserActor object`

        - `type: optional "user_actor"`

          default: user_actor

        - `email_address: string`

          format: email

        - `ip_address: string`

        - `user_agent: string`

        - `user_id: string`

      - `UnauthenticatedUserActor object`

        - `type: optional "unauthenticated_user_actor"`

          default: unauthenticated_user_actor

        - `ip_address: string`

        - `user_agent: string`

        - `unauthenticated_email_address: optional string or null`

          format: email

      - `AnthropicActor object`

        - `type: optional "anthropic_actor"`

          default: anthropic_actor

        - `email_address: optional string or null`

          format: email

      - `SystemActor object`

        Automated background processing performed by Anthropic systems, acting
        without a user or customer credential.

        - `type: optional "system_actor"`

          default: system_actor

        - `service: optional string or null`

          Name of the automated process that performed the action, when known.

      - `AgentActor object`

        An agent acting under its own identity rather than a user's.

        - `type: optional "agent_actor"`

          default: agent_actor

        - `agent_id: string`

          The agent's ID, such as "cagt_01HX...".

      - `AdminAPIKeyActor object`

        - `type: optional "admin_api_key_actor"`

          default: admin_api_key_actor

        - `admin_api_key_id: string`

        - `ip_address: string`

        - `user_agent: string`

      - `ServiceAccountActor object`

        - `type: optional "service_account_actor"`

          default: service_account_actor

        - `ip_address: string`

        - `service_account_id: string`

        - `user_agent: string`

      - `ScimDirectorySyncActor object`

        - `type: optional "scim_directory_sync_actor"`

          default: scim_directory_sync_actor

        - `directory_id: string`

        - `workos_event_id: string`

        - `idp_connection_type: optional string or null`

      - `FederatedIdentityActor object`

        A federated external workload authenticated via a verified OIDC token.

        Carries the verified issuer, subject, and audience claims from the
        presented JWT.

        - `type: optional "federated_identity_actor"`

          default: federated_identity_actor

        - `issuer: string`

        - `subject: string`

        - `audience: optional array of string`

        - `ip_address: optional string or null`

        - `user_agent: optional string or null`

      - `FederatedActor object`

        An external identity asserted by a trusted provider — a cloud-provider
        gateway or a customer-registered federation issuer — acting without an
        Anthropic-provisioned account or service account.

        - `type: optional "federated_actor"`

          default: federated_actor

        - `provider: Aws or Azure or Gcp or Oidc`

          - `Aws object`

            Asserting party: the AWS account the organization is bound to.

            - `type: optional "aws"`

              default: aws

            - `account_id: string`

            - `signed_principal: string`

              The AWS-signed ARN of the IAM principal that requested the token.

          - `Azure object`

            Asserting party: the Azure subscription the organization is bound to.

            - `type: optional "azure"`

              default: azure

            - `subscription_id: string`

          - `Gcp object`

            Asserting party: the GCP project the organization is bound to.

            - `type: optional "gcp"`

              default: gcp

            - `project_number: string`

          - `Oidc object`

            Asserting party: a customer-registered OIDC federation issuer.

            - `type: optional "oidc"`

              default: oidc

            - `issuer: optional string or null`

              The federation issuer's URL. Null when the presented credential failed verification.

        - `ip_address: optional string or null`

        - `subject: optional string or null`

          The provider's verified identifier for the caller; its form depends on the provider.

        - `user_agent: optional string or null`

      - `AttestedDeviceActor object`

        An attested mobile device authenticated via Apple App Attest.

        - `type: optional "attested_device_actor"`

          default: attested_device_actor

        - `external_client_id: string`

        - `kid_hash: string`

        - `ip_address: optional string or null`

        - `user_agent: optional string or null`

    - `environment_id: string`

      Tagged ID of the environment the token granted access to.

    - `token_id: string`

      Tagged ID of the revoked token.

    - `id: optional string`

      Unique identifier for the activity, e.g. `activity_abcd1234`.

    - `created_at: optional string`

      When this activity occurred.

      format: date-time

    - `organization_id: optional string or null`

      ID of the organization this activity is associated with.

    - `organization_uuid: optional string or null`

      Organization UUID where the activity occurred. Null when the activity is not tied to an organization (for example, login and logout events or calls to the Compliance API).

    - `workspace_id: optional string or null`

      Tagged ID of the workspace specified when the token was revoked. Unset when no workspace was specified, which means the organization's default workspace, if it has one.
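
Both `environment_token_minted` and `environment_token_revoked` carry a `token_id`, so the two can be joined to list tokens with no recorded revocation. This is a minimal sketch, assuming the same `token_id` appears on both activities and that all pages have already been fetched into a list. The helper name and sample IDs are hypothetical.

```python
from collections import defaultdict


def unrevoked_tokens(activities: list) -> dict:
    """Hypothetical helper: map environment_id to tokens with no revocation."""
    # Collect revocations first so the result does not depend on feed order.
    # Assumption: token_id is stable between the mint and revoke activities.
    revoked = {
        a["token_id"]
        for a in activities
        if a.get("type") == "environment_token_revoked"
    }

    by_environment = defaultdict(set)
    for a in activities:
        if a.get("type") == "environment_token_minted" and a["token_id"] not in revoked:
            by_environment[a["environment_id"]].add(a["token_id"])

    # Sorted lists give a stable report.
    return {env: sorted(tokens) for env, tokens in by_environment.items()}


# Placeholder IDs; unrelated fields are omitted for brevity.
feed = [
    {"type": "environment_token_revoked", "environment_id": "env_a", "token_id": "tok_1"},
    {"type": "environment_token_minted", "environment_id": "env_a", "token_id": "tok_2"},
    {"type": "environment_token_minted", "environment_id": "env_a", "token_id": "tok_1"},
]
print(unrevoked_tokens(feed))  # {'env_a': ['tok_2']}
```

The result only reflects the activities passed in. A token missing a revocation in this list is not necessarily still usable.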

  - `EnvironmentUpdated object`

    An environment was updated.

    - `type: optional "environment_updated"`

      default: environment_updated

    - `actor: APIActor or UserActor or UnauthenticatedUserActor or 9 more`

      - `APIActor object`

        - `type: optional "api_actor"`

          default: api_actor

        - `api_key_id: string`

        - `ip_address: string`

        - `user_agent: string`

      - `UserActor object`

        - `type: optional "user_actor"`

          default: user_actor

        - `email_address: string`

          format: email

        - `ip_address: string`

        - `user_agent: string`

        - `user_id: string`

      - `UnauthenticatedUserActor object`

        - `type: optional "unauthenticated_user_actor"`

          default: unauthenticated_user_actor

        - `ip_address: string`

        - `user_agent: string`

        - `unauthenticated_email_address: optional string or null`

          format: email

      - `AnthropicActor object`

        - `type: optional "anthropic_actor"`

          default: anthropic_actor

        - `email_address: optional string or null`

          format: email

      - `SystemActor object`

        Automated background processing performed by Anthropic systems, acting
        without a user or customer credential.

        - `type: optional "system_actor"`

          default: system_actor

        - `service: optional string or null`

          Name of the automated process that performed the action, when known.

      - `AgentActor object`

        An agent acting under its own identity rather than a user's.

        - `type: optional "agent_actor"`

          default: agent_actor

        - `agent_id: string`

          The agent's ID, such as "cagt_01HX...".

      - `AdminAPIKeyActor object`

        - `type: optional "admin_api_key_actor"`

          default: admin_api_key_actor

        - `admin_api_key_id: string`

        - `ip_address: string`

        - `user_agent: string`

      - `ServiceAccountActor object`

        - `type: optional "service_account_actor"`

          default: service_account_actor

        - `ip_address: string`

        - `service_account_id: string`

        - `user_agent: string`

      - `ScimDirectorySyncActor object`

        - `type: optional "scim_directory_sync_actor"`

          default: scim_directory_sync_actor

        - `directory_id: string`

        - `workos_event_id: string`

        - `idp_connection_type: optional string or null`

      - `FederatedIdentityActor object`

        A federated external workload authenticated via a verified OIDC token.

        Carries the verified issuer, subject, and audience claims from the
        presented JWT.

        - `type: optional "federated_identity_actor"`

          default: federated_identity_actor

        - `issuer: string`

        - `subject: string`

        - `audience: optional array of string`

        - `ip_address: optional string or null`

        - `user_agent: optional string or null`

      - `FederatedActor object`

        An external identity asserted by a trusted provider — a cloud-provider
        gateway or a customer-registered federation issuer — acting without an
        Anthropic-provisioned account or service account.

        - `type: optional "federated_actor"`

          default: federated_actor

        - `provider: Aws or Azure or Gcp or Oidc`

          - `Aws object`

            Asserting party: the AWS account the organization is bound to.

            - `type: optional "aws"`

              default: aws

            - `account_id: string`

            - `signed_principal: string`

              The AWS-signed ARN of the IAM principal that requested the token.

          - `Azure object`

            Asserting party: the Azure subscription the organization is bound to.

            - `type: optional "azure"`

              default: azure

            - `subscription_id: string`

          - `Gcp object`

            Asserting party: the GCP project the organization is bound to.

            - `type: optional "gcp"`

              default: gcp

            - `project_number: string`

          - `Oidc object`

            Asserting party: a customer-registered OIDC federation issuer.

            - `type: optional "oidc"`

              default: oidc

            - `issuer: optional string or null`

              The federation issuer's URL. Null when the presented credential failed verification.

        - `ip_address: optional string or null`

        - `subject: optional string or null`

          The provider's verified identifier for the caller; its form depends on the provider.

        - `user_agent: optional string or null`

      - `AttestedDeviceActor object`

        An attested mobile device authenticated via Apple App Attest.

        - `type: optional "attested_device_actor"`

          default: attested_device_actor

        - `external_client_id: string`

        - `kid_hash: string`

        - `ip_address: optional string or null`

        - `user_agent: optional string or null`

    - `environment_id: string`

      Tagged ID of the updated environment.

    - `updates: array of Name or Description or Visibility or 6 more`

      The field-level changes applied in this update.

      - `Name object`

        The environment's name was changed; the name itself is never recorded.

        - `type: optional "name"`

          default: name

      - `Description object`

        The environment's description was changed; the description itself is never recorded.

        - `type: optional "description"`

          default: description

      - `Visibility object`

        The environment's visibility scope was changed.

        - `type: optional "visibility"`

          default: visibility

        - `current_scope: optional "account" or "organization" or "unspecified" or null`

          Visibility scope after the change.

          - `"account"`

          - `"organization"`

          - `"unspecified"`

        - `previous_scope: optional "account" or "organization" or "unspecified" or null`

          Visibility scope before the change.

          - `"account"`

          - `"organization"`

          - `"unspecified"`

      - `Network object`

        The environment's networking settings were changed: its mode, its host allowlist, or whether package-manager or MCP server egress is allowed. On older records, the mode may be `package_managers_and_custom` or `custom_only`, which are earlier forms of `limited`.

        - `type: optional "network"`

          default: network

        - `current_value: "custom_only" or "limited" or "package_managers_and_custom" or 2 more`

          Networking mode after the change.

          - `"custom_only"`

          - `"limited"`

          - `"package_managers_and_custom"`

          - `"unrestricted"`

          - `"unspecified"`

        - `previous_value: "custom_only" or "limited" or "package_managers_and_custom" or 2 more`

          Networking mode before the change.

          - `"custom_only"`

          - `"limited"`

          - `"package_managers_and_custom"`

          - `"unrestricted"`

          - `"unspecified"`

        - `current_allow_mcp_servers: optional boolean or null`

          Whether MCP server egress is allowed after the change; unset when the new networking mode has no such setting.

        - `current_allow_package_managers: optional boolean or null`

          Whether package-manager egress is allowed after the change; unset when the new networking mode has no such setting.

        - `current_num_allowed_hosts: optional number or null`

          Number of allowlisted hosts after the change; unset when the new networking mode carries no allowlist.

        - `num_added_hosts: optional number or null`

          Number of hosts added to the allowlist; unset when either side of the change carried no allowlist.

        - `num_removed_hosts: optional number or null`

          Number of hosts removed from the allowlist; unset when either side of the change carried no allowlist.

        - `previous_allow_mcp_servers: optional boolean or null`

          Whether MCP server egress was allowed before the change; unset when the previous networking mode had no such setting.

        - `previous_allow_package_managers: optional boolean or null`

          Whether package-manager egress was allowed before the change; unset when the previous networking mode had no such setting.

        - `previous_num_allowed_hosts: optional number or null`

          Number of allowlisted hosts before the change; unset when the previous networking mode carried no allowlist.

      - `Metadata object`

        The environment's metadata was changed; only the number of keys is recorded.

        - `type: optional "metadata"`

          default: metadata

        - `current_num_keys: number`

          Number of metadata keys after the change.

        - `previous_num_keys: number`

          Number of metadata keys before the change.

      - `InitScript object`

        The environment's init script (the setup script in Claude Code) was changed; only its size and SHA-256 digest before and after are recorded.

        - `type: optional "init_script"`

          default: init_script

        - `current_sha256: string`

          SHA-256 digest (lowercase hex) of the init script's UTF-8 bytes after the change; the digest of the empty string when no script is set.

        - `current_size_bytes: number`

          Size of the init script in bytes after the change; 0 when no script is set.

        - `previous_sha256: string`

          SHA-256 digest (lowercase hex) of the init script's UTF-8 bytes before the change; the digest of the empty string when no script was set. Lets an auditor match an event to the live script and detect a swap to a different script of the same length; the script itself is never recorded.

        - `previous_size_bytes: number`

          Size of the init script in bytes before the change; 0 when no script was set.

      - `EnvironmentVariables object`

        The environment variables were changed; only key counts are recorded, never variable names or values.

        - `type: optional "environment_variables"`

          default: environment_variables

        - `current_num_keys: number`

          Number of environment variables after the change.

        - `num_added_keys: number`

          Number of environment variables added.

        - `num_changed_keys: number`

          Number of environment variables whose value changed.

        - `num_removed_keys: number`

          Number of environment variables removed.

        - `previous_num_keys: number`

          Number of environment variables before the change.

      - `Packages object`

        The packages the environment installs were changed; only counts of distinct package specs across every package manager are recorded, never the specs themselves. A version change counts as one spec removed and one added.

        - `type: optional "packages"`

          default: packages

        - `current_num_packages: number`

          Number of distinct package specs to install after the change, counted across every package manager.

        - `num_added_packages: number`

          Number of package specs added under any package manager.

        - `num_removed_packages: number`

          Number of package specs removed under any package manager.

        - `previous_num_packages: number`

          Number of distinct package specs to install before the change, counted across every package manager.

      - `Products object`

        The list of products that may start new sessions in the environment was set, or may have been set if a change failed and its outcome is not known. The earlier list is not recorded.

        - `type: optional "products"`

          default: products

        - `current_products: optional array of string`

          Names of the products that may start new sessions in the environment after the change, such as `claude_tag`; empty when every product may.

    - `id: optional string`

      Unique identifier for the activity, e.g. `activity_abcd1234`.

    - `created_at: optional string`

      When this activity occurred.

      format: date-time

    - `organization_id: optional string or null`

      ID of the organization this activity is associated with.

    - `organization_uuid: optional string or null`

      Organization UUID where the activity occurred. Null when the activity is not tied to an organization (for example, login and logout events or calls to the Compliance API).
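
The `updates` array holds before-and-after values that can drive a review queue. The sketch here maps the older networking modes to `limited`, then flags a switch to `unrestricted`, newly allowlisted hosts, and init script changes, including a swap to a script of the same length. It assumes `type` is present on each update; which changes deserve a flag, the helper names, and the sample values are illustrative assumptions.

```python
# Older records may use these earlier forms of "limited".
LEGACY_MODES = {"package_managers_and_custom": "limited", "custom_only": "limited"}


def normalize_mode(mode: str) -> str:
    """Hypothetical helper: collapse legacy networking modes into `limited`."""
    return LEGACY_MODES.get(mode, mode)


def review_flags(activity: dict) -> list:
    """Hypothetical helper: list changes worth a human look (assumed policy)."""
    flags = []
    for update in activity["updates"]:
        kind = update.get("type")
        if kind == "network":
            before = normalize_mode(update["previous_value"])
            after = normalize_mode(update["current_value"])
            if after == "unrestricted" and before != "unrestricted":
                flags.append(f"network opened: {before} -> {after}")
            # Unset when either side of the change carried no allowlist.
            added = update.get("num_added_hosts") or 0
            if added > 0:
                flags.append(f"{added} host(s) added to allowlist")
        elif kind == "init_script":
            if update["previous_sha256"] != update["current_sha256"]:
                # Equal sizes with different digests: a same-length swap.
                same_size = update["previous_size_bytes"] == update["current_size_bytes"]
                flags.append("init script swapped (same size)" if same_size else "init script changed")
    return flags


# Placeholder values; the digests are shortened stand-ins, not real hashes.
updated = {
    "type": "environment_updated",
    "environment_id": "env_example",
    "updates": [
        {"type": "name"},
        {"type": "network", "previous_value": "custom_only", "current_value": "unrestricted"},
        {
            "type": "init_script",
            "previous_sha256": "aaaa",
            "current_sha256": "bbbb",
            "previous_size_bytes": 120,
            "current_size_bytes": 120,
        },
    ],
}
print(review_flags(updated))
# ['network opened: limited -> unrestricted', 'init script swapped (same size)']
```

Update types the function does not handle, such as `name`, are skipped.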

  - `ExtraUsageBillingEnabled object`

    Usage credit billing was enabled for an organization.

    - `type: optional "extra_usage_billing_enabled"`

      default: extra_usage_billing_enabled

    - `actor: APIActor or UserActor or UnauthenticatedUserActor or 9 more`

      - `APIActor object`

        - `type: optional "api_actor"`

          default: api_actor

        - `api_key_id: string`

        - `ip_address: string`

        - `user_agent: string`

      - `UserActor object`

        - `type: optional "user_actor"`

          default: user_actor

        - `email_address: string`

          format: email

        - `ip_address: string`

        - `user_agent: string`

        - `user_id: string`

      - `UnauthenticatedUserActor object`

        - `type: optional "unauthenticated_user_actor"`

          default: unauthenticated_user_actor

        - `ip_address: string`

        - `user_agent: string`

        - `unauthenticated_email_address: optional string or null`

          format: email

      - `AnthropicActor object`

        - `type: optional "anthropic_actor"`

          default: anthropic_actor

        - `email_address: optional string or null`

          format: email

      - `SystemActor object`

        Automated background processing performed by Anthropic systems, acting
        without a user or customer credential.

        - `type: optional "system_actor"`

          default: system_actor

        - `service: optional string or null`

          Name of the automated process that performed the action, when known.

      - `AgentActor object`

        An agent acting under its own identity rather than a user's.

        - `type: optional "agent_actor"`

          default: agent_actor

        - `agent_id: string`

          The agent's ID, such as "cagt_01HX...".

      - `AdminAPIKeyActor object`

        - `type: optional "admin_api_key_actor"`

          default: admin_api_key_actor

        - `admin_api_key_id: string`

        - `ip_address: string`

        - `user_agent: string`

      - `ServiceAccountActor object`

        - `type: optional "service_account_actor"`

          default: service_account_actor

        - `ip_address: string`

        - `service_account_id: string`

        - `user_agent: string`

      - `ScimDirectorySyncActor object`

        - `type: optional "scim_directory_sync_actor"`

          default: scim_directory_sync_actor

        - `directory_id: string`

        - `workos_event_id: string`

        - `idp_connection_type: optional string or null`

      - `FederatedIdentityActor object`

        A federated external workload authenticated via a verified OIDC token.

        Carries the verified issuer, subject, and audience claims from the
        presented JWT.

        - `type: optional "federated_identity_actor"`

          default: federated_identity_actor

        - `issuer: string`

        - `subject: string`

        - `audience: optional array of string`

        - `ip_address: optional string or null`

        - `user_agent: optional string or null`

      - `FederatedActor object`

        An external identity asserted by a trusted provider — a cloud-provider
        gateway or a customer-registered federation issuer — acting without an
        Anthropic-provisioned account or service account.

        - `type: optional "federated_actor"`

          default: federated_actor

        - `provider: Aws or Azure or Gcp or Oidc`

          - `Aws object`

            Asserting party: the AWS account the organization is bound to.

            - `type: optional "aws"`

              default: aws

            - `account_id: string`

            - `signed_principal: string`

              The AWS-signed ARN of the IAM principal that requested the token.

          - `Azure object`

            Asserting party: the Azure subscription the organization is bound to.

            - `type: optional "azure"`

              default: azure

            - `subscription_id: string`

          - `Gcp object`

            Asserting party: the GCP project the organization is bound to.

            - `type: optional "gcp"`

              default: gcp

            - `project_number: string`

          - `Oidc object`

            Asserting party: a customer-registered OIDC federation issuer.

            - `type: optional "oidc"`

              default: oidc

            - `issuer: optional string or null`

              The federation issuer's URL. Null when the presented credential failed verification.

        - `ip_address: optional string or null`

        - `subject: optional string or null`

          The provider's verified identifier for the caller; its form depends on the provider.

        - `user_agent: optional string or null`

      - `AttestedDeviceActor object`

        An attested mobile device authenticated via Apple App Attest.

        - `type: optional "attested_device_actor"`

          default: attested_device_actor

        - `external_client_id: string`

        - `kid_hash: string`

        - `ip_address: optional string or null`

        - `user_agent: optional string or null`

    - `id: optional string`

      Unique identifier for the activity, e.g. `activity_abcd1234`.

    - `created_at: optional string`

      When this activity occurred.

      format: date-time

    - `organization_id: optional string or null`

      ID of the organization this activity is associated with.

    - `organization_uuid: optional string or null`

      Organization UUID where the activity occurred. Null when the activity is not tied to an organization (for example, login and logout events or calls to the Compliance API).
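
    The `provider` of a `FederatedActor` is itself a union whose identifying field differs per variant. A minimal sketch of turning it into a display label follows, assuming `type` is populated on every provider object (the schema marks it optional with a default). The helper name `describeFederatedActor`, the label format, and the sample values are hypothetical.

    ```typescript
    // Field names follow the schema. Assumption: `type` is always present.
    type FederatedProvider =
      | { type: "aws"; account_id: string; signed_principal: string }
      | { type: "azure"; subscription_id: string }
      | { type: "gcp"; project_number: string }
      | { type: "oidc"; issuer?: string | null };

    interface FederatedActor {
      type: "federated_actor";
      provider: FederatedProvider;
      subject?: string | null;
    }

    // Hypothetical helper: builds "<provider>:<asserting party> (<subject>)".
    function describeFederatedActor(actor: FederatedActor): string {
      const p = actor.provider;
      let party: string;
      switch (p.type) {
        case "aws":
          party = p.account_id;
          break;
        case "azure":
          party = p.subscription_id;
          break;
        case "gcp":
          party = p.project_number;
          break;
        case "oidc":
          // `issuer` is null when the credential failed verification.
          party = p.issuer ?? "unverified issuer";
          break;
      }
      return `${p.type}:${party} (${actor.subject ?? "unknown subject"})`;
    }

    // Hypothetical sample values.
    console.log(
      describeFederatedActor({
        type: "federated_actor",
        provider: { type: "oidc", issuer: null },
      }),
    ); // prints "oidc:unverified issuer (unknown subject)"
    ```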

  - `ExtraUsageCreditGranted object`

    A promotional usage credit grant was claimed.

    - `type: optional "extra_usage_credit_granted"`

      default: extra_usage_credit_granted

    - `actor: APIActor or UserActor or UnauthenticatedUserActor or 9 more`

      - `APIActor object`

        - `type: optional "api_actor"`

          default: api_actor

        - `api_key_id: string`

        - `ip_address: string`

        - `user_agent: string`

      - `UserActor object`

        - `type: optional "user_actor"`

          default: user_actor

        - `email_address: string`

          format: email

        - `ip_address: string`

        - `user_agent: string`

        - `user_id: string`

      - `UnauthenticatedUserActor object`

        - `type: optional "unauthenticated_user_actor"`

          default: unauthenticated_user_actor

        - `ip_address: string`

        - `user_agent: string`

        - `unauthenticated_email_address: optional string or null`

          format: email

      - `AnthropicActor object`

        - `type: optional "anthropic_actor"`

          default: anthropic_actor

        - `email_address: optional string or null`

          format: email

      - `SystemActor object`

        Automated background processing performed by Anthropic systems, acting
        without a user or customer credential.

        - `type: optional "system_actor"`

          default: system_actor

        - `service: optional string or null`

          Name of the automated process that performed the action, when known.

      - `AgentActor object`

        An agent acting under its own identity rather than a user's.

        - `type: optional "agent_actor"`

          default: agent_actor

        - `agent_id: string`

          The agent's ID, such as "cagt_01HX...".

      - `AdminAPIKeyActor object`

        - `type: optional "admin_api_key_actor"`

          default: admin_api_key_actor

        - `admin_api_key_id: string`

        - `ip_address: string`

        - `user_agent: string`

      - `ServiceAccountActor object`

        - `type: optional "service_account_actor"`

          default: service_account_actor

        - `ip_address: string`

        - `service_account_id: string`

        - `user_agent: string`

      - `ScimDirectorySyncActor object`

        - `type: optional "scim_directory_sync_actor"`

          default: scim_directory_sync_actor

        - `directory_id: string`

        - `workos_event_id: string`

        - `idp_connection_type: optional string or null`

      - `FederatedIdentityActor object`

        A federated external workload authenticated via a verified OIDC token.

        Carries the verified issuer, subject, and audience claims from the
        presented JWT.

        - `type: optional "federated_identity_actor"`

          default: federated_identity_actor

        - `issuer: string`

        - `subject: string`

        - `audience: optional array of string`

        - `ip_address: optional string or null`

        - `user_agent: optional string or null`

      - `FederatedActor object`

        An external identity asserted by a trusted provider — a cloud-provider
        gateway or a customer-registered federation issuer — acting without an
        Anthropic-provisioned account or service account.

        - `type: optional "federated_actor"`

          default: federated_actor

        - `provider: Aws or Azure or Gcp or Oidc`

          - `Aws object`

            Asserting party: the AWS account the organization is bound to.

            - `type: optional "aws"`

              default: aws

            - `account_id: string`

            - `signed_principal: string`

              The AWS-signed ARN of the IAM principal that requested the token.

          - `Azure object`

            Asserting party: the Azure subscription the organization is bound to.

            - `type: optional "azure"`

              default: azure

            - `subscription_id: string`

          - `Gcp object`

            Asserting party: the GCP project the organization is bound to.

            - `type: optional "gcp"`

              default: gcp

            - `project_number: string`

          - `Oidc object`

            Asserting party: a customer-registered OIDC federation issuer.

            - `type: optional "oidc"`

              default: oidc

            - `issuer: optional string or null`

              The federation issuer's URL. Null when the presented credential failed verification.

        - `ip_address: optional string or null`

        - `subject: optional string or null`

          The provider's verified identifier for the caller; its form depends on the provider.

        - `user_agent: optional string or null`

      - `AttestedDeviceActor object`

        An attested mobile device authenticated via Apple App Attest.

        - `type: optional "attested_device_actor"`

          default: attested_device_actor

        - `external_client_id: string`

        - `kid_hash: string`

        - `ip_address: optional string or null`

        - `user_agent: optional string or null`

    - `id: optional string`

      Unique identifier for the activity, e.g. `activity_abcd1234`.

    - `created_at: optional string`

      When this activity occurred.

      format: date-time

    - `organization_id: optional string or null`

      ID of the organization this activity is associated with.

    - `organization_uuid: optional string or null`

      Organization UUID where the activity occurred. Null when the activity is not tied to an organization (for example, login and logout events or calls to the Compliance API).
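
    To request only credit grant activities, the `type` value can be passed to the `activity_types[]` query parameter. The sketch below builds the request path, assuming array values are sent by repeating the parameter once per value. The helper name `buildActivitiesPath` is hypothetical, and the base URL and authentication are omitted.

    ```typescript
    // Hypothetical helper. Assumption: array parameters are repeated per value.
    function buildActivitiesPath(activityTypes: string[]): string {
      const base = "/v1/compliance/activities";
      if (activityTypes.length === 0) {
        return base; // no filter requested
      }
      // Percent-encode the brackets in the parameter name and each value.
      const key = encodeURIComponent("activity_types[]");
      const query = activityTypes
        .map((t) => `${key}=${encodeURIComponent(t)}`)
        .join("&");
      return `${base}?${query}`;
    }

    console.log(buildActivitiesPath(["extra_usage_credit_granted"]));
    // prints "/v1/compliance/activities?activity_types%5B%5D=extra_usage_credit_granted"
    ```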

  - `ExtraUsageSpendLimitCreated object`

    A usage credit spend limit was created.

    - `type: optional "extra_usage_spend_limit_created"`

      default: extra_usage_spend_limit_created

    - `actor: APIActor or UserActor or UnauthenticatedUserActor or 9 more`

      - `APIActor object`

        - `type: optional "api_actor"`

          default: api_actor

        - `api_key_id: string`

        - `ip_address: string`

        - `user_agent: string`

      - `UserActor object`

        - `type: optional "user_actor"`

          default: user_actor

        - `email_address: string`

          format: email

        - `ip_address: string`

        - `user_agent: string`

        - `user_id: string`

      - `UnauthenticatedUserActor object`

        - `type: optional "unauthenticated_user_actor"`

          default: unauthenticated_user_actor

        - `ip_address: string`

        - `user_agent: string`

        - `unauthenticated_email_address: optional string or null`

          format: email

      - `AnthropicActor object`

        - `type: optional "anthropic_actor"`

          default: anthropic_actor

        - `email_address: optional string or null`

          format: email

      - `SystemActor object`

        Automated background processing performed by Anthropic systems, acting
        without a user or customer credential.

        - `type: optional "system_actor"`

          default: system_actor

        - `service: optional string or null`

          Name of the automated process that performed the action, when known.

      - `AgentActor object`

        An agent acting under its own identity rather than a user's.

        - `type: optional "agent_actor"`

          default: agent_actor

        - `agent_id: string`

          The agent's ID, such as "cagt_01HX...".

      - `AdminAPIKeyActor object`

        - `type: optional "admin_api_key_actor"`

          default: admin_api_key_actor

        - `admin_api_key_id: string`

        - `ip_address: string`

        - `user_agent: string`

      - `ServiceAccountActor object`

        - `type: optional "service_account_actor"`

          default: service_account_actor

        - `ip_address: string`

        - `service_account_id: string`

        - `user_agent: string`

      - `ScimDirectorySyncActor object`

        - `type: optional "scim_directory_sync_actor"`

          default: scim_directory_sync_actor

        - `directory_id: string`

        - `workos_event_id: string`

        - `idp_connection_type: optional string or null`

      - `FederatedIdentityActor object`

        A federated external workload authenticated via a verified OIDC token.

        Carries the verified issuer, subject, and audience claims from the
        presented JWT.

        - `type: optional "federated_identity_actor"`

          default: federated_identity_actor

        - `issuer: string`

        - `subject: string`

        - `audience: optional array of string`

        - `ip_address: optional string or null`

        - `user_agent: optional string or null`

      - `FederatedActor object`

        An external identity asserted by a trusted provider — a cloud-provider
        gateway or a customer-registered federation issuer — acting without an
        Anthropic-provisioned account or service account.

        - `type: optional "federated_actor"`

          default: federated_actor

        - `provider: Aws or Azure or Gcp or Oidc`

          - `Aws object`

            Asserting party: the AWS account the organization is bound to.

            - `type: optional "aws"`

              default: aws

            - `account_id: string`

            - `signed_principal: string`

              The AWS-signed ARN of the IAM principal that requested the token.

          - `Azure object`

            Asserting party: the Azure subscription the organization is bound to.

            - `type: optional "azure"`

              default: azure

            - `subscription_id: string`

          - `Gcp object`

            Asserting party: the GCP project the organization is bound to.

            - `type: optional "gcp"`

              default: gcp

            - `project_number: string`

          - `Oidc object`

            Asserting party: a customer-registered OIDC federation issuer.

            - `type: optional "oidc"`

              default: oidc

            - `issuer: optional string or null`

              The federation issuer's URL. Null when the presented credential failed verification.

        - `ip_address: optional string or null`

        - `subject: optional string or null`

          The provider's verified identifier for the caller; its form depends on the provider.

        - `user_agent: optional string or null`

      - `AttestedDeviceActor object`

        An attested mobile device authenticated via Apple App Attest.

        - `type: optional "attested_device_actor"`

          default: attested_device_actor

        - `external_client_id: string`

        - `kid_hash: string`

        - `ip_address: optional string or null`

        - `user_agent: optional string or null`

    - `id: optional string`

      Unique identifier for the activity, e.g. `activity_abcd1234`.

    - `amount: optional number or null`

      The monthly credit limit amount in minor units (e.g. cents).

    - `created_at: optional string`

      When this activity occurred.

      format: date-time

    - `is_enabled: optional boolean or null`

      Whether the spend limit is enabled.

    - `limit_type: optional string or null`

      The type of spend limit created (e.g. `organization`, `seat_tier`, `member`, `service`, `group`).

    - `organization_id: optional string or null`

      ID of the organization this activity is associated with.

    - `organization_uuid: optional string or null`

      Organization UUID where the activity occurred. Null when the activity is not tied to an organization (for example, login and logout events or calls to the Compliance API).

    - `spend_limit_id: optional string or null`

      Tagged ID of the spend limit.

    - `user_id: optional string or null`

      **Deprecated**

      Tagged ID of the admin who performed the action, not of the target member. Use `spend_limit_id` to look up the target member.
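
    Because `amount` is in minor units and most fields are nullable, a consumer typically converts the amount and handles missing values before display. A minimal sketch, assuming a currency with 100 minor units per major unit (the fields listed here do not state the currency); the helper name `summarizeLimitCreated` and the sample values are hypothetical.

    ```typescript
    // Subset of the activity fields; the deprecated `user_id` is not read.
    interface SpendLimitCreated {
      amount?: number | null;
      is_enabled?: boolean | null;
      limit_type?: string | null;
    }

    // Assumption: 100 minor units per major unit (e.g. cents per dollar).
    const MINOR_UNITS_PER_MAJOR = 100;

    // Hypothetical helper: one-line summary of a created spend limit.
    function summarizeLimitCreated(activity: SpendLimitCreated): string {
      // `== null` matches both null and an absent field, but not 0 or false.
      const amount =
        activity.amount == null
          ? "amount unknown"
          : `${(activity.amount / MINOR_UNITS_PER_MAJOR).toFixed(2)} per month`;
      const state =
        activity.is_enabled == null
          ? "state unknown"
          : activity.is_enabled
            ? "enabled"
            : "disabled";
      return `${activity.limit_type ?? "unknown"} limit: ${amount}, ${state}`;
    }

    // Hypothetical sample values.
    console.log(
      summarizeLimitCreated({ amount: 5000, is_enabled: true, limit_type: "member" }),
    ); // prints "member limit: 50.00 per month, enabled"
    ```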

  - `ExtraUsageSpendLimitDeleted object`

    A usage credit spend limit was deleted.

    - `type: optional "extra_usage_spend_limit_deleted"`

      default: extra_usage_spend_limit_deleted

    - `actor: APIActor or UserActor or UnauthenticatedUserActor or 9 more`

      - `APIActor object`

        - `type: optional "api_actor"`

          default: api_actor

        - `api_key_id: string`

        - `ip_address: string`

        - `user_agent: string`

      - `UserActor object`

        - `type: optional "user_actor"`

          default: user_actor

        - `email_address: string`

          format: email

        - `ip_address: string`

        - `user_agent: string`

        - `user_id: string`

      - `UnauthenticatedUserActor object`

        - `type: optional "unauthenticated_user_actor"`

          default: unauthenticated_user_actor

        - `ip_address: string`

        - `user_agent: string`

        - `unauthenticated_email_address: optional string or null`

          format: email

      - `AnthropicActor object`

        - `type: optional "anthropic_actor"`

          default: anthropic_actor

        - `email_address: optional string or null`

          format: email

      - `SystemActor object`

        Automated background processing performed by Anthropic systems, acting
        without a user or customer credential.

        - `type: optional "system_actor"`

          default: system_actor

        - `service: optional string or null`

          Name of the automated process that performed the action, when known.

      - `AgentActor object`

        An agent acting under its own identity rather than a user's.

        - `type: optional "agent_actor"`

          default: agent_actor

        - `agent_id: string`

          The agent's ID, such as "cagt_01HX...".

      - `AdminAPIKeyActor object`

        - `type: optional "admin_api_key_actor"`

          default: admin_api_key_actor

        - `admin_api_key_id: string`

        - `ip_address: string`

        - `user_agent: string`

      - `ServiceAccountActor object`

        - `type: optional "service_account_actor"`

          default: service_account_actor

        - `ip_address: string`

        - `service_account_id: string`

        - `user_agent: string`

      - `ScimDirectorySyncActor object`

        - `type: optional "scim_directory_sync_actor"`

          default: scim_directory_sync_actor

        - `directory_id: string`

        - `workos_event_id: string`

        - `idp_connection_type: optional string or null`

      - `FederatedIdentityActor object`

        A federated external workload authenticated via a verified OIDC token.

        Carries the verified issuer, subject, and audience claims from the
        presented JWT.

        - `type: optional "federated_identity_actor"`

          default: federated_identity_actor

        - `issuer: string`

        - `subject: string`

        - `audience: optional array of string`

        - `ip_address: optional string or null`

        - `user_agent: optional string or null`

      - `FederatedActor object`

        An external identity asserted by a trusted provider — a cloud-provider
        gateway or a customer-registered federation issuer — acting without an
        Anthropic-provisioned account or service account.

        - `type: optional "federated_actor"`

          default: federated_actor

        - `provider: Aws or Azure or Gcp or Oidc`

          - `Aws object`

            Asserting party: the AWS account the organization is bound to.

            - `type: optional "aws"`

              default: aws

            - `account_id: string`

            - `signed_principal: string`

              The AWS-signed ARN of the IAM principal that requested the token.

          - `Azure object`

            Asserting party: the Azure subscription the organization is bound to.

            - `type: optional "azure"`

              default: azure

            - `subscription_id: string`

          - `Gcp object`

            Asserting party: the GCP project the organization is bound to.

            - `type: optional "gcp"`

              default: gcp

            - `project_number: string`

          - `Oidc object`

            Asserting party: a customer-registered OIDC federation issuer.

            - `type: optional "oidc"`

              default: oidc

            - `issuer: optional string or null`

              The federation issuer's URL. Null when the presented credential failed verification.

        - `ip_address: optional string or null`

        - `subject: optional string or null`

          The provider's verified identifier for the caller; its form depends on the provider.

        - `user_agent: optional string or null`

      - `AttestedDeviceActor object`

        An attested mobile device authenticated via Apple App Attest.

        - `type: optional "attested_device_actor"`

          default: attested_device_actor

        - `external_client_id: string`

        - `kid_hash: string`

        - `ip_address: optional string or null`

        - `user_agent: optional string or null`

    - `id: optional string`

      Unique identifier for the activity, e.g. `activity_abcd1234`.

    - `created_at: optional string`

      When this activity occurred.

      format: date-time

    - `organization_id: optional string or null`

      ID of the organization this activity is associated with.

    - `organization_uuid: optional string or null`

      Organization UUID where the activity occurred. Null when the activity is not tied to an organization (for example, login and logout events or calls to the Compliance API).

    - `spend_limit_id: optional string or null`

      Tagged ID of the spend limit.

    - `user_id: optional string or null`

      **Deprecated**

      Tagged ID of the admin who performed the action, not of the target member. Use `spend_limit_id` to look up the target member.
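
    The created and deleted activities share `spend_limit_id`, so they can be replayed in time order to see which limits were created and not later deleted. A minimal sketch, assuming all relevant pages have already been fetched; the helper name `undeletedSpendLimitIds` and the sample IDs are hypothetical.

    ```typescript
    interface SpendLimitActivity {
      type?: string;
      created_at?: string;
      spend_limit_id?: string | null;
    }

    // Hypothetical helper: replays creations and deletions, oldest first.
    function undeletedSpendLimitIds(activities: SpendLimitActivity[]): Set<string> {
      // Skip activities that cannot be ordered or matched to a limit.
      const ordered = activities
        .filter((a) => a.created_at != null && a.spend_limit_id != null)
        .sort((a, b) => Date.parse(a.created_at!) - Date.parse(b.created_at!));

      const ids = new Set<string>();
      for (const a of ordered) {
        if (a.type === "extra_usage_spend_limit_created") {
          ids.add(a.spend_limit_id!);
        } else if (a.type === "extra_usage_spend_limit_deleted") {
          ids.delete(a.spend_limit_id!);
        }
      }
      return ids;
    }

    // Hypothetical sample: "limit_a" is created, then deleted.
    const remaining = undeletedSpendLimitIds([
      { type: "extra_usage_spend_limit_deleted", created_at: "2025-01-03T00:00:00Z", spend_limit_id: "limit_a" },
      { type: "extra_usage_spend_limit_created", created_at: "2025-01-01T00:00:00Z", spend_limit_id: "limit_a" },
      { type: "extra_usage_spend_limit_created", created_at: "2025-01-02T00:00:00Z", spend_limit_id: "limit_b" },
    ]);
    console.log(remaining.has("limit_a"), remaining.has("limit_b")); // prints "false true"
    ```

    The result only covers limits whose creation appears in the fetched activities, so it should not be treated as a complete inventory.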

  - `ExtraUsageSpendLimitIncreaseRequestApproved object`

    A usage credit spend limit increase request was approved.

    - `type: optional "extra_usage_spend_limit_increase_request_approved"`

      default: extra_usage_spend_limit_increase_request_approved

    - `actor: APIActor or UserActor or UnauthenticatedUserActor or 9 more`

      - `APIActor object`

        - `type: optional "api_actor"`

          default: api_actor

        - `api_key_id: string`

        - `ip_address: string`

        - `user_agent: string`

      - `UserActor object`

        - `type: optional "user_actor"`

          default: user_actor

        - `email_address: string`

          format: email

        - `ip_address: string`

        - `user_agent: string`

        - `user_id: string`

      - `UnauthenticatedUserActor object`

        - `type: optional "unauthenticated_user_actor"`

          default: unauthenticated_user_actor

        - `ip_address: string`

        - `user_agent: string`

        - `unauthenticated_email_address: optional string or null`

          format: email

      - `AnthropicActor object`

        - `type: optional "anthropic_actor"`

          default: anthropic_actor

        - `email_address: optional string or null`

          format: email

      - `SystemActor object`

        Automated background processing performed by Anthropic systems, acting
        without a user or customer credential.

        - `type: optional "system_actor"`

          default: system_actor

        - `service: optional string or null`

          Name of the automated process that performed the action, when known.

      - `AgentActor object`

        An agent acting under its own identity rather than a user's.

        - `type: optional "agent_actor"`

          default: agent_actor

        - `agent_id: string`

          The agent's ID, such as "cagt_01HX...".

      - `AdminAPIKeyActor object`

        - `type: optional "admin_api_key_actor"`

          default: admin_api_key_actor

        - `admin_api_key_id: string`

        - `ip_address: string`

        - `user_agent: string`

      - `ServiceAccountActor object`

        - `type: optional "service_account_actor"`

          default: service_account_actor

        - `ip_address: string`

        - `service_account_id: string`

        - `user_agent: string`

      - `ScimDirectorySyncActor object`

        - `type: optional "scim_directory_sync_actor"`

          default: scim_directory_sync_actor

        - `directory_id: string`

        - `workos_event_id: string`

        - `idp_connection_type: optional string or null`

      - `FederatedIdentityActor object`

        A federated external workload authenticated via a verified OIDC token.

        Carries the verified issuer, subject, and audience claims from the
        presented JWT.

        - `type: optional "federated_identity_actor"`

          default: federated_identity_actor

        - `issuer: string`

        - `subject: string`

        - `audience: optional array of string`

        - `ip_address: optional string or null`

        - `user_agent: optional string or null`

      - `FederatedActor object`

        An external identity asserted by a trusted provider — a cloud-provider
        gateway or a customer-registered federation issuer — acting without an
        Anthropic-provisioned account or service account.

        - `type: optional "federated_actor"`

          default: federated_actor

        - `provider: Aws or Azure or Gcp or Oidc`

          - `Aws object`

            Asserting party: the AWS account the organization is bound to.

            - `type: optional "aws"`

              default: aws

            - `account_id: string`

            - `signed_principal: string`

              The AWS-signed ARN of the IAM principal that requested the token.

          - `Azure object`

            Asserting party: the Azure subscription the organization is bound to.

            - `type: optional "azure"`

              default: azure

            - `subscription_id: string`

          - `Gcp object`

            Asserting party: the GCP project the organization is bound to.

            - `type: optional "gcp"`

              default: gcp

            - `project_number: string`

          - `Oidc object`

            Asserting party: a customer-registered OIDC federation issuer.

            - `type: optional "oidc"`

              default: oidc

            - `issuer: optional string or null`

              The federation issuer's URL. Null when the presented credential failed verification.

        - `ip_address: optional string or null`

        - `subject: optional string or null`

          The provider's verified identifier for the caller; its form depends on the provider.

        - `user_agent: optional string or null`

      - `AttestedDeviceActor object`

        An attested mobile device authenticated via Apple App Attest.

        - `type: optional "attested_device_actor"`

          default: attested_device_actor

        - `external_client_id: string`

        - `kid_hash: string`

        - `ip_address: optional string or null`

        - `user_agent: optional string or null`

    - `id: optional string`

      Unique identifier for the activity, e.g. `activity_abcd1234`.

    - `amount: optional number or null`

      The approved spend limit amount in minor units (e.g. cents).

    - `created_at: optional string`

      When this activity occurred.

      format: date-time

    - `organization_id: optional string or null`

      ID of the organization this activity is associated with.

    - `organization_uuid: optional string or null`

      Organization UUID where the activity occurred. Null when the activity is not tied to an organization (for example, login and logout events or calls to the Compliance API).

    - `requester_user_id: optional string or null`

      Tagged ID of the member who requested the increase, e.g. "user_01HX...".

    - `spend_limit_id: optional string or null`

      Tagged ID of the member's spend limit that the approval created or updated.

    - `spend_limit_increase_request_id: optional string or null`

      Tagged ID of the spend limit increase request that was approved.
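
    An approval carries both the requesting member and the spend limit it created or updated, so approvals can be used to map limits to members. A minimal sketch, assuming the requester is the member the limit applies to; the helper name `membersBySpendLimit` and the sample IDs are hypothetical.

    ```typescript
    interface ApprovalActivity {
      type?: string;
      requester_user_id?: string | null;
      spend_limit_id?: string | null;
    }

    // Hypothetical helper: spend_limit_id -> requester_user_id.
    // Assumption: the requester is the member the limit applies to.
    function membersBySpendLimit(activities: ApprovalActivity[]): Map<string, string> {
      const members = new Map<string, string>();
      for (const a of activities) {
        if (a.type !== "extra_usage_spend_limit_increase_request_approved") {
          continue;
        }
        // Both fields are nullable, so record only complete pairs.
        if (a.spend_limit_id != null && a.requester_user_id != null) {
          members.set(a.spend_limit_id, a.requester_user_id);
        }
      }
      return members;
    }

    // Hypothetical sample IDs.
    const memberLookup = membersBySpendLimit([
      {
        type: "extra_usage_spend_limit_increase_request_approved",
        requester_user_id: "user_a",
        spend_limit_id: "limit_a",
      },
    ]);
    console.log(memberLookup.get("limit_a")); // prints "user_a"
    ```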

  - `ExtraUsageSpendLimitIncreaseRequestDenied object`

    A usage credit spend limit increase request was denied.

    - `type: optional "extra_usage_spend_limit_increase_request_denied"`

      default: extra_usage_spend_limit_increase_request_denied

    - `actor: APIActor or UserActor or UnauthenticatedUserActor or 9 more`

      - `APIActor object`

        - `type: optional "api_actor"`

          default: api_actor

        - `api_key_id: string`

        - `ip_address: string`

        - `user_agent: string`

      - `UserActor object`

        - `type: optional "user_actor"`

          default: user_actor

        - `email_address: string`

          format: email

        - `ip_address: string`

        - `user_agent: string`

        - `user_id: string`

      - `UnauthenticatedUserActor object`

        - `type: optional "unauthenticated_user_actor"`

          default: unauthenticated_user_actor

        - `ip_address: string`

        - `user_agent: string`

        - `unauthenticated_email_address: optional string or null`

          format: email

      - `AnthropicActor object`

        - `type: optional "anthropic_actor"`

          default: anthropic_actor

        - `email_address: optional string or null`

          format: email

      - `SystemActor object`

        Automated background processing performed by Anthropic systems, acting
        without a user or customer credential.

        - `type: optional "system_actor"`

          default: system_actor

        - `service: optional string or null`

          Name of the automated process that performed the action, when known.

      - `AgentActor object`

        An agent acting under its own identity rather than a user's.

        - `type: optional "agent_actor"`

          default: agent_actor

        - `agent_id: string`

          The agent's ID, such as "cagt_01HX...".

      - `AdminAPIKeyActor object`

        - `type: optional "admin_api_key_actor"`

          default: admin_api_key_actor

        - `admin_api_key_id: string`

        - `ip_address: string`

        - `user_agent: string`

      - `ServiceAccountActor object`

        - `type: optional "service_account_actor"`

          default: service_account_actor

        - `ip_address: string`

        - `service_account_id: string`

        - `user_agent: string`

      - `ScimDirectorySyncActor object`

        - `type: optional "scim_directory_sync_actor"`

          default: scim_directory_sync_actor

        - `directory_id: string`

        - `workos_event_id: string`

        - `idp_connection_type: optional string or null`

      - `FederatedIdentityActor object`

        A federated external workload authenticated via a verified OIDC token.

        Carries the verified issuer, subject, and audience claims from the
        presented JWT.

        - `type: optional "federated_identity_actor"`

          default: federated_identity_actor

        - `issuer: string`

        - `subject: string`

        - `audience: optional array of string`

        - `ip_address: optional string or null`

        - `user_agent: optional string or null`

      - `FederatedActor object`

        An external identity asserted by a trusted provider — a cloud-provider
        gateway or a customer-registered federation issuer — acting without an
        Anthropic-provisioned account or service account.

        - `type: optional "federated_actor"`

          default: federated_actor

        - `provider: Aws or Azure or Gcp or Oidc`

          - `Aws object`

            Asserting party: the AWS account the organization is bound to.

            - `type: optional "aws"`

              default: aws

            - `account_id: string`

            - `signed_principal: string`

              The AWS-signed ARN of the IAM principal that requested the token.

          - `Azure object`

            Asserting party: the Azure subscription the organization is bound to.

            - `type: optional "azure"`

              default: azure

            - `subscription_id: string`

          - `Gcp object`

            Asserting party: the GCP project the organization is bound to.

            - `type: optional "gcp"`

              default: gcp

            - `project_number: string`

          - `Oidc object`

            Asserting party: a customer-registered OIDC federation issuer.

            - `type: optional "oidc"`

              default: oidc

            - `issuer: optional string or null`

              The federation issuer's URL. Null when the presented credential failed verification.

        - `ip_address: optional string or null`

        - `subject: optional string or null`

          The provider's verified identifier for the caller; its form depends on the provider.

        - `user_agent: optional string or null`

      - `AttestedDeviceActor object`

        An attested mobile device authenticated via Apple App Attest.

        - `type: optional "attested_device_actor"`

          default: attested_device_actor

        - `external_client_id: string`

        - `kid_hash: string`

        - `ip_address: optional string or null`

        - `user_agent: optional string or null`

    - `id: optional string`

      Unique identifier for the activity, e.g. `activity_abcd1234`.

    - `created_at: optional string`

      When this activity occurred.

      format: date-time

    - `organization_id: optional string or null`

      ID of the organization this activity is associated with.

    - `organization_uuid: optional string or null`

      Organization UUID where the activity occurred. Null when the activity is not tied to an organization (for example, login and logout events or calls to the Compliance API).

    - `requester_user_id: optional string or null`

      Tagged ID of the member who requested the increase, e.g. "user_01HX...".

    - `spend_limit_increase_request_id: optional string or null`

      Tagged ID of the spend limit increase request that was denied.
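
The `provider` union on a federated actor names its asserting party in a different field for each variant. A minimal sketch of reducing it to one label follows, assuming the activity JSON has been parsed into a `dict`. The helper `asserting_party`, the label format, and the fallback that infers a missing `type` from the variant's required field are illustrative assumptions, not part of the API.

```python
# Required field that identifies each cloud variant. Oidc has no required field.
PARTY_FIELD = {
    "aws": "account_id",
    "azure": "subscription_id",
    "gcp": "project_number",
}


def asserting_party(provider: dict) -> str:
    """Hypothetical helper: label the party that asserted a federated identity."""
    kind = provider.get("type")
    if kind is None:
        # Assumption: when the optional `type` is missing, infer the variant
        # from its required field, and fall back to Oidc if none is present.
        kind = next((k for k, f in PARTY_FIELD.items() if f in provider), "oidc")
    if kind in PARTY_FIELD:
        return f"{kind}:{provider[PARTY_FIELD[kind]]}"
    if kind == "oidc":
        # `issuer` is null when the presented credential failed verification.
        issuer = provider.get("issuer")
        return f"oidc:{issuer}" if issuer else "oidc:no-issuer"
    return "unknown"  # a provider type this sketch does not cover


# Placeholder value, not a real GCP project.
print(asserting_party({"type": "gcp", "project_number": "123456789"}))  # gcp:123456789
```
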

  - `ExtraUsageSpendLimitUpdated object`

    A usage credit spend limit was updated.

    - `type: optional "extra_usage_spend_limit_updated"`

      default: extra_usage_spend_limit_updated

    - `actor: APIActor or UserActor or UnauthenticatedUserActor or 9 more`

      - `APIActor object`

        - `type: optional "api_actor"`

          default: api_actor

        - `api_key_id: string`

        - `ip_address: string`

        - `user_agent: string`

      - `UserActor object`

        - `type: optional "user_actor"`

          default: user_actor

        - `email_address: string`

          format: email

        - `ip_address: string`

        - `user_agent: string`

        - `user_id: string`

      - `UnauthenticatedUserActor object`

        - `type: optional "unauthenticated_user_actor"`

          default: unauthenticated_user_actor

        - `ip_address: string`

        - `user_agent: string`

        - `unauthenticated_email_address: optional string or null`

          format: email

      - `AnthropicActor object`

        - `type: optional "anthropic_actor"`

          default: anthropic_actor

        - `email_address: optional string or null`

          format: email

      - `SystemActor object`

        Automated background processing performed by Anthropic systems, acting
        without a user or customer credential.

        - `type: optional "system_actor"`

          default: system_actor

        - `service: optional string or null`

          Name of the automated process that performed the action, when known.

      - `AgentActor object`

        An agent acting under its own identity rather than a user's.

        - `type: optional "agent_actor"`

          default: agent_actor

        - `agent_id: string`

          The agent's ID, such as "cagt_01HX...".

      - `AdminAPIKeyActor object`

        - `type: optional "admin_api_key_actor"`

          default: admin_api_key_actor

        - `admin_api_key_id: string`

        - `ip_address: string`

        - `user_agent: string`

      - `ServiceAccountActor object`

        - `type: optional "service_account_actor"`

          default: service_account_actor

        - `ip_address: string`

        - `service_account_id: string`

        - `user_agent: string`

      - `ScimDirectorySyncActor object`

        - `type: optional "scim_directory_sync_actor"`

          default: scim_directory_sync_actor

        - `directory_id: string`

        - `workos_event_id: string`

        - `idp_connection_type: optional string or null`

      - `FederatedIdentityActor object`

        A federated external workload authenticated via a verified OIDC token.

        Carries the verified issuer, subject, and audience claims from the
        presented JWT.

        - `type: optional "federated_identity_actor"`

          default: federated_identity_actor

        - `issuer: string`

        - `subject: string`

        - `audience: optional array of string`

        - `ip_address: optional string or null`

        - `user_agent: optional string or null`

      - `FederatedActor object`

        An external identity asserted by a trusted provider (a cloud-provider
        gateway or a customer-registered federation issuer) that acts without an
        Anthropic-provisioned account or service account.

        - `type: optional "federated_actor"`

          default: federated_actor

        - `provider: Aws or Azure or Gcp or Oidc`

          - `Aws object`

            Asserting party: the AWS account the organization is bound to.

            - `type: optional "aws"`

              default: aws

            - `account_id: string`

            - `signed_principal: string`

              The AWS-signed ARN of the IAM principal that requested the token.

          - `Azure object`

            Asserting party: the Azure subscription the organization is bound to.

            - `type: optional "azure"`

              default: azure

            - `subscription_id: string`

          - `Gcp object`

            Asserting party: the GCP project the organization is bound to.

            - `type: optional "gcp"`

              default: gcp

            - `project_number: string`

          - `Oidc object`

            Asserting party: a customer-registered OIDC federation issuer.

            - `type: optional "oidc"`

              default: oidc

            - `issuer: optional string or null`

              The federation issuer's URL. Null when the presented credential failed verification.

        - `ip_address: optional string or null`

        - `subject: optional string or null`

          The provider's verified identifier for the caller; its form depends on the provider.

        - `user_agent: optional string or null`

      - `AttestedDeviceActor object`

        An attested mobile device authenticated via Apple App Attest.

        - `type: optional "attested_device_actor"`

          default: attested_device_actor

        - `external_client_id: string`

        - `kid_hash: string`

        - `ip_address: optional string or null`

        - `user_agent: optional string or null`

    - `id: optional string`

      Unique identifier for the activity, e.g. "activity_abcd1234".

    - `amount: optional number or null`

      The new monthly credit limit amount in minor units (e.g. cents).

    - `created_at: optional string`

      When this activity occurred.

      format: date-time

    - `is_enabled: optional boolean or null`

      Whether the spend limit is enabled.

    - `limit_type: optional string or null`

      The type of spend limit updated (e.g. `organization`, `seat_tier`, `member`, `service`, `group`).

    - `organization_id: optional string or null`

      ID of the organization this activity is associated with.

    - `organization_uuid: optional string or null`

      UUID of the organization where the activity occurred. Null when the activity is not tied to an organization (for example, login and logout events or calls to the Compliance API).

    - `spend_limit_id: optional string or null`

      Tagged ID of the spend limit.

    - `user_id: optional string or null`

      **Deprecated**

      Tagged ID of the admin who performed the action, not of the target member. Use `spend_limit_id` to look up the target member.
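
Because `amount` is in minor units and `user_id` is deprecated, a consumer might convert the amount itself and read the performer from `actor`. The sketch below does both on a parsed `dict`. The helper names, the choice of identifying field per actor type, and the two-digit minor unit (as for cents) are assumptions; the schema does not state the currency.

```python
from decimal import Decimal

# Assumption: one identifying field chosen per actor type from the schema.
ACTOR_ID_FIELD = {
    "api_actor": "api_key_id",
    "user_actor": "user_id",
    "unauthenticated_user_actor": "unauthenticated_email_address",
    "anthropic_actor": "email_address",
    "system_actor": "service",
    "agent_actor": "agent_id",
    "admin_api_key_actor": "admin_api_key_id",
    "service_account_actor": "service_account_id",
    "scim_directory_sync_actor": "directory_id",
    "federated_identity_actor": "subject",
    "federated_actor": "subject",
    "attested_device_actor": "external_client_id",
}


def actor_label(actor: dict) -> str:
    """Hypothetical helper: "type:id", or just the type when no ID is available."""
    kind = actor.get("type", "unknown")
    field = ACTOR_ID_FIELD.get(kind)
    value = actor.get(field) if field else None
    return f"{kind}:{value}" if value else kind


def summarize_limit_update(activity: dict, minor_digits: int = 2) -> str:
    """Hypothetical helper. Assumption: two minor-unit digits by default."""
    amount = activity.get("amount")
    if amount is None:
        limit = "unspecified"
    else:
        # Shift the decimal point with Decimal to avoid float rounding.
        major = Decimal(str(amount)).scaleb(-minor_digits)
        limit = f"{major:.{minor_digits}f}"
    limit_type = activity.get("limit_type") or "unknown"
    return f"{actor_label(activity['actor'])} set {limit_type} limit to {limit}"


# Placeholder data with only the fields this sketch reads.
event = {
    "actor": {"type": "user_actor", "user_id": "user_example"},
    "amount": 50000,
    "limit_type": "member",
}
print(summarize_limit_update(event))  # user_actor:user_example set member limit to 500.00
```
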

  - `ClaudeFileDeleted object`

    A file was deleted.

    - `type: optional "claude_file_deleted"`

      default: claude_file_deleted

    - `actor: APIActor or UserActor or UnauthenticatedUserActor or 9 more`

      - `APIActor object`

        - `type: optional "api_actor"`

          default: api_actor

        - `api_key_id: string`

        - `ip_address: string`

        - `user_agent: string`

      - `UserActor object`

        - `type: optional "user_actor"`

          default: user_actor

        - `email_address: string`

          format: email

        - `ip_address: string`

        - `user_agent: string`

        - `user_id: string`

      - `UnauthenticatedUserActor object`

        - `type: optional "unauthenticated_user_actor"`

          default: unauthenticated_user_actor

        - `ip_address: string`

        - `user_agent: string`

        - `unauthenticated_email_address: optional string or null`

          format: email

      - `AnthropicActor object`

        - `type: optional "anthropic_actor"`

          default: anthropic_actor

        - `email_address: optional string or null`

          format: email

      - `SystemActor object`

        Automated background processing performed by Anthropic systems, acting
        without a user or customer credential.

        - `type: optional "system_actor"`

          default: system_actor

        - `service: optional string or null`

          Name of the automated process that performed the action, when known.

      - `AgentActor object`

        An agent acting under its own identity rather than a user's.

        - `type: optional "agent_actor"`

          default: agent_actor

        - `agent_id: string`

          The agent's ID, such as "cagt_01HX...".

      - `AdminAPIKeyActor object`

        - `type: optional "admin_api_key_actor"`

          default: admin_api_key_actor

        - `admin_api_key_id: string`

        - `ip_address: string`

        - `user_agent: string`

      - `ServiceAccountActor object`

        - `type: optional "service_account_actor"`

          default: service_account_actor

        - `ip_address: string`

        - `service_account_id: string`

        - `user_agent: string`

      - `ScimDirectorySyncActor object`

        - `type: optional "scim_directory_sync_actor"`

          default: scim_directory_sync_actor

        - `directory_id: string`

        - `workos_event_id: string`

        - `idp_connection_type: optional string or null`

      - `FederatedIdentityActor object`

        A federated external workload authenticated via a verified OIDC token.

        Carries the verified issuer, subject, and audience claims from the
        presented JWT.

        - `type: optional "federated_identity_actor"`

          default: federated_identity_actor

        - `issuer: string`

        - `subject: string`

        - `audience: optional array of string`

        - `ip_address: optional string or null`

        - `user_agent: optional string or null`

      - `FederatedActor object`

        An external identity asserted by a trusted provider (a cloud-provider
        gateway or a customer-registered federation issuer) that acts without an
        Anthropic-provisioned account or service account.

        - `type: optional "federated_actor"`

          default: federated_actor

        - `provider: Aws or Azure or Gcp or Oidc`

          - `Aws object`

            Asserting party: the AWS account the organization is bound to.

            - `type: optional "aws"`

              default: aws

            - `account_id: string`

            - `signed_principal: string`

              The AWS-signed ARN of the IAM principal that requested the token.

          - `Azure object`

            Asserting party: the Azure subscription the organization is bound to.

            - `type: optional "azure"`

              default: azure

            - `subscription_id: string`

          - `Gcp object`

            Asserting party: the GCP project the organization is bound to.

            - `type: optional "gcp"`

              default: gcp

            - `project_number: string`

          - `Oidc object`

            Asserting party: a customer-registered OIDC federation issuer.

            - `type: optional "oidc"`

              default: oidc

            - `issuer: optional string or null`

              The federation issuer's URL. Null when the presented credential failed verification.

        - `ip_address: optional string or null`

        - `subject: optional string or null`

          The provider's verified identifier for the caller; its form depends on the provider.

        - `user_agent: optional string or null`

      - `AttestedDeviceActor object`

        An attested mobile device authenticated via Apple App Attest.

        - `type: optional "attested_device_actor"`

          default: attested_device_actor

        - `external_client_id: string`

        - `kid_hash: string`

        - `ip_address: optional string or null`

        - `user_agent: optional string or null`

    - `claude_file_id: string`

      Tagged ID of the file that was deleted, e.g. "claude_file_01HX...".

    - `id: optional string`

      Unique identifier for the activity, e.g. "activity_abcd1234".

    - `created_at: optional string`

      When this activity occurred.

      format: date-time

    - `organization_id: optional string or null`

      ID of the organization this activity is associated with.

    - `organization_uuid: optional string or null`

      UUID of the organization where the activity occurred. Null when the activity is not tied to an organization (for example, login and logout events or calls to the Compliance API).

    - `filename: optional string or null`

      **Deprecated**

      No longer populated. The name can't be looked up once the file is deleted.
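
Since the name of a deleted file cannot be looked up afterwards, one option is to store names while files still exist and join on `claude_file_id` later. A minimal sketch of that join follows; `name_cache` (a store you populate yourself) and `deleted_file_names` are hypothetical names, and the IDs are placeholders.

```python
from typing import Optional


def deleted_file_names(
    activities: list, name_cache: dict
) -> dict:
    """Hypothetical helper: map each deleted file ID to its cached name, or None."""
    names = {}
    for activity in activities:
        if activity.get("type") != "claude_file_deleted":
            continue  # ignore other activity types
        file_id = activity["claude_file_id"]
        # Assumption: `name_cache` was filled before the file was deleted.
        cached: Optional[str] = name_cache.get(file_id)
        names[file_id] = cached
    return names


feed = [
    {"type": "claude_file_uploaded", "claude_file_id": "file_a"},
    {"type": "claude_file_deleted", "claude_file_id": "file_a"},
    {"type": "claude_file_deleted", "claude_file_id": "file_b"},
]
print(deleted_file_names(feed, {"file_a": "report.pdf"}))
# {'file_a': 'report.pdf', 'file_b': None}
```
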

  - `ClaudeFileUploaded object`

    A file was uploaded.

    - `type: optional "claude_file_uploaded"`

      default: claude_file_uploaded

    - `actor: APIActor or UserActor or UnauthenticatedUserActor or 9 more`

      - `APIActor object`

        - `type: optional "api_actor"`

          default: api_actor

        - `api_key_id: string`

        - `ip_address: string`

        - `user_agent: string`

      - `UserActor object`

        - `type: optional "user_actor"`

          default: user_actor

        - `email_address: string`

          format: email

        - `ip_address: string`

        - `user_agent: string`

        - `user_id: string`

      - `UnauthenticatedUserActor object`

        - `type: optional "unauthenticated_user_actor"`

          default: unauthenticated_user_actor

        - `ip_address: string`

        - `user_agent: string`

        - `unauthenticated_email_address: optional string or null`

          format: email

      - `AnthropicActor object`

        - `type: optional "anthropic_actor"`

          default: anthropic_actor

        - `email_address: optional string or null`

          format: email

      - `SystemActor object`

        Automated background processing performed by Anthropic systems, acting
        without a user or customer credential.

        - `type: optional "system_actor"`

          default: system_actor

        - `service: optional string or null`

          Name of the automated process that performed the action, when known.

      - `AgentActor object`

        An agent acting under its own identity rather than a user's.

        - `type: optional "agent_actor"`

          default: agent_actor

        - `agent_id: string`

          The agent's ID, such as "cagt_01HX...".

      - `AdminAPIKeyActor object`

        - `type: optional "admin_api_key_actor"`

          default: admin_api_key_actor

        - `admin_api_key_id: string`

        - `ip_address: string`

        - `user_agent: string`

      - `ServiceAccountActor object`

        - `type: optional "service_account_actor"`

          default: service_account_actor

        - `ip_address: string`

        - `service_account_id: string`

        - `user_agent: string`

      - `ScimDirectorySyncActor object`

        - `type: optional "scim_directory_sync_actor"`

          default: scim_directory_sync_actor

        - `directory_id: string`

        - `workos_event_id: string`

        - `idp_connection_type: optional string or null`

      - `FederatedIdentityActor object`

        A federated external workload authenticated via a verified OIDC token.

        Carries the verified issuer, subject, and audience claims from the
        presented JWT.

        - `type: optional "federated_identity_actor"`

          default: federated_identity_actor

        - `issuer: string`

        - `subject: string`

        - `audience: optional array of string`

        - `ip_address: optional string or null`

        - `user_agent: optional string or null`

      - `FederatedActor object`

        An external identity asserted by a trusted provider (a cloud-provider
        gateway or a customer-registered federation issuer) that acts without an
        Anthropic-provisioned account or service account.

        - `type: optional "federated_actor"`

          default: federated_actor

        - `provider: Aws or Azure or Gcp or Oidc`

          - `Aws object`

            Asserting party: the AWS account the organization is bound to.

            - `type: optional "aws"`

              default: aws

            - `account_id: string`

            - `signed_principal: string`

              The AWS-signed ARN of the IAM principal that requested the token.

          - `Azure object`

            Asserting party: the Azure subscription the organization is bound to.

            - `type: optional "azure"`

              default: azure

            - `subscription_id: string`

          - `Gcp object`

            Asserting party: the GCP project the organization is bound to.

            - `type: optional "gcp"`

              default: gcp

            - `project_number: string`

          - `Oidc object`

            Asserting party: a customer-registered OIDC federation issuer.

            - `type: optional "oidc"`

              default: oidc

            - `issuer: optional string or null`

              The federation issuer's URL. Null when the presented credential failed verification.

        - `ip_address: optional string or null`

        - `subject: optional string or null`

          The provider's verified identifier for the caller; its form depends on the provider.

        - `user_agent: optional string or null`

      - `AttestedDeviceActor object`

        An attested mobile device authenticated via Apple App Attest.

        - `type: optional "attested_device_actor"`

          default: attested_device_actor

        - `external_client_id: string`

        - `kid_hash: string`

        - `ip_address: optional string or null`

        - `user_agent: optional string or null`

    - `claude_file_id: string`

      Tagged ID of the file that was uploaded, e.g. "claude_file_01HX...".

    - `id: optional string`

      Unique identifier for the activity, e.g. "activity_abcd1234".

    - `claude_chat_id: optional string or null`

      Chat ID, if known at upload time (null for the upload-then-attach flow). To find which chats a file was later attached to, use `GET /v1/compliance/apps/chats/files/{claude_file_id}`.

    - `claude_project_id: optional string or null`

      Project ID, if the file was uploaded to a project.

    - `created_at: optional string`

      When this activity occurred.

      format: date-time

    - `inference_hooks_not_checked_reason: optional "circuit_breaker_tripped" or "failed_open" or "unspecified" or null`

      Why this file was stored without a verdict from the Inference hooks endpoint. Absent when the file was checked, but absence does not prove that a check ran: the field is also absent in shadow mode, when the Inference hooks rollout percentage excluded the file, when no check applies to this upload, and on records created before this field existed.

      - `"circuit_breaker_tripped"`

      - `"failed_open"`

      - `"unspecified"`

    - `organization_id: optional string or null`

      ID of the organization this activity is associated with.

    - `organization_uuid: optional string or null`

      UUID of the organization where the activity occurred. Null when the activity is not tied to an organization (for example, login and logout events or calls to the Compliance API).

    - `purview_sensitivity_labels: optional Found or NotApplicable or Unreadable or NotChecked or null`

      The Microsoft Purview sensitivity labels that the file had when it was uploaded. Null or absent when no answer was recorded, for example because Anthropic had not enabled this field for the organization when the file was uploaded. An absent value does not prove that the field was disabled.

      Only `found` with an empty `labels` array means that the file had no label. `found` alone does not mean that the file had one, so a rule that looks for labeled files must test the entries of `labels`, not only `type`. Treat a `type` that you do not recognize as an unknown answer.

      The values come from unsigned text inside the file, so they are a signal to alert on, not proof of how the file is classified. They are not encrypted with the organization's customer-managed key, if it has one.

      - `Found object`

        The file's labels were read. If `labels` is empty, every place where a file of this type can store a label was read, and the file has no label other than ones marked disabled or removed.

        - `type: optional "found"`

          default: found

        - `labels: optional array of object`

          The labels that the file applies, in no particular order: at most 16, and no two with the same `label_id` and `entra_tenant_id`. A non-empty list may be incomplete: other labels can exist if part of the file could not be read, the file names more than 16, or an ID in it is not a GUID.

          - `label_id: string`

            ID of the label in Microsoft Purview, a lowercase GUID.

          - `entra_tenant_id: optional string or null`

            Directory (tenant) ID of the Microsoft Entra tenant that the label belongs to, a lowercase GUID. Null or absent when the file does not name exactly one tenant for the label, or names something that is not a GUID.

          - `has_protection: optional boolean or null`

            Whether the file says that the label encrypts it. Null or absent when the file does not say.

          - `label_name: optional string or null`

            The name that the file gives the label, at most 256 characters. Returned only in file metadata and on the files of chat messages, not in the Activity Feed. It can differ from the label's display name in Microsoft Purview, so use `label_id` to look that up. Null or absent when no name was recorded, for example because the file stores no usable name or was uploaded before Anthropic began recording names.

          - `set_at: optional string or null`

            When the file says the label was applied, in UTC and whole seconds. Null or absent when it gives no time that can be read.

            format: date-time

      - `NotApplicable object`

        Labels are not read from files of this type, whether or not such a file could hold one.

        - `type: optional "not_applicable"`

          default: not_applicable

      - `Unreadable object`

        No label could be read because of the file itself, for example because it is damaged or in an older Office format such as .doc.

        - `type: optional "unreadable"`

          default: unreadable

      - `NotChecked object`

        The read was not attempted or not completed for a reason unrelated to the file's content, such as a timeout.

        - `type: optional "not_checked"`

          default: not_checked

    - `filename: optional string or null`

      **Deprecated**

      No longer populated. The feed carries the file's ID (`claude_file_id`); resolve the name via the Compliance API.
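
The rules for `purview_sensitivity_labels` and `inference_hooks_not_checked_reason` are easy to misread, so here is a minimal sketch of applying them to a parsed upload activity. The helpers `label_status` and `upload_alerts`, the status and alert strings, and the watch list of label IDs are hypothetical. Treating `found` with a missing `labels` field as unknown is also an assumption.

```python
def label_status(activity: dict) -> str:
    """Hypothetical helper: return "labeled", "unlabeled", or "unknown"."""
    answer = activity.get("purview_sensitivity_labels")
    if answer is None or answer.get("type") != "found":
        # Covers null or absent, not_applicable, unreadable, not_checked,
        # and any type this code does not recognize.
        return "unknown"
    labels = answer.get("labels")
    if labels is None:
        return "unknown"  # assumption: a missing list is not an empty list
    return "labeled" if labels else "unlabeled"


def upload_alerts(activity: dict, watched_label_ids: set) -> list:
    """Hypothetical helper: collect alert strings for one upload activity."""
    alerts = []
    if label_status(activity) == "labeled":
        for label in activity["purview_sensitivity_labels"]["labels"]:
            # Match on `label_id`, since `label_name` is not returned in the feed.
            if label["label_id"] in watched_label_ids:
                alerts.append(f"watched_label:{label['label_id']}")
    reason = activity.get("inference_hooks_not_checked_reason")
    if reason is not None:
        # A present reason means no verdict; an absent one proves nothing.
        alerts.append(f"no_hook_verdict:{reason}")
    return alerts


WATCHED = "00000000-0000-0000-0000-000000000001"  # placeholder GUID
upload = {
    "purview_sensitivity_labels": {"type": "found", "labels": [{"label_id": WATCHED}]},
    "inference_hooks_not_checked_reason": "failed_open",
}
print(upload_alerts(upload, {WATCHED}))
```

An empty alert list here means only that no signal was found, because the label list can be incomplete and its values are unsigned.
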

  - `GheConfigurationCreated object`

    An admin created a GitHub Enterprise (GHE) configuration.

    - `type: optional "ghe_configuration_created"`

      default: ghe_configuration_created

    - `actor: APIActor or UserActor or UnauthenticatedUserActor or 9 more`

      - `APIActor object`

        - `type: optional "api_actor"`

          default: api_actor

        - `api_key_id: string`

        - `ip_address: string`

        - `user_agent: string`

      - `UserActor object`

        - `type: optional "user_actor"`

          default: user_actor

        - `email_address: string`

          format: email

        - `ip_address: string`

        - `user_agent: string`

        - `user_id: string`

      - `UnauthenticatedUserActor object`

        - `type: optional "unauthenticated_user_actor"`

          default: unauthenticated_user_actor

        - `ip_address: string`

        - `user_agent: string`

        - `unauthenticated_email_address: optional string or null`

          format: email

      - `AnthropicActor object`

        - `type: optional "anthropic_actor"`

          default: anthropic_actor

        - `email_address: optional string or null`

          format: email

      - `SystemActor object`

        Automated background processing performed by Anthropic systems, acting
        without a user or customer credential.

        - `type: optional "system_actor"`

          default: system_actor

        - `service: optional string or null`

          Name of the automated process that performed the action, when known.

      - `AgentActor object`

        An agent acting under its own identity rather than a user's.

        - `type: optional "agent_actor"`

          default: agent_actor

        - `agent_id: string`

          The agent's ID, such as "cagt_01HX...".

      - `AdminAPIKeyActor object`

        - `type: optional "admin_api_key_actor"`

          default: admin_api_key_actor

        - `admin_api_key_id: string`

        - `ip_address: string`

        - `user_agent: string`

      - `ServiceAccountActor object`

        - `type: optional "service_account_actor"`

          default: service_account_actor

        - `ip_address: string`

        - `service_account_id: string`

        - `user_agent: string`

      - `ScimDirectorySyncActor object`

        - `type: optional "scim_directory_sync_actor"`

          default: scim_directory_sync_actor

        - `directory_id: string`

        - `workos_event_id: string`

        - `idp_connection_type: optional string or null`

      - `FederatedIdentityActor object`

        A federated external workload authenticated via a verified OIDC token.

        Carries the verified issuer, subject, and audience claims from the
        presented JWT.

        - `type: optional "federated_identity_actor"`

          default: federated_identity_actor

        - `issuer: string`

        - `subject: string`

        - `audience: optional array of string`

        - `ip_address: optional string or null`

        - `user_agent: optional string or null`

      - `FederatedActor object`

        An external identity asserted by a trusted provider (a cloud-provider
        gateway or a customer-registered federation issuer) that acts without an
        Anthropic-provisioned account or service account.

        - `type: optional "federated_actor"`

          default: federated_actor

        - `provider: Aws or Azure or Gcp or Oidc`

          - `Aws object`

            Asserting party: the AWS account the organization is bound to.

            - `type: optional "aws"`

              default: aws

            - `account_id: string`

            - `signed_principal: string`

              The AWS-signed ARN of the IAM principal that requested the token.

          - `Azure object`

            Asserting party: the Azure subscription the organization is bound to.

            - `type: optional "azure"`

              default: azure

            - `subscription_id: string`

          - `Gcp object`

            Asserting party: the GCP project the organization is bound to.

            - `type: optional "gcp"`

              default: gcp

            - `project_number: string`

          - `Oidc object`

            Asserting party: a customer-registered OIDC federation issuer.

            - `type: optional "oidc"`

              default: oidc

            - `issuer: optional string or null`

              The federation issuer's URL. Null when the presented credential failed verification.

        - `ip_address: optional string or null`

        - `subject: optional string or null`

          The provider's verified identifier for the caller; its form depends on the provider.

        - `user_agent: optional string or null`

      - `AttestedDeviceActor object`

        An attested mobile device authenticated via Apple App Attest.

        - `type: optional "attested_device_actor"`

          default: attested_device_actor

        - `external_client_id: string`

        - `kid_hash: string`

        - `ip_address: optional string or null`

        - `user_agent: optional string or null`

    - `ghe_configuration_id: string`

      ID of the GHE configuration.

    - `id: optional string`

      Unique identifier for the activity, e.g. "activity_abcd1234".

    - `created_at: optional string`

      When this activity occurred.

      format: date-time

    - `display_name: optional string or null`

      Display name given to the configuration.

    - `hostname: optional string or null`

      Hostname of the GitHub Enterprise instance.

    - `organization_id: optional string or null`

      ID of the organization this activity is associated with.

    - `organization_uuid: optional string or null`

      UUID of the organization where the activity occurred. Null when the activity is not tied to an organization (for example, login and logout events or calls to the Compliance API).

    - `port: optional number or null`

      Custom port, if not the HTTPS default (443).
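
The `hostname` and `port` fields together describe where the instance lives. A minimal sketch of combining them into a base URL follows, assuming `hostname` is a bare host name with no scheme and that the instance uses HTTPS. The helper `ghe_base_url` and the sample host are hypothetical.

```python
from typing import Optional

HTTPS_DEFAULT_PORT = 443


def ghe_base_url(activity: dict) -> Optional[str]:
    """Hypothetical helper: build a base URL, or None when `hostname` is missing."""
    host = activity.get("hostname")
    if not host:
        return None
    port = activity.get("port")
    # Assumption: HTTPS scheme and a bare host name. Omit the default port.
    if port is None or port == HTTPS_DEFAULT_PORT:
        return f"https://{host}"
    return f"https://{host}:{int(port)}"


print(ghe_base_url({"hostname": "ghe.example.com", "port": 8443}))
# https://ghe.example.com:8443
```
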

  - `GheConfigurationDeleted object`

    An admin deleted a GitHub Enterprise (GHE) configuration.

    - `type: optional "ghe_configuration_deleted"`

      default: ghe_configuration_deleted

    - `actor: APIActor or UserActor or UnauthenticatedUserActor or 9 more`

      - `APIActor object`

        - `type: optional "api_actor"`

          default: api_actor

        - `api_key_id: string`

        - `ip_address: string`

        - `user_agent: string`

      - `UserActor object`

        - `type: optional "user_actor"`

          default: user_actor

        - `email_address: string`

          format: email

        - `ip_address: string`

        - `user_agent: string`

        - `user_id: string`

      - `UnauthenticatedUserActor object`

        - `type: optional "unauthenticated_user_actor"`

          default: unauthenticated_user_actor

        - `ip_address: string`

        - `user_agent: string`

        - `unauthenticated_email_address: optional string or null`

          format: email

      - `AnthropicActor object`

        - `type: optional "anthropic_actor"`

          default: anthropic_actor

        - `email_address: optional string or null`

          format: email

      - `SystemActor object`

        Automated background processing performed by Anthropic systems, acting
        without a user or customer credential.

        - `type: optional "system_actor"`

          default: system_actor

        - `service: optional string or null`

          Name of the automated process that performed the action, when known.

      - `AgentActor object`

        An agent acting under its own identity rather than a user's.

        - `type: optional "agent_actor"`

          default: agent_actor

        - `agent_id: string`

          The agent's ID, such as "cagt_01HX...".

      - `AdminAPIKeyActor object`

        - `type: optional "admin_api_key_actor"`

          default: admin_api_key_actor

        - `admin_api_key_id: string`

        - `ip_address: string`

        - `user_agent: string`

      - `ServiceAccountActor object`

        - `type: optional "service_account_actor"`

          default: service_account_actor

        - `ip_address: string`

        - `service_account_id: string`

        - `user_agent: string`

      - `ScimDirectorySyncActor object`

        - `type: optional "scim_directory_sync_actor"`

          default: scim_directory_sync_actor

        - `directory_id: string`

        - `workos_event_id: string`

        - `idp_connection_type: optional string or null`

      - `FederatedIdentityActor object`

        A federated external workload authenticated via a verified OIDC token.

        Carries the verified issuer, subject, and audience claims from the
        presented JWT.

        - `type: optional "federated_identity_actor"`

          default: federated_identity_actor

        - `issuer: string`

        - `subject: string`

        - `audience: optional array of string`

        - `ip_address: optional string or null`

        - `user_agent: optional string or null`

      - `FederatedActor object`

        An external identity asserted by a trusted provider — a cloud-provider
        gateway or a customer-registered federation issuer — acting without an
        Anthropic-provisioned account or service account.

        - `type: optional "federated_actor"`

          default: federated_actor

        - `provider: Aws or Azure or Gcp or Oidc`

          - `Aws object`

            Asserting party: the AWS account the organization is bound to.

            - `type: optional "aws"`

              default: aws

            - `account_id: string`

            - `signed_principal: string`

              The AWS-signed ARN of the IAM principal that requested the token.

          - `Azure object`

            Asserting party: the Azure subscription the organization is bound to.

            - `type: optional "azure"`

              default: azure

            - `subscription_id: string`

          - `Gcp object`

            Asserting party: the GCP project the organization is bound to.

            - `type: optional "gcp"`

              default: gcp

            - `project_number: string`

          - `Oidc object`

            Asserting party: a customer-registered OIDC federation issuer.

            - `type: optional "oidc"`

              default: oidc

            - `issuer: optional string or null`

              The federation issuer's URL. Null when the presented credential failed verification.

        - `ip_address: optional string or null`

        - `subject: optional string or null`

          The provider's verified identifier for the caller; its form depends on the provider.

        - `user_agent: optional string or null`

      - `AttestedDeviceActor object`

        An attested mobile device authenticated via Apple App Attest.

        - `type: optional "attested_device_actor"`

          default: attested_device_actor

        - `external_client_id: string`

        - `kid_hash: string`

        - `ip_address: optional string or null`

        - `user_agent: optional string or null`

    - `ghe_configuration_id: string`

      ID of the GitHub Enterprise (GHE) configuration.

    - `id: optional string`

      Unique identifier for the activity, e.g. "activity_abcd1234".

    - `created_at: optional string`

      When this activity occurred.

      format: date-time

    - `display_name: optional string or null`

      Display name the configuration had when it was deleted.

    - `hostname: optional string or null`

      Hostname of the GitHub Enterprise instance.

    - `organization_id: optional string or null`

      ID of the organization this activity is associated with.

    - `organization_uuid: optional string or null`

      Organization UUID where the activity occurred. Null when the activity is not tied to an organization (for example, login and logout events or calls to the Compliance API).

    - `port: optional number or null`

      Custom port, if the instance does not use the HTTPS default.
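
    A minimal sketch of combining `hostname` and `port` into an origin for display, assuming the instance is reached over HTTPS and that a missing or null `port` means the HTTPS default. `GheHostFields` and `gheOrigin` are hypothetical names, not part of the API.

    ```typescript
    // Hypothetical subset of the activity: only the two fields used here.
    interface GheHostFields {
      hostname?: string | null;
      port?: number | null;
    }

    // Hypothetical helper. Returns null when the activity carries no hostname.
    function gheOrigin(activity: GheHostFields): string | null {
      if (!activity.hostname) {
        return null;
      }
      // Assumption: no port means the HTTPS default, so it is left out of the URL.
      return activity.port == null
        ? `https://${activity.hostname}`
        : `https://${activity.hostname}:${activity.port}`;
    }
    ```

    The same reading does not carry over to `ghe_configuration_updated`, where `port` is recorded only when it changed.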

  - `GheConfigurationUpdated object`

    An admin updated a GHE configuration. Pairs of previous and new values are recorded only for settings that changed in the update. Secret credentials are never recorded; the activity shows only whether they were replaced.

    - `type: optional "ghe_configuration_updated"`

      default: ghe_configuration_updated

    - `actor: APIActor or UserActor or UnauthenticatedUserActor or 9 more`

      - `APIActor object`

        - `type: optional "api_actor"`

          default: api_actor

        - `api_key_id: string`

        - `ip_address: string`

        - `user_agent: string`

      - `UserActor object`

        - `type: optional "user_actor"`

          default: user_actor

        - `email_address: string`

          format: email

        - `ip_address: string`

        - `user_agent: string`

        - `user_id: string`

      - `UnauthenticatedUserActor object`

        - `type: optional "unauthenticated_user_actor"`

          default: unauthenticated_user_actor

        - `ip_address: string`

        - `user_agent: string`

        - `unauthenticated_email_address: optional string or null`

          format: email

      - `AnthropicActor object`

        - `type: optional "anthropic_actor"`

          default: anthropic_actor

        - `email_address: optional string or null`

          format: email

      - `SystemActor object`

        Automated background processing performed by Anthropic systems, acting
        without a user or customer credential.

        - `type: optional "system_actor"`

          default: system_actor

        - `service: optional string or null`

          Name of the automated process that performed the action, when known.

      - `AgentActor object`

        An agent acting under its own identity rather than a user's.

        - `type: optional "agent_actor"`

          default: agent_actor

        - `agent_id: string`

          The agent's ID, such as "cagt_01HX...".

      - `AdminAPIKeyActor object`

        - `type: optional "admin_api_key_actor"`

          default: admin_api_key_actor

        - `admin_api_key_id: string`

        - `ip_address: string`

        - `user_agent: string`

      - `ServiceAccountActor object`

        - `type: optional "service_account_actor"`

          default: service_account_actor

        - `ip_address: string`

        - `service_account_id: string`

        - `user_agent: string`

      - `ScimDirectorySyncActor object`

        - `type: optional "scim_directory_sync_actor"`

          default: scim_directory_sync_actor

        - `directory_id: string`

        - `workos_event_id: string`

        - `idp_connection_type: optional string or null`

      - `FederatedIdentityActor object`

        A federated external workload authenticated via a verified OIDC token.

        Carries the verified issuer, subject, and audience claims from the
        presented JWT.

        - `type: optional "federated_identity_actor"`

          default: federated_identity_actor

        - `issuer: string`

        - `subject: string`

        - `audience: optional array of string`

        - `ip_address: optional string or null`

        - `user_agent: optional string or null`

      - `FederatedActor object`

        An external identity asserted by a trusted provider — a cloud-provider
        gateway or a customer-registered federation issuer — acting without an
        Anthropic-provisioned account or service account.

        - `type: optional "federated_actor"`

          default: federated_actor

        - `provider: Aws or Azure or Gcp or Oidc`

          - `Aws object`

            Asserting party: the AWS account the organization is bound to.

            - `type: optional "aws"`

              default: aws

            - `account_id: string`

            - `signed_principal: string`

              The AWS-signed ARN of the IAM principal that requested the token.

          - `Azure object`

            Asserting party: the Azure subscription the organization is bound to.

            - `type: optional "azure"`

              default: azure

            - `subscription_id: string`

          - `Gcp object`

            Asserting party: the GCP project the organization is bound to.

            - `type: optional "gcp"`

              default: gcp

            - `project_number: string`

          - `Oidc object`

            Asserting party: a customer-registered OIDC federation issuer.

            - `type: optional "oidc"`

              default: oidc

            - `issuer: optional string or null`

              The federation issuer's URL. Null when the presented credential failed verification.

        - `ip_address: optional string or null`

        - `subject: optional string or null`

          The provider's verified identifier for the caller; its form depends on the provider.

        - `user_agent: optional string or null`

      - `AttestedDeviceActor object`

        An attested mobile device authenticated via Apple App Attest.

        - `type: optional "attested_device_actor"`

          default: attested_device_actor

        - `external_client_id: string`

        - `kid_hash: string`

        - `ip_address: optional string or null`

        - `user_agent: optional string or null`
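
      The actor variants above can be told apart by their `type` value. One way to turn any of them into a single audit-log label is sketched here. The schema marks `type` optional with a default, so the sketch falls back to a generic label when it is missing. The types keep only the fields used, and `describeActor`, `describeProvider`, and the label formats are hypothetical.

      ```typescript
      // Trimmed, hypothetical types. `type` is optional, as in the schema.
      type Provider =
        | { type?: "aws"; account_id: string; signed_principal: string }
        | { type?: "azure"; subscription_id: string }
        | { type?: "gcp"; project_number: string }
        | { type?: "oidc"; issuer?: string | null };

      type Actor =
        | { type?: "api_actor"; api_key_id: string }
        | { type?: "user_actor"; user_id: string; email_address: string }
        | { type?: "unauthenticated_user_actor"; ip_address: string; unauthenticated_email_address?: string | null }
        | { type?: "anthropic_actor"; email_address?: string | null }
        | { type?: "system_actor"; service?: string | null }
        | { type?: "agent_actor"; agent_id: string }
        | { type?: "admin_api_key_actor"; admin_api_key_id: string }
        | { type?: "service_account_actor"; service_account_id: string }
        | { type?: "scim_directory_sync_actor"; directory_id: string }
        | { type?: "federated_identity_actor"; issuer: string; subject: string }
        | { type?: "federated_actor"; provider: Provider; subject?: string | null }
        | { type?: "attested_device_actor"; external_client_id: string };

      // Names the party that asserted a federated identity.
      function describeProvider(p: Provider): string {
        switch (p.type) {
          case "aws":
            return `aws:${p.account_id}`;
          case "azure":
            return `azure:${p.subscription_id}`;
          case "gcp":
            return `gcp:${p.project_number}`;
          case "oidc":
            // A null issuer means the presented credential failed verification.
            if (p.issuer === null) return "oidc:unverified";
            return `oidc:${p.issuer ?? "(no issuer)"}`;
          default:
            // Fallback for a missing or unrecognized `type` at runtime.
            return "unknown provider";
        }
      }

      // Picks one identifying field for each actor variant.
      function describeActor(a: Actor): string {
        switch (a.type) {
          case "api_actor":
            return `API key ${a.api_key_id}`;
          case "user_actor":
            return `user ${a.email_address}`;
          case "unauthenticated_user_actor":
            return `unauthenticated ${a.unauthenticated_email_address ?? a.ip_address}`;
          case "anthropic_actor":
            return `Anthropic ${a.email_address ?? "(no email)"}`;
          case "system_actor":
            return `system ${a.service ?? "(unknown service)"}`;
          case "agent_actor":
            return `agent ${a.agent_id}`;
          case "admin_api_key_actor":
            return `admin API key ${a.admin_api_key_id}`;
          case "service_account_actor":
            return `service account ${a.service_account_id}`;
          case "scim_directory_sync_actor":
            return `SCIM directory ${a.directory_id}`;
          case "federated_identity_actor":
            return `${a.subject} via ${a.issuer}`;
          case "federated_actor":
            return `${a.subject ?? "(no subject)"} via ${describeProvider(a.provider)}`;
          case "attested_device_actor":
            return `device ${a.external_client_id}`;
          default:
            // Fallback for a missing or unrecognized `type` at runtime.
            return "unknown actor";
        }
      }
      ```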

    - `ghe_configuration_id: string`

      ID of the GHE configuration.

    - `id: optional string`

      Unique identifier for the activity, e.g. "activity_abcd1234".

    - `created_at: optional string`

      When this activity occurred.

      format: date-time

    - `custom_ca_certificate_updated: optional boolean or null`

      Whether the custom CA certificate was replaced in this update.

    - `display_name: optional string or null`

      New display name, if it changed.

    - `github_app_client_id: optional string or null`

      New GitHub App client ID, if it changed.

    - `github_app_client_secret_updated: optional boolean or null`

      Whether the GitHub App client secret was replaced in this update.

    - `github_app_id: optional number or null`

      New GitHub App ID, if it changed.

    - `github_app_private_key_updated: optional boolean or null`

      Whether the GitHub App private key was replaced in this update.

    - `hostname: optional string or null`

      Hostname of the GitHub Enterprise instance (immutable; included for context).

    - `is_active: optional boolean or null`

      New active state, if it changed.

    - `organization_id: optional string or null`

      ID of the organization this activity is associated with.

    - `organization_uuid: optional string or null`

      Organization UUID where the activity occurred. Null when the activity is not tied to an organization (for example, login and logout events or calls to the Compliance API).

    - `port: optional number or null`

      New port, if it changed.

    - `previous_display_name: optional string or null`

      Display name before this update, if it changed.

    - `previous_github_app_client_id: optional string or null`

      GitHub App client ID before this update, if it changed.

    - `previous_github_app_id: optional number or null`

      GitHub App ID before this update, if it changed.

    - `previous_is_active: optional boolean or null`

      Active state before this update, if it changed.

    - `previous_port: optional number or null`

      Port before this update, if it changed.

    - `read_replica_hostnames_updated: optional boolean or null`

      Whether the read replica hostnames were replaced in this update.

    - `webhook_secret_updated: optional boolean or null`

      Whether the webhook secret was replaced in this update.
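
    The fields above fall into two groups: `previous_*`/new value pairs, and `*_updated` flags that report a replacement without its value. A minimal sketch of summarizing both, assuming an unchanged setting has both sides of its pair missing or null. `summarizeGheUpdate` and its return shape are hypothetical.

    ```typescript
    // Settings recorded as a previous/new pair.
    const PAIRED_FIELDS = [
      "display_name",
      "github_app_client_id",
      "github_app_id",
      "is_active",
      "port",
    ];

    // Settings recorded only as a "was replaced" flag.
    const REPLACED_FLAGS = [
      "custom_ca_certificate_updated",
      "github_app_client_secret_updated",
      "github_app_private_key_updated",
      "read_replica_hostnames_updated",
      "webhook_secret_updated",
    ];

    // Hypothetical helper over a parsed `ghe_configuration_updated` activity.
    function summarizeGheUpdate(activity: Record<string, unknown>) {
      const changed = PAIRED_FIELDS.map((field) => ({
        field,
        // `??` maps missing values to null but keeps `false` and `0`.
        from: activity[`previous_${field}`] ?? null,
        to: activity[field] ?? null,
      }))
        // Assumption: unchanged settings are null on both sides, so they drop out.
        .filter((change) => change.from !== change.to);

      const replaced = REPLACED_FLAGS.filter((flag) => activity[flag] === true);
      return { changed, replaced };
    }
    ```

    Comparing both sides, rather than checking only the new value, keeps changes where one side is null. `hostname` is left out because it is immutable.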

  - `GheUserConnected object`

    A user connected to a GHE instance.

    - `type: optional "ghe_user_connected"`

      default: ghe_user_connected

    - `actor: APIActor or UserActor or UnauthenticatedUserActor or 9 more`

      - `APIActor object`

        - `type: optional "api_actor"`

          default: api_actor

        - `api_key_id: string`

        - `ip_address: string`

        - `user_agent: string`

      - `UserActor object`

        - `type: optional "user_actor"`

          default: user_actor

        - `email_address: string`

          format: email

        - `ip_address: string`

        - `user_agent: string`

        - `user_id: string`

      - `UnauthenticatedUserActor object`

        - `type: optional "unauthenticated_user_actor"`

          default: unauthenticated_user_actor

        - `ip_address: string`

        - `user_agent: string`

        - `unauthenticated_email_address: optional string or null`

          format: email

      - `AnthropicActor object`

        - `type: optional "anthropic_actor"`

          default: anthropic_actor

        - `email_address: optional string or null`

          format: email

      - `SystemActor object`

        Automated background processing performed by Anthropic systems, acting
        without a user or customer credential.

        - `type: optional "system_actor"`

          default: system_actor

        - `service: optional string or null`

          Name of the automated process that performed the action, when known.

      - `AgentActor object`

        An agent acting under its own identity rather than a user's.

        - `type: optional "agent_actor"`

          default: agent_actor

        - `agent_id: string`

          The agent's ID, such as "cagt_01HX...".

      - `AdminAPIKeyActor object`

        - `type: optional "admin_api_key_actor"`

          default: admin_api_key_actor

        - `admin_api_key_id: string`

        - `ip_address: string`

        - `user_agent: string`

      - `ServiceAccountActor object`

        - `type: optional "service_account_actor"`

          default: service_account_actor

        - `ip_address: string`

        - `service_account_id: string`

        - `user_agent: string`

      - `ScimDirectorySyncActor object`

        - `type: optional "scim_directory_sync_actor"`

          default: scim_directory_sync_actor

        - `directory_id: string`

        - `workos_event_id: string`

        - `idp_connection_type: optional string or null`

      - `FederatedIdentityActor object`

        A federated external workload authenticated via a verified OIDC token.

        Carries the verified issuer, subject, and audience claims from the
        presented JWT.

        - `type: optional "federated_identity_actor"`

          default: federated_identity_actor

        - `issuer: string`

        - `subject: string`

        - `audience: optional array of string`

        - `ip_address: optional string or null`

        - `user_agent: optional string or null`

      - `FederatedActor object`

        An external identity asserted by a trusted provider — a cloud-provider
        gateway or a customer-registered federation issuer — acting without an
        Anthropic-provisioned account or service account.

        - `type: optional "federated_actor"`

          default: federated_actor

        - `provider: Aws or Azure or Gcp or Oidc`

          - `Aws object`

            Asserting party: the AWS account the organization is bound to.

            - `type: optional "aws"`

              default: aws

            - `account_id: string`

            - `signed_principal: string`

              The AWS-signed ARN of the IAM principal that requested the token.

          - `Azure object`

            Asserting party: the Azure subscription the organization is bound to.

            - `type: optional "azure"`

              default: azure

            - `subscription_id: string`

          - `Gcp object`

            Asserting party: the GCP project the organization is bound to.

            - `type: optional "gcp"`

              default: gcp

            - `project_number: string`

          - `Oidc object`

            Asserting party: a customer-registered OIDC federation issuer.

            - `type: optional "oidc"`

              default: oidc

            - `issuer: optional string or null`

              The federation issuer's URL. Null when the presented credential failed verification.

        - `ip_address: optional string or null`

        - `subject: optional string or null`

          The provider's verified identifier for the caller; its form depends on the provider.

        - `user_agent: optional string or null`

      - `AttestedDeviceActor object`

        An attested mobile device authenticated via Apple App Attest.

        - `type: optional "attested_device_actor"`

          default: attested_device_actor

        - `external_client_id: string`

        - `kid_hash: string`

        - `ip_address: optional string or null`

        - `user_agent: optional string or null`

    - `id: optional string`

      Unique identifier for the activity, e.g. "activity_abcd1234".

    - `created_at: optional string`

      When this activity occurred.

      format: date-time

    - `ghe_configuration_id: optional string or null`

      ID of the GHE configuration.

    - `organization_id: optional string or null`

      ID of the organization this activity is associated with.

    - `organization_uuid: optional string or null`

      Organization UUID where the activity occurred. Null when the activity is not tied to an organization (for example, login and logout events or calls to the Compliance API).

  - `GheUserDisconnected object`

    A user disconnected from a GHE instance.

    - `type: optional "ghe_user_disconnected"`

      default: ghe_user_disconnected

    - `actor: APIActor or UserActor or UnauthenticatedUserActor or 9 more`

      - `APIActor object`

        - `type: optional "api_actor"`

          default: api_actor

        - `api_key_id: string`

        - `ip_address: string`

        - `user_agent: string`

      - `UserActor object`

        - `type: optional "user_actor"`

          default: user_actor

        - `email_address: string`

          format: email

        - `ip_address: string`

        - `user_agent: string`

        - `user_id: string`

      - `UnauthenticatedUserActor object`

        - `type: optional "unauthenticated_user_actor"`

          default: unauthenticated_user_actor

        - `ip_address: string`

        - `user_agent: string`

        - `unauthenticated_email_address: optional string or null`

          format: email

      - `AnthropicActor object`

        - `type: optional "anthropic_actor"`

          default: anthropic_actor

        - `email_address: optional string or null`

          format: email

      - `SystemActor object`

        Automated background processing performed by Anthropic systems, acting
        without a user or customer credential.

        - `type: optional "system_actor"`

          default: system_actor

        - `service: optional string or null`

          Name of the automated process that performed the action, when known.

      - `AgentActor object`

        An agent acting under its own identity rather than a user's.

        - `type: optional "agent_actor"`

          default: agent_actor

        - `agent_id: string`

          The agent's ID, such as "cagt_01HX...".

      - `AdminAPIKeyActor object`

        - `type: optional "admin_api_key_actor"`

          default: admin_api_key_actor

        - `admin_api_key_id: string`

        - `ip_address: string`

        - `user_agent: string`

      - `ServiceAccountActor object`

        - `type: optional "service_account_actor"`

          default: service_account_actor

        - `ip_address: string`

        - `service_account_id: string`

        - `user_agent: string`

      - `ScimDirectorySyncActor object`

        - `type: optional "scim_directory_sync_actor"`

          default: scim_directory_sync_actor

        - `directory_id: string`

        - `workos_event_id: string`

        - `idp_connection_type: optional string or null`

      - `FederatedIdentityActor object`

        A federated external workload authenticated via a verified OIDC token.

        Carries the verified issuer, subject, and audience claims from the
        presented JWT.

        - `type: optional "federated_identity_actor"`

          default: federated_identity_actor

        - `issuer: string`

        - `subject: string`

        - `audience: optional array of string`

        - `ip_address: optional string or null`

        - `user_agent: optional string or null`

      - `FederatedActor object`

        An external identity asserted by a trusted provider — a cloud-provider
        gateway or a customer-registered federation issuer — acting without an
        Anthropic-provisioned account or service account.

        - `type: optional "federated_actor"`

          default: federated_actor

        - `provider: Aws or Azure or Gcp or Oidc`

          - `Aws object`

            Asserting party: the AWS account the organization is bound to.

            - `type: optional "aws"`

              default: aws

            - `account_id: string`

            - `signed_principal: string`

              The AWS-signed ARN of the IAM principal that requested the token.

          - `Azure object`

            Asserting party: the Azure subscription the organization is bound to.

            - `type: optional "azure"`

              default: azure

            - `subscription_id: string`

          - `Gcp object`

            Asserting party: the GCP project the organization is bound to.

            - `type: optional "gcp"`

              default: gcp

            - `project_number: string`

          - `Oidc object`

            Asserting party: a customer-registered OIDC federation issuer.

            - `type: optional "oidc"`

              default: oidc

            - `issuer: optional string or null`

              The federation issuer's URL. Null when the presented credential failed verification.

        - `ip_address: optional string or null`

        - `subject: optional string or null`

          The provider's verified identifier for the caller; its form depends on the provider.

        - `user_agent: optional string or null`

      - `AttestedDeviceActor object`

        An attested mobile device authenticated via Apple App Attest.

        - `type: optional "attested_device_actor"`

          default: attested_device_actor

        - `external_client_id: string`

        - `kid_hash: string`

        - `ip_address: optional string or null`

        - `user_agent: optional string or null`

    - `id: optional string`

      Unique identifier for the activity, e.g. "activity_abcd1234".

    - `created_at: optional string`

      When this activity occurred.

      format: date-time

    - `ghe_configuration_id: optional string or null`

      ID of the GHE configuration.

    - `organization_id: optional string or null`

      ID of the organization this activity is associated with.

    - `organization_uuid: optional string or null`

      Organization UUID where the activity occurred. Null when the activity is not tied to an organization (for example, login and logout events or calls to the Compliance API).

  - `GheWebhookSignatureInvalid object`

    Signature validation failed for a webhook associated with a GHE configuration.

    - `type: optional "ghe_webhook_signature_invalid"`

      default: ghe_webhook_signature_invalid

    - `actor: APIActor or UserActor or UnauthenticatedUserActor or 9 more`

      - `APIActor object`

        - `type: optional "api_actor"`

          default: api_actor

        - `api_key_id: string`

        - `ip_address: string`

        - `user_agent: string`

      - `UserActor object`

        - `type: optional "user_actor"`

          default: user_actor

        - `email_address: string`

          format: email

        - `ip_address: string`

        - `user_agent: string`

        - `user_id: string`

      - `UnauthenticatedUserActor object`

        - `type: optional "unauthenticated_user_actor"`

          default: unauthenticated_user_actor

        - `ip_address: string`

        - `user_agent: string`

        - `unauthenticated_email_address: optional string or null`

          format: email

      - `AnthropicActor object`

        - `type: optional "anthropic_actor"`

          default: anthropic_actor

        - `email_address: optional string or null`

          format: email

      - `SystemActor object`

        Automated background processing performed by Anthropic systems, acting
        without a user or customer credential.

        - `type: optional "system_actor"`

          default: system_actor

        - `service: optional string or null`

          Name of the automated process that performed the action, when known.

      - `AgentActor object`

        An agent acting under its own identity rather than a user's.

        - `type: optional "agent_actor"`

          default: agent_actor

        - `agent_id: string`

          The agent's ID, such as "cagt_01HX...".

      - `AdminAPIKeyActor object`

        - `type: optional "admin_api_key_actor"`

          default: admin_api_key_actor

        - `admin_api_key_id: string`

        - `ip_address: string`

        - `user_agent: string`

      - `ServiceAccountActor object`

        - `type: optional "service_account_actor"`

          default: service_account_actor

        - `ip_address: string`

        - `service_account_id: string`

        - `user_agent: string`

      - `ScimDirectorySyncActor object`

        - `type: optional "scim_directory_sync_actor"`

          default: scim_directory_sync_actor

        - `directory_id: string`

        - `workos_event_id: string`

        - `idp_connection_type: optional string or null`

      - `FederatedIdentityActor object`

        A federated external workload authenticated via a verified OIDC token.

        Carries the verified issuer, subject, and audience claims from the
        presented JWT.

        - `type: optional "federated_identity_actor"`

          default: federated_identity_actor

        - `issuer: string`

        - `subject: string`

        - `audience: optional array of string`

        - `ip_address: optional string or null`

        - `user_agent: optional string or null`

      - `FederatedActor object`

        An external identity asserted by a trusted provider — a cloud-provider
        gateway or a customer-registered federation issuer — acting without an
        Anthropic-provisioned account or service account.

        - `type: optional "federated_actor"`

          default: federated_actor

        - `provider: Aws or Azure or Gcp or Oidc`

          - `Aws object`

            Asserting party: the AWS account the organization is bound to.

            - `type: optional "aws"`

              default: aws

            - `account_id: string`

            - `signed_principal: string`

              The AWS-signed ARN of the IAM principal that requested the token.

          - `Azure object`

            Asserting party: the Azure subscription the organization is bound to.

            - `type: optional "azure"`

              default: azure

            - `subscription_id: string`

          - `Gcp object`

            Asserting party: the GCP project the organization is bound to.

            - `type: optional "gcp"`

              default: gcp

            - `project_number: string`

          - `Oidc object`

            Asserting party: a customer-registered OIDC federation issuer.

            - `type: optional "oidc"`

              default: oidc

            - `issuer: optional string or null`

              The federation issuer's URL. Null when the presented credential failed verification.

        - `ip_address: optional string or null`

        - `subject: optional string or null`

          The provider's verified identifier for the caller; its form depends on the provider.

        - `user_agent: optional string or null`

      - `AttestedDeviceActor object`

        An attested mobile device authenticated via Apple App Attest.

        - `type: optional "attested_device_actor"`

          default: attested_device_actor

        - `external_client_id: string`

        - `kid_hash: string`

        - `ip_address: optional string or null`

        - `user_agent: optional string or null`

    - `ghe_configuration_id: string`

      ID of the GHE configuration.

    - `id: optional string`

      Unique identifier for the activity, e.g. "activity_abcd1234".

    - `created_at: optional string`

      When this activity occurred.

      format: date-time

    - `organization_id: optional string or null`

      ID of the organization this activity is associated with.

    - `organization_uuid: optional string or null`

      Organization UUID where the activity occurred. Null when the activity is not tied to an organization (for example, login and logout events or calls to the Compliance API).
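
    Because `ghe_configuration_id` is required on this activity, failures can be grouped per configuration. A minimal sketch, assuming the activities have already been fetched; `configsWithRepeatedFailures` and its `threshold` parameter are hypothetical and chosen by the caller.

    ```typescript
    // Hypothetical subset of an activity from the feed.
    interface FeedActivity {
      type?: string;
      ghe_configuration_id?: string | null;
    }

    // Returns the sorted IDs of configurations with at least `threshold` failures.
    function configsWithRepeatedFailures(
      activities: FeedActivity[],
      threshold: number, // Hypothetical cutoff, not an API parameter.
    ): string[] {
      const counts: Record<string, number> = {};
      for (const a of activities) {
        if (a.type === "ghe_webhook_signature_invalid" && a.ghe_configuration_id) {
          counts[a.ghe_configuration_id] = (counts[a.ghe_configuration_id] ?? 0) + 1;
        }
      }
      return Object.keys(counts)
        .filter((id) => counts[id] >= threshold)
        .sort();
    }
    ```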

  - `ClaudeGitHubIntegrationCreated object`

    A GitHub integration was enabled for the organization.

    - `type: optional "claude_github_integration_created"`

      default: claude_github_integration_created

    - `actor: APIActor or UserActor or UnauthenticatedUserActor or 9 more`

      - `APIActor object`

        - `type: optional "api_actor"`

          default: api_actor

        - `api_key_id: string`

        - `ip_address: string`

        - `user_agent: string`

      - `UserActor object`

        - `type: optional "user_actor"`

          default: user_actor

        - `email_address: string`

          format: email

        - `ip_address: string`

        - `user_agent: string`

        - `user_id: string`

      - `UnauthenticatedUserActor object`

        - `type: optional "unauthenticated_user_actor"`

          default: unauthenticated_user_actor

        - `ip_address: string`

        - `user_agent: string`

        - `unauthenticated_email_address: optional string or null`

          format: email

      - `AnthropicActor object`

        - `type: optional "anthropic_actor"`

          default: anthropic_actor

        - `email_address: optional string or null`

          format: email

      - `SystemActor object`

        Automated background processing performed by Anthropic systems, acting
        without a user or customer credential.

        - `type: optional "system_actor"`

          default: system_actor

        - `service: optional string or null`

          Name of the automated process that performed the action, when known.

      - `AgentActor object`

        An agent acting under its own identity rather than a user's.

        - `type: optional "agent_actor"`

          default: agent_actor

        - `agent_id: string`

          The agent's ID, such as "cagt_01HX...".

      - `AdminAPIKeyActor object`

        - `type: optional "admin_api_key_actor"`

          default: admin_api_key_actor

        - `admin_api_key_id: string`

        - `ip_address: string`

        - `user_agent: string`

      - `ServiceAccountActor object`

        - `type: optional "service_account_actor"`

          default: service_account_actor

        - `ip_address: string`

        - `service_account_id: string`

        - `user_agent: string`

      - `ScimDirectorySyncActor object`

        - `type: optional "scim_directory_sync_actor"`

          default: scim_directory_sync_actor

        - `directory_id: string`

        - `workos_event_id: string`

        - `idp_connection_type: optional string or null`

      - `FederatedIdentityActor object`

        A federated external workload authenticated via a verified OIDC token.

        Carries the verified issuer, subject, and audience claims from the
        presented JWT.

        - `type: optional "federated_identity_actor"`

          default: federated_identity_actor

        - `issuer: string`

        - `subject: string`

        - `audience: optional array of string`

        - `ip_address: optional string or null`

        - `user_agent: optional string or null`

      - `FederatedActor object`

        An external identity asserted by a trusted provider — a cloud-provider
        gateway or a customer-registered federation issuer — acting without an
        Anthropic-provisioned account or service account.

        - `type: optional "federated_actor"`

          default: federated_actor

        - `provider: Aws or Azure or Gcp or Oidc`

          - `Aws object`

            Asserting party: the AWS account the organization is bound to.

            - `type: optional "aws"`

              default: aws

            - `account_id: string`

            - `signed_principal: string`

              The AWS-signed ARN of the IAM principal that requested the token.

          - `Azure object`

            Asserting party: the Azure subscription the organization is bound to.

            - `type: optional "azure"`

              default: azure

            - `subscription_id: string`

          - `Gcp object`

            Asserting party: the GCP project the organization is bound to.

            - `type: optional "gcp"`

              default: gcp

            - `project_number: string`

          - `Oidc object`

            Asserting party: a customer-registered OIDC federation issuer.

            - `type: optional "oidc"`

              default: oidc

            - `issuer: optional string or null`

              The federation issuer's URL. Null when the presented credential failed verification.

        - `ip_address: optional string or null`

        - `subject: optional string or null`

          The provider's verified identifier for the caller; its form depends on the provider.

        - `user_agent: optional string or null`

      - `AttestedDeviceActor object`

        An attested mobile device authenticated via Apple App Attest.

        - `type: optional "attested_device_actor"`

          default: attested_device_actor

        - `external_client_id: string`

        - `kid_hash: string`

        - `ip_address: optional string or null`

        - `user_agent: optional string or null`
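
      The `provider` field of a `FederatedActor` can be narrowed on its `type`. This is a minimal sketch: the field names come from the schema, while the `assertingParty` helper and its label format are hypothetical.

      ```typescript
      // Provider variants as listed in the schema; `type` is optional on each.
      type Provider =
        | { type?: "aws"; account_id: string; signed_principal: string }
        | { type?: "azure"; subscription_id: string }
        | { type?: "gcp"; project_number: string }
        | { type?: "oidc"; issuer?: string | null };

      // Hypothetical helper: builds a short label for the asserting party.
      // The "provider:identifier" format is an assumption, not part of the API.
      function assertingParty(p: Provider): string {
        switch (p.type) {
          case "aws":
            return `aws:${p.account_id}`;
          case "azure":
            return `azure:${p.subscription_id}`;
          case "gcp":
            return `gcp:${p.project_number}`;
          case "oidc":
            // A null issuer means the presented credential failed verification.
            if (p.issuer === null) return "oidc:unverified";
            return `oidc:${p.issuer ?? "unknown"}`;
          default:
            // `type` was omitted, so this sketch does not guess the variant.
            return "unknown";
        }
      }
      ```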

    - `integration_id: string`

      Tagged ID of the GitHub integration, e.g. "claude_sync_source_01HX...".

    - `id: optional string`

      Unique identifier for the activity, e.g. "activity_abcd1234".

    - `attestations: optional array of object`

      Legal attestations given with this change, such as "safe_for_phi"; empty when the request carried none.

      - `type: string`

        Attestation type, such as "safe_for_phi" (acceptance of the HIPAA notice shown for the change).

      - `content_hash: string`

        Digest of the accepted legal text, identifying its version. The value is reported by the actor's client and is not verified against a known document.

    - `created_at: optional string`

      When this activity occurred.

      format: date-time

    - `enabled: optional boolean or null`

      Whether the integration is enabled after this change.

    - `organization_id: optional string or null`

      ID of the organization this activity is associated with.

    - `organization_name: optional string or null`

      Name of the GitHub organization the integration is connected to, when known.

    - `organization_uuid: optional string or null`

      Organization UUID where the activity occurred. Null when the activity is not tied to an organization (for example, login and logout events or calls to the Compliance API).

    - `previous_enabled: optional boolean or null`

      Whether the integration was enabled before this change; null when the integration had never been configured.

    - `repository_name: optional string or null`

      Name of the GitHub repository the integration is connected to, when known.
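
    One way to read `attestations` is to collect the digests recorded for a given attestation type. In this sketch, the `acceptedHashes` helper is hypothetical, and treating an absent array like an empty one is an assumption.

    ```typescript
    interface Attestation {
      type: string;
      content_hash: string; // Client-reported; not verified against a known document.
    }

    // Hypothetical helper: returns the content hashes for one attestation type.
    function acceptedHashes(
      activity: { attestations?: Attestation[] },
      type: string,
    ): string[] {
      // Assumption: an absent array is handled the same as an empty one.
      return (activity.attestations ?? [])
        .filter((a) => a.type === type)
        .map((a) => a.content_hash);
    }
    ```

    Because the digest is client-reported, a consumer that needs assurance about the accepted text would have to compare it with its own records.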

  - `ClaudeGitHubIntegrationDeleted object`

    A GitHub integration was disabled for the organization.

    - `type: optional "claude_github_integration_deleted"`

      default: claude_github_integration_deleted

    - `actor: APIActor or UserActor or UnauthenticatedUserActor or 9 more`

      - `APIActor object`

        - `type: optional "api_actor"`

          default: api_actor

        - `api_key_id: string`

        - `ip_address: string`

        - `user_agent: string`

      - `UserActor object`

        - `type: optional "user_actor"`

          default: user_actor

        - `email_address: string`

          format: email

        - `ip_address: string`

        - `user_agent: string`

        - `user_id: string`

      - `UnauthenticatedUserActor object`

        - `type: optional "unauthenticated_user_actor"`

          default: unauthenticated_user_actor

        - `ip_address: string`

        - `user_agent: string`

        - `unauthenticated_email_address: optional string or null`

          format: email

      - `AnthropicActor object`

        - `type: optional "anthropic_actor"`

          default: anthropic_actor

        - `email_address: optional string or null`

          format: email

      - `SystemActor object`

        Automated background processing performed by Anthropic systems, acting
        without a user or customer credential.

        - `type: optional "system_actor"`

          default: system_actor

        - `service: optional string or null`

          Name of the automated process that performed the action, when known.

      - `AgentActor object`

        An agent acting under its own identity rather than a user's.

        - `type: optional "agent_actor"`

          default: agent_actor

        - `agent_id: string`

          The agent's ID, such as "cagt_01HX...".

      - `AdminAPIKeyActor object`

        - `type: optional "admin_api_key_actor"`

          default: admin_api_key_actor

        - `admin_api_key_id: string`

        - `ip_address: string`

        - `user_agent: string`

      - `ServiceAccountActor object`

        - `type: optional "service_account_actor"`

          default: service_account_actor

        - `ip_address: string`

        - `service_account_id: string`

        - `user_agent: string`

      - `ScimDirectorySyncActor object`

        - `type: optional "scim_directory_sync_actor"`

          default: scim_directory_sync_actor

        - `directory_id: string`

        - `workos_event_id: string`

        - `idp_connection_type: optional string or null`

      - `FederatedIdentityActor object`

        A federated external workload authenticated via a verified OIDC token.

        Carries the verified issuer, subject, and audience claims from the
        presented JWT.

        - `type: optional "federated_identity_actor"`

          default: federated_identity_actor

        - `issuer: string`

        - `subject: string`

        - `audience: optional array of string`

        - `ip_address: optional string or null`

        - `user_agent: optional string or null`

      - `FederatedActor object`

        An external identity asserted by a trusted provider — a cloud-provider
        gateway or a customer-registered federation issuer — acting without an
        Anthropic-provisioned account or service account.

        - `type: optional "federated_actor"`

          default: federated_actor

        - `provider: Aws or Azure or Gcp or Oidc`

          - `Aws object`

            Asserting party: the AWS account the organization is bound to.

            - `type: optional "aws"`

              default: aws

            - `account_id: string`

            - `signed_principal: string`

              The AWS-signed ARN of the IAM principal that requested the token.

          - `Azure object`

            Asserting party: the Azure subscription the organization is bound to.

            - `type: optional "azure"`

              default: azure

            - `subscription_id: string`

          - `Gcp object`

            Asserting party: the GCP project the organization is bound to.

            - `type: optional "gcp"`

              default: gcp

            - `project_number: string`

          - `Oidc object`

            Asserting party: a customer-registered OIDC federation issuer.

            - `type: optional "oidc"`

              default: oidc

            - `issuer: optional string or null`

              The federation issuer's URL. Null when the presented credential failed verification.

        - `ip_address: optional string or null`

        - `subject: optional string or null`

          The provider's verified identifier for the caller; its form depends on the provider.

        - `user_agent: optional string or null`

      - `AttestedDeviceActor object`

        An attested mobile device authenticated via Apple App Attest.

        - `type: optional "attested_device_actor"`

          default: attested_device_actor

        - `external_client_id: string`

        - `kid_hash: string`

        - `ip_address: optional string or null`

        - `user_agent: optional string or null`
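
      The `actor` variants carry different sets of fields. The sketch below models one field per variant; the `actorIdentifier` helper is hypothetical, and the field it picks for each variant is its own choice.

      ```typescript
      // Partial model of the actor union: one field per variant.
      type Actor =
        | { type?: "api_actor"; api_key_id: string }
        | { type?: "user_actor"; user_id: string }
        | { type?: "unauthenticated_user_actor"; unauthenticated_email_address?: string | null }
        | { type?: "anthropic_actor"; email_address?: string | null }
        | { type?: "system_actor"; service?: string | null }
        | { type?: "agent_actor"; agent_id: string }
        | { type?: "admin_api_key_actor"; admin_api_key_id: string }
        | { type?: "service_account_actor"; service_account_id: string }
        | { type?: "scim_directory_sync_actor"; directory_id: string }
        | { type?: "federated_identity_actor"; subject: string }
        | { type?: "federated_actor"; subject?: string | null }
        | { type?: "attested_device_actor"; external_client_id: string };

      // Hypothetical helper; the field chosen per variant is its own choice.
      // Returns null when the field is empty or `type` is omitted.
      function actorIdentifier(a: Actor): string | null {
        switch (a.type) {
          case "api_actor":
            return a.api_key_id;
          case "user_actor":
            return a.user_id;
          case "unauthenticated_user_actor":
            return a.unauthenticated_email_address ?? null;
          case "anthropic_actor":
            return a.email_address ?? null;
          case "system_actor":
            return a.service ?? null;
          case "agent_actor":
            return a.agent_id;
          case "admin_api_key_actor":
            return a.admin_api_key_id;
          case "service_account_actor":
            return a.service_account_id;
          case "scim_directory_sync_actor":
            return a.directory_id;
          case "federated_identity_actor":
            return a.subject;
          case "federated_actor":
            return a.subject ?? null;
          case "attested_device_actor":
            return a.external_client_id;
          default:
            return null;
        }
      }
      ```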

    - `integration_id: string`

      Tagged ID of the GitHub integration, e.g. "claude_sync_source_01HX...".

    - `id: optional string`

      Unique identifier for the activity, e.g. "activity_abcd1234".

    - `created_at: optional string`

      When this activity occurred.

      format: date-time

    - `enabled: optional boolean or null`

      Whether the integration is enabled after this change.

    - `organization_id: optional string or null`

      ID of the organization this activity is associated with.

    - `organization_name: optional string or null`

      Name of the GitHub organization the integration was connected to, when known.

    - `organization_uuid: optional string or null`

      Organization UUID where the activity occurred. Null when the activity is not tied to an organization (for example, login and logout events or calls to the Compliance API).

    - `previous_enabled: optional boolean or null`

      Whether the integration was enabled before this change; null when the integration had never been configured.

    - `repository_name: optional string or null`

      Name of the GitHub repository the integration was connected to, when known.
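
    Read together, `previous_enabled` and `enabled` describe the state change. A minimal sketch, assuming an absent field should be reported as unknown; the `describeChange` helper and its output strings are hypothetical.

    ```typescript
    interface IntegrationState {
      enabled?: boolean | null;
      previous_enabled?: boolean | null;
    }

    // Hypothetical helper: renders the change as "before -> after".
    function describeChange(a: IntegrationState): string {
      // Assumption: a null or absent flag is reported as "unknown".
      const label = (v?: boolean | null): string =>
        v == null ? "unknown" : v ? "enabled" : "disabled";
      // A null `previous_enabled` means the integration was never configured.
      const before =
        a.previous_enabled === null ? "never configured" : label(a.previous_enabled);
      return `${before} -> ${label(a.enabled)}`;
    }
    ```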

  - `ClaudeGitHubIntegrationUpdated object`

    A GitHub integration's configuration was updated.

    - `type: optional "claude_github_integration_updated"`

      default: claude_github_integration_updated

    - `actor: APIActor or UserActor or UnauthenticatedUserActor or 9 more`

      - `APIActor object`

        - `type: optional "api_actor"`

          default: api_actor

        - `api_key_id: string`

        - `ip_address: string`

        - `user_agent: string`

      - `UserActor object`

        - `type: optional "user_actor"`

          default: user_actor

        - `email_address: string`

          format: email

        - `ip_address: string`

        - `user_agent: string`

        - `user_id: string`

      - `UnauthenticatedUserActor object`

        - `type: optional "unauthenticated_user_actor"`

          default: unauthenticated_user_actor

        - `ip_address: string`

        - `user_agent: string`

        - `unauthenticated_email_address: optional string or null`

          format: email

      - `AnthropicActor object`

        - `type: optional "anthropic_actor"`

          default: anthropic_actor

        - `email_address: optional string or null`

          format: email

      - `SystemActor object`

        Automated background processing performed by Anthropic systems, acting
        without a user or customer credential.

        - `type: optional "system_actor"`

          default: system_actor

        - `service: optional string or null`

          Name of the automated process that performed the action, when known.

      - `AgentActor object`

        An agent acting under its own identity rather than a user's.

        - `type: optional "agent_actor"`

          default: agent_actor

        - `agent_id: string`

          The agent's ID, such as "cagt_01HX...".

      - `AdminAPIKeyActor object`

        - `type: optional "admin_api_key_actor"`

          default: admin_api_key_actor

        - `admin_api_key_id: string`

        - `ip_address: string`

        - `user_agent: string`

      - `ServiceAccountActor object`

        - `type: optional "service_account_actor"`

          default: service_account_actor

        - `ip_address: string`

        - `service_account_id: string`

        - `user_agent: string`

      - `ScimDirectorySyncActor object`

        - `type: optional "scim_directory_sync_actor"`

          default: scim_directory_sync_actor

        - `directory_id: string`

        - `workos_event_id: string`

        - `idp_connection_type: optional string or null`

      - `FederatedIdentityActor object`

        A federated external workload authenticated via a verified OIDC token.

        Carries the verified issuer, subject, and audience claims from the
        presented JWT.

        - `type: optional "federated_identity_actor"`

          default: federated_identity_actor

        - `issuer: string`

        - `subject: string`

        - `audience: optional array of string`

        - `ip_address: optional string or null`

        - `user_agent: optional string or null`

      - `FederatedActor object`

        An external identity asserted by a trusted provider — a cloud-provider
        gateway or a customer-registered federation issuer — acting without an
        Anthropic-provisioned account or service account.

        - `type: optional "federated_actor"`

          default: federated_actor

        - `provider: Aws or Azure or Gcp or Oidc`

          - `Aws object`

            Asserting party: the AWS account the organization is bound to.

            - `type: optional "aws"`

              default: aws

            - `account_id: string`

            - `signed_principal: string`

              The AWS-signed ARN of the IAM principal that requested the token.

          - `Azure object`

            Asserting party: the Azure subscription the organization is bound to.

            - `type: optional "azure"`

              default: azure

            - `subscription_id: string`

          - `Gcp object`

            Asserting party: the GCP project the organization is bound to.

            - `type: optional "gcp"`

              default: gcp

            - `project_number: string`

          - `Oidc object`

            Asserting party: a customer-registered OIDC federation issuer.

            - `type: optional "oidc"`

              default: oidc

            - `issuer: optional string or null`

              The federation issuer's URL. Null when the presented credential failed verification.

        - `ip_address: optional string or null`

        - `subject: optional string or null`

          The provider's verified identifier for the caller; its form depends on the provider.

        - `user_agent: optional string or null`

      - `AttestedDeviceActor object`

        An attested mobile device authenticated via Apple App Attest.

        - `type: optional "attested_device_actor"`

          default: attested_device_actor

        - `external_client_id: string`

        - `kid_hash: string`

        - `ip_address: optional string or null`

        - `user_agent: optional string or null`

    - `integration_id: string`

      Tagged ID of the GitHub integration, e.g. "claude_sync_source_01HX...".

    - `id: optional string`

      Unique identifier for the activity, e.g. "activity_abcd1234".

    - `created_at: optional string`

      When this activity occurred.

      format: date-time

    - `organization_id: optional string or null`

      ID of the organization this activity is associated with.

    - `organization_name: optional string or null`

      Name of the GitHub organization the integration is connected to, when known.

    - `organization_uuid: optional string or null`

      Organization UUID where the activity occurred. Null when the activity is not tied to an organization (for example, login and logout events or calls to the Compliance API).

    - `repository_name: optional string or null`

      Name of the GitHub repository the integration is connected to, when known.
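
    To request only GitHub integration changes, the `type` values can be passed to the `activity_types[]` filter. This sketch assumes the filter accepts these values and takes one repeated key per value; the `activitiesPath` helper is hypothetical.

    ```typescript
    // Hypothetical helper: builds the request path for a set of activity types.
    // Assumption: array filters are serialized as one repeated key per value.
    function activitiesPath(types: string[]): string {
      const key = encodeURIComponent("activity_types[]");
      const query = types.map((t) => `${key}=${encodeURIComponent(t)}`).join("&");
      return `/v1/compliance/activities?${query}`;
    }

    const integrationChangesPath = activitiesPath([
      "claude_github_integration_updated",
      "claude_github_integration_deleted",
    ]);
    ```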

  - `GitHubAppInstallationLinked object`

    An installation of the Claude GitHub App or the Claude Approvals GitHub App was linked to the organization. An installation is a GitHub organization or user account where the App is installed; linking it lets the organization's Claude Code features act on that account's repositories through the App.

    - `type: optional "github_app_installation_linked"`

      default: github_app_installation_linked

    - `actor: APIActor or UserActor or UnauthenticatedUserActor or 9 more`

      - `APIActor object`

        - `type: optional "api_actor"`

          default: api_actor

        - `api_key_id: string`

        - `ip_address: string`

        - `user_agent: string`

      - `UserActor object`

        - `type: optional "user_actor"`

          default: user_actor

        - `email_address: string`

          format: email

        - `ip_address: string`

        - `user_agent: string`

        - `user_id: string`

      - `UnauthenticatedUserActor object`

        - `type: optional "unauthenticated_user_actor"`

          default: unauthenticated_user_actor

        - `ip_address: string`

        - `user_agent: string`

        - `unauthenticated_email_address: optional string or null`

          format: email

      - `AnthropicActor object`

        - `type: optional "anthropic_actor"`

          default: anthropic_actor

        - `email_address: optional string or null`

          format: email

      - `SystemActor object`

        Automated background processing performed by Anthropic systems, acting
        without a user or customer credential.

        - `type: optional "system_actor"`

          default: system_actor

        - `service: optional string or null`

          Name of the automated process that performed the action, when known.

      - `AgentActor object`

        An agent acting under its own identity rather than a user's.

        - `type: optional "agent_actor"`

          default: agent_actor

        - `agent_id: string`

          The agent's ID, such as "cagt_01HX...".

      - `AdminAPIKeyActor object`

        - `type: optional "admin_api_key_actor"`

          default: admin_api_key_actor

        - `admin_api_key_id: string`

        - `ip_address: string`

        - `user_agent: string`

      - `ServiceAccountActor object`

        - `type: optional "service_account_actor"`

          default: service_account_actor

        - `ip_address: string`

        - `service_account_id: string`

        - `user_agent: string`

      - `ScimDirectorySyncActor object`

        - `type: optional "scim_directory_sync_actor"`

          default: scim_directory_sync_actor

        - `directory_id: string`

        - `workos_event_id: string`

        - `idp_connection_type: optional string or null`

      - `FederatedIdentityActor object`

        A federated external workload authenticated via a verified OIDC token.

        Carries the verified issuer, subject, and audience claims from the
        presented JWT.

        - `type: optional "federated_identity_actor"`

          default: federated_identity_actor

        - `issuer: string`

        - `subject: string`

        - `audience: optional array of string`

        - `ip_address: optional string or null`

        - `user_agent: optional string or null`

      - `FederatedActor object`

        An external identity asserted by a trusted provider — a cloud-provider
        gateway or a customer-registered federation issuer — acting without an
        Anthropic-provisioned account or service account.

        - `type: optional "federated_actor"`

          default: federated_actor

        - `provider: Aws or Azure or Gcp or Oidc`

          - `Aws object`

            Asserting party: the AWS account the organization is bound to.

            - `type: optional "aws"`

              default: aws

            - `account_id: string`

            - `signed_principal: string`

              The AWS-signed ARN of the IAM principal that requested the token.

          - `Azure object`

            Asserting party: the Azure subscription the organization is bound to.

            - `type: optional "azure"`

              default: azure

            - `subscription_id: string`

          - `Gcp object`

            Asserting party: the GCP project the organization is bound to.

            - `type: optional "gcp"`

              default: gcp

            - `project_number: string`

          - `Oidc object`

            Asserting party: a customer-registered OIDC federation issuer.

            - `type: optional "oidc"`

              default: oidc

            - `issuer: optional string or null`

              The federation issuer's URL. Null when the presented credential failed verification.

        - `ip_address: optional string or null`

        - `subject: optional string or null`

          The provider's verified identifier for the caller; its form depends on the provider.

        - `user_agent: optional string or null`

      - `AttestedDeviceActor object`

        An attested mobile device authenticated via Apple App Attest.

        - `type: optional "attested_device_actor"`

          default: attested_device_actor

        - `external_client_id: string`

        - `kid_hash: string`

        - `ip_address: optional string or null`

        - `user_agent: optional string or null`

    - `github_installation_id: number`

      Numeric GitHub ID of the installation that was linked.

    - `id: optional string`

      Unique identifier for the activity, e.g. "activity_abcd1234".

    - `created_at: optional string`

      When this activity occurred.

      format: date-time

    - `github_account_login: optional string or null`

      Login of the GitHub organization or user account the App is installed on.

    - `github_account_type: optional string or null`

      Whether that GitHub account is an organization or a user account, as reported by GitHub ("Organization" or "User").

    - `github_app: optional "claude_approvals" or "unspecified" or null`

      Which GitHub App the installation belongs to. Set only for the Claude Approvals GitHub App (`claude_approvals`); when absent, the installation belongs to the Claude GitHub App.

      - `"claude_approvals"`

      - `"unspecified"`

    - `organization_id: optional string or null`

      ID of the organization this activity is associated with.

    - `organization_uuid: optional string or null`

      Organization UUID where the activity occurred. Null when the activity is not tied to an organization (for example, login and logout events or calls to the Compliance API).
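
    The `github_app` rule can be sketched as a small lookup. The `appName` helper is hypothetical. `null` and `"unspecified"` are left unresolved because the schema does not say which App they denote.

    ```typescript
    type GitHubApp = "claude_approvals" | "unspecified" | null;

    // Hypothetical helper: names the App an installation belongs to.
    function appName(githubApp?: GitHubApp): string {
      if (githubApp === "claude_approvals") return "Claude Approvals GitHub App";
      // The schema does not define "unspecified" or null, so they are left unresolved.
      if (githubApp === "unspecified") return "unspecified";
      if (githubApp === null) return "unresolved";
      // Absent means the Claude GitHub App.
      return "Claude GitHub App";
    }
    ```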

  - `GitHubAppInstallationUnlinked object`

    An installation of the Claude GitHub App or the Claude Approvals GitHub App was unlinked from the organization. The organization's Claude Code features can no longer use that installation to act on the repositories of the GitHub account where the App is installed.

    - `type: optional "github_app_installation_unlinked"`

      default: github_app_installation_unlinked

    - `actor: APIActor or UserActor or UnauthenticatedUserActor or 9 more`

      - `APIActor object`

        - `type: optional "api_actor"`

          default: api_actor

        - `api_key_id: string`

        - `ip_address: string`

        - `user_agent: string`

      - `UserActor object`

        - `type: optional "user_actor"`

          default: user_actor

        - `email_address: string`

          format: email

        - `ip_address: string`

        - `user_agent: string`

        - `user_id: string`

      - `UnauthenticatedUserActor object`

        - `type: optional "unauthenticated_user_actor"`

          default: unauthenticated_user_actor

        - `ip_address: string`

        - `user_agent: string`

        - `unauthenticated_email_address: optional string or null`

          format: email

      - `AnthropicActor object`

        - `type: optional "anthropic_actor"`

          default: anthropic_actor

        - `email_address: optional string or null`

          format: email

      - `SystemActor object`

        Automated background processing performed by Anthropic systems, acting
        without a user or customer credential.

        - `type: optional "system_actor"`

          default: system_actor

        - `service: optional string or null`

          Name of the automated process that performed the action, when known.

      - `AgentActor object`

        An agent acting under its own identity rather than a user's.

        - `type: optional "agent_actor"`

          default: agent_actor

        - `agent_id: string`

          The agent's ID, such as "cagt_01HX...".

      - `AdminAPIKeyActor object`

        - `type: optional "admin_api_key_actor"`

          default: admin_api_key_actor

        - `admin_api_key_id: string`

        - `ip_address: string`

        - `user_agent: string`

      - `ServiceAccountActor object`

        - `type: optional "service_account_actor"`

          default: service_account_actor

        - `ip_address: string`

        - `service_account_id: string`

        - `user_agent: string`

      - `ScimDirectorySyncActor object`

        - `type: optional "scim_directory_sync_actor"`

          default: scim_directory_sync_actor

        - `directory_id: string`

        - `workos_event_id: string`

        - `idp_connection_type: optional string or null`

      - `FederatedIdentityActor object`

        A federated external workload authenticated via a verified OIDC token.

        Carries the verified issuer, subject, and audience claims from the
        presented JWT.

        - `type: optional "federated_identity_actor"`

          default: federated_identity_actor

        - `issuer: string`

        - `subject: string`

        - `audience: optional array of string`

        - `ip_address: optional string or null`

        - `user_agent: optional string or null`

      - `FederatedActor object`

        An external identity asserted by a trusted provider — a cloud-provider
        gateway or a customer-registered federation issuer — acting without an
        Anthropic-provisioned account or service account.

        - `type: optional "federated_actor"`

          default: federated_actor

        - `provider: Aws or Azure or Gcp or Oidc`

          - `Aws object`

            Asserting party: the AWS account the organization is bound to.

            - `type: optional "aws"`

              default: aws

            - `account_id: string`

            - `signed_principal: string`

              The AWS-signed ARN of the IAM principal that requested the token.

          - `Azure object`

            Asserting party: the Azure subscription the organization is bound to.

            - `type: optional "azure"`

              default: azure

            - `subscription_id: string`

          - `Gcp object`

            Asserting party: the GCP project the organization is bound to.

            - `type: optional "gcp"`

              default: gcp

            - `project_number: string`

          - `Oidc object`

            Asserting party: a customer-registered OIDC federation issuer.

            - `type: optional "oidc"`

              default: oidc

            - `issuer: optional string or null`

              The federation issuer's URL. Null when the presented credential failed verification.

        - `ip_address: optional string or null`

        - `subject: optional string or null`

          The provider's verified identifier for the caller; its form depends on the provider.

        - `user_agent: optional string or null`

      - `AttestedDeviceActor object`

        An attested mobile device authenticated via Apple App Attest.

        - `type: optional "attested_device_actor"`

          default: attested_device_actor

        - `external_client_id: string`

        - `kid_hash: string`

        - `ip_address: optional string or null`

        - `user_agent: optional string or null`

    - `github_installation_id: number`

      Numeric GitHub ID of the installation that was unlinked.

    - `id: optional string`

      Unique identifier for the activity, e.g. "activity_abcd1234".

    - `created_at: optional string`

      When this activity occurred.

      format: date-time

    - `github_account_login: optional string or null`

      Login of the GitHub organization or user account the App is installed on.

    - `github_account_type: optional string or null`

      Whether that GitHub account is an organization or a user account, as reported by GitHub ("Organization" or "User").

    - `github_app: optional "claude_approvals" or "unspecified" or null`

      Which GitHub App the installation belongs to. Set only for the Claude Approvals GitHub App (`claude_approvals`); when absent, the installation belongs to the Claude GitHub App.

      - `"claude_approvals"`

      - `"unspecified"`

    - `organization_id: optional string or null`

      ID of the organization this activity is associated with.

    - `organization_uuid: optional string or null`

      Organization UUID where the activity occurred. Null when the activity is not tied to an organization (for example, login and logout events or calls to the Compliance API).
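
    Link and unlink activities share `github_installation_id`, so replaying them in time order gives an estimate of which installations are still linked. This sketch assumes the input covers one organization's full history; the `linkedInstallations` helper is hypothetical.

    ```typescript
    interface InstallationEvent {
      type?: "github_app_installation_linked" | "github_app_installation_unlinked";
      github_installation_id: number;
      created_at?: string; // date-time
    }

    // Hypothetical helper: the latest event per installation decides its state.
    // Assumption: `events` holds one organization's complete history.
    function linkedInstallations(events: InstallationEvent[]): number[] {
      // Events without a type or timestamp cannot be replayed, so skip them.
      const ordered = events
        .filter((e) => e.type !== undefined && e.created_at !== undefined)
        .sort((a, b) => Date.parse(a.created_at!) - Date.parse(b.created_at!));

      const linked: Record<number, boolean> = {};
      for (const e of ordered) {
        linked[e.github_installation_id] =
          e.type === "github_app_installation_linked";
      }
      return Object.keys(linked)
        .map(Number)
        .filter((id) => linked[id]);
    }
    ```

    Sorting by `created_at` first means the result does not depend on the order in which pages were fetched.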

  - `GitHubAppLinkAllowlistUpdated object`

    The organization's allowlist of GitHub accounts for the Claude GitHub App was turned on or off, or the accounts on it were changed.

    - `type: optional "github_app_link_allowlist_updated"`

      default: github_app_link_allowlist_updated

    - `actor: APIActor or UserActor or UnauthenticatedUserActor or 9 more`

      - `APIActor object`

        - `type: optional "api_actor"`

          default: api_actor

        - `api_key_id: string`

        - `ip_address: string`

        - `user_agent: string`

      - `UserActor object`

        - `type: optional "user_actor"`

          default: user_actor

        - `email_address: string`

          format: email

        - `ip_address: string`

        - `user_agent: string`

        - `user_id: string`

      - `UnauthenticatedUserActor object`

        - `type: optional "unauthenticated_user_actor"`

          default: unauthenticated_user_actor

        - `ip_address: string`

        - `user_agent: string`

        - `unauthenticated_email_address: optional string or null`

          format: email

      - `AnthropicActor object`

        - `type: optional "anthropic_actor"`

          default: anthropic_actor

        - `email_address: optional string or null`

          format: email

      - `SystemActor object`

        Automated background processing performed by Anthropic systems, acting
        without a user or customer credential.

        - `type: optional "system_actor"`

          default: system_actor

        - `service: optional string or null`

          Name of the automated process that performed the action, when known.

      - `AgentActor object`

        An agent acting under its own identity rather than a user's.

        - `type: optional "agent_actor"`

          default: agent_actor

        - `agent_id: string`

          The agent's ID, such as "cagt_01HX...".

      - `AdminAPIKeyActor object`

        - `type: optional "admin_api_key_actor"`

          default: admin_api_key_actor

        - `admin_api_key_id: string`

        - `ip_address: string`

        - `user_agent: string`

      - `ServiceAccountActor object`

        - `type: optional "service_account_actor"`

          default: service_account_actor

        - `ip_address: string`

        - `service_account_id: string`

        - `user_agent: string`

      - `ScimDirectorySyncActor object`

        - `type: optional "scim_directory_sync_actor"`

          default: scim_directory_sync_actor

        - `directory_id: string`

        - `workos_event_id: string`

        - `idp_connection_type: optional string or null`

      - `FederatedIdentityActor object`

        A federated external workload authenticated via a verified OIDC token.

        Carries the verified issuer, subject, and audience claims from the
        presented JWT.

        - `type: optional "federated_identity_actor"`

          default: federated_identity_actor

        - `issuer: string`

        - `subject: string`

        - `audience: optional array of string`

        - `ip_address: optional string or null`

        - `user_agent: optional string or null`

      - `FederatedActor object`

        An external identity asserted by a trusted provider — a cloud-provider
        gateway or a customer-registered federation issuer — acting without an
        Anthropic-provisioned account or service account.

        - `type: optional "federated_actor"`

          default: federated_actor

        - `provider: Aws or Azure or Gcp or Oidc`

          - `Aws object`

            Asserting party: the AWS account the organization is bound to.

            - `type: optional "aws"`

              default: aws

            - `account_id: string`

            - `signed_principal: string`

              The AWS-signed ARN of the IAM principal that requested the token.

          - `Azure object`

            Asserting party: the Azure subscription the organization is bound to.

            - `type: optional "azure"`

              default: azure

            - `subscription_id: string`

          - `Gcp object`

            Asserting party: the GCP project the organization is bound to.

            - `type: optional "gcp"`

              default: gcp

            - `project_number: string`

          - `Oidc object`

            Asserting party: a customer-registered OIDC federation issuer.

            - `type: optional "oidc"`

              default: oidc

            - `issuer: optional string or null`

              The federation issuer's URL. Null when the presented credential failed verification.

        - `ip_address: optional string or null`

        - `subject: optional string or null`

          The provider's verified identifier for the caller; its form depends on the provider.

        - `user_agent: optional string or null`

      - `AttestedDeviceActor object`

        An attested mobile device authenticated via Apple App Attest.

        - `type: optional "attested_device_actor"`

          default: attested_device_actor

        - `external_client_id: string`

        - `kid_hash: string`

        - `ip_address: optional string or null`

        - `user_agent: optional string or null`

    - `enabled: boolean`

      Whether the allowlist is on after the update.

    - `id: optional string`

      Unique identifier for the activity, e.g. `activity_abcd1234`.

    - `created_at: optional string`

      When this activity occurred.

      format: date-time

    - `github_account_ids_added: optional array of number`

      Numeric GitHub IDs of the organization or user accounts that the update added to the allowlist. At most 1,000 entries.

    - `github_account_ids_removed: optional array of number`

      Numeric GitHub IDs of the organization or user accounts that the update removed from the allowlist. At most 1,000 entries.

    - `organization_id: optional string or null`

      ID of the organization this activity is associated with.

    - `organization_uuid: optional string or null`

      Organization UUID where the activity occurred. Null when the activity is not tied to an organization (for example, login and logout events or calls to the Compliance API).
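
    Each allowlist update records only what was added and removed, so a consumer has to replay updates to track membership. The following is a minimal sketch, assuming updates are applied in `created_at` order. `AllowlistState` and `applyAllowlistUpdate` are hypothetical names, not part of the API.

    ```typescript
    // The subset of activity fields this sketch reads.
    interface AllowlistUpdate {
      enabled: boolean;
      github_account_ids_added?: number[];
      github_account_ids_removed?: number[];
    }

    // Hypothetical client-side view of the allowlist.
    interface AllowlistState {
      enabled: boolean;
      accountIds: Set<number>;
    }

    // Hypothetical helper: returns a new state and leaves the input untouched.
    function applyAllowlistUpdate(state: AllowlistState, update: AllowlistUpdate): AllowlistState {
      const added = update.github_account_ids_added ?? [];
      const removed = update.github_account_ids_removed ?? [];
      const accountIds = new Set<number>(state.accountIds);
      for (const id of removed) accountIds.delete(id);
      for (const id of added) accountIds.add(id);
      return {
        enabled: update.enabled,
        accountIds,
      };
    }
    ```

    The replayed set is only as complete as the history it starts from; IDs added before the first replayed activity do not appear in it.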

  - `GitHubTokenImport object`

    A user attempted to import a personal GitHub access token for use with Claude Code. The `result` field indicates the outcome of the import (imported, rejected, or failed).

    - `type: optional "github_token_import"`

      default: github_token_import

    - `actor: APIActor or UserActor or UnauthenticatedUserActor or 9 more`

      - `APIActor object`

        - `type: optional "api_actor"`

          default: api_actor

        - `api_key_id: string`

        - `ip_address: string`

        - `user_agent: string`

      - `UserActor object`

        - `type: optional "user_actor"`

          default: user_actor

        - `email_address: string`

          format: email

        - `ip_address: string`

        - `user_agent: string`

        - `user_id: string`

      - `UnauthenticatedUserActor object`

        - `type: optional "unauthenticated_user_actor"`

          default: unauthenticated_user_actor

        - `ip_address: string`

        - `user_agent: string`

        - `unauthenticated_email_address: optional string or null`

          format: email

      - `AnthropicActor object`

        - `type: optional "anthropic_actor"`

          default: anthropic_actor

        - `email_address: optional string or null`

          format: email

      - `SystemActor object`

        Automated background processing performed by Anthropic systems, acting
        without a user or customer credential.

        - `type: optional "system_actor"`

          default: system_actor

        - `service: optional string or null`

          Name of the automated process that performed the action, when known.

      - `AgentActor object`

        An agent acting under its own identity rather than a user's.

        - `type: optional "agent_actor"`

          default: agent_actor

        - `agent_id: string`

          The agent's ID, such as "cagt_01HX...".

      - `AdminAPIKeyActor object`

        - `type: optional "admin_api_key_actor"`

          default: admin_api_key_actor

        - `admin_api_key_id: string`

        - `ip_address: string`

        - `user_agent: string`

      - `ServiceAccountActor object`

        - `type: optional "service_account_actor"`

          default: service_account_actor

        - `ip_address: string`

        - `service_account_id: string`

        - `user_agent: string`

      - `ScimDirectorySyncActor object`

        - `type: optional "scim_directory_sync_actor"`

          default: scim_directory_sync_actor

        - `directory_id: string`

        - `workos_event_id: string`

        - `idp_connection_type: optional string or null`

      - `FederatedIdentityActor object`

        A federated external workload authenticated via a verified OIDC token.

        Carries the verified issuer, subject, and audience claims from the
        presented JWT.

        - `type: optional "federated_identity_actor"`

          default: federated_identity_actor

        - `issuer: string`

        - `subject: string`

        - `audience: optional array of string`

        - `ip_address: optional string or null`

        - `user_agent: optional string or null`

      - `FederatedActor object`

        An external identity asserted by a trusted provider — a cloud-provider
        gateway or a customer-registered federation issuer — acting without an
        Anthropic-provisioned account or service account.

        - `type: optional "federated_actor"`

          default: federated_actor

        - `provider: Aws or Azure or Gcp or Oidc`

          - `Aws object`

            Asserting party: the AWS account the organization is bound to.

            - `type: optional "aws"`

              default: aws

            - `account_id: string`

            - `signed_principal: string`

              The AWS-signed ARN of the IAM principal that requested the token.

          - `Azure object`

            Asserting party: the Azure subscription the organization is bound to.

            - `type: optional "azure"`

              default: azure

            - `subscription_id: string`

          - `Gcp object`

            Asserting party: the GCP project the organization is bound to.

            - `type: optional "gcp"`

              default: gcp

            - `project_number: string`

          - `Oidc object`

            Asserting party: a customer-registered OIDC federation issuer.

            - `type: optional "oidc"`

              default: oidc

            - `issuer: optional string or null`

              The federation issuer's URL. Null when the presented credential failed verification.

        - `ip_address: optional string or null`

        - `subject: optional string or null`

          The provider's verified identifier for the caller; its form depends on the provider.

        - `user_agent: optional string or null`

      - `AttestedDeviceActor object`

        An attested mobile device authenticated via Apple App Attest.

        - `type: optional "attested_device_actor"`

          default: attested_device_actor

        - `external_client_id: string`

        - `kid_hash: string`

        - `ip_address: optional string or null`

        - `user_agent: optional string or null`

    - `result: "failed_internal" or "imported" or "rejected_feature_disabled" or 5 more`

      The outcome of the import.

      - `"failed_internal"`

      - `"imported"`

      - `"rejected_feature_disabled"`

      - `"rejected_invalid_credential"`

      - `"rejected_missing_repo_scope"`

      - `"rejected_tenant_not_ready"`

      - `"rejected_zdr_policy"`

      - `"unspecified"`

    - `source: string`

      How the token was imported.

    - `id: optional string`

      Unique identifier for the activity, e.g. `activity_abcd1234`.

    - `created_at: optional string`

      When this activity occurred.

      format: date-time

    - `github_username: optional string or null`

      The GitHub username the imported token authenticates as, when known.

    - `granted_scopes: optional string or null`

      The scopes granted to the imported token, when available.

    - `organization_id: optional string or null`

      ID of the organization this activity is associated with.

    - `organization_uuid: optional string or null`

      Organization UUID where the activity occurred. Null when the activity is not tied to an organization (for example, login and logout events or calls to the Compliance API).

    - `token_fingerprint_sha256: optional string or null`

      Not populated.
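
    The eight `result` values can be grouped into the three outcomes named in this activity's description: imported, rejected, or failed. This is a minimal sketch, assuming the `rejected_` and `failed_` prefixes identify the group and that `unspecified` belongs to none of them. `classifyImport` and `countOutcomes` are hypothetical helpers.

    ```typescript
    type ImportOutcome = "imported" | "rejected" | "failed" | "unknown";

    // Hypothetical helper: maps a `result` value to a coarse outcome.
    function classifyImport(result: string): ImportOutcome {
      if (result === "imported") return "imported";
      // Assumption: the prefix names the group, as it does for the listed values.
      if (result.startsWith("rejected_")) return "rejected";
      if (result.startsWith("failed_")) return "failed";
      // Covers "unspecified" and any value this sketch does not recognize.
      return "unknown";
    }

    // Hypothetical helper: tallies outcomes across `github_token_import` activities.
    function countOutcomes(activities: { result: string }[]): Record<ImportOutcome, number> {
      const counts: Record<ImportOutcome, number> = { imported: 0, rejected: 0, failed: 0, unknown: 0 };
      for (const activity of activities) {
        counts[classifyImport(activity.result)] += 1;
      }
      return counts;
    }
    ```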

  - `GitlabConfigurationCreated object`

    An organization admin created a self-managed GitLab configuration for syncing plugin marketplaces.

    - `type: optional "gitlab_configuration_created"`

      default: gitlab_configuration_created

    - `actor: APIActor or UserActor or UnauthenticatedUserActor or 9 more`

      - `APIActor object`

        - `type: optional "api_actor"`

          default: api_actor

        - `api_key_id: string`

        - `ip_address: string`

        - `user_agent: string`

      - `UserActor object`

        - `type: optional "user_actor"`

          default: user_actor

        - `email_address: string`

          format: email

        - `ip_address: string`

        - `user_agent: string`

        - `user_id: string`

      - `UnauthenticatedUserActor object`

        - `type: optional "unauthenticated_user_actor"`

          default: unauthenticated_user_actor

        - `ip_address: string`

        - `user_agent: string`

        - `unauthenticated_email_address: optional string or null`

          format: email

      - `AnthropicActor object`

        - `type: optional "anthropic_actor"`

          default: anthropic_actor

        - `email_address: optional string or null`

          format: email

      - `SystemActor object`

        Automated background processing performed by Anthropic systems, acting
        without a user or customer credential.

        - `type: optional "system_actor"`

          default: system_actor

        - `service: optional string or null`

          Name of the automated process that performed the action, when known.

      - `AgentActor object`

        An agent acting under its own identity rather than a user's.

        - `type: optional "agent_actor"`

          default: agent_actor

        - `agent_id: string`

          The agent's ID, such as "cagt_01HX...".

      - `AdminAPIKeyActor object`

        - `type: optional "admin_api_key_actor"`

          default: admin_api_key_actor

        - `admin_api_key_id: string`

        - `ip_address: string`

        - `user_agent: string`

      - `ServiceAccountActor object`

        - `type: optional "service_account_actor"`

          default: service_account_actor

        - `ip_address: string`

        - `service_account_id: string`

        - `user_agent: string`

      - `ScimDirectorySyncActor object`

        - `type: optional "scim_directory_sync_actor"`

          default: scim_directory_sync_actor

        - `directory_id: string`

        - `workos_event_id: string`

        - `idp_connection_type: optional string or null`

      - `FederatedIdentityActor object`

        A federated external workload authenticated via a verified OIDC token.

        Carries the verified issuer, subject, and audience claims from the
        presented JWT.

        - `type: optional "federated_identity_actor"`

          default: federated_identity_actor

        - `issuer: string`

        - `subject: string`

        - `audience: optional array of string`

        - `ip_address: optional string or null`

        - `user_agent: optional string or null`

      - `FederatedActor object`

        An external identity asserted by a trusted provider — a cloud-provider
        gateway or a customer-registered federation issuer — acting without an
        Anthropic-provisioned account or service account.

        - `type: optional "federated_actor"`

          default: federated_actor

        - `provider: Aws or Azure or Gcp or Oidc`

          - `Aws object`

            Asserting party: the AWS account the organization is bound to.

            - `type: optional "aws"`

              default: aws

            - `account_id: string`

            - `signed_principal: string`

              The AWS-signed ARN of the IAM principal that requested the token.

          - `Azure object`

            Asserting party: the Azure subscription the organization is bound to.

            - `type: optional "azure"`

              default: azure

            - `subscription_id: string`

          - `Gcp object`

            Asserting party: the GCP project the organization is bound to.

            - `type: optional "gcp"`

              default: gcp

            - `project_number: string`

          - `Oidc object`

            Asserting party: a customer-registered OIDC federation issuer.

            - `type: optional "oidc"`

              default: oidc

            - `issuer: optional string or null`

              The federation issuer's URL. Null when the presented credential failed verification.

        - `ip_address: optional string or null`

        - `subject: optional string or null`

          The provider's verified identifier for the caller; its form depends on the provider.

        - `user_agent: optional string or null`

      - `AttestedDeviceActor object`

        An attested mobile device authenticated via Apple App Attest.

        - `type: optional "attested_device_actor"`

          default: attested_device_actor

        - `external_client_id: string`

        - `kid_hash: string`

        - `ip_address: optional string or null`

        - `user_agent: optional string or null`

    - `gitlab_configuration_id: string`

      ID of the GitLab configuration.

    - `id: optional string`

      Unique identifier for the activity, e.g. `activity_abcd1234`.

    - `created_at: optional string`

      When this activity occurred.

      format: date-time

    - `display_name: optional string or null`

      Display name given to the configuration.

    - `hostname: optional string or null`

      Hostname of the GitLab instance.

    - `organization_id: optional string or null`

      ID of the organization this activity is associated with.

    - `organization_uuid: optional string or null`

      Organization UUID where the activity occurred. Null when the activity is not tied to an organization (for example, login and logout events or calls to the Compliance API).

    - `port: optional number or null`

      Custom port, if not the HTTPS default (443).
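
    `hostname` and `port` together locate the GitLab instance. As a minimal sketch, assuming the instance is reached over HTTPS and that a missing or null `port` means the default port 443, the two fields can be combined into an origin. `gitlabOrigin` is a hypothetical helper.

    ```typescript
    // The subset of activity fields this sketch reads.
    interface GitlabEndpoint {
      hostname?: string | null;
      port?: number | null;
    }

    const HTTPS_DEFAULT_PORT = 443;

    // Hypothetical helper: returns null when the activity carries no hostname.
    function gitlabOrigin(activity: GitlabEndpoint): string | null {
      if (!activity.hostname) return null;
      // Assumption: an absent or null port means the HTTPS default.
      const port = activity.port ?? HTTPS_DEFAULT_PORT;
      // The default port is left out of the origin.
      return port === HTTPS_DEFAULT_PORT
        ? `https://${activity.hostname}`
        : `https://${activity.hostname}:${port}`;
    }
    ```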

  - `GitlabConfigurationDeleted object`

    An organization admin deleted a self-managed GitLab configuration.

    - `type: optional "gitlab_configuration_deleted"`

      default: gitlab_configuration_deleted

    - `actor: APIActor or UserActor or UnauthenticatedUserActor or 9 more`

      - `APIActor object`

        - `type: optional "api_actor"`

          default: api_actor

        - `api_key_id: string`

        - `ip_address: string`

        - `user_agent: string`

      - `UserActor object`

        - `type: optional "user_actor"`

          default: user_actor

        - `email_address: string`

          format: email

        - `ip_address: string`

        - `user_agent: string`

        - `user_id: string`

      - `UnauthenticatedUserActor object`

        - `type: optional "unauthenticated_user_actor"`

          default: unauthenticated_user_actor

        - `ip_address: string`

        - `user_agent: string`

        - `unauthenticated_email_address: optional string or null`

          format: email

      - `AnthropicActor object`

        - `type: optional "anthropic_actor"`

          default: anthropic_actor

        - `email_address: optional string or null`

          format: email

      - `SystemActor object`

        Automated background processing performed by Anthropic systems, acting
        without a user or customer credential.

        - `type: optional "system_actor"`

          default: system_actor

        - `service: optional string or null`

          Name of the automated process that performed the action, when known.

      - `AgentActor object`

        An agent acting under its own identity rather than a user's.

        - `type: optional "agent_actor"`

          default: agent_actor

        - `agent_id: string`

          The agent's ID, such as "cagt_01HX...".

      - `AdminAPIKeyActor object`

        - `type: optional "admin_api_key_actor"`

          default: admin_api_key_actor

        - `admin_api_key_id: string`

        - `ip_address: string`

        - `user_agent: string`

      - `ServiceAccountActor object`

        - `type: optional "service_account_actor"`

          default: service_account_actor

        - `ip_address: string`

        - `service_account_id: string`

        - `user_agent: string`

      - `ScimDirectorySyncActor object`

        - `type: optional "scim_directory_sync_actor"`

          default: scim_directory_sync_actor

        - `directory_id: string`

        - `workos_event_id: string`

        - `idp_connection_type: optional string or null`

      - `FederatedIdentityActor object`

        A federated external workload authenticated via a verified OIDC token.

        Carries the verified issuer, subject, and audience claims from the
        presented JWT.

        - `type: optional "federated_identity_actor"`

          default: federated_identity_actor

        - `issuer: string`

        - `subject: string`

        - `audience: optional array of string`

        - `ip_address: optional string or null`

        - `user_agent: optional string or null`

      - `FederatedActor object`

        An external identity asserted by a trusted provider — a cloud-provider
        gateway or a customer-registered federation issuer — acting without an
        Anthropic-provisioned account or service account.

        - `type: optional "federated_actor"`

          default: federated_actor

        - `provider: Aws or Azure or Gcp or Oidc`

          - `Aws object`

            Asserting party: the AWS account the organization is bound to.

            - `type: optional "aws"`

              default: aws

            - `account_id: string`

            - `signed_principal: string`

              The AWS-signed ARN of the IAM principal that requested the token.

          - `Azure object`

            Asserting party: the Azure subscription the organization is bound to.

            - `type: optional "azure"`

              default: azure

            - `subscription_id: string`

          - `Gcp object`

            Asserting party: the GCP project the organization is bound to.

            - `type: optional "gcp"`

              default: gcp

            - `project_number: string`

          - `Oidc object`

            Asserting party: a customer-registered OIDC federation issuer.

            - `type: optional "oidc"`

              default: oidc

            - `issuer: optional string or null`

              The federation issuer's URL. Null when the presented credential failed verification.

        - `ip_address: optional string or null`

        - `subject: optional string or null`

          The provider's verified identifier for the caller; its form depends on the provider.

        - `user_agent: optional string or null`

      - `AttestedDeviceActor object`

        An attested mobile device authenticated via Apple App Attest.

        - `type: optional "attested_device_actor"`

          default: attested_device_actor

        - `external_client_id: string`

        - `kid_hash: string`

        - `ip_address: optional string or null`

        - `user_agent: optional string or null`

    - `gitlab_configuration_id: string`

      ID of the GitLab configuration.

    - `id: optional string`

      Unique identifier for the activity, e.g. `activity_abcd1234`.

    - `created_at: optional string`

      When this activity occurred.

      format: date-time

    - `display_name: optional string or null`

      Display name the configuration had when it was deleted.

    - `hostname: optional string or null`

      Hostname of the GitLab instance.

    - `organization_id: optional string or null`

      ID of the organization this activity is associated with.

    - `organization_uuid: optional string or null`

      Organization UUID where the activity occurred. Null when the activity is not tied to an organization (for example, login and logout events or calls to the Compliance API).

    - `port: optional number or null`

      Custom port, if not the HTTPS default (443).
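
    `actor` is a union of twelve object shapes, and each shape identifies the caller through different fields. The sketch below switches on `type` to build a one-line summary of a deletion. It assumes `type` is present on every actor even though the schema marks it optional, and it models only the fields it reads. `actorLabel`, `describeDeletion`, and the label wording are hypothetical.

    ```typescript
    // Assumption: `type` is always present, so it can act as the discriminant.
    type Actor =
      | { type: "api_actor"; api_key_id: string }
      | { type: "user_actor"; email_address: string }
      | { type: "unauthenticated_user_actor"; unauthenticated_email_address?: string | null }
      | { type: "anthropic_actor"; email_address?: string | null }
      | { type: "system_actor"; service?: string | null }
      | { type: "agent_actor"; agent_id: string }
      | { type: "admin_api_key_actor"; admin_api_key_id: string }
      | { type: "service_account_actor"; service_account_id: string }
      | { type: "scim_directory_sync_actor"; directory_id: string }
      | { type: "federated_identity_actor"; issuer: string; subject: string }
      | { type: "federated_actor"; provider: { type?: string }; subject?: string | null }
      | { type: "attested_device_actor"; external_client_id: string };

    // Hypothetical helper: picks an identifying field for each actor shape.
    function actorLabel(actor: Actor): string {
      switch (actor.type) {
        case "api_actor":
          return `API key ${actor.api_key_id}`;
        case "user_actor":
          return actor.email_address;
        case "unauthenticated_user_actor":
          return actor.unauthenticated_email_address ?? "unauthenticated user";
        case "anthropic_actor":
          return actor.email_address ?? "Anthropic";
        case "system_actor":
          return `system (${actor.service ?? "unknown process"})`;
        case "agent_actor":
          return `agent ${actor.agent_id}`;
        case "admin_api_key_actor":
          return `admin API key ${actor.admin_api_key_id}`;
        case "service_account_actor":
          return `service account ${actor.service_account_id}`;
        case "scim_directory_sync_actor":
          return `SCIM directory ${actor.directory_id}`;
        case "federated_identity_actor":
          return `${actor.subject} (issuer ${actor.issuer})`;
        case "federated_actor":
          return `${actor.subject ?? "unknown subject"} via ${actor.provider.type ?? "unknown provider"}`;
        case "attested_device_actor":
          return `device ${actor.external_client_id}`;
      }
    }

    // Hypothetical helper: falls back to the configuration ID when no display name was recorded.
    function describeDeletion(activity: {
      actor: Actor;
      gitlab_configuration_id: string;
      display_name?: string | null;
    }): string {
      const name = activity.display_name ?? activity.gitlab_configuration_id;
      return `${actorLabel(activity.actor)} deleted GitLab configuration ${name}`;
    }
    ```

    Because the `switch` has no `default` branch, the compiler in strict mode reports a missing return if a shape is added to `Actor` without a matching `case`.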

  - `GitlabConfigurationUpdated object`

    An organization admin updated a self-managed GitLab configuration. Previous and new values are recorded as field pairs only for settings that changed in the update. Secret credentials are never recorded; the activity notes only whether they were replaced.

    - `type: optional "gitlab_configuration_updated"`

      default: gitlab_configuration_updated

    - `actor: APIActor or UserActor or UnauthenticatedUserActor or 9 more`

      - `APIActor object`

        - `type: optional "api_actor"`

          default: api_actor

        - `api_key_id: string`

        - `ip_address: string`

        - `user_agent: string`

      - `UserActor object`

        - `type: optional "user_actor"`

          default: user_actor

        - `email_address: string`

          format: email

        - `ip_address: string`

        - `user_agent: string`

        - `user_id: string`

      - `UnauthenticatedUserActor object`

        - `type: optional "unauthenticated_user_actor"`

          default: unauthenticated_user_actor

        - `ip_address: string`

        - `user_agent: string`

        - `unauthenticated_email_address: optional string or null`

          format: email

      - `AnthropicActor object`

        - `type: optional "anthropic_actor"`

          default: anthropic_actor

        - `email_address: optional string or null`

          format: email

      - `SystemActor object`

        Automated background processing performed by Anthropic systems, acting
        without a user or customer credential.

        - `type: optional "system_actor"`

          default: system_actor

        - `service: optional string or null`

          Name of the automated process that performed the action, when known.

      - `AgentActor object`

        An agent acting under its own identity rather than a user's.

        - `type: optional "agent_actor"`

          default: agent_actor

        - `agent_id: string`

          The agent's ID, such as "cagt_01HX...".

      - `AdminAPIKeyActor object`

        - `type: optional "admin_api_key_actor"`

          default: admin_api_key_actor

        - `admin_api_key_id: string`

        - `ip_address: string`

        - `user_agent: string`

      - `ServiceAccountActor object`

        - `type: optional "service_account_actor"`

          default: service_account_actor

        - `ip_address: string`

        - `service_account_id: string`

        - `user_agent: string`

      - `ScimDirectorySyncActor object`

        - `type: optional "scim_directory_sync_actor"`

          default: scim_directory_sync_actor

        - `directory_id: string`

        - `workos_event_id: string`

        - `idp_connection_type: optional string or null`

      - `FederatedIdentityActor object`

        A federated external workload authenticated via a verified OIDC token.

        Carries the verified issuer, subject, and audience claims from the
        presented JWT.

        - `type: optional "federated_identity_actor"`

          default: federated_identity_actor

        - `issuer: string`

        - `subject: string`

        - `audience: optional array of string`

        - `ip_address: optional string or null`

        - `user_agent: optional string or null`

      - `FederatedActor object`

        An external identity asserted by a trusted provider — a cloud-provider
        gateway or a customer-registered federation issuer — acting without an
        Anthropic-provisioned account or service account.

        - `type: optional "federated_actor"`

          default: federated_actor

        - `provider: Aws or Azure or Gcp or Oidc`

          - `Aws object`

            Asserting party: the AWS account the organization is bound to.

            - `type: optional "aws"`

              default: aws

            - `account_id: string`

            - `signed_principal: string`

              The AWS-signed ARN of the IAM principal that requested the token.

          - `Azure object`

            Asserting party: the Azure subscription the organization is bound to.

            - `type: optional "azure"`

              default: azure

            - `subscription_id: string`

          - `Gcp object`

            Asserting party: the GCP project the organization is bound to.

            - `type: optional "gcp"`

              default: gcp

            - `project_number: string`

          - `Oidc object`

            Asserting party: a customer-registered OIDC federation issuer.

            - `type: optional "oidc"`

              default: oidc

            - `issuer: optional string or null`

              The federation issuer's URL. Null when the presented credential failed verification.

        - `ip_address: optional string or null`

        - `subject: optional string or null`

          The provider's verified identifier for the caller; its form depends on the provider.

        - `user_agent: optional string or null`

      - `AttestedDeviceActor object`

        An attested mobile device authenticated via Apple App Attest.

        - `type: optional "attested_device_actor"`

          default: attested_device_actor

        - `external_client_id: string`

        - `kid_hash: string`

        - `ip_address: optional string or null`

        - `user_agent: optional string or null`

    - `gitlab_configuration_id: string`

      ID of the GitLab configuration.

    - `id: optional string`

      Unique identifier for the activity, e.g. `activity_abcd1234`.

    - `access_token_updated: optional boolean or null`

      Whether the access token was replaced in this update.

    - `created_at: optional string`

      When this activity occurred.

      format: date-time

    - `custom_ca_certificate_updated: optional boolean or null`

      Whether the custom CA certificate was replaced in this update.

    - `display_name: optional string or null`

      New display name, if it changed in this update.

    - `hostname: optional string or null`

      Hostname of the GitLab instance (immutable; included for context).

    - `is_active: optional boolean or null`

      New active state, if it changed in this update.

    - `organization_id: optional string or null`

      ID of the organization this activity is associated with.

    - `organization_uuid: optional string or null`

      Organization UUID where the activity occurred. Null when the activity is not tied to an organization (for example, login and logout events or calls to the Compliance API).

    - `port: optional number or null`

      New port, if it changed in this update.

    - `previous_display_name: optional string or null`

      Previous display name, if it changed in this update.

    - `previous_is_active: optional boolean or null`

      Previous active state, if it changed in this update.

    - `previous_port: optional number or null`

      Previous port, if it changed in this update.
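
    Since only changed settings carry a previous/new pair and credentials appear only as replacement flags, a change list can be derived from a single activity. This is a minimal sketch, assuming an unchanged setting has both fields of its pair absent or null. `listChanges` and its output format are hypothetical.

    ```typescript
    // The subset of activity fields this sketch reads.
    interface GitlabConfigurationUpdate {
      display_name?: string | null;
      previous_display_name?: string | null;
      is_active?: boolean | null;
      previous_is_active?: boolean | null;
      port?: number | null;
      previous_port?: number | null;
      access_token_updated?: boolean | null;
      custom_ca_certificate_updated?: boolean | null;
    }

    // Hypothetical helper: returns one human-readable entry per change.
    function listChanges(update: GitlabConfigurationUpdate): string[] {
      const changes: string[] = [];
      const pairs: [string, unknown, unknown][] = [
        ["display_name", update.previous_display_name, update.display_name],
        ["is_active", update.previous_is_active, update.is_active],
        ["port", update.previous_port, update.port],
      ];
      for (const [field, before, after] of pairs) {
        // Assumption: both sides empty means the setting did not change.
        if (before == null && after == null) continue;
        // `??` keeps falsy values such as `false`, which `||` would discard.
        changes.push(`${field}: ${String(before ?? "unset")} -> ${String(after ?? "unset")}`);
      }
      // These fields are booleans, so only the fact of replacement is reported.
      if (update.access_token_updated) changes.push("access token replaced");
      if (update.custom_ca_certificate_updated) changes.push("custom CA certificate replaced");
      return changes;
    }
    ```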

  - `ClaudeGdriveIntegrationCreated object`

    A Google Drive integration was enabled for the organization.

    - `type: optional "claude_gdrive_integration_created"`

      default: claude_gdrive_integration_created

    - `actor: APIActor or UserActor or UnauthenticatedUserActor or 9 more`

      - `APIActor object`

        - `type: optional "api_actor"`

          default: api_actor

        - `api_key_id: string`

        - `ip_address: string`

        - `user_agent: string`

      - `UserActor object`

        - `type: optional "user_actor"`

          default: user_actor

        - `email_address: string`

          format: email

        - `ip_address: string`

        - `user_agent: string`

        - `user_id: string`

      - `UnauthenticatedUserActor object`

        - `type: optional "unauthenticated_user_actor"`

          default: unauthenticated_user_actor

        - `ip_address: string`

        - `user_agent: string`

        - `unauthenticated_email_address: optional string or null`

          format: email

      - `AnthropicActor object`

        - `type: optional "anthropic_actor"`

          default: anthropic_actor

        - `email_address: optional string or null`

          format: email

      - `SystemActor object`

        Automated background processing performed by Anthropic systems, acting
        without a user or customer credential.

        - `type: optional "system_actor"`

          default: system_actor

        - `service: optional string or null`

          Name of the automated process that performed the action, when known.

      - `AgentActor object`

        An agent acting under its own identity rather than a user's.

        - `type: optional "agent_actor"`

          default: agent_actor

        - `agent_id: string`

          The agent's ID, such as "cagt_01HX...".

      - `AdminAPIKeyActor object`

        - `type: optional "admin_api_key_actor"`

          default: admin_api_key_actor

        - `admin_api_key_id: string`

        - `ip_address: string`

        - `user_agent: string`

      - `ServiceAccountActor object`

        - `type: optional "service_account_actor"`

          default: service_account_actor

        - `ip_address: string`

        - `service_account_id: string`

        - `user_agent: string`

      - `ScimDirectorySyncActor object`

        - `type: optional "scim_directory_sync_actor"`

          default: scim_directory_sync_actor

        - `directory_id: string`

        - `workos_event_id: string`

        - `idp_connection_type: optional string or null`

      - `FederatedIdentityActor object`

        A federated external workload authenticated via a verified OIDC token.

        Carries the verified issuer, subject, and audience claims from the
        presented JWT.

        - `type: optional "federated_identity_actor"`

          default: federated_identity_actor

        - `issuer: string`

        - `subject: string`

        - `audience: optional array of string`

        - `ip_address: optional string or null`

        - `user_agent: optional string or null`

      - `FederatedActor object`

        An external identity asserted by a trusted provider — a cloud-provider
        gateway or a customer-registered federation issuer — acting without an
        Anthropic-provisioned account or service account.

        - `type: optional "federated_actor"`

          default: federated_actor

        - `provider: Aws or Azure or Gcp or Oidc`

          - `Aws object`

            Asserting party: the AWS account the organization is bound to.

            - `type: optional "aws"`

              default: aws

            - `account_id: string`

            - `signed_principal: string`

              The AWS-signed ARN of the IAM principal that requested the token.

          - `Azure object`

            Asserting party: the Azure subscription the organization is bound to.

            - `type: optional "azure"`

              default: azure

            - `subscription_id: string`

          - `Gcp object`

            Asserting party: the GCP project the organization is bound to.

            - `type: optional "gcp"`

              default: gcp

            - `project_number: string`

          - `Oidc object`

            Asserting party: a customer-registered OIDC federation issuer.

            - `type: optional "oidc"`

              default: oidc

            - `issuer: optional string or null`

              The federation issuer's URL. Null when the presented credential failed verification.

        - `ip_address: optional string or null`

        - `subject: optional string or null`

          The provider's verified identifier for the caller; its form depends on the provider.

        - `user_agent: optional string or null`

      - `AttestedDeviceActor object`

        An attested mobile device authenticated via Apple App Attest.

        - `type: optional "attested_device_actor"`

          default: attested_device_actor

        - `external_client_id: string`

        - `kid_hash: string`

        - `ip_address: optional string or null`

        - `user_agent: optional string or null`

    - `integration_id: string`

      Tagged ID of the Google Drive integration, e.g. "claude_sync_source_01HX...".

    - `id: optional string`

      Unique identifier for the activity, e.g. "activity_abcd1234".

    - `attestations: optional array of object`

      Legal attestations given with this change, such as "safe_for_phi"; empty when the request carried none.

      - `type: string`

        Attestation type, such as "safe_for_phi" (acceptance of the HIPAA notice shown for the change).

      - `content_hash: string`

        Digest identifying the version of the legal text that was accepted, as reported by the actor's client. It is not verified against a known document.

    - `created_at: optional string`

      When this activity occurred.

      format: date-time

    - `folder_id: optional string or null`

      Identifier of the Google Drive folder the integration is connected to, when known.

    - `organization_id: optional string or null`

      ID of the organization this activity is associated with.

    - `organization_uuid: optional string or null`

      Organization UUID where the activity occurred. Null when the activity is not tied to an organization (for example, login and logout events or calls to the Compliance API).
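
Because `content_hash` is reported by the client and not verified, a consumer may want to compare it against its own record of reviewed legal texts. The following is a minimal sketch, assuming the activity has already been decoded from JSON. The helper name, the set of known hashes, and all sample values are hypothetical, and the digest format is not specified here.

```python
def unrecognized_attestations(activity: dict, known_hashes: set) -> list:
    """Hypothetical helper: return attestations whose digest is not in known_hashes."""
    # `attestations` is optional and may be empty, so fall back to an empty list.
    attestations = activity.get("attestations") or []
    return [a for a in attestations if a["content_hash"] not in known_hashes]


# Assumption: placeholder values only; real digests will look different.
activity = {
    "integration_id": "claude_sync_source_EXAMPLE",
    "attestations": [
        {"type": "safe_for_phi", "content_hash": "hash-of-reviewed-text"},
        {"type": "safe_for_phi", "content_hash": "hash-of-unknown-text"},
    ],
}
flagged = unrecognized_attestations(activity, {"hash-of-reviewed-text"})
print([a["content_hash"] for a in flagged])  # ['hash-of-unknown-text']
```

A match only shows that the client reported a digest you recognize; it does not prove which text was displayed.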

  - `ClaudeGdriveIntegrationDeleted object`

    A Google Drive integration was disabled for the organization.

    - `type: optional "claude_gdrive_integration_deleted"`

      default: claude_gdrive_integration_deleted

    - `actor: APIActor or UserActor or UnauthenticatedUserActor or 9 more`

      - `APIActor object`

        - `type: optional "api_actor"`

          default: api_actor

        - `api_key_id: string`

        - `ip_address: string`

        - `user_agent: string`

      - `UserActor object`

        - `type: optional "user_actor"`

          default: user_actor

        - `email_address: string`

          format: email

        - `ip_address: string`

        - `user_agent: string`

        - `user_id: string`

      - `UnauthenticatedUserActor object`

        - `type: optional "unauthenticated_user_actor"`

          default: unauthenticated_user_actor

        - `ip_address: string`

        - `user_agent: string`

        - `unauthenticated_email_address: optional string or null`

          format: email

      - `AnthropicActor object`

        - `type: optional "anthropic_actor"`

          default: anthropic_actor

        - `email_address: optional string or null`

          format: email

      - `SystemActor object`

        Automated background processing performed by Anthropic systems, acting
        without a user or customer credential.

        - `type: optional "system_actor"`

          default: system_actor

        - `service: optional string or null`

          Name of the automated process that performed the action, when known.

      - `AgentActor object`

        An agent acting under its own identity rather than a user's.

        - `type: optional "agent_actor"`

          default: agent_actor

        - `agent_id: string`

          The agent's ID, such as "cagt_01HX...".

      - `AdminAPIKeyActor object`

        - `type: optional "admin_api_key_actor"`

          default: admin_api_key_actor

        - `admin_api_key_id: string`

        - `ip_address: string`

        - `user_agent: string`

      - `ServiceAccountActor object`

        - `type: optional "service_account_actor"`

          default: service_account_actor

        - `ip_address: string`

        - `service_account_id: string`

        - `user_agent: string`

      - `ScimDirectorySyncActor object`

        - `type: optional "scim_directory_sync_actor"`

          default: scim_directory_sync_actor

        - `directory_id: string`

        - `workos_event_id: string`

        - `idp_connection_type: optional string or null`

      - `FederatedIdentityActor object`

        A federated external workload authenticated via a verified OIDC token.

        Carries the verified issuer, subject, and audience claims from the
        presented JWT.

        - `type: optional "federated_identity_actor"`

          default: federated_identity_actor

        - `issuer: string`

        - `subject: string`

        - `audience: optional array of string`

        - `ip_address: optional string or null`

        - `user_agent: optional string or null`

      - `FederatedActor object`

        An external identity asserted by a trusted provider — a cloud-provider
        gateway or a customer-registered federation issuer — acting without an
        Anthropic-provisioned account or service account.

        - `type: optional "federated_actor"`

          default: federated_actor

        - `provider: Aws or Azure or Gcp or Oidc`

          - `Aws object`

            Asserting party: the AWS account the organization is bound to.

            - `type: optional "aws"`

              default: aws

            - `account_id: string`

            - `signed_principal: string`

              The AWS-signed ARN of the IAM principal that requested the token.

          - `Azure object`

            Asserting party: the Azure subscription the organization is bound to.

            - `type: optional "azure"`

              default: azure

            - `subscription_id: string`

          - `Gcp object`

            Asserting party: the GCP project the organization is bound to.

            - `type: optional "gcp"`

              default: gcp

            - `project_number: string`

          - `Oidc object`

            Asserting party: a customer-registered OIDC federation issuer.

            - `type: optional "oidc"`

              default: oidc

            - `issuer: optional string or null`

              The federation issuer's URL. Null when the presented credential failed verification.

        - `ip_address: optional string or null`

        - `subject: optional string or null`

          The provider's verified identifier for the caller; its form depends on the provider.

        - `user_agent: optional string or null`

      - `AttestedDeviceActor object`

        An attested mobile device authenticated via Apple App Attest.

        - `type: optional "attested_device_actor"`

          default: attested_device_actor

        - `external_client_id: string`

        - `kid_hash: string`

        - `ip_address: optional string or null`

        - `user_agent: optional string or null`

    - `integration_id: string`

      Tagged ID of the Google Drive integration, e.g. "claude_sync_source_01HX...".

    - `id: optional string`

      Unique identifier for the activity, e.g. "activity_abcd1234".

    - `created_at: optional string`

      When this activity occurred.

      format: date-time

    - `folder_id: optional string or null`

      Identifier of the Google Drive folder the integration was connected to, when known.

    - `organization_id: optional string or null`

      ID of the organization this activity is associated with.

    - `organization_uuid: optional string or null`

      Organization UUID where the activity occurred. Null when the activity is not tied to an organization (for example, login and logout events or calls to the Compliance API).
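
The `actor` field is a union whose variants carry different identifying fields, and `FederatedActor` nests a second union in `provider`. The sketch below shows one way to reduce any variant to a short label by switching on `type`. The field names come from the schema above; the choice of one identifying field per variant, the label format, the helper names, and the sample values are assumptions.

```python
# Assumption: one identifying field chosen per actor variant, for display only.
ID_FIELD = {
    "api_actor": "api_key_id",
    "user_actor": "user_id",
    "unauthenticated_user_actor": "unauthenticated_email_address",
    "anthropic_actor": "email_address",
    "system_actor": "service",
    "agent_actor": "agent_id",
    "admin_api_key_actor": "admin_api_key_id",
    "service_account_actor": "service_account_id",
    "scim_directory_sync_actor": "directory_id",
    "federated_identity_actor": "subject",
    "attested_device_actor": "external_client_id",
}

# Field that names the asserting party for each federated provider variant.
PROVIDER_FIELD = {
    "aws": "account_id",
    "azure": "subscription_id",
    "gcp": "project_number",
    "oidc": "issuer",
}


def describe_actor(actor: dict) -> str:
    """Hypothetical helper: build a label, using "-" for null or missing values."""
    kind = actor.get("type", "unknown")  # `type` is optional in the schema
    if kind == "federated_actor":
        provider = actor["provider"]
        name = provider.get("type", "unknown")
        party = provider.get(PROVIDER_FIELD.get(name, ""))
        return f"{kind}:{name}:{party or '-'}:{actor.get('subject') or '-'}"
    value = actor.get(ID_FIELD.get(kind, ""))
    return f"{kind}:{value or '-'}"


print(describe_actor({"type": "system_actor", "service": None}))  # system_actor:-
print(describe_actor({
    "type": "federated_actor",
    "provider": {"type": "gcp", "project_number": "123456789012"},
    "subject": None,
}))  # federated_actor:gcp:123456789012:-
```

An unrecognized `type` still yields a label instead of raising an error.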

  - `ClaudeGdriveIntegrationUpdated object`

    A Google Drive integration's configuration was updated.

    - `type: optional "claude_gdrive_integration_updated"`

      default: claude_gdrive_integration_updated

    - `actor: APIActor or UserActor or UnauthenticatedUserActor or 9 more`

      - `APIActor object`

        - `type: optional "api_actor"`

          default: api_actor

        - `api_key_id: string`

        - `ip_address: string`

        - `user_agent: string`

      - `UserActor object`

        - `type: optional "user_actor"`

          default: user_actor

        - `email_address: string`

          format: email

        - `ip_address: string`

        - `user_agent: string`

        - `user_id: string`

      - `UnauthenticatedUserActor object`

        - `type: optional "unauthenticated_user_actor"`

          default: unauthenticated_user_actor

        - `ip_address: string`

        - `user_agent: string`

        - `unauthenticated_email_address: optional string or null`

          format: email

      - `AnthropicActor object`

        - `type: optional "anthropic_actor"`

          default: anthropic_actor

        - `email_address: optional string or null`

          format: email

      - `SystemActor object`

        Automated background processing performed by Anthropic systems, acting
        without a user or customer credential.

        - `type: optional "system_actor"`

          default: system_actor

        - `service: optional string or null`

          Name of the automated process that performed the action, when known.

      - `AgentActor object`

        An agent acting under its own identity rather than a user's.

        - `type: optional "agent_actor"`

          default: agent_actor

        - `agent_id: string`

          The agent's ID, such as "cagt_01HX...".

      - `AdminAPIKeyActor object`

        - `type: optional "admin_api_key_actor"`

          default: admin_api_key_actor

        - `admin_api_key_id: string`

        - `ip_address: string`

        - `user_agent: string`

      - `ServiceAccountActor object`

        - `type: optional "service_account_actor"`

          default: service_account_actor

        - `ip_address: string`

        - `service_account_id: string`

        - `user_agent: string`

      - `ScimDirectorySyncActor object`

        - `type: optional "scim_directory_sync_actor"`

          default: scim_directory_sync_actor

        - `directory_id: string`

        - `workos_event_id: string`

        - `idp_connection_type: optional string or null`

      - `FederatedIdentityActor object`

        A federated external workload authenticated via a verified OIDC token.

        Carries the verified issuer, subject, and audience claims from the
        presented JWT.

        - `type: optional "federated_identity_actor"`

          default: federated_identity_actor

        - `issuer: string`

        - `subject: string`

        - `audience: optional array of string`

        - `ip_address: optional string or null`

        - `user_agent: optional string or null`

      - `FederatedActor object`

        An external identity asserted by a trusted provider — a cloud-provider
        gateway or a customer-registered federation issuer — acting without an
        Anthropic-provisioned account or service account.

        - `type: optional "federated_actor"`

          default: federated_actor

        - `provider: Aws or Azure or Gcp or Oidc`

          - `Aws object`

            Asserting party: the AWS account the organization is bound to.

            - `type: optional "aws"`

              default: aws

            - `account_id: string`

            - `signed_principal: string`

              The AWS-signed ARN of the IAM principal that requested the token.

          - `Azure object`

            Asserting party: the Azure subscription the organization is bound to.

            - `type: optional "azure"`

              default: azure

            - `subscription_id: string`

          - `Gcp object`

            Asserting party: the GCP project the organization is bound to.

            - `type: optional "gcp"`

              default: gcp

            - `project_number: string`

          - `Oidc object`

            Asserting party: a customer-registered OIDC federation issuer.

            - `type: optional "oidc"`

              default: oidc

            - `issuer: optional string or null`

              The federation issuer's URL. Null when the presented credential failed verification.

        - `ip_address: optional string or null`

        - `subject: optional string or null`

          The provider's verified identifier for the caller; its form depends on the provider.

        - `user_agent: optional string or null`

      - `AttestedDeviceActor object`

        An attested mobile device authenticated via Apple App Attest.

        - `type: optional "attested_device_actor"`

          default: attested_device_actor

        - `external_client_id: string`

        - `kid_hash: string`

        - `ip_address: optional string or null`

        - `user_agent: optional string or null`

    - `integration_id: string`

      Tagged ID of the Google Drive integration, e.g. "claude_sync_source_01HX...".

    - `id: optional string`

      Unique identifier for the activity, e.g. "activity_abcd1234".

    - `created_at: optional string`

      When this activity occurred.

      format: date-time

    - `folder_id: optional string or null`

      Identifier of the Google Drive folder the integration is connected to, when known.

    - `organization_id: optional string or null`

      ID of the organization this activity is associated with.

    - `organization_uuid: optional string or null`

      Organization UUID where the activity occurred. Null when the activity is not tied to an organization (for example, login and logout events or calls to the Compliance API).
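
The Google Drive activities share `integration_id`, so replaying them in `created_at` order gives an approximate last-known state for each integration. This is a minimal sketch, assuming the input holds only Google Drive integration activities and that a null `folder_id` means "unknown" rather than "disconnected". The helper names and sample values are hypothetical.

```python
from datetime import datetime


def parse_time(value: str) -> datetime:
    # fromisoformat accepts a trailing "Z" only in Python 3.11 and later.
    return datetime.fromisoformat(value.replace("Z", "+00:00"))


def latest_state(activities: list) -> dict:
    """Hypothetical helper: map integration_id to its last-known folder and status."""
    state = {}
    # `created_at` is optional; undated activities cannot be ordered, so skip them.
    dated = [a for a in activities if a.get("created_at")]
    for a in sorted(dated, key=lambda item: parse_time(item["created_at"])):
        entry = state.setdefault(
            a["integration_id"], {"folder_id": None, "disabled": False}
        )
        # Assumption: a null folder_id should not erase a previously seen value.
        if a.get("folder_id") is not None:
            entry["folder_id"] = a["folder_id"]
        entry["disabled"] = a.get("type") == "claude_gdrive_integration_deleted"
    return state


# Placeholder activities, deliberately out of order.
activities = [
    {"type": "claude_gdrive_integration_deleted", "integration_id": "sync_a",
     "folder_id": None, "created_at": "2025-01-02T00:00:00Z"},
    {"type": "claude_gdrive_integration_updated", "integration_id": "sync_a",
     "folder_id": "folder_1", "created_at": "2025-01-01T00:00:00Z"},
]
print(latest_state(activities))
# {'sync_a': {'folder_id': 'folder_1', 'disabled': True}}
```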

  - `GroupCreated object`

    A group was created, either by an RBAC admin or through SCIM provisioning.

    - `type: optional "group_created"`

      default: group_created

    - `actor: APIActor or UserActor or UnauthenticatedUserActor or 9 more`

      - `APIActor object`

        - `type: optional "api_actor"`

          default: api_actor

        - `api_key_id: string`

        - `ip_address: string`

        - `user_agent: string`

      - `UserActor object`

        - `type: optional "user_actor"`

          default: user_actor

        - `email_address: string`

          format: email

        - `ip_address: string`

        - `user_agent: string`

        - `user_id: string`

      - `UnauthenticatedUserActor object`

        - `type: optional "unauthenticated_user_actor"`

          default: unauthenticated_user_actor

        - `ip_address: string`

        - `user_agent: string`

        - `unauthenticated_email_address: optional string or null`

          format: email

      - `AnthropicActor object`

        - `type: optional "anthropic_actor"`

          default: anthropic_actor

        - `email_address: optional string or null`

          format: email

      - `SystemActor object`

        Automated background processing performed by Anthropic systems, acting
        without a user or customer credential.

        - `type: optional "system_actor"`

          default: system_actor

        - `service: optional string or null`

          Name of the automated process that performed the action, when known.

      - `AgentActor object`

        An agent acting under its own identity rather than a user's.

        - `type: optional "agent_actor"`

          default: agent_actor

        - `agent_id: string`

          The agent's ID, such as "cagt_01HX...".

      - `AdminAPIKeyActor object`

        - `type: optional "admin_api_key_actor"`

          default: admin_api_key_actor

        - `admin_api_key_id: string`

        - `ip_address: string`

        - `user_agent: string`

      - `ServiceAccountActor object`

        - `type: optional "service_account_actor"`

          default: service_account_actor

        - `ip_address: string`

        - `service_account_id: string`

        - `user_agent: string`

      - `ScimDirectorySyncActor object`

        - `type: optional "scim_directory_sync_actor"`

          default: scim_directory_sync_actor

        - `directory_id: string`

        - `workos_event_id: string`

        - `idp_connection_type: optional string or null`

      - `FederatedIdentityActor object`

        A federated external workload authenticated via a verified OIDC token.

        Carries the verified issuer, subject, and audience claims from the
        presented JWT.

        - `type: optional "federated_identity_actor"`

          default: federated_identity_actor

        - `issuer: string`

        - `subject: string`

        - `audience: optional array of string`

        - `ip_address: optional string or null`

        - `user_agent: optional string or null`

      - `FederatedActor object`

        An external identity asserted by a trusted provider — a cloud-provider
        gateway or a customer-registered federation issuer — acting without an
        Anthropic-provisioned account or service account.

        - `type: optional "federated_actor"`

          default: federated_actor

        - `provider: Aws or Azure or Gcp or Oidc`

          - `Aws object`

            Asserting party: the AWS account the organization is bound to.

            - `type: optional "aws"`

              default: aws

            - `account_id: string`

            - `signed_principal: string`

              The AWS-signed ARN of the IAM principal that requested the token.

          - `Azure object`

            Asserting party: the Azure subscription the organization is bound to.

            - `type: optional "azure"`

              default: azure

            - `subscription_id: string`

          - `Gcp object`

            Asserting party: the GCP project the organization is bound to.

            - `type: optional "gcp"`

              default: gcp

            - `project_number: string`

          - `Oidc object`

            Asserting party: a customer-registered OIDC federation issuer.

            - `type: optional "oidc"`

              default: oidc

            - `issuer: optional string or null`

              The federation issuer's URL. Null when the presented credential failed verification.

        - `ip_address: optional string or null`

        - `subject: optional string or null`

          The provider's verified identifier for the caller; its form depends on the provider.

        - `user_agent: optional string or null`

      - `AttestedDeviceActor object`

        An attested mobile device authenticated via Apple App Attest.

        - `type: optional "attested_device_actor"`

          default: attested_device_actor

        - `external_client_id: string`

        - `kid_hash: string`

        - `ip_address: optional string or null`

        - `user_agent: optional string or null`

    - `group_id: string`

      Tagged ID of the created group.

    - `group_name: string`

      Name of the created group.

    - `id: optional string`

      Unique identifier for the activity, e.g. "activity_abcd1234".

    - `created_at: optional string`

      When this activity occurred.

      format: date-time

    - `organization_id: optional string or null`

      ID of the organization this activity is associated with.

    - `organization_uuid: optional string or null`

      Organization UUID where the activity occurred. Null when the activity is not tied to an organization (for example, login and logout events or calls to the Compliance API).
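
A `group_created` activity has no field that states how the group was provisioned, but the actor offers a likely signal. The sketch below assumes that SCIM provisioning is recorded with a `scim_directory_sync_actor`, which the schema does not state explicitly. The helper name and sample values are hypothetical.

```python
def split_by_source(activities: list) -> dict:
    """Hypothetical helper: bucket created group names by their likely source."""
    buckets = {"scim": [], "other": []}
    for a in activities:
        if a.get("type") != "group_created":
            continue
        # Assumption: SCIM-provisioned groups carry a SCIM directory sync actor.
        is_scim = a["actor"].get("type") == "scim_directory_sync_actor"
        buckets["scim" if is_scim else "other"].append(a["group_name"])
    return buckets


# Placeholder activities; actors are trimmed to the field the helper reads.
activities = [
    {"type": "group_created", "group_id": "g1", "group_name": "Engineering",
     "actor": {"type": "scim_directory_sync_actor"}},
    {"type": "group_created", "group_id": "g2", "group_name": "Auditors",
     "actor": {"type": "user_actor"}},
]
print(split_by_source(activities))
# {'scim': ['Engineering'], 'other': ['Auditors']}
```

The second bucket is named `other` rather than `admin` because the `actor` union also allows API keys, service accounts, and system processes.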

  - `GroupDeleted object`

    A group was deleted, either by an RBAC admin or through SCIM provisioning.

    - `type: optional "group_deleted"`

      default: group_deleted

    - `actor: APIActor or UserActor or UnauthenticatedUserActor or 9 more`

      - `APIActor object`

        - `type: optional "api_actor"`

          default: api_actor

        - `api_key_id: string`

        - `ip_address: string`

        - `user_agent: string`

      - `UserActor object`

        - `type: optional "user_actor"`

          default: user_actor

        - `email_address: string`

          format: email

        - `ip_address: string`

        - `user_agent: string`

        - `user_id: string`

      - `UnauthenticatedUserActor object`

        - `type: optional "unauthenticated_user_actor"`

          default: unauthenticated_user_actor

        - `ip_address: string`

        - `user_agent: string`

        - `unauthenticated_email_address: optional string or null`

          format: email

      - `AnthropicActor object`

        - `type: optional "anthropic_actor"`

          default: anthropic_actor

        - `email_address: optional string or null`

          format: email

      - `SystemActor object`

        Automated background processing performed by Anthropic systems, acting
        without a user or customer credential.

        - `type: optional "system_actor"`

          default: system_actor

        - `service: optional string or null`

          Name of the automated process that performed the action, when known.

      - `AgentActor object`

        An agent acting under its own identity rather than a user's.

        - `type: optional "agent_actor"`

          default: agent_actor

        - `agent_id: string`

          The agent's ID, such as "cagt_01HX...".

      - `AdminAPIKeyActor object`

        - `type: optional "admin_api_key_actor"`

          default: admin_api_key_actor

        - `admin_api_key_id: string`

        - `ip_address: string`

        - `user_agent: string`

      - `ServiceAccountActor object`

        - `type: optional "service_account_actor"`

          default: service_account_actor

        - `ip_address: string`

        - `service_account_id: string`

        - `user_agent: string`

      - `ScimDirectorySyncActor object`

        - `type: optional "scim_directory_sync_actor"`

          default: scim_directory_sync_actor

        - `directory_id: string`

        - `workos_event_id: string`

        - `idp_connection_type: optional string or null`

      - `FederatedIdentityActor object`

        A federated external workload authenticated via a verified OIDC token.

        Carries the verified issuer, subject, and audience claims from the
        presented JWT.

        - `type: optional "federated_identity_actor"`

          default: federated_identity_actor

        - `issuer: string`

        - `subject: string`

        - `audience: optional array of string`

        - `ip_address: optional string or null`

        - `user_agent: optional string or null`

      - `FederatedActor object`

        An external identity asserted by a trusted provider — a cloud-provider
        gateway or a customer-registered federation issuer — acting without an
        Anthropic-provisioned account or service account.

        - `type: optional "federated_actor"`

          default: federated_actor

        - `provider: Aws or Azure or Gcp or Oidc`

          - `Aws object`

            Asserting party: the AWS account the organization is bound to.

            - `type: optional "aws"`

              default: aws

            - `account_id: string`

            - `signed_principal: string`

              The AWS-signed ARN of the IAM principal that requested the token.

          - `Azure object`

            Asserting party: the Azure subscription the organization is bound to.

            - `type: optional "azure"`

              default: azure

            - `subscription_id: string`

          - `Gcp object`

            Asserting party: the GCP project the organization is bound to.

            - `type: optional "gcp"`

              default: gcp

            - `project_number: string`

          - `Oidc object`

            Asserting party: a customer-registered OIDC federation issuer.

            - `type: optional "oidc"`

              default: oidc

            - `issuer: optional string or null`

              The federation issuer's URL. Null when the presented credential failed verification.

        - `ip_address: optional string or null`

        - `subject: optional string or null`

          The provider's verified identifier for the caller; its form depends on the provider.

        - `user_agent: optional string or null`

      - `AttestedDeviceActor object`

        An attested mobile device authenticated via Apple App Attest.

        - `type: optional "attested_device_actor"`

          default: attested_device_actor

        - `external_client_id: string`

        - `kid_hash: string`

        - `ip_address: optional string or null`

        - `user_agent: optional string or null`

    - `group_id: string`

      Tagged ID of the deleted group.

    - `id: optional string`

      Unique identifier for the activity, e.g. "activity_abcd1234".

    - `created_at: optional string`

      When this activity occurred.

      format: date-time

    - `organization_id: optional string or null`

      ID of the organization this activity is associated with.

    - `organization_uuid: optional string or null`

      Organization UUID where the activity occurred. Null when the activity is not tied to an organization (for example, login and logout events or calls to the Compliance API).
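
Unlike `group_created`, a `group_deleted` activity carries only `group_id`, not `group_name`. One way to report a readable name is to join on `group_id` against the creation activity. This is a minimal sketch, assuming both activity types were fetched into one list; the helper name and sample values are hypothetical.

```python
def deleted_group_names(activities: list) -> dict:
    """Hypothetical helper: map each deleted group_id to its name at creation."""
    names = {
        a["group_id"]: a["group_name"]
        for a in activities
        if a.get("type") == "group_created"
    }
    # The value is None when the creation activity is not in the input.
    return {
        a["group_id"]: names.get(a["group_id"])
        for a in activities
        if a.get("type") == "group_deleted"
    }


# Assumption: placeholder IDs and names.
activities = [
    {"type": "group_created", "group_id": "g1", "group_name": "Contractors"},
    {"type": "group_deleted", "group_id": "g1"},
    {"type": "group_deleted", "group_id": "g2"},
]
print(deleted_group_names(activities))  # {'g1': 'Contractors', 'g2': None}
```

The result is the name recorded at creation, which may differ from the name the group had when it was deleted.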

  - `GroupListViewed object`

    An admin viewed the list of RBAC groups.

    - `type: optional "group_list_viewed"`

      default: group_list_viewed

    - `actor: APIActor or UserActor or UnauthenticatedUserActor or 9 more`

      - `APIActor object`

        - `type: optional "api_actor"`

          default: api_actor

        - `api_key_id: string`

        - `ip_address: string`

        - `user_agent: string`

      - `UserActor object`

        - `type: optional "user_actor"`

          default: user_actor

        - `email_address: string`

          format: email

        - `ip_address: string`

        - `user_agent: string`

        - `user_id: string`

      - `UnauthenticatedUserActor object`

        - `type: optional "unauthenticated_user_actor"`

          default: unauthenticated_user_actor

        - `ip_address: string`

        - `user_agent: string`

        - `unauthenticated_email_address: optional string or null`

          format: email

      - `AnthropicActor object`

        - `type: optional "anthropic_actor"`

          default: anthropic_actor

        - `email_address: optional string or null`

          format: email

      - `SystemActor object`

        Automated background processing performed by Anthropic systems, acting
        without a user or customer credential.

        - `type: optional "system_actor"`

          default: system_actor

        - `service: optional string or null`

          Name of the automated process that performed the action, when known.

      - `AgentActor object`

        An agent acting under its own identity rather than a user's.

        - `type: optional "agent_actor"`

          default: agent_actor

        - `agent_id: string`

          The agent's ID, such as "cagt_01HX...".

      - `AdminAPIKeyActor object`

        - `type: optional "admin_api_key_actor"`

          default: admin_api_key_actor

        - `admin_api_key_id: string`

        - `ip_address: string`

        - `user_agent: string`

      - `ServiceAccountActor object`

        - `type: optional "service_account_actor"`

          default: service_account_actor

        - `ip_address: string`

        - `service_account_id: string`

        - `user_agent: string`

      - `ScimDirectorySyncActor object`

        - `type: optional "scim_directory_sync_actor"`

          default: scim_directory_sync_actor

        - `directory_id: string`

        - `workos_event_id: string`

        - `idp_connection_type: optional string or null`

      - `FederatedIdentityActor object`

        A federated external workload authenticated via a verified OIDC token.

        Carries the verified issuer, subject, and audience claims from the
        presented JWT.

        - `type: optional "federated_identity_actor"`

          default: federated_identity_actor

        - `issuer: string`

        - `subject: string`

        - `audience: optional array of string`

        - `ip_address: optional string or null`

        - `user_agent: optional string or null`

      - `FederatedActor object`

        An external identity asserted by a trusted provider — a cloud-provider
        gateway or a customer-registered federation issuer — acting without an
        Anthropic-provisioned account or service account.

        - `type: optional "federated_actor"`

          default: federated_actor

        - `provider: Aws or Azure or Gcp or Oidc`

          - `Aws object`

            Asserting party: the AWS account the organization is bound to.

            - `type: optional "aws"`

              default: aws

            - `account_id: string`

            - `signed_principal: string`

              The AWS-signed ARN of the IAM principal that requested the token.

          - `Azure object`

            Asserting party: the Azure subscription the organization is bound to.

            - `type: optional "azure"`

              default: azure

            - `subscription_id: string`

          - `Gcp object`

            Asserting party: the GCP project the organization is bound to.

            - `type: optional "gcp"`

              default: gcp

            - `project_number: string`

          - `Oidc object`

            Asserting party: a customer-registered OIDC federation issuer.

            - `type: optional "oidc"`

              default: oidc

            - `issuer: optional string or null`

              The federation issuer's URL. Null when the presented credential failed verification.

        - `ip_address: optional string or null`

        - `subject: optional string or null`

          The provider's verified identifier for the caller; its form depends on the provider.

        - `user_agent: optional string or null`

      - `AttestedDeviceActor object`

        An attested mobile device authenticated via Apple App Attest.

        - `type: optional "attested_device_actor"`

          default: attested_device_actor

        - `external_client_id: string`

        - `kid_hash: string`

        - `ip_address: optional string or null`

        - `user_agent: optional string or null`

    - `id: optional string`

      Unique identifier for the activity, e.g. "activity_abcd1234".

    - `created_at: optional string`

      When this activity occurred.

      format: date-time

    - `organization_id: optional string or null`

      ID of the organization this activity is associated with.

    - `organization_uuid: optional string or null`

      Organization UUID where the activity occurred. Null when the activity is not tied to an organization (for example, login and logout events or calls to the Compliance API).
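
`group_list_viewed` has no group-specific fields, so the useful information is who viewed the list and how often. The sketch below builds a request path filtered with `activity_types[]` and tallies views by user. It assumes the array parameter is sent as a repeated key, and it leaves out the host, authentication, and paging. The helper names and sample values are hypothetical.

```python
from collections import Counter
from urllib.parse import urlencode


def activities_path(types: list) -> str:
    # Assumption: array values are sent by repeating the `activity_types[]` key.
    query = urlencode([("activity_types[]", t) for t in types])
    return f"/v1/compliance/activities?{query}"


def views_by_user(activities: list) -> Counter:
    """Hypothetical helper: count list views made by `user_actor` actors."""
    return Counter(
        a["actor"]["email_address"]
        for a in activities
        if a.get("type") == "group_list_viewed"
        and a["actor"].get("type") == "user_actor"
    )


print(activities_path(["group_list_viewed"]))
# /v1/compliance/activities?activity_types%5B%5D=group_list_viewed

# Placeholder activities; actors are trimmed to the fields the helper reads.
admin = {"type": "user_actor", "email_address": "admin@example.com"}
activities = [
    {"type": "group_list_viewed", "actor": admin},
    {"type": "group_list_viewed", "actor": admin},
    {"type": "group_list_viewed", "actor": {"type": "admin_api_key_actor"}},
]
print(views_by_user(activities))  # Counter({'admin@example.com': 2})
```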

  - `GroupMemberAdded object`

    One or more members were added to a group.

    - `type: optional "group_member_added"`

      default: group_member_added

    - `actor: APIActor or UserActor or UnauthenticatedUserActor or 9 more`

      - `APIActor object`

        - `type: optional "api_actor"`

          default: api_actor

        - `api_key_id: string`

        - `ip_address: string`

        - `user_agent: string`

      - `UserActor object`

        - `type: optional "user_actor"`

          default: user_actor

        - `email_address: string`

          format: email

        - `ip_address: string`

        - `user_agent: string`

        - `user_id: string`

      - `UnauthenticatedUserActor object`

        - `type: optional "unauthenticated_user_actor"`

          default: unauthenticated_user_actor

        - `ip_address: string`

        - `user_agent: string`

        - `unauthenticated_email_address: optional string or null`

          format: email

      - `AnthropicActor object`

        - `type: optional "anthropic_actor"`

          default: anthropic_actor

        - `email_address: optional string or null`

          format: email

      - `SystemActor object`

        Automated background processing performed by Anthropic systems, acting
        without a user or customer credential.

        - `type: optional "system_actor"`

          default: system_actor

        - `service: optional string or null`

          Name of the automated process that performed the action, when known.

      - `AgentActor object`

        An agent acting under its own identity rather than a user's.

        - `type: optional "agent_actor"`

          default: agent_actor

        - `agent_id: string`

          The agent's ID, such as "cagt_01HX...".

      - `AdminAPIKeyActor object`

        - `type: optional "admin_api_key_actor"`

          default: admin_api_key_actor

        - `admin_api_key_id: string`

        - `ip_address: string`

        - `user_agent: string`

      - `ServiceAccountActor object`

        - `type: optional "service_account_actor"`

          default: service_account_actor

        - `ip_address: string`

        - `service_account_id: string`

        - `user_agent: string`

      - `ScimDirectorySyncActor object`

        - `type: optional "scim_directory_sync_actor"`

          default: scim_directory_sync_actor

        - `directory_id: string`

        - `workos_event_id: string`

        - `idp_connection_type: optional string or null`

      - `FederatedIdentityActor object`

        A federated external workload authenticated via a verified OIDC token.

        Carries the verified issuer, subject, and audience claims from the
        presented JWT.

        - `type: optional "federated_identity_actor"`

          default: federated_identity_actor

        - `issuer: string`

        - `subject: string`

        - `audience: optional array of string`

        - `ip_address: optional string or null`

        - `user_agent: optional string or null`

      - `FederatedActor object`

        An external identity asserted by a trusted provider (a cloud-provider
        gateway or a customer-registered federation issuer), acting without an
        Anthropic-provisioned account or service account.

        - `type: optional "federated_actor"`

          default: federated_actor

        - `provider: Aws or Azure or Gcp or Oidc`

          - `Aws object`

            Asserting party: the AWS account the organization is bound to.

            - `type: optional "aws"`

              default: aws

            - `account_id: string`

            - `signed_principal: string`

              The AWS-signed ARN of the IAM principal that requested the token.

          - `Azure object`

            Asserting party: the Azure subscription the organization is bound to.

            - `type: optional "azure"`

              default: azure

            - `subscription_id: string`

          - `Gcp object`

            Asserting party: the GCP project the organization is bound to.

            - `type: optional "gcp"`

              default: gcp

            - `project_number: string`

          - `Oidc object`

            Asserting party: a customer-registered OIDC federation issuer.

            - `type: optional "oidc"`

              default: oidc

            - `issuer: optional string or null`

              The federation issuer's URL. Null when the presented credential failed verification.

        - `ip_address: optional string or null`

        - `subject: optional string or null`

          The provider's verified identifier for the caller; its form depends on the provider.

        - `user_agent: optional string or null`

      - `AttestedDeviceActor object`

        An attested mobile device authenticated via Apple App Attest.

        - `type: optional "attested_device_actor"`

          default: attested_device_actor

        - `external_client_id: string`

        - `kid_hash: string`

        - `ip_address: optional string or null`

        - `user_agent: optional string or null`

    - `group_id: string`

      Tagged ID of the group.

    - `id: optional string`

      Unique identifier for the activity, e.g. `activity_abcd1234`.

    - `created_at: optional string`

      When this activity occurred.

      format: date-time

    - `member_ids: optional array of string`

      Tagged IDs of the members added: user IDs, or service account IDs (`svac_...`) when a service account was added.

    - `organization_id: optional string or null`

      ID of the organization this activity is associated with.

    - `organization_uuid: optional string or null`

      Organization UUID where the activity occurred. Null when the activity is not tied to an organization (for example, login and logout events or calls to the Compliance API).
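
    `member_ids` can mix user IDs and service account IDs, and the `svac_` prefix marks the latter. A minimal sketch of separating the two, assuming every ID without that prefix is a user ID. The `splitAddedMembers` helper and the sample IDs are hypothetical.

    ```typescript
    // Subset of the GroupMemberAdded fields.
    interface GroupMemberAdded {
      type?: "group_member_added";
      group_id: string;
      member_ids?: string[];
    }

    // Hypothetical helper: separate service accounts from users.
    // Assumption: any ID without the "svac_" prefix is a user ID.
    function splitAddedMembers(activity: GroupMemberAdded): {
      users: string[];
      serviceAccounts: string[];
    } {
      const ids = activity.member_ids ?? []; // the field is optional
      return {
        users: ids.filter((id) => !id.startsWith("svac_")),
        serviceAccounts: ids.filter((id) => id.startsWith("svac_")),
      };
    }

    // Placeholder data, not real identifiers.
    const addedMembers = splitAddedMembers({
      type: "group_member_added",
      group_id: "example-group",
      member_ids: ["example-user-1", "svac_example", "example-user-2"],
    });
    console.log(addedMembers.serviceAccounts.join(",")); // svac_example
    ```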

  - `GroupMemberAdditionFailed object`

    A request to add members to a group failed. Some of the requested members may have been added before the failure.

    - `type: optional "group_member_addition_failed"`

      default: group_member_addition_failed

    - `actor: APIActor or UserActor or UnauthenticatedUserActor or 9 more`

      - `APIActor object`

        - `type: optional "api_actor"`

          default: api_actor

        - `api_key_id: string`

        - `ip_address: string`

        - `user_agent: string`

      - `UserActor object`

        - `type: optional "user_actor"`

          default: user_actor

        - `email_address: string`

          format: email

        - `ip_address: string`

        - `user_agent: string`

        - `user_id: string`

      - `UnauthenticatedUserActor object`

        - `type: optional "unauthenticated_user_actor"`

          default: unauthenticated_user_actor

        - `ip_address: string`

        - `user_agent: string`

        - `unauthenticated_email_address: optional string or null`

          format: email

      - `AnthropicActor object`

        - `type: optional "anthropic_actor"`

          default: anthropic_actor

        - `email_address: optional string or null`

          format: email

      - `SystemActor object`

        Automated background processing performed by Anthropic systems, acting
        without a user or customer credential.

        - `type: optional "system_actor"`

          default: system_actor

        - `service: optional string or null`

          Name of the automated process that performed the action, when known.

      - `AgentActor object`

        An agent acting under its own identity rather than a user's.

        - `type: optional "agent_actor"`

          default: agent_actor

        - `agent_id: string`

          The agent's ID, such as "cagt_01HX...".

      - `AdminAPIKeyActor object`

        - `type: optional "admin_api_key_actor"`

          default: admin_api_key_actor

        - `admin_api_key_id: string`

        - `ip_address: string`

        - `user_agent: string`

      - `ServiceAccountActor object`

        - `type: optional "service_account_actor"`

          default: service_account_actor

        - `ip_address: string`

        - `service_account_id: string`

        - `user_agent: string`

      - `ScimDirectorySyncActor object`

        - `type: optional "scim_directory_sync_actor"`

          default: scim_directory_sync_actor

        - `directory_id: string`

        - `workos_event_id: string`

        - `idp_connection_type: optional string or null`

      - `FederatedIdentityActor object`

        A federated external workload authenticated via a verified OIDC token.

        Carries the verified issuer, subject, and audience claims from the
        presented JWT.

        - `type: optional "federated_identity_actor"`

          default: federated_identity_actor

        - `issuer: string`

        - `subject: string`

        - `audience: optional array of string`

        - `ip_address: optional string or null`

        - `user_agent: optional string or null`

      - `FederatedActor object`

        An external identity asserted by a trusted provider (a cloud-provider
        gateway or a customer-registered federation issuer), acting without an
        Anthropic-provisioned account or service account.

        - `type: optional "federated_actor"`

          default: federated_actor

        - `provider: Aws or Azure or Gcp or Oidc`

          - `Aws object`

            Asserting party: the AWS account the organization is bound to.

            - `type: optional "aws"`

              default: aws

            - `account_id: string`

            - `signed_principal: string`

              The AWS-signed ARN of the IAM principal that requested the token.

          - `Azure object`

            Asserting party: the Azure subscription the organization is bound to.

            - `type: optional "azure"`

              default: azure

            - `subscription_id: string`

          - `Gcp object`

            Asserting party: the GCP project the organization is bound to.

            - `type: optional "gcp"`

              default: gcp

            - `project_number: string`

          - `Oidc object`

            Asserting party: a customer-registered OIDC federation issuer.

            - `type: optional "oidc"`

              default: oidc

            - `issuer: optional string or null`

              The federation issuer's URL. Null when the presented credential failed verification.

        - `ip_address: optional string or null`

        - `subject: optional string or null`

          The provider's verified identifier for the caller; its form depends on the provider.

        - `user_agent: optional string or null`

      - `AttestedDeviceActor object`

        An attested mobile device authenticated via Apple App Attest.

        - `type: optional "attested_device_actor"`

          default: attested_device_actor

        - `external_client_id: string`

        - `kid_hash: string`

        - `ip_address: optional string or null`

        - `user_agent: optional string or null`

    - `group_id: string`

      Tagged ID of the group.

    - `id: optional string`

      Unique identifier for the activity, e.g. `activity_abcd1234`.

    - `created_at: optional string`

      When this activity occurred.

      format: date-time

    - `member_ids: optional array of string`

      Tagged IDs of the members the request attempted to add.

    - `organization_id: optional string or null`

      ID of the organization this activity is associated with.

    - `organization_uuid: optional string or null`

      Organization UUID where the activity occurred. Null when the activity is not tied to an organization (for example, login and logout events or calls to the Compliance API).
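
    A failed addition can be partial, so `member_ids` lists the members that were attempted, not the ones that were rejected. One way to find out what still needs a retry is to compare the attempted IDs against the group's current membership. This sketch assumes that membership is obtained separately; the `reconcileFailedAddition` helper, its `currentMembers` parameter, and the sample IDs are hypothetical.

    ```typescript
    // Subset of the GroupMemberAdditionFailed fields.
    interface GroupMemberAdditionFailed {
      type?: "group_member_addition_failed";
      group_id: string;
      member_ids?: string[];
    }

    // Hypothetical helper. Assumption: `currentMembers` is a snapshot of the
    // group's membership taken from another source after the failure.
    function reconcileFailedAddition(
      activity: GroupMemberAdditionFailed,
      currentMembers: Set<string>,
    ): { present: string[]; missing: string[] } {
      const attempted = activity.member_ids ?? [];
      return {
        present: attempted.filter((id) => currentMembers.has(id)),
        missing: attempted.filter((id) => !currentMembers.has(id)),
      };
    }

    // Placeholder data, not real identifiers.
    const outcome = reconcileFailedAddition(
      { group_id: "example-group", member_ids: ["member-a", "member-b"] },
      new Set(["member-a", "member-z"]),
    );
    console.log(outcome.missing.join(",")); // member-b
    ```

    An ID in `present` was not necessarily added by this request: it may have been in the group already, or been added later.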

  - `GroupMemberListViewed object`

    An admin viewed the members of an RBAC group.

    - `type: optional "group_member_list_viewed"`

      default: group_member_list_viewed

    - `actor: APIActor or UserActor or UnauthenticatedUserActor or 9 more`

      - `APIActor object`

        - `type: optional "api_actor"`

          default: api_actor

        - `api_key_id: string`

        - `ip_address: string`

        - `user_agent: string`

      - `UserActor object`

        - `type: optional "user_actor"`

          default: user_actor

        - `email_address: string`

          format: email

        - `ip_address: string`

        - `user_agent: string`

        - `user_id: string`

      - `UnauthenticatedUserActor object`

        - `type: optional "unauthenticated_user_actor"`

          default: unauthenticated_user_actor

        - `ip_address: string`

        - `user_agent: string`

        - `unauthenticated_email_address: optional string or null`

          format: email

      - `AnthropicActor object`

        - `type: optional "anthropic_actor"`

          default: anthropic_actor

        - `email_address: optional string or null`

          format: email

      - `SystemActor object`

        Automated background processing performed by Anthropic systems, acting
        without a user or customer credential.

        - `type: optional "system_actor"`

          default: system_actor

        - `service: optional string or null`

          Name of the automated process that performed the action, when known.

      - `AgentActor object`

        An agent acting under its own identity rather than a user's.

        - `type: optional "agent_actor"`

          default: agent_actor

        - `agent_id: string`

          The agent's ID, such as "cagt_01HX...".

      - `AdminAPIKeyActor object`

        - `type: optional "admin_api_key_actor"`

          default: admin_api_key_actor

        - `admin_api_key_id: string`

        - `ip_address: string`

        - `user_agent: string`

      - `ServiceAccountActor object`

        - `type: optional "service_account_actor"`

          default: service_account_actor

        - `ip_address: string`

        - `service_account_id: string`

        - `user_agent: string`

      - `ScimDirectorySyncActor object`

        - `type: optional "scim_directory_sync_actor"`

          default: scim_directory_sync_actor

        - `directory_id: string`

        - `workos_event_id: string`

        - `idp_connection_type: optional string or null`

      - `FederatedIdentityActor object`

        A federated external workload authenticated via a verified OIDC token.

        Carries the verified issuer, subject, and audience claims from the
        presented JWT.

        - `type: optional "federated_identity_actor"`

          default: federated_identity_actor

        - `issuer: string`

        - `subject: string`

        - `audience: optional array of string`

        - `ip_address: optional string or null`

        - `user_agent: optional string or null`

      - `FederatedActor object`

        An external identity asserted by a trusted provider (a cloud-provider
        gateway or a customer-registered federation issuer), acting without an
        Anthropic-provisioned account or service account.

        - `type: optional "federated_actor"`

          default: federated_actor

        - `provider: Aws or Azure or Gcp or Oidc`

          - `Aws object`

            Asserting party: the AWS account the organization is bound to.

            - `type: optional "aws"`

              default: aws

            - `account_id: string`

            - `signed_principal: string`

              The AWS-signed ARN of the IAM principal that requested the token.

          - `Azure object`

            Asserting party: the Azure subscription the organization is bound to.

            - `type: optional "azure"`

              default: azure

            - `subscription_id: string`

          - `Gcp object`

            Asserting party: the GCP project the organization is bound to.

            - `type: optional "gcp"`

              default: gcp

            - `project_number: string`

          - `Oidc object`

            Asserting party: a customer-registered OIDC federation issuer.

            - `type: optional "oidc"`

              default: oidc

            - `issuer: optional string or null`

              The federation issuer's URL. Null when the presented credential failed verification.

        - `ip_address: optional string or null`

        - `subject: optional string or null`

          The provider's verified identifier for the caller; its form depends on the provider.

        - `user_agent: optional string or null`

      - `AttestedDeviceActor object`

        An attested mobile device authenticated via Apple App Attest.

        - `type: optional "attested_device_actor"`

          default: attested_device_actor

        - `external_client_id: string`

        - `kid_hash: string`

        - `ip_address: optional string or null`

        - `user_agent: optional string or null`

    - `group_id: string`

      Tagged ID of the group.

    - `id: optional string`

      Unique identifier for the activity, e.g. `activity_abcd1234`.

    - `created_at: optional string`

      When this activity occurred.

      format: date-time

    - `organization_id: optional string or null`

      ID of the organization this activity is associated with.

    - `organization_uuid: optional string or null`

      Organization UUID where the activity occurred. Null when the activity is not tied to an organization (for example, login and logout events or calls to the Compliance API).
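
    Reporting who viewed a member list means branching on `actor.type`, since each actor variant identifies the caller through a different field. A minimal sketch that models the variants as a discriminated union, keeping only the identifying fields. It assumes `type` is populated on the actor and provider even though the schema marks it optional; the helper names, label formats, and sample values are hypothetical.

    ```typescript
    // Assumption: `type` is present, although the schema marks it optional.
    type FederatedProvider =
      | { type: "aws"; account_id: string; signed_principal: string }
      | { type: "azure"; subscription_id: string }
      | { type: "gcp"; project_number: string }
      | { type: "oidc"; issuer?: string | null };

    // Only the identifying fields of each actor variant are modeled.
    type ActivityActor =
      | { type: "api_actor"; api_key_id: string }
      | { type: "user_actor"; email_address: string }
      | { type: "unauthenticated_user_actor"; unauthenticated_email_address?: string | null }
      | { type: "anthropic_actor"; email_address?: string | null }
      | { type: "system_actor"; service?: string | null }
      | { type: "agent_actor"; agent_id: string }
      | { type: "admin_api_key_actor"; admin_api_key_id: string }
      | { type: "service_account_actor"; service_account_id: string }
      | { type: "scim_directory_sync_actor"; directory_id: string }
      | { type: "federated_identity_actor"; issuer: string; subject: string }
      | { type: "federated_actor"; provider: FederatedProvider; subject?: string | null }
      | { type: "attested_device_actor"; external_client_id: string };

    // Hypothetical helper: label the asserting party of a federated actor.
    function describeProvider(p: FederatedProvider): string {
      switch (p.type) {
        case "aws": return `aws:${p.account_id}`;
        case "azure": return `azure:${p.subscription_id}`;
        case "gcp": return `gcp:${p.project_number}`;
        // A null issuer means the presented credential failed verification.
        case "oidc": return `oidc:${p.issuer ?? "unverified"}`;
        default: return "unknown provider";
      }
    }

    // Hypothetical helper: produce a one-line label for an audit report.
    function describeActor(a: ActivityActor): string {
      switch (a.type) {
        case "api_actor": return `API key ${a.api_key_id}`;
        case "user_actor": return `user ${a.email_address}`;
        case "unauthenticated_user_actor":
          return `unauthenticated ${a.unauthenticated_email_address ?? "user"}`;
        case "anthropic_actor": return `Anthropic ${a.email_address ?? "actor"}`;
        case "system_actor": return `system ${a.service ?? "process"}`;
        case "agent_actor": return `agent ${a.agent_id}`;
        case "admin_api_key_actor": return `admin API key ${a.admin_api_key_id}`;
        case "service_account_actor": return `service account ${a.service_account_id}`;
        case "scim_directory_sync_actor": return `SCIM directory ${a.directory_id}`;
        case "federated_identity_actor": return `${a.subject} via ${a.issuer}`;
        case "federated_actor":
          return `${a.subject ?? "unknown subject"} via ${describeProvider(a.provider)}`;
        case "attested_device_actor": return `device client ${a.external_client_id}`;
        // Fallback for actor types this sketch does not model.
        default: return "unknown actor";
      }
    }

    // Placeholder data, not a real identity.
    const viewerLabel = describeActor({
      type: "federated_actor",
      provider: { type: "oidc", issuer: null },
    });
    console.log(viewerLabel); // unknown subject via oidc:unverified
    ```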

  - `GroupMemberRemovalFailed object`

    A request to remove members from a group failed. Some of the requested members may have been removed before the failure.

    - `type: optional "group_member_removal_failed"`

      default: group_member_removal_failed

    - `actor: APIActor or UserActor or UnauthenticatedUserActor or 9 more`

      - `APIActor object`

        - `type: optional "api_actor"`

          default: api_actor

        - `api_key_id: string`

        - `ip_address: string`

        - `user_agent: string`

      - `UserActor object`

        - `type: optional "user_actor"`

          default: user_actor

        - `email_address: string`

          format: email

        - `ip_address: string`

        - `user_agent: string`

        - `user_id: string`

      - `UnauthenticatedUserActor object`

        - `type: optional "unauthenticated_user_actor"`

          default: unauthenticated_user_actor

        - `ip_address: string`

        - `user_agent: string`

        - `unauthenticated_email_address: optional string or null`

          format: email

      - `AnthropicActor object`

        - `type: optional "anthropic_actor"`

          default: anthropic_actor

        - `email_address: optional string or null`

          format: email

      - `SystemActor object`

        Automated background processing performed by Anthropic systems, acting
        without a user or customer credential.

        - `type: optional "system_actor"`

          default: system_actor

        - `service: optional string or null`

          Name of the automated process that performed the action, when known.

      - `AgentActor object`

        An agent acting under its own identity rather than a user's.

        - `type: optional "agent_actor"`

          default: agent_actor

        - `agent_id: string`

          The agent's ID, such as "cagt_01HX...".

      - `AdminAPIKeyActor object`

        - `type: optional "admin_api_key_actor"`

          default: admin_api_key_actor

        - `admin_api_key_id: string`

        - `ip_address: string`

        - `user_agent: string`

      - `ServiceAccountActor object`

        - `type: optional "service_account_actor"`

          default: service_account_actor

        - `ip_address: string`

        - `service_account_id: string`

        - `user_agent: string`

      - `ScimDirectorySyncActor object`

        - `type: optional "scim_directory_sync_actor"`

          default: scim_directory_sync_actor

        - `directory_id: string`

        - `workos_event_id: string`

        - `idp_connection_type: optional string or null`

      - `FederatedIdentityActor object`

        A federated external workload authenticated via a verified OIDC token.

        Carries the verified issuer, subject, and audience claims from the
        presented JWT.

        - `type: optional "federated_identity_actor"`

          default: federated_identity_actor

        - `issuer: string`

        - `subject: string`

        - `audience: optional array of string`

        - `ip_address: optional string or null`

        - `user_agent: optional string or null`

      - `FederatedActor object`

        An external identity asserted by a trusted provider (a cloud-provider
        gateway or a customer-registered federation issuer), acting without an
        Anthropic-provisioned account or service account.

        - `type: optional "federated_actor"`

          default: federated_actor

        - `provider: Aws or Azure or Gcp or Oidc`

          - `Aws object`

            Asserting party: the AWS account the organization is bound to.

            - `type: optional "aws"`

              default: aws

            - `account_id: string`

            - `signed_principal: string`

              The AWS-signed ARN of the IAM principal that requested the token.

          - `Azure object`

            Asserting party: the Azure subscription the organization is bound to.

            - `type: optional "azure"`

              default: azure

            - `subscription_id: string`

          - `Gcp object`

            Asserting party: the GCP project the organization is bound to.

            - `type: optional "gcp"`

              default: gcp

            - `project_number: string`

          - `Oidc object`

            Asserting party: a customer-registered OIDC federation issuer.

            - `type: optional "oidc"`

              default: oidc

            - `issuer: optional string or null`

              The federation issuer's URL. Null when the presented credential failed verification.

        - `ip_address: optional string or null`

        - `subject: optional string or null`

          The provider's verified identifier for the caller; its form depends on the provider.

        - `user_agent: optional string or null`

      - `AttestedDeviceActor object`

        An attested mobile device authenticated via Apple App Attest.

        - `type: optional "attested_device_actor"`

          default: attested_device_actor

        - `external_client_id: string`

        - `kid_hash: string`

        - `ip_address: optional string or null`

        - `user_agent: optional string or null`

    - `group_id: string`

      Tagged ID of the group.

    - `id: optional string`

      Unique identifier for the activity, e.g. `activity_abcd1234`.

    - `created_at: optional string`

      When this activity occurred.

      format: date-time

    - `member_ids: optional array of string`

      Tagged IDs of the members the request attempted to remove. These are always recorded as user IDs, because a member is identified as a service account only once its removal succeeds.

    - `organization_id: optional string or null`

      ID of the organization this activity is associated with.

    - `organization_uuid: optional string or null`

      Organization UUID where the activity occurred. Null when the activity is not tied to an organization (for example, login and logout events or calls to the Compliance API).
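
    Since a failed removal records every member as a user ID, the form of an ID in this activity says nothing about whether the member is a user or a service account. A minimal sketch of a classifier that accounts for this. In `group_member_removed` activities, a removed service account is listed by its `svac_` ID, and a requested member that was not in the group is listed as a user ID. The `memberKind` helper and the sample IDs are hypothetical.

    ```typescript
    type MembershipActivityType =
      | "group_member_removed"
      | "group_member_removal_failed";

    type MemberKind = "user" | "service_account" | "unknown";

    // Hypothetical helper: infer the member kind from the activity and the ID.
    function memberKind(
      activityType: MembershipActivityType,
      memberId: string,
    ): MemberKind {
      // Failed removals record every ID as a user ID, so the kind is unknown.
      if (activityType === "group_member_removal_failed") {
        return "unknown";
      }
      // Removed service accounts have "svac_" IDs. Other IDs are user IDs,
      // including a requested member that was not in the group.
      return memberId.startsWith("svac_") ? "service_account" : "user";
    }

    // Placeholder data, not real identifiers.
    console.log(memberKind("group_member_removal_failed", "example-id")); // unknown
    console.log(memberKind("group_member_removed", "svac_example")); // service_account
    ```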

  - `GroupMemberRemoved object`

    One or more members were removed from a group.

    - `type: optional "group_member_removed"`

      default: group_member_removed

    - `actor: APIActor or UserActor or UnauthenticatedUserActor or 9 more`

      - `APIActor object`

        - `type: optional "api_actor"`

          default: api_actor

        - `api_key_id: string`

        - `ip_address: string`

        - `user_agent: string`

      - `UserActor object`

        - `type: optional "user_actor"`

          default: user_actor

        - `email_address: string`

          format: email

        - `ip_address: string`

        - `user_agent: string`

        - `user_id: string`

      - `UnauthenticatedUserActor object`

        - `type: optional "unauthenticated_user_actor"`

          default: unauthenticated_user_actor

        - `ip_address: string`

        - `user_agent: string`

        - `unauthenticated_email_address: optional string or null`

          format: email

      - `AnthropicActor object`

        - `type: optional "anthropic_actor"`

          default: anthropic_actor

        - `email_address: optional string or null`

          format: email

      - `SystemActor object`

        Automated background processing performed by Anthropic systems, acting
        without a user or customer credential.

        - `type: optional "system_actor"`

          default: system_actor

        - `service: optional string or null`

          Name of the automated process that performed the action, when known.

      - `AgentActor object`

        An agent acting under its own identity rather than a user's.

        - `type: optional "agent_actor"`

          default: agent_actor

        - `agent_id: string`

          The agent's ID, such as "cagt_01HX...".

      - `AdminAPIKeyActor object`

        - `type: optional "admin_api_key_actor"`

          default: admin_api_key_actor

        - `admin_api_key_id: string`

        - `ip_address: string`

        - `user_agent: string`

      - `ServiceAccountActor object`

        - `type: optional "service_account_actor"`

          default: service_account_actor

        - `ip_address: string`

        - `service_account_id: string`

        - `user_agent: string`

      - `ScimDirectorySyncActor object`

        - `type: optional "scim_directory_sync_actor"`

          default: scim_directory_sync_actor

        - `directory_id: string`

        - `workos_event_id: string`

        - `idp_connection_type: optional string or null`

      - `FederatedIdentityActor object`

        A federated external workload authenticated via a verified OIDC token.

        Carries the verified issuer, subject, and audience claims from the
        presented JWT.

        - `type: optional "federated_identity_actor"`

          default: federated_identity_actor

        - `issuer: string`

        - `subject: string`

        - `audience: optional array of string`

        - `ip_address: optional string or null`

        - `user_agent: optional string or null`

      - `FederatedActor object`

        An external identity asserted by a trusted provider (a cloud-provider
        gateway or a customer-registered federation issuer), acting without an
        Anthropic-provisioned account or service account.

        - `type: optional "federated_actor"`

          default: federated_actor

        - `provider: Aws or Azure or Gcp or Oidc`

          - `Aws object`

            Asserting party: the AWS account the organization is bound to.

            - `type: optional "aws"`

              default: aws

            - `account_id: string`

            - `signed_principal: string`

              The AWS-signed ARN of the IAM principal that requested the token.

          - `Azure object`

            Asserting party: the Azure subscription the organization is bound to.

            - `type: optional "azure"`

              default: azure

            - `subscription_id: string`

          - `Gcp object`

            Asserting party: the GCP project the organization is bound to.

            - `type: optional "gcp"`

              default: gcp

            - `project_number: string`

          - `Oidc object`

            Asserting party: a customer-registered OIDC federation issuer.

            - `type: optional "oidc"`

              default: oidc

            - `issuer: optional string or null`

              The federation issuer's URL. Null when the presented credential failed verification.

        - `ip_address: optional string or null`

        - `subject: optional string or null`

          The provider's verified identifier for the caller; its form depends on the provider.

        - `user_agent: optional string or null`

      - `AttestedDeviceActor object`

        An attested mobile device authenticated via Apple App Attest.

        - `type: optional "attested_device_actor"`

          default: attested_device_actor

        - `external_client_id: string`

        - `kid_hash: string`

        - `ip_address: optional string or null`

        - `user_agent: optional string or null`

    - `group_id: string`

      Tagged ID of the group.

    - `id: optional string`

      Unique identifier for the activity, e.g. `activity_abcd1234`.

    - `created_at: optional string`

      When this activity occurred.

      format: date-time

    - `member_ids: optional array of string`

      Tagged IDs of the members removed: user IDs, or service account IDs (`svac_...`) when a service account was removed. A requested member that was not in the group is listed as a user ID.

    - `organization_id: optional string or null`

      ID of the organization this activity is associated with.

    - `organization_uuid: optional string or null`

      Organization UUID where the activity occurred. Null when the activity is not tied to an organization (for example, login and logout events or calls to the Compliance API).
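
    `group_member_added` and `group_member_removed` activities can be replayed in `created_at` order to estimate a group's membership. A minimal sketch, assuming a known starting membership and that `type` and `created_at` are populated even though the schema marks them optional. The `replayMembership` helper, its `baseline` parameter, and the sample data are hypothetical.

    ```typescript
    // Assumption: `type` and `created_at` are present on each activity.
    interface MembershipChange {
      type: "group_member_added" | "group_member_removed";
      group_id: string;
      created_at: string;
      member_ids?: string[];
    }

    // Hypothetical helper: apply one group's changes, oldest first.
    function replayMembership(
      groupId: string,
      baseline: string[],
      changes: MembershipChange[],
    ): string[] {
      const members = new Set(baseline);
      const ordered = changes
        .filter((c) => c.group_id === groupId)
        .sort((a, b) => Date.parse(a.created_at) - Date.parse(b.created_at));
      for (const change of ordered) {
        for (const id of change.member_ids ?? []) {
          if (change.type === "group_member_added") {
            members.add(id);
          } else {
            // Deleting an ID that was not in the group is a no-op.
            members.delete(id);
          }
        }
      }
      return Array.from(members).sort();
    }

    // Placeholder data, deliberately listed newest first.
    const membership = replayMembership("example-group", ["member-a"], [
      {
        type: "group_member_removed",
        group_id: "example-group",
        created_at: "2025-01-02T00:00:00Z",
        member_ids: ["member-b", "never-a-member"],
      },
      {
        type: "group_member_added",
        group_id: "example-group",
        created_at: "2025-01-01T00:00:00Z",
        member_ids: ["member-b", "svac_example"],
      },
    ]);
    console.log(membership.join(",")); // member-a,svac_example
    ```

    The result is only an estimate: failed additions and removals may have partially applied, and their activities do not say which members were affected.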

  - `GroupProjectSharesRevoked object`

    An RBAC group's project shares in one organization were revoked in bulk.

    - `type: optional "group_project_shares_revoked"`

      default: group_project_shares_revoked

    - `actor: APIActor or UserActor or UnauthenticatedUserActor or 9 more`

      - `APIActor object`

        - `type: optional "api_actor"`

          default: api_actor

        - `api_key_id: string`

        - `ip_address: string`

        - `user_agent: string`

      - `UserActor object`

        - `type: optional "user_actor"`

          default: user_actor

        - `email_address: string`

          format: email

        - `ip_address: string`

        - `user_agent: string`

        - `user_id: string`

      - `UnauthenticatedUserActor object`

        - `type: optional "unauthenticated_user_actor"`

          default: unauthenticated_user_actor

        - `ip_address: string`

        - `user_agent: string`

        - `unauthenticated_email_address: optional string or null`

          format: email

      - `AnthropicActor object`

        - `type: optional "anthropic_actor"`

          default: anthropic_actor

        - `email_address: optional string or null`

          format: email

      - `SystemActor object`

        Automated background processing performed by Anthropic systems, acting
        without a user or customer credential.

        - `type: optional "system_actor"`

          default: system_actor

        - `service: optional string or null`

          Name of the automated process that performed the action, when known.

      - `AgentActor object`

        An agent acting under its own identity rather than a user's.

        - `type: optional "agent_actor"`

          default: agent_actor

        - `agent_id: string`

          The agent's ID, such as "cagt_01HX...".

      - `AdminAPIKeyActor object`

        - `type: optional "admin_api_key_actor"`

          default: admin_api_key_actor

        - `admin_api_key_id: string`

        - `ip_address: string`

        - `user_agent: string`

      - `ServiceAccountActor object`

        - `type: optional "service_account_actor"`

          default: service_account_actor

        - `ip_address: string`

        - `service_account_id: string`

        - `user_agent: string`

      - `ScimDirectorySyncActor object`

        - `type: optional "scim_directory_sync_actor"`

          default: scim_directory_sync_actor

        - `directory_id: string`

        - `workos_event_id: string`

        - `idp_connection_type: optional string or null`

      - `FederatedIdentityActor object`

        A federated external workload authenticated via a verified OIDC token.

        Carries the verified issuer, subject, and audience claims from the
        presented JWT.

        - `type: optional "federated_identity_actor"`

          default: federated_identity_actor

        - `issuer: string`

        - `subject: string`

        - `audience: optional array of string`

        - `ip_address: optional string or null`

        - `user_agent: optional string or null`

      - `FederatedActor object`

        An external identity asserted by a trusted provider — a cloud-provider
        gateway or a customer-registered federation issuer — acting without an
        Anthropic-provisioned account or service account.

        - `type: optional "federated_actor"`

          default: federated_actor

        - `provider: Aws or Azure or Gcp or Oidc`

          - `Aws object`

            Asserting party: the AWS account the organization is bound to.

            - `type: optional "aws"`

              default: aws

            - `account_id: string`

            - `signed_principal: string`

              The AWS-signed ARN of the IAM principal that requested the token.

          - `Azure object`

            Asserting party: the Azure subscription the organization is bound to.

            - `type: optional "azure"`

              default: azure

            - `subscription_id: string`

          - `Gcp object`

            Asserting party: the GCP project the organization is bound to.

            - `type: optional "gcp"`

              default: gcp

            - `project_number: string`

          - `Oidc object`

            Asserting party: a customer-registered OIDC federation issuer.

            - `type: optional "oidc"`

              default: oidc

            - `issuer: optional string or null`

              The federation issuer's URL. Null when the presented credential failed verification.

        - `ip_address: optional string or null`

        - `subject: optional string or null`

          The provider's verified identifier for the caller; its form depends on the provider.

        - `user_agent: optional string or null`

      - `AttestedDeviceActor object`

        An attested mobile device authenticated via Apple App Attest.

        - `type: optional "attested_device_actor"`

          default: attested_device_actor

        - `external_client_id: string`

        - `kid_hash: string`

        - `ip_address: optional string or null`

        - `user_agent: optional string or null`

    - `group_id: string`

      Tagged ID of the group whose project shares were revoked.

    - `revoked_count: number`

      Number of distinct projects whose share with this group was revoked.

    - `id: optional string`

      Unique identifier for the activity, e.g. `activity_abcd1234`.

    - `claude_project_ids: optional array of string`

      Tagged IDs of the projects whose share with this group was revoked.

    - `created_at: optional string`

      When this activity occurred.

      format: date-time

    - `organization_id: optional string or null`

      ID of the organization this activity is associated with.

    - `organization_uuid: optional string or null`

      Organization UUID where the activity occurred. Null when the activity is not tied to an organization (for example, login and logout events or calls to the Compliance API).
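
    Because `actor` is a union whose variants carry different identifying fields, a client typically branches on `type` before reading them. A minimal sketch, assuming `type` is present in responses (the schema marks it optional) and covering only a subset of the variants. The type names, the `providerLabel` and `actorLabel` helpers, the label format, and the sample values are hypothetical.

    ```typescript
    // Hypothetical types mirroring a subset of the actor schema; not SDK types.
    // Assumption: `type` is always populated in responses.
    type Provider =
      | { type: "aws"; account_id: string; signed_principal: string }
      | { type: "azure"; subscription_id: string }
      | { type: "gcp"; project_number: string }
      | { type: "oidc"; issuer?: string | null };

    type Actor =
      | { type: "system_actor"; service?: string | null }
      | { type: "agent_actor"; agent_id: string }
      | { type: "service_account_actor"; service_account_id: string }
      | { type: "federated_actor"; provider: Provider; subject?: string | null };

    // Hypothetical helper: names the asserting party of a federated actor.
    function providerLabel(p: Provider): string {
      switch (p.type) {
        case "aws":
          return `aws:${p.account_id}`;
        case "azure":
          return `azure:${p.subscription_id}`;
        case "gcp":
          return `gcp:${p.project_number}`;
        case "oidc":
          // `issuer` is null when the credential failed verification.
          return `oidc:${p.issuer ?? "no-verified-issuer"}`;
      }
    }

    // Hypothetical helper: builds a one-line label for an audit log.
    function actorLabel(a: Actor): string {
      switch (a.type) {
        case "system_actor":
          return `system:${a.service ?? "unknown"}`;
        case "agent_actor":
          return `agent:${a.agent_id}`;
        case "service_account_actor":
          return `service_account:${a.service_account_id}`;
        case "federated_actor":
          return `${providerLabel(a.provider)}/${a.subject ?? "unknown"}`;
      }
    }

    // Prints "oidc:no-verified-issuer/unknown"
    console.log(
      actorLabel({ type: "federated_actor", provider: { type: "oidc", issuer: null } })
    );
    ```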

  - `GroupSkillSharesRevoked object`

    An RBAC group's skill shares in one organization were revoked in bulk.

    - `type: optional "group_skill_shares_revoked"`

      default: group_skill_shares_revoked

    - `actor: APIActor or UserActor or UnauthenticatedUserActor or 9 more`

      - `APIActor object`

        - `type: optional "api_actor"`

          default: api_actor

        - `api_key_id: string`

        - `ip_address: string`

        - `user_agent: string`

      - `UserActor object`

        - `type: optional "user_actor"`

          default: user_actor

        - `email_address: string`

          format: email

        - `ip_address: string`

        - `user_agent: string`

        - `user_id: string`

      - `UnauthenticatedUserActor object`

        - `type: optional "unauthenticated_user_actor"`

          default: unauthenticated_user_actor

        - `ip_address: string`

        - `user_agent: string`

        - `unauthenticated_email_address: optional string or null`

          format: email

      - `AnthropicActor object`

        - `type: optional "anthropic_actor"`

          default: anthropic_actor

        - `email_address: optional string or null`

          format: email

      - `SystemActor object`

        Automated background processing performed by Anthropic systems, acting
        without a user or customer credential.

        - `type: optional "system_actor"`

          default: system_actor

        - `service: optional string or null`

          Name of the automated process that performed the action, when known.

      - `AgentActor object`

        An agent acting under its own identity rather than a user's.

        - `type: optional "agent_actor"`

          default: agent_actor

        - `agent_id: string`

          The agent's ID, such as "cagt_01HX...".

      - `AdminAPIKeyActor object`

        - `type: optional "admin_api_key_actor"`

          default: admin_api_key_actor

        - `admin_api_key_id: string`

        - `ip_address: string`

        - `user_agent: string`

      - `ServiceAccountActor object`

        - `type: optional "service_account_actor"`

          default: service_account_actor

        - `ip_address: string`

        - `service_account_id: string`

        - `user_agent: string`

      - `ScimDirectorySyncActor object`

        - `type: optional "scim_directory_sync_actor"`

          default: scim_directory_sync_actor

        - `directory_id: string`

        - `workos_event_id: string`

        - `idp_connection_type: optional string or null`

      - `FederatedIdentityActor object`

        A federated external workload authenticated via a verified OIDC token.

        Carries the verified issuer, subject, and audience claims from the
        presented JWT.

        - `type: optional "federated_identity_actor"`

          default: federated_identity_actor

        - `issuer: string`

        - `subject: string`

        - `audience: optional array of string`

        - `ip_address: optional string or null`

        - `user_agent: optional string or null`

      - `FederatedActor object`

        An external identity asserted by a trusted provider — a cloud-provider
        gateway or a customer-registered federation issuer — acting without an
        Anthropic-provisioned account or service account.

        - `type: optional "federated_actor"`

          default: federated_actor

        - `provider: Aws or Azure or Gcp or Oidc`

          - `Aws object`

            Asserting party: the AWS account the organization is bound to.

            - `type: optional "aws"`

              default: aws

            - `account_id: string`

            - `signed_principal: string`

              The AWS-signed ARN of the IAM principal that requested the token.

          - `Azure object`

            Asserting party: the Azure subscription the organization is bound to.

            - `type: optional "azure"`

              default: azure

            - `subscription_id: string`

          - `Gcp object`

            Asserting party: the GCP project the organization is bound to.

            - `type: optional "gcp"`

              default: gcp

            - `project_number: string`

          - `Oidc object`

            Asserting party: a customer-registered OIDC federation issuer.

            - `type: optional "oidc"`

              default: oidc

            - `issuer: optional string or null`

              The federation issuer's URL. Null when the presented credential failed verification.

        - `ip_address: optional string or null`

        - `subject: optional string or null`

          The provider's verified identifier for the caller; its form depends on the provider.

        - `user_agent: optional string or null`

      - `AttestedDeviceActor object`

        An attested mobile device authenticated via Apple App Attest.

        - `type: optional "attested_device_actor"`

          default: attested_device_actor

        - `external_client_id: string`

        - `kid_hash: string`

        - `ip_address: optional string or null`

        - `user_agent: optional string or null`

    - `group_id: string`

      Tagged ID of the group whose skill shares were revoked.

    - `revoked_count: number`

      Number of distinct skills and plugins whose share with this group was revoked: the combined size of `skill_ids` and `plugin_ids`.

    - `id: optional string`

      Unique identifier for the activity, e.g. `activity_abcd1234`.

    - `created_at: optional string`

      When this activity occurred.

      format: date-time

    - `organization_id: optional string or null`

      ID of the organization this activity is associated with.

    - `organization_uuid: optional string or null`

      Organization UUID where the activity occurred. Null when the activity is not tied to an organization (for example, login and logout events or calls to the Compliance API).

    - `plugin_ids: optional array of string`

      Tagged IDs of the plugins whose share with this group was revoked.

    - `skill_ids: optional array of string`

      Tagged IDs of the skills whose share with this group was revoked.
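
    Since `revoked_count` is defined as the combined size of `skill_ids` and `plugin_ids`, a consumer can use it as a consistency check. A minimal sketch; both arrays are optional, and the helper counts an omitted array as empty. The `SkillSharesRevoked` type, the `countMatches` helper, and the sample IDs are hypothetical.

    ```typescript
    // Hypothetical type holding only the fields this check reads.
    interface SkillSharesRevoked {
      revoked_count: number;
      skill_ids?: string[];
      plugin_ids?: string[];
    }

    // Hypothetical helper: true when revoked_count equals the combined list size.
    // This helper counts an omitted array as empty.
    function countMatches(activity: SkillSharesRevoked): boolean {
      const skills = activity.skill_ids ?? [];
      const plugins = activity.plugin_ids ?? [];
      return activity.revoked_count === skills.length + plugins.length;
    }

    // Two skills plus one plugin (placeholder IDs). Prints "true"
    console.log(
      countMatches({ revoked_count: 3, skill_ids: ["s1", "s2"], plugin_ids: ["p1"] })
    );
    ```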

  - `GroupUpdated object`

    A group was updated, either by an RBAC admin or through SCIM provisioning.

    - `type: optional "group_updated"`

      default: group_updated

    - `actor: APIActor or UserActor or UnauthenticatedUserActor or 9 more`

      - `APIActor object`

        - `type: optional "api_actor"`

          default: api_actor

        - `api_key_id: string`

        - `ip_address: string`

        - `user_agent: string`

      - `UserActor object`

        - `type: optional "user_actor"`

          default: user_actor

        - `email_address: string`

          format: email

        - `ip_address: string`

        - `user_agent: string`

        - `user_id: string`

      - `UnauthenticatedUserActor object`

        - `type: optional "unauthenticated_user_actor"`

          default: unauthenticated_user_actor

        - `ip_address: string`

        - `user_agent: string`

        - `unauthenticated_email_address: optional string or null`

          format: email

      - `AnthropicActor object`

        - `type: optional "anthropic_actor"`

          default: anthropic_actor

        - `email_address: optional string or null`

          format: email

      - `SystemActor object`

        Automated background processing performed by Anthropic systems, acting
        without a user or customer credential.

        - `type: optional "system_actor"`

          default: system_actor

        - `service: optional string or null`

          Name of the automated process that performed the action, when known.

      - `AgentActor object`

        An agent acting under its own identity rather than a user's.

        - `type: optional "agent_actor"`

          default: agent_actor

        - `agent_id: string`

          The agent's ID, such as "cagt_01HX...".

      - `AdminAPIKeyActor object`

        - `type: optional "admin_api_key_actor"`

          default: admin_api_key_actor

        - `admin_api_key_id: string`

        - `ip_address: string`

        - `user_agent: string`

      - `ServiceAccountActor object`

        - `type: optional "service_account_actor"`

          default: service_account_actor

        - `ip_address: string`

        - `service_account_id: string`

        - `user_agent: string`

      - `ScimDirectorySyncActor object`

        - `type: optional "scim_directory_sync_actor"`

          default: scim_directory_sync_actor

        - `directory_id: string`

        - `workos_event_id: string`

        - `idp_connection_type: optional string or null`

      - `FederatedIdentityActor object`

        A federated external workload authenticated via a verified OIDC token.

        Carries the verified issuer, subject, and audience claims from the
        presented JWT.

        - `type: optional "federated_identity_actor"`

          default: federated_identity_actor

        - `issuer: string`

        - `subject: string`

        - `audience: optional array of string`

        - `ip_address: optional string or null`

        - `user_agent: optional string or null`

      - `FederatedActor object`

        An external identity asserted by a trusted provider — a cloud-provider
        gateway or a customer-registered federation issuer — acting without an
        Anthropic-provisioned account or service account.

        - `type: optional "federated_actor"`

          default: federated_actor

        - `provider: Aws or Azure or Gcp or Oidc`

          - `Aws object`

            Asserting party: the AWS account the organization is bound to.

            - `type: optional "aws"`

              default: aws

            - `account_id: string`

            - `signed_principal: string`

              The AWS-signed ARN of the IAM principal that requested the token.

          - `Azure object`

            Asserting party: the Azure subscription the organization is bound to.

            - `type: optional "azure"`

              default: azure

            - `subscription_id: string`

          - `Gcp object`

            Asserting party: the GCP project the organization is bound to.

            - `type: optional "gcp"`

              default: gcp

            - `project_number: string`

          - `Oidc object`

            Asserting party: a customer-registered OIDC federation issuer.

            - `type: optional "oidc"`

              default: oidc

            - `issuer: optional string or null`

              The federation issuer's URL. Null when the presented credential failed verification.

        - `ip_address: optional string or null`

        - `subject: optional string or null`

          The provider's verified identifier for the caller; its form depends on the provider.

        - `user_agent: optional string or null`

      - `AttestedDeviceActor object`

        An attested mobile device authenticated via Apple App Attest.

        - `type: optional "attested_device_actor"`

          default: attested_device_actor

        - `external_client_id: string`

        - `kid_hash: string`

        - `ip_address: optional string or null`

        - `user_agent: optional string or null`

    - `group_id: string`

      Tagged ID of the updated group.

    - `id: optional string`

      Unique identifier for the activity, e.g. `activity_abcd1234`.

    - `created_at: optional string`

      When this activity occurred.

      format: date-time

    - `organization_id: optional string or null`

      ID of the organization this activity is associated with.

    - `organization_uuid: optional string or null`

      Organization UUID where the activity occurred. Null when the activity is not tied to an organization (for example, login and logout events or calls to the Compliance API).
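
    This activity has no field that names the source of the update, so one option is to group updates by actor type. A minimal sketch that separates updates whose actor is `scim_directory_sync_actor` from the rest. The `GroupUpdate` type and the `splitBySource` helper are hypothetical.

    ```typescript
    // Hypothetical type holding only the fields this sketch reads.
    interface GroupUpdate {
      group_id: string;
      actor: { type?: string };
    }

    // Hypothetical helper: partitions group IDs by whether the actor type
    // is scim_directory_sync_actor.
    function splitBySource(updates: GroupUpdate[]): { scim: string[]; other: string[] } {
      const result = { scim: [] as string[], other: [] as string[] };
      updates.forEach((u) => {
        const bucket =
          u.actor.type === "scim_directory_sync_actor" ? result.scim : result.other;
        bucket.push(u.group_id);
      });
      return result;
    }
    ```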

  - `GroupViewed object`

    A group was viewed.

    - `type: optional "group_viewed"`

      default: group_viewed

    - `actor: APIActor or UserActor or UnauthenticatedUserActor or 9 more`

      - `APIActor object`

        - `type: optional "api_actor"`

          default: api_actor

        - `api_key_id: string`

        - `ip_address: string`

        - `user_agent: string`

      - `UserActor object`

        - `type: optional "user_actor"`

          default: user_actor

        - `email_address: string`

          format: email

        - `ip_address: string`

        - `user_agent: string`

        - `user_id: string`

      - `UnauthenticatedUserActor object`

        - `type: optional "unauthenticated_user_actor"`

          default: unauthenticated_user_actor

        - `ip_address: string`

        - `user_agent: string`

        - `unauthenticated_email_address: optional string or null`

          format: email

      - `AnthropicActor object`

        - `type: optional "anthropic_actor"`

          default: anthropic_actor

        - `email_address: optional string or null`

          format: email

      - `SystemActor object`

        Automated background processing performed by Anthropic systems, acting
        without a user or customer credential.

        - `type: optional "system_actor"`

          default: system_actor

        - `service: optional string or null`

          Name of the automated process that performed the action, when known.

      - `AgentActor object`

        An agent acting under its own identity rather than a user's.

        - `type: optional "agent_actor"`

          default: agent_actor

        - `agent_id: string`

          The agent's ID, such as "cagt_01HX...".

      - `AdminAPIKeyActor object`

        - `type: optional "admin_api_key_actor"`

          default: admin_api_key_actor

        - `admin_api_key_id: string`

        - `ip_address: string`

        - `user_agent: string`

      - `ServiceAccountActor object`

        - `type: optional "service_account_actor"`

          default: service_account_actor

        - `ip_address: string`

        - `service_account_id: string`

        - `user_agent: string`

      - `ScimDirectorySyncActor object`

        - `type: optional "scim_directory_sync_actor"`

          default: scim_directory_sync_actor

        - `directory_id: string`

        - `workos_event_id: string`

        - `idp_connection_type: optional string or null`

      - `FederatedIdentityActor object`

        A federated external workload authenticated via a verified OIDC token.

        Carries the verified issuer, subject, and audience claims from the
        presented JWT.

        - `type: optional "federated_identity_actor"`

          default: federated_identity_actor

        - `issuer: string`

        - `subject: string`

        - `audience: optional array of string`

        - `ip_address: optional string or null`

        - `user_agent: optional string or null`

      - `FederatedActor object`

        An external identity asserted by a trusted provider — a cloud-provider
        gateway or a customer-registered federation issuer — acting without an
        Anthropic-provisioned account or service account.

        - `type: optional "federated_actor"`

          default: federated_actor

        - `provider: Aws or Azure or Gcp or Oidc`

          - `Aws object`

            Asserting party: the AWS account the organization is bound to.

            - `type: optional "aws"`

              default: aws

            - `account_id: string`

            - `signed_principal: string`

              The AWS-signed ARN of the IAM principal that requested the token.

          - `Azure object`

            Asserting party: the Azure subscription the organization is bound to.

            - `type: optional "azure"`

              default: azure

            - `subscription_id: string`

          - `Gcp object`

            Asserting party: the GCP project the organization is bound to.

            - `type: optional "gcp"`

              default: gcp

            - `project_number: string`

          - `Oidc object`

            Asserting party: a customer-registered OIDC federation issuer.

            - `type: optional "oidc"`

              default: oidc

            - `issuer: optional string or null`

              The federation issuer's URL. Null when the presented credential failed verification.

        - `ip_address: optional string or null`

        - `subject: optional string or null`

          The provider's verified identifier for the caller; its form depends on the provider.

        - `user_agent: optional string or null`

      - `AttestedDeviceActor object`

        An attested mobile device authenticated via Apple App Attest.

        - `type: optional "attested_device_actor"`

          default: attested_device_actor

        - `external_client_id: string`

        - `kid_hash: string`

        - `ip_address: optional string or null`

        - `user_agent: optional string or null`

    - `group_id: string`

      Tagged ID of the viewed group.

    - `id: optional string`

      Unique identifier for the activity, e.g. `activity_abcd1234`.

    - `created_at: optional string`

      When this activity occurred.

      format: date-time

    - `organization_id: optional string or null`

      ID of the organization this activity is associated with.

    - `organization_uuid: optional string or null`

      Organization UUID where the activity occurred. Null when the activity is not tied to an organization (for example, login and logout events or calls to the Compliance API).
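
    To request only activities such as `group_viewed`, pass their `type` values in the `activity_types[]` query parameter. A minimal sketch that builds the request path, assuming multiple values are sent by repeating the parameter. The `activitiesPath` helper is hypothetical, and the host and authentication headers are omitted.

    ```typescript
    // Hypothetical helper: builds the path and query string for the list endpoint.
    // Assumption: array parameters are encoded by repeating the key once per value.
    function activitiesPath(activityTypes: string[]): string {
      const params = new URLSearchParams();
      activityTypes.forEach((t) => params.append("activity_types[]", t));
      return `/v1/compliance/activities?${params.toString()}`;
    }

    // URLSearchParams percent-encodes the brackets in the key.
    // Prints "/v1/compliance/activities?activity_types%5B%5D=group_viewed"
    console.log(activitiesPath(["group_viewed"]));
    ```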

  - `GroupVisibilityUpdated object`

    An RBAC group's visibility policy was updated.

    - `type: optional "group_visibility_updated"`

      default: group_visibility_updated

    - `actor: APIActor or UserActor or UnauthenticatedUserActor or 9 more`

      - `APIActor object`

        - `type: optional "api_actor"`

          default: api_actor

        - `api_key_id: string`

        - `ip_address: string`

        - `user_agent: string`

      - `UserActor object`

        - `type: optional "user_actor"`

          default: user_actor

        - `email_address: string`

          format: email

        - `ip_address: string`

        - `user_agent: string`

        - `user_id: string`

      - `UnauthenticatedUserActor object`

        - `type: optional "unauthenticated_user_actor"`

          default: unauthenticated_user_actor

        - `ip_address: string`

        - `user_agent: string`

        - `unauthenticated_email_address: optional string or null`

          format: email

      - `AnthropicActor object`

        - `type: optional "anthropic_actor"`

          default: anthropic_actor

        - `email_address: optional string or null`

          format: email

      - `SystemActor object`

        Automated background processing performed by Anthropic systems, acting
        without a user or customer credential.

        - `type: optional "system_actor"`

          default: system_actor

        - `service: optional string or null`

          Name of the automated process that performed the action, when known.

      - `AgentActor object`

        An agent acting under its own identity rather than a user's.

        - `type: optional "agent_actor"`

          default: agent_actor

        - `agent_id: string`

          The agent's ID, such as "cagt_01HX...".

      - `AdminAPIKeyActor object`

        - `type: optional "admin_api_key_actor"`

          default: admin_api_key_actor

        - `admin_api_key_id: string`

        - `ip_address: string`

        - `user_agent: string`

      - `ServiceAccountActor object`

        - `type: optional "service_account_actor"`

          default: service_account_actor

        - `ip_address: string`

        - `service_account_id: string`

        - `user_agent: string`

      - `ScimDirectorySyncActor object`

        - `type: optional "scim_directory_sync_actor"`

          default: scim_directory_sync_actor

        - `directory_id: string`

        - `workos_event_id: string`

        - `idp_connection_type: optional string or null`

      - `FederatedIdentityActor object`

        A federated external workload authenticated via a verified OIDC token.

        Carries the verified issuer, subject, and audience claims from the
        presented JWT.

        - `type: optional "federated_identity_actor"`

          default: federated_identity_actor

        - `issuer: string`

        - `subject: string`

        - `audience: optional array of string`

        - `ip_address: optional string or null`

        - `user_agent: optional string or null`

      - `FederatedActor object`

        An external identity asserted by a trusted provider — a cloud-provider
        gateway or a customer-registered federation issuer — acting without an
        Anthropic-provisioned account or service account.

        - `type: optional "federated_actor"`

          default: federated_actor

        - `provider: Aws or Azure or Gcp or Oidc`

          - `Aws object`

            Asserting party: the AWS account the organization is bound to.

            - `type: optional "aws"`

              default: aws

            - `account_id: string`

            - `signed_principal: string`

              The AWS-signed ARN of the IAM principal that requested the token.

          - `Azure object`

            Asserting party: the Azure subscription the organization is bound to.

            - `type: optional "azure"`

              default: azure

            - `subscription_id: string`

          - `Gcp object`

            Asserting party: the GCP project the organization is bound to.

            - `type: optional "gcp"`

              default: gcp

            - `project_number: string`

          - `Oidc object`

            Asserting party: a customer-registered OIDC federation issuer.

            - `type: optional "oidc"`

              default: oidc

            - `issuer: optional string or null`

              The federation issuer's URL. Null when the presented credential failed verification.

        - `ip_address: optional string or null`

        - `subject: optional string or null`

          The provider's verified identifier for the caller; its form depends on the provider.

        - `user_agent: optional string or null`

      - `AttestedDeviceActor object`

        An attested mobile device authenticated via Apple App Attest.

        - `type: optional "attested_device_actor"`

          default: attested_device_actor

        - `external_client_id: string`

        - `kid_hash: string`

        - `ip_address: optional string or null`

        - `user_agent: optional string or null`

    - `group_id: string`

      Tagged ID of the group whose visibility policy was updated.

    - `id: optional string`

      Unique identifier for the activity, e.g. `activity_abcd1234`.

    - `created_at: optional string`

      When this activity occurred.

      format: date-time

    - `organization_id: optional string or null`

      ID of the organization this activity is associated with.

    - `organization_uuid: optional string or null`

      Organization UUID where the activity occurred. Null when the activity is not tied to an organization (for example, login and logout events or calls to the Compliance API).

    - `policies: optional array of object`

      The group's visibility policy after this update.

      - `audience: "everyone" or "members" or "none" or "unspecified"`

        The audience granted this visibility facet.

        - `"everyone"`

        - `"members"`

        - `"none"`

        - `"unspecified"`

      - `visibility_type: "discover" or "share_with" or "unspecified" or "view_members"`

        The visibility facet this entry grants.

        - `"discover"`

        - `"share_with"`

        - `"unspecified"`

        - `"view_members"`

    - `previous_policies: optional array of object`

      The group's visibility policy before this update.

      - `audience: "everyone" or "members" or "none" or "unspecified"`

        The audience granted this visibility facet.

        - `"everyone"`

        - `"members"`

        - `"none"`

        - `"unspecified"`

      - `visibility_type: "discover" or "share_with" or "unspecified" or "view_members"`

        The visibility facet this entry grants.

        - `"discover"`

        - `"share_with"`

        - `"unspecified"`

        - `"view_members"`
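
    Comparing `previous_policies` with `policies` shows which visibility facets changed. A minimal sketch that collects every audience listed for each `visibility_type`; both arrays are optional, and the helper treats an omitted array as empty. The type names and the `diffPolicies` helper are hypothetical.

    ```typescript
    // Hypothetical types mirroring the policy entry schema; not SDK types.
    type Audience = "everyone" | "members" | "none" | "unspecified";
    type Facet = "discover" | "share_with" | "unspecified" | "view_members";
    interface PolicyEntry {
      audience: Audience;
      visibility_type: Facet;
    }
    interface FacetChange {
      facet: Facet;
      from: Audience[]; // empty: no entry for this facet
      to: Audience[];
    }

    const FACETS: Facet[] = ["discover", "share_with", "unspecified", "view_members"];

    // Collects every audience listed for the facet, sorted for comparison.
    function audiencesFor(entries: PolicyEntry[], facet: Facet): Audience[] {
      const matches = entries.filter((e) => e.visibility_type === facet);
      return matches.map((e) => e.audience).sort();
    }

    // Hypothetical helper: lists only the facets whose audiences differ.
    function diffPolicies(
      before: PolicyEntry[] = [],
      after: PolicyEntry[] = []
    ): FacetChange[] {
      return FACETS.map((facet) => ({
        facet,
        from: audiencesFor(before, facet),
        to: audiencesFor(after, facet),
      })).filter((change) => change.from.join() !== change.to.join());
    }
    ```

    Using an empty list for a missing entry keeps it distinct from the explicit `"none"` and `"unspecified"` audiences.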

  - `InferenceHooksCircuitBreakerTripped object`

    The organization's Inference hooks circuit breaker tripped automatically: calls to the organization's Inference hooks endpoint crossed a failure threshold, and inspection was suspended to protect live traffic.

    While the breaker is tripped, requests follow the organization's failure handling setting: they are either allowed through uninspected (fail open) or rejected (fail closed). No per-request Inference hooks activities are recorded during this time.

    Inspection resumes automatically once the endpoint again returns a valid allow or deny answer to Anthropic's test request, at least 3 minutes after the trip. An administrator can also end the tripped state by re-enabling Inference hooks inspection. If an administrator saves the Inference hooks settings after the trip (even without changing anything) or generates a new signing secret, inspection no longer resumes automatically and stays off until an administrator re-enables it.
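
    These recovery rules can be modeled as a small decision function. This is a sketch of the behavior described above, not Anthropic's implementation. The `TrippedBreaker` fields and the `inspectionResumes` helper are hypothetical and are not part of the activity payload.

    ```typescript
    // Hypothetical state describing what has happened since the breaker tripped.
    interface TrippedBreaker {
      minutesSinceTrip: number;
      testRequestAnswered: boolean; // endpoint gave a valid allow or deny answer
      settingsSavedSinceTrip: boolean;
      newSigningSecretSinceTrip: boolean;
      adminReenabled: boolean;
    }

    const MIN_MINUTES_AFTER_TRIP = 3;

    // Hypothetical helper: true when inspection is expected to be back on.
    function inspectionResumes(b: TrippedBreaker): boolean {
      // An administrator re-enabling inspection ends the tripped state.
      if (b.adminReenabled) return true;
      // Saving settings or generating a new secret disables automatic recovery.
      if (b.settingsSavedSinceTrip || b.newSigningSecretSinceTrip) return false;
      // Otherwise recovery needs a valid test answer and the minimum wait.
      return b.testRequestAnswered && b.minutesSinceTrip >= MIN_MINUTES_AFTER_TRIP;
    }
    ```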

    - `type: optional "inference_hooks_circuit_breaker_tripped"`

      default: inference_hooks_circuit_breaker_tripped

    - `actor: APIActor or UserActor or UnauthenticatedUserActor or 9 more`

      - `APIActor object`

        - `type: optional "api_actor"`

          default: api_actor

        - `api_key_id: string`

        - `ip_address: string`

        - `user_agent: string`

      - `UserActor object`

        - `type: optional "user_actor"`

          default: user_actor

        - `email_address: string`

          format: email

        - `ip_address: string`

        - `user_agent: string`

        - `user_id: string`

      - `UnauthenticatedUserActor object`

        - `type: optional "unauthenticated_user_actor"`

          default: unauthenticated_user_actor

        - `ip_address: string`

        - `user_agent: string`

        - `unauthenticated_email_address: optional string or null`

          format: email

      - `AnthropicActor object`

        - `type: optional "anthropic_actor"`

          default: anthropic_actor

        - `email_address: optional string or null`

          format: email

      - `SystemActor object`

        Automated background processing performed by Anthropic systems, acting
        without a user or customer credential.

        - `type: optional "system_actor"`

          default: system_actor

        - `service: optional string or null`

          Name of the automated process that performed the action, when known.

      - `AgentActor object`

        An agent acting under its own identity rather than a user's.

        - `type: optional "agent_actor"`

          default: agent_actor

        - `agent_id: string`

          The agent's ID, such as "cagt_01HX...".

      - `AdminAPIKeyActor object`

        - `type: optional "admin_api_key_actor"`

          default: admin_api_key_actor

        - `admin_api_key_id: string`

        - `ip_address: string`

        - `user_agent: string`

      - `ServiceAccountActor object`

        - `type: optional "service_account_actor"`

          default: service_account_actor

        - `ip_address: string`

        - `service_account_id: string`

        - `user_agent: string`

      - `ScimDirectorySyncActor object`

        - `type: optional "scim_directory_sync_actor"`

          default: scim_directory_sync_actor

        - `directory_id: string`

        - `workos_event_id: string`

        - `idp_connection_type: optional string or null`

      - `FederatedIdentityActor object`

        A federated external workload authenticated via a verified OIDC token.

        Carries the verified issuer, subject, and audience claims from the
        presented JWT.

        - `type: optional "federated_identity_actor"`

          default: federated_identity_actor

        - `issuer: string`

        - `subject: string`

        - `audience: optional array of string`

        - `ip_address: optional string or null`

        - `user_agent: optional string or null`

      - `FederatedActor object`

        An external identity asserted by a trusted provider — a cloud-provider
        gateway or a customer-registered federation issuer — acting without an
        Anthropic-provisioned account or service account.

        - `type: optional "federated_actor"`

          default: federated_actor

        - `provider: Aws or Azure or Gcp or Oidc`

          - `Aws object`

            Asserting party: the AWS account the organization is bound to.

            - `type: optional "aws"`

              default: aws

            - `account_id: string`

            - `signed_principal: string`

              The AWS-signed ARN of the IAM principal that requested the token.

          - `Azure object`

            Asserting party: the Azure subscription the organization is bound to.

            - `type: optional "azure"`

              default: azure

            - `subscription_id: string`

          - `Gcp object`

            Asserting party: the GCP project the organization is bound to.

            - `type: optional "gcp"`

              default: gcp

            - `project_number: string`

          - `Oidc object`

            Asserting party: a customer-registered OIDC federation issuer.

            - `type: optional "oidc"`

              default: oidc

            - `issuer: optional string or null`

              The federation issuer's URL. Null when the presented credential failed verification.

        - `ip_address: optional string or null`

        - `subject: optional string or null`

          The provider's verified identifier for the caller; its form depends on the provider.

        - `user_agent: optional string or null`

      - `AttestedDeviceActor object`

        An attested mobile device authenticated via Apple App Attest.

        - `type: optional "attested_device_actor"`

          default: attested_device_actor

        - `external_client_id: string`

        - `kid_hash: string`

        - `ip_address: optional string or null`

        - `user_agent: optional string or null`

    - `fail_mode: string`

      The failure handling in effect when the breaker tripped: "fail_open" (requests proceed uninspected) or "fail_closed" (requests are rejected).

    - `trigger_reason: string`

      The kind of failure that crossed the threshold. Currently always "webhook_error": repeated failures of calls to the organization's Inference hooks endpoint.

    - `id: optional string`

      Unique identifier for the activity, e.g. "activity_abcd1234".

    - `created_at: optional string`

      When this activity occurred.

      format: date-time

    - `organization_id: optional string or null`

      ID of the organization this activity is associated with.

    - `organization_uuid: optional string or null`

      UUID of the organization where the activity occurred. Null when the activity is not tied to an organization (for example, login and logout events or calls to the Compliance API).

    - `surface: optional string or null`

      The product surface of the request whose failure tripped the breaker, e.g. "claude-ai" or "claude-code".
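
    The effect of a breaker trip depends on `fail_mode`, so a consumer will usually branch on it. A minimal sketch follows, assuming the activity has already been parsed from JSON. The `BreakerTripFields` type, the `describeBreakerTrip` helper, and the message wording are hypothetical; only the field names and the two `fail_mode` values come from the schema above.

    ```typescript
    // Hypothetical type: only the fields this sketch reads.
    interface BreakerTripFields {
      fail_mode: string;
      trigger_reason: string;
      surface?: string | null;
    }

    // Hypothetical helper: builds a one-line alert message from the activity.
    function describeBreakerTrip(activity: BreakerTripFields): string {
      // `surface` may be absent or null, so fall back to a placeholder.
      const context = `${activity.trigger_reason} on ${activity.surface ?? "unknown surface"}`;
      switch (activity.fail_mode) {
        case "fail_open":
          return `Requests proceed uninspected (${context})`;
        case "fail_closed":
          return `Requests are rejected (${context})`;
        default:
          // `fail_mode` is typed as a plain string, so tolerate other values.
          return `Unrecognized fail mode "${activity.fail_mode}" (${context})`;
      }
    }
    ```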

  - `InferenceHooksRequestDenied object`

    Inference hooks inspection denied a request. The request was blocked.

    - `type: optional "inference_hooks_request_denied"`

      default: inference_hooks_request_denied

    - `actor: APIActor or UserActor or UnauthenticatedUserActor or 9 more`

      - `APIActor object`

        - `type: optional "api_actor"`

          default: api_actor

        - `api_key_id: string`

        - `ip_address: string`

        - `user_agent: string`

      - `UserActor object`

        - `type: optional "user_actor"`

          default: user_actor

        - `email_address: string`

          format: email

        - `ip_address: string`

        - `user_agent: string`

        - `user_id: string`

      - `UnauthenticatedUserActor object`

        - `type: optional "unauthenticated_user_actor"`

          default: unauthenticated_user_actor

        - `ip_address: string`

        - `user_agent: string`

        - `unauthenticated_email_address: optional string or null`

          format: email

      - `AnthropicActor object`

        - `type: optional "anthropic_actor"`

          default: anthropic_actor

        - `email_address: optional string or null`

          format: email

      - `SystemActor object`

        Automated background processing performed by Anthropic systems, acting
        without a user or customer credential.

        - `type: optional "system_actor"`

          default: system_actor

        - `service: optional string or null`

          Name of the automated process that performed the action, when known.

      - `AgentActor object`

        An agent acting under its own identity rather than a user's.

        - `type: optional "agent_actor"`

          default: agent_actor

        - `agent_id: string`

          The agent's ID, such as "cagt_01HX...".

      - `AdminAPIKeyActor object`

        - `type: optional "admin_api_key_actor"`

          default: admin_api_key_actor

        - `admin_api_key_id: string`

        - `ip_address: string`

        - `user_agent: string`

      - `ServiceAccountActor object`

        - `type: optional "service_account_actor"`

          default: service_account_actor

        - `ip_address: string`

        - `service_account_id: string`

        - `user_agent: string`

      - `ScimDirectorySyncActor object`

        - `type: optional "scim_directory_sync_actor"`

          default: scim_directory_sync_actor

        - `directory_id: string`

        - `workos_event_id: string`

        - `idp_connection_type: optional string or null`

      - `FederatedIdentityActor object`

        A federated external workload authenticated via a verified OIDC token.

        Carries the verified issuer, subject, and audience claims from the
        presented JWT.

        - `type: optional "federated_identity_actor"`

          default: federated_identity_actor

        - `issuer: string`

        - `subject: string`

        - `audience: optional array of string`

        - `ip_address: optional string or null`

        - `user_agent: optional string or null`

      - `FederatedActor object`

        An external identity asserted by a trusted provider — a cloud-provider
        gateway or a customer-registered federation issuer — acting without an
        Anthropic-provisioned account or service account.

        - `type: optional "federated_actor"`

          default: federated_actor

        - `provider: Aws or Azure or Gcp or Oidc`

          - `Aws object`

            Asserting party: the AWS account the organization is bound to.

            - `type: optional "aws"`

              default: aws

            - `account_id: string`

            - `signed_principal: string`

              The AWS-signed ARN of the IAM principal that requested the token.

          - `Azure object`

            Asserting party: the Azure subscription the organization is bound to.

            - `type: optional "azure"`

              default: azure

            - `subscription_id: string`

          - `Gcp object`

            Asserting party: the GCP project the organization is bound to.

            - `type: optional "gcp"`

              default: gcp

            - `project_number: string`

          - `Oidc object`

            Asserting party: a customer-registered OIDC federation issuer.

            - `type: optional "oidc"`

              default: oidc

            - `issuer: optional string or null`

              The federation issuer's URL. Null when the presented credential failed verification.

        - `ip_address: optional string or null`

        - `subject: optional string or null`

          The provider's verified identifier for the caller; its form depends on the provider.

        - `user_agent: optional string or null`

      - `AttestedDeviceActor object`

        An attested mobile device authenticated via Apple App Attest.

        - `type: optional "attested_device_actor"`

          default: attested_device_actor

        - `external_client_id: string`

        - `kid_hash: string`

        - `ip_address: optional string or null`

        - `user_agent: optional string or null`
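
      The actor variants above are distinguished by `type`, and `FederatedActor` nests a second union under `provider`. One way to reduce any actor to a display string is sketched here. The `Actor` and `Provider` types, the `actorLabel` and `providerLabel` helpers, and the label formats are hypothetical, and each type lists only the fields the sketch reads.

      ```typescript
      // Hypothetical types: trimmed to the identifying fields of each variant.
      type Provider =
        | { type?: "aws"; signed_principal: string }
        | { type?: "azure"; subscription_id: string }
        | { type?: "gcp"; project_number: string }
        | { type?: "oidc"; issuer?: string | null };

      type Actor =
        | { type?: "api_actor"; api_key_id: string }
        | { type?: "user_actor"; user_id: string }
        | { type?: "unauthenticated_user_actor"; ip_address: string }
        | { type?: "anthropic_actor"; email_address?: string | null }
        | { type?: "system_actor"; service?: string | null }
        | { type?: "agent_actor"; agent_id: string }
        | { type?: "admin_api_key_actor"; admin_api_key_id: string }
        | { type?: "service_account_actor"; service_account_id: string }
        | { type?: "scim_directory_sync_actor"; directory_id: string }
        | { type?: "federated_identity_actor"; issuer: string; subject: string }
        | { type?: "federated_actor"; provider: Provider }
        | { type?: "attested_device_actor"; external_client_id: string };

      // Hypothetical helper: names the asserting party of a federated actor.
      function providerLabel(provider: Provider): string {
        switch (provider.type) {
          case "aws": return `aws:${provider.signed_principal}`;
          case "azure": return `azure:${provider.subscription_id}`;
          case "gcp": return `gcp:${provider.project_number}`;
          // A null issuer means the presented credential failed verification.
          case "oidc": return `oidc:${provider.issuer ?? "unverified"}`;
          default: return "unknown provider";
        }
      }

      // Hypothetical helper: picks one identifying value per actor variant.
      function actorLabel(actor: Actor): string {
        switch (actor.type) {
          case "api_actor": return `api key ${actor.api_key_id}`;
          case "user_actor": return `user ${actor.user_id}`;
          case "unauthenticated_user_actor": return `unauthenticated ${actor.ip_address}`;
          case "anthropic_actor": return `anthropic ${actor.email_address ?? "unknown"}`;
          case "system_actor": return `system ${actor.service ?? "unknown"}`;
          case "agent_actor": return `agent ${actor.agent_id}`;
          case "admin_api_key_actor": return `admin key ${actor.admin_api_key_id}`;
          case "service_account_actor": return `service account ${actor.service_account_id}`;
          case "scim_directory_sync_actor": return `scim directory ${actor.directory_id}`;
          case "federated_identity_actor": return `federated ${actor.subject} from ${actor.issuer}`;
          case "federated_actor": return `federated ${providerLabel(actor.provider)}`;
          case "attested_device_actor": return `device ${actor.external_client_id}`;
          // `type` is optional in the schema, so handle a missing value.
          default: return "unknown actor";
        }
      }
      ```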

    - `id: optional string`

      Unique identifier for the activity, e.g. "activity_abcd1234".

    - `conversation_id: optional string or null`

      The conversation the denied request belonged to, when available. The identifier format depends on `surface`.

    - `created_at: optional string`

      When this activity occurred.

      format: date-time

    - `event: optional string or null`

      The hook event the Inference hooks endpoint denied. This is the same value the endpoint received as `type`: "prompt" (the request's prompt, inspected before the model ran), "tool_call" (the tool calls in a model response, inspected before any of them ran), or "file" (an uploaded file, inspected before it was stored). When absent, the event is "prompt".

    - `organization_id: optional string or null`

      ID of the organization this activity is associated with.

    - `organization_uuid: optional string or null`

      UUID of the organization where the activity occurred. Null when the activity is not tied to an organization (for example, login and logout events or calls to the Compliance API).

    - `reference_id: optional string or null`

      The Inference hooks endpoint's own identifier for this scan, when it returned one. Use it to match this denial to the corresponding record in the inspection provider's console.

    - `request_id: optional string or null`

      Anthropic's identifier for the denied request. This is the same value sent to the Inference hooks endpoint as `request_id`.

    - `surface: optional string or null`

      The product surface the request came from, e.g. "claude-ai" or "claude-code".
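
    A denial can be matched to the inspection side through either `reference_id` or `request_id`, and a missing `event` means "prompt". A minimal sketch of both rules follows. The types and the `correlateDenial` helper are hypothetical; preferring `reference_id` over `request_id` and treating a null `event` like an absent one are assumptions of this sketch.

    ```typescript
    // Hypothetical type: only the fields this sketch reads.
    interface RequestDeniedFields {
      event?: string | null;
      reference_id?: string | null;
      request_id?: string | null;
    }

    // Hypothetical result shape: the event plus the identifier to look up.
    interface DenialLookup {
      event: string;
      matchOn: "reference_id" | "request_id" | null;
      value: string | null;
    }

    function correlateDenial(activity: RequestDeniedFields): DenialLookup {
      // Absent means "prompt"; treating null the same way is an assumption.
      const event = activity.event ?? "prompt";
      // Assumption: prefer the endpoint's own scan identifier when it returned one.
      if (activity.reference_id != null) {
        return { event, matchOn: "reference_id", value: activity.reference_id };
      }
      // Otherwise use the `request_id` that was sent to the endpoint.
      if (activity.request_id != null) {
        return { event, matchOn: "request_id", value: activity.request_id };
      }
      return { event, matchOn: null, value: null };
    }
    ```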

  - `InferenceHooksRequestFailedOpen object`

    A request proceeded without Inference hooks inspection because a verdict could not be obtained and the organization's Inference hooks configuration is set to fail open.

    - `type: optional "inference_hooks_request_failed_open"`

      default: inference_hooks_request_failed_open

    - `actor: APIActor or UserActor or UnauthenticatedUserActor or 9 more`

      - `APIActor object`

        - `type: optional "api_actor"`

          default: api_actor

        - `api_key_id: string`

        - `ip_address: string`

        - `user_agent: string`

      - `UserActor object`

        - `type: optional "user_actor"`

          default: user_actor

        - `email_address: string`

          format: email

        - `ip_address: string`

        - `user_agent: string`

        - `user_id: string`

      - `UnauthenticatedUserActor object`

        - `type: optional "unauthenticated_user_actor"`

          default: unauthenticated_user_actor

        - `ip_address: string`

        - `user_agent: string`

        - `unauthenticated_email_address: optional string or null`

          format: email

      - `AnthropicActor object`

        - `type: optional "anthropic_actor"`

          default: anthropic_actor

        - `email_address: optional string or null`

          format: email

      - `SystemActor object`

        Automated background processing performed by Anthropic systems, acting
        without a user or customer credential.

        - `type: optional "system_actor"`

          default: system_actor

        - `service: optional string or null`

          Name of the automated process that performed the action, when known.

      - `AgentActor object`

        An agent acting under its own identity rather than a user's.

        - `type: optional "agent_actor"`

          default: agent_actor

        - `agent_id: string`

          The agent's ID, such as "cagt_01HX...".

      - `AdminAPIKeyActor object`

        - `type: optional "admin_api_key_actor"`

          default: admin_api_key_actor

        - `admin_api_key_id: string`

        - `ip_address: string`

        - `user_agent: string`

      - `ServiceAccountActor object`

        - `type: optional "service_account_actor"`

          default: service_account_actor

        - `ip_address: string`

        - `service_account_id: string`

        - `user_agent: string`

      - `ScimDirectorySyncActor object`

        - `type: optional "scim_directory_sync_actor"`

          default: scim_directory_sync_actor

        - `directory_id: string`

        - `workos_event_id: string`

        - `idp_connection_type: optional string or null`

      - `FederatedIdentityActor object`

        A federated external workload authenticated via a verified OIDC token.

        Carries the verified issuer, subject, and audience claims from the
        presented JWT.

        - `type: optional "federated_identity_actor"`

          default: federated_identity_actor

        - `issuer: string`

        - `subject: string`

        - `audience: optional array of string`

        - `ip_address: optional string or null`

        - `user_agent: optional string or null`

      - `FederatedActor object`

        An external identity asserted by a trusted provider — a cloud-provider
        gateway or a customer-registered federation issuer — acting without an
        Anthropic-provisioned account or service account.

        - `type: optional "federated_actor"`

          default: federated_actor

        - `provider: Aws or Azure or Gcp or Oidc`

          - `Aws object`

            Asserting party: the AWS account the organization is bound to.

            - `type: optional "aws"`

              default: aws

            - `account_id: string`

            - `signed_principal: string`

              The AWS-signed ARN of the IAM principal that requested the token.

          - `Azure object`

            Asserting party: the Azure subscription the organization is bound to.

            - `type: optional "azure"`

              default: azure

            - `subscription_id: string`

          - `Gcp object`

            Asserting party: the GCP project the organization is bound to.

            - `type: optional "gcp"`

              default: gcp

            - `project_number: string`

          - `Oidc object`

            Asserting party: a customer-registered OIDC federation issuer.

            - `type: optional "oidc"`

              default: oidc

            - `issuer: optional string or null`

              The federation issuer's URL. Null when the presented credential failed verification.

        - `ip_address: optional string or null`

        - `subject: optional string or null`

          The provider's verified identifier for the caller; its form depends on the provider.

        - `user_agent: optional string or null`

      - `AttestedDeviceActor object`

        An attested mobile device authenticated via Apple App Attest.

        - `type: optional "attested_device_actor"`

          default: attested_device_actor

        - `external_client_id: string`

        - `kid_hash: string`

        - `ip_address: optional string or null`

        - `user_agent: optional string or null`

    - `reason: "endpoint_error" or "endpoint_timeout" or "internal_error" or "unspecified"`

      Why Inference hooks inspection did not return a verdict.

      - `"endpoint_error"`

      - `"endpoint_timeout"`

      - `"internal_error"`

      - `"unspecified"`

    - `id: optional string`

      Unique identifier for the activity, e.g. "activity_abcd1234".

    - `conversation_id: optional string or null`

      The conversation the request belonged to, when available. The identifier format depends on `surface`.

    - `created_at: optional string`

      When this activity occurred.

      format: date-time

    - `event: optional string or null`

      Set to "file" when an uploaded file proceeded without a verdict; this is the same value a call to the Inference hooks endpoint carries as `type` for a file. When absent, the activity concerns the request's prompt or its tool calls.

    - `organization_id: optional string or null`

      ID of the organization this activity is associated with.

    - `organization_uuid: optional string or null`

      UUID of the organization where the activity occurred. Null when the activity is not tied to an organization (for example, login and logout events or calls to the Compliance API).

    - `request_id: optional string or null`

      Anthropic's identifier for the request that proceeded uninspected. When a call to the Inference hooks endpoint was made for this request, it carried this value as `request_id`.

    - `surface: optional string or null`

      The product surface the request came from, e.g. "claude-ai" or "claude-code".
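
    For this activity type, a missing `event` does not distinguish a prompt from tool calls, so reports need a combined bucket. A minimal sketch that counts uninspected requests by `reason` and `event` follows. The types, the `tallyFailOpen` helper, and the "prompt_or_tool_call" bucket name are hypothetical, and treating a null `event` like an absent one is an assumption.

    ```typescript
    // The four `reason` values listed in the schema.
    type FailOpenReason = "endpoint_error" | "endpoint_timeout" | "internal_error" | "unspecified";

    // Hypothetical type: only the fields this sketch reads.
    interface FailedOpenFields {
      reason: FailOpenReason;
      event?: string | null;
    }

    // Hypothetical helper: counts activities per "reason/scope" key.
    function tallyFailOpen(activities: FailedOpenFields[]): Record<string, number> {
      const counts: Record<string, number> = {};
      for (const activity of activities) {
        // Hypothetical bucket name for an absent (or, by assumption, null) event.
        const scope = activity.event ?? "prompt_or_tool_call";
        const key = `${activity.reason}/${scope}`;
        counts[key] = (counts[key] ?? 0) + 1;
      }
      return counts;
    }
    ```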

  - `IntegrationUserConnected object`

    A user connected to an integration.

    - `type: optional "integration_user_connected"`

      default: integration_user_connected

    - `actor: APIActor or UserActor or UnauthenticatedUserActor or 9 more`

      - `APIActor object`

        - `type: optional "api_actor"`

          default: api_actor

        - `api_key_id: string`

        - `ip_address: string`

        - `user_agent: string`

      - `UserActor object`

        - `type: optional "user_actor"`

          default: user_actor

        - `email_address: string`

          format: email

        - `ip_address: string`

        - `user_agent: string`

        - `user_id: string`

      - `UnauthenticatedUserActor object`

        - `type: optional "unauthenticated_user_actor"`

          default: unauthenticated_user_actor

        - `ip_address: string`

        - `user_agent: string`

        - `unauthenticated_email_address: optional string or null`

          format: email

      - `AnthropicActor object`

        - `type: optional "anthropic_actor"`

          default: anthropic_actor

        - `email_address: optional string or null`

          format: email

      - `SystemActor object`

        Automated background processing performed by Anthropic systems, acting
        without a user or customer credential.

        - `type: optional "system_actor"`

          default: system_actor

        - `service: optional string or null`

          Name of the automated process that performed the action, when known.

      - `AgentActor object`

        An agent acting under its own identity rather than a user's.

        - `type: optional "agent_actor"`

          default: agent_actor

        - `agent_id: string`

          The agent's ID, such as "cagt_01HX...".

      - `AdminAPIKeyActor object`

        - `type: optional "admin_api_key_actor"`

          default: admin_api_key_actor

        - `admin_api_key_id: string`

        - `ip_address: string`

        - `user_agent: string`

      - `ServiceAccountActor object`

        - `type: optional "service_account_actor"`

          default: service_account_actor

        - `ip_address: string`

        - `service_account_id: string`

        - `user_agent: string`

      - `ScimDirectorySyncActor object`

        - `type: optional "scim_directory_sync_actor"`

          default: scim_directory_sync_actor

        - `directory_id: string`

        - `workos_event_id: string`

        - `idp_connection_type: optional string or null`

      - `FederatedIdentityActor object`

        A federated external workload authenticated via a verified OIDC token.

        Carries the verified issuer, subject, and audience claims from the
        presented JWT.

        - `type: optional "federated_identity_actor"`

          default: federated_identity_actor

        - `issuer: string`

        - `subject: string`

        - `audience: optional array of string`

        - `ip_address: optional string or null`

        - `user_agent: optional string or null`

      - `FederatedActor object`

        An external identity asserted by a trusted provider — a cloud-provider
        gateway or a customer-registered federation issuer — acting without an
        Anthropic-provisioned account or service account.

        - `type: optional "federated_actor"`

          default: federated_actor

        - `provider: Aws or Azure or Gcp or Oidc`

          - `Aws object`

            Asserting party: the AWS account the organization is bound to.

            - `type: optional "aws"`

              default: aws

            - `account_id: string`

            - `signed_principal: string`

              The AWS-signed ARN of the IAM principal that requested the token.

          - `Azure object`

            Asserting party: the Azure subscription the organization is bound to.

            - `type: optional "azure"`

              default: azure

            - `subscription_id: string`

          - `Gcp object`

            Asserting party: the GCP project the organization is bound to.

            - `type: optional "gcp"`

              default: gcp

            - `project_number: string`

          - `Oidc object`

            Asserting party: a customer-registered OIDC federation issuer.

            - `type: optional "oidc"`

              default: oidc

            - `issuer: optional string or null`

              The federation issuer's URL. Null when the presented credential failed verification.

        - `ip_address: optional string or null`

        - `subject: optional string or null`

          The provider's verified identifier for the caller; its form depends on the provider.

        - `user_agent: optional string or null`

      - `AttestedDeviceActor object`

        An attested mobile device authenticated via Apple App Attest.

        - `type: optional "attested_device_actor"`

          default: attested_device_actor

        - `external_client_id: string`

        - `kid_hash: string`

        - `ip_address: optional string or null`

        - `user_agent: optional string or null`

    - `id: optional string`

      Unique identifier for the activity, e.g. "activity_abcd1234".

    - `created_at: optional string`

      When this activity occurred.

      format: date-time

    - `integration_type: optional string or null`

      The kind of integration the user connected, e.g. "github", "gdrive", "slack", or "mcp" for a remote MCP server.

    - `mcp_server_id: optional string or null`

      ID of the connected remote MCP server, when the integration is a remote MCP server.

    - `mcp_server_name: optional string or null`

      Display name of the connected remote MCP server, when the integration is a remote MCP server.

    - `organization_id: optional string or null`

      ID of the organization this activity is associated with.

    - `organization_uuid: optional string or null`

      UUID of the organization where the activity occurred. Null when the activity is not tied to an organization (for example, login and logout events or calls to the Compliance API).

    - `token_vault_connect_mode: optional string or null`

      How a token vault credential sign-in was completed: "authorization_server" for a sign-in at an administrator-provided authorization server, or "mcp_server" for a sign-in at a tool server the organization has not registered as a connector.
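
    The `mcp_server_*` fields apply only to remote MCP servers, and every field the sketch reads can be absent or null. A minimal sketch that turns them into a readable label follows. The `IntegrationFields` type, the `integrationLabel` helper, the fallback order, and the label format are hypothetical.

    ```typescript
    // Hypothetical type: only the fields this sketch reads.
    interface IntegrationFields {
      integration_type?: string | null;
      mcp_server_id?: string | null;
      mcp_server_name?: string | null;
      token_vault_connect_mode?: string | null;
    }

    // Hypothetical helper: describes what the user connected to.
    function integrationLabel(activity: IntegrationFields): string {
      // Assumption: for MCP servers, prefer the display name, then the ID.
      const base =
        activity.integration_type === "mcp"
          ? `mcp:${activity.mcp_server_name ?? activity.mcp_server_id ?? "unknown"}`
          : activity.integration_type ?? "unknown";
      // Append the token vault sign-in mode only when one was recorded.
      return activity.token_vault_connect_mode != null
        ? `${base} (via ${activity.token_vault_connect_mode})`
        : base;
    }
    ```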

  - `IntegrationUserDisconnected object`

    A user disconnected from an integration.

    - `type: optional "integration_user_disconnected"`

      default: integration_user_disconnected

    - `actor: APIActor or UserActor or UnauthenticatedUserActor or 9 more`

      - `APIActor object`

        - `type: optional "api_actor"`

          default: api_actor

        - `api_key_id: string`

        - `ip_address: string`

        - `user_agent: string`

      - `UserActor object`

        - `type: optional "user_actor"`

          default: user_actor

        - `email_address: string`

          format: email

        - `ip_address: string`

        - `user_agent: string`

        - `user_id: string`

      - `UnauthenticatedUserActor object`

        - `type: optional "unauthenticated_user_actor"`

          default: unauthenticated_user_actor

        - `ip_address: string`

        - `user_agent: string`

        - `unauthenticated_email_address: optional string or null`

          format: email

      - `AnthropicActor object`

        - `type: optional "anthropic_actor"`

          default: anthropic_actor

        - `email_address: optional string or null`

          format: email

      - `SystemActor object`

        Automated background processing performed by Anthropic systems, acting
        without a user or customer credential.

        - `type: optional "system_actor"`

          default: system_actor

        - `service: optional string or null`

          Name of the automated process that performed the action, when known.

      - `AgentActor object`

        An agent acting under its own identity rather than a user's.

        - `type: optional "agent_actor"`

          default: agent_actor

        - `agent_id: string`

          The agent's ID, such as "cagt_01HX...".

      - `AdminAPIKeyActor object`

        - `type: optional "admin_api_key_actor"`

          default: admin_api_key_actor

        - `admin_api_key_id: string`

        - `ip_address: string`

        - `user_agent: string`

      - `ServiceAccountActor object`

        - `type: optional "service_account_actor"`

          default: service_account_actor

        - `ip_address: string`

        - `service_account_id: string`

        - `user_agent: string`

      - `ScimDirectorySyncActor object`

        - `type: optional "scim_directory_sync_actor"`

          default: scim_directory_sync_actor

        - `directory_id: string`

        - `workos_event_id: string`

        - `idp_connection_type: optional string or null`

      - `FederatedIdentityActor object`

        A federated external workload authenticated via a verified OIDC token.

        Carries the verified issuer, subject, and audience claims from the
        presented JWT.

        - `type: optional "federated_identity_actor"`

          default: federated_identity_actor

        - `issuer: string`

        - `subject: string`

        - `audience: optional array of string`

        - `ip_address: optional string or null`

        - `user_agent: optional string or null`

      - `FederatedActor object`

        An external identity asserted by a trusted provider — a cloud-provider
        gateway or a customer-registered federation issuer — acting without an
        Anthropic-provisioned account or service account.

        - `type: optional "federated_actor"`

          default: federated_actor

        - `provider: Aws or Azure or Gcp or Oidc`

          - `Aws object`

            Asserting party: the AWS account the organization is bound to.

            - `type: optional "aws"`

              default: aws

            - `account_id: string`

            - `signed_principal: string`

              The AWS-signed ARN of the IAM principal that requested the token.

          - `Azure object`

            Asserting party: the Azure subscription the organization is bound to.

            - `type: optional "azure"`

              default: azure

            - `subscription_id: string`

          - `Gcp object`

            Asserting party: the GCP project the organization is bound to.

            - `type: optional "gcp"`

              default: gcp

            - `project_number: string`

          - `Oidc object`

            Asserting party: a customer-registered OIDC federation issuer.

            - `type: optional "oidc"`

              default: oidc

            - `issuer: optional string or null`

              The federation issuer's URL. Null when the presented credential failed verification.

        - `ip_address: optional string or null`

        - `subject: optional string or null`

          The provider's verified identifier for the caller; its form depends on the provider.

        - `user_agent: optional string or null`

      - `AttestedDeviceActor object`

        An attested mobile device authenticated via Apple App Attest.

        - `type: optional "attested_device_actor"`

          default: attested_device_actor

        - `external_client_id: string`

        - `kid_hash: string`

        - `ip_address: optional string or null`

        - `user_agent: optional string or null`

    - `id: optional string`

      Unique identifier for the activity, e.g. "activity_abcd1234".

    - `created_at: optional string`

      When this activity occurred.

      format: date-time

    - `integration_type: optional string or null`

      The kind of integration the user disconnected, e.g. "github", "gdrive", "slack", or "mcp" for a remote MCP server.

    - `mcp_server_id: optional string or null`

      ID of the disconnected remote MCP server, when the integration is a remote MCP server.

    - `mcp_server_name: optional string or null`

      Display name of the disconnected remote MCP server, when the integration is a remote MCP server.

    - `organization_id: optional string or null`

      ID of the organization this activity is associated with.

    - `organization_uuid: optional string or null`

      UUID of the organization where the activity occurred. Null when the activity is not tied to an organization (for example, login and logout events or calls to the Compliance API).
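
    Replaying `integration_user_connected` and `integration_user_disconnected` activities in time order gives an estimate of which integrations are still connected. A minimal sketch follows, assuming the full history has been fetched, `type` is present, and the `user_actor` on each activity is the user whose connection changed. The `IntegrationActivity` type, the `connectedIntegrations` helper, and the key format are hypothetical.

    ```typescript
    // Hypothetical type: only the fields this sketch reads.
    interface IntegrationActivity {
      type: "integration_user_connected" | "integration_user_disconnected";
      actor: { type?: string; user_id?: string };
      created_at?: string;
      integration_type?: string | null;
      mcp_server_id?: string | null;
    }

    // Hypothetical helper: returns sorted "user|integration|server" keys
    // whose most recent activity is a connection.
    function connectedIntegrations(activities: IntegrationActivity[]): string[] {
      // Skip activities that cannot be ordered or attributed to a user.
      const ordered = activities
        .filter((a) => a.created_at !== undefined && a.actor.user_id !== undefined)
        .sort((a, b) => Date.parse(a.created_at!) - Date.parse(b.created_at!));

      const connected: Record<string, boolean> = {};
      for (const a of ordered) {
        // Assumption: the actor is the user whose connection changed.
        const key = [a.actor.user_id, a.integration_type ?? "unknown", a.mcp_server_id ?? ""].join("|");
        // Later activities overwrite earlier ones for the same key.
        connected[key] = a.type === "integration_user_connected";
      }
      return Object.keys(connected).filter((key) => connected[key]).sort();
    }
    ```

    Including `mcp_server_id` in the key keeps connections to different remote MCP servers separate.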

  - `InvoiceCollectionMethodUpdated object`

    The invoice collection method was changed.

    - `type: optional "invoice_collection_method_updated"`

      default: invoice_collection_method_updated

    - `actor: APIActor or UserActor or UnauthenticatedUserActor or 9 more`

      - `APIActor object`

        - `type: optional "api_actor"`

          default: api_actor

        - `api_key_id: string`

        - `ip_address: string`

        - `user_agent: string`

      - `UserActor object`

        - `type: optional "user_actor"`

          default: user_actor

        - `email_address: string`

          format: email

        - `ip_address: string`

        - `user_agent: string`

        - `user_id: string`

      - `UnauthenticatedUserActor object`

        - `type: optional "unauthenticated_user_actor"`

          default: unauthenticated_user_actor

        - `ip_address: string`

        - `user_agent: string`

        - `unauthenticated_email_address: optional string or null`

          format: email

      - `AnthropicActor object`

        - `type: optional "anthropic_actor"`

          default: anthropic_actor

        - `email_address: optional string or null`

          format: email

      - `SystemActor object`

        Automated background processing performed by Anthropic systems, acting
        without a user or customer credential.

        - `type: optional "system_actor"`

          default: system_actor

        - `service: optional string or null`

          Name of the automated process that performed the action, when known.

      - `AgentActor object`

        An agent acting under its own identity rather than a user's.

        - `type: optional "agent_actor"`

          default: agent_actor

        - `agent_id: string`

          The agent's ID, such as "cagt_01HX...".

      - `AdminAPIKeyActor object`

        - `type: optional "admin_api_key_actor"`

          default: admin_api_key_actor

        - `admin_api_key_id: string`

        - `ip_address: string`

        - `user_agent: string`

      - `ServiceAccountActor object`

        - `type: optional "service_account_actor"`

          default: service_account_actor

        - `ip_address: string`

        - `service_account_id: string`

        - `user_agent: string`

      - `ScimDirectorySyncActor object`

        - `type: optional "scim_directory_sync_actor"`

          default: scim_directory_sync_actor

        - `directory_id: string`

        - `workos_event_id: string`

        - `idp_connection_type: optional string or null`

      - `FederatedIdentityActor object`

        A federated external workload authenticated via a verified OIDC token.

        Carries the verified issuer, subject, and audience claims from the
        presented JWT.

        - `type: optional "federated_identity_actor"`

          default: federated_identity_actor

        - `issuer: string`

        - `subject: string`

        - `audience: optional array of string`

        - `ip_address: optional string or null`

        - `user_agent: optional string or null`

      - `FederatedActor object`

        An external identity asserted by a trusted provider — a cloud-provider
        gateway or a customer-registered federation issuer — acting without an
        Anthropic-provisioned account or service account.

        - `type: optional "federated_actor"`

          default: federated_actor

        - `provider: Aws or Azure or Gcp or Oidc`

          - `Aws object`

            Asserting party: the AWS account the organization is bound to.

            - `type: optional "aws"`

              default: aws

            - `account_id: string`

            - `signed_principal: string`

              The AWS-signed ARN of the IAM principal that requested the token.

          - `Azure object`

            Asserting party: the Azure subscription the organization is bound to.

            - `type: optional "azure"`

              default: azure

            - `subscription_id: string`

          - `Gcp object`

            Asserting party: the GCP project the organization is bound to.

            - `type: optional "gcp"`

              default: gcp

            - `project_number: string`

          - `Oidc object`

            Asserting party: a customer-registered OIDC federation issuer.

            - `type: optional "oidc"`

              default: oidc

            - `issuer: optional string or null`

              The federation issuer's URL. Null when the presented credential failed verification.

        - `ip_address: optional string or null`

        - `subject: optional string or null`

          The provider's verified identifier for the caller; its form depends on the provider.

        - `user_agent: optional string or null`

      - `AttestedDeviceActor object`

        An attested mobile device authenticated via Apple App Attest.

        - `type: optional "attested_device_actor"`

          default: attested_device_actor

        - `external_client_id: string`

        - `kid_hash: string`

        - `ip_address: optional string or null`

        - `user_agent: optional string or null`

    - `id: optional string`

      Unique identifier for the activity, e.g. `activity_abcd1234`.

    - `created_at: optional string`

      When this activity occurred.

      format: date-time

    - `new_collection_method: optional string or null`

      New collection method (e.g. `charge_automatically`, `send_invoice`).

    - `organization_id: optional string or null`

      ID of the organization this activity is associated with.

    - `organization_uuid: optional string or null`

      Organization UUID where the activity occurred. Null when the activity is not tied to an organization (for example, login and logout events or calls to the Compliance API).
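
    The `provider` field of a `FederatedActor` takes one of four shapes, so a consumer can branch on its `type`. This is a minimal sketch that also handles an absent `type` (the schema marks it optional). The `describeProvider` helper and its label format are hypothetical.

    ```typescript
    // Provider shapes from the FederatedActor schema.
    // `type` is optional in the schema.
    type Provider =
      | { type?: "aws"; account_id: string; signed_principal: string }
      | { type?: "azure"; subscription_id: string }
      | { type?: "gcp"; project_number: string }
      | { type?: "oidc"; issuer?: string | null };

    // Hypothetical helper: builds a short label for the asserting party.
    function describeProvider(provider: Provider): string {
      switch (provider.type) {
        case "aws":
          return `aws:${provider.account_id}`;
        case "azure":
          return `azure:${provider.subscription_id}`;
        case "gcp":
          return `gcp:${provider.project_number}`;
        case "oidc":
          // A null issuer means the presented credential failed verification.
          if (provider.issuer === null) return "oidc:unverified";
          // An absent issuer is reported separately.
          return `oidc:${provider.issuer ?? "unknown"}`;
        default:
          // `type` is absent.
          return "unknown";
      }
    }

    console.log(describeProvider({ type: "oidc", issuer: null })); // oidc:unverified
    ```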

  - `UserLoggedOut object`

    A user signed out of one or all sessions.

    - `type: optional "user_logged_out"`

      default: user_logged_out

    - `actor: APIActor or UserActor or UnauthenticatedUserActor or 9 more`

      - `APIActor object`

        - `type: optional "api_actor"`

          default: api_actor

        - `api_key_id: string`

        - `ip_address: string`

        - `user_agent: string`

      - `UserActor object`

        - `type: optional "user_actor"`

          default: user_actor

        - `email_address: string`

          format: email

        - `ip_address: string`

        - `user_agent: string`

        - `user_id: string`

      - `UnauthenticatedUserActor object`

        - `type: optional "unauthenticated_user_actor"`

          default: unauthenticated_user_actor

        - `ip_address: string`

        - `user_agent: string`

        - `unauthenticated_email_address: optional string or null`

          format: email

      - `AnthropicActor object`

        - `type: optional "anthropic_actor"`

          default: anthropic_actor

        - `email_address: optional string or null`

          format: email

      - `SystemActor object`

        Automated background processing performed by Anthropic systems, acting
        without a user or customer credential.

        - `type: optional "system_actor"`

          default: system_actor

        - `service: optional string or null`

          Name of the automated process that performed the action, when known.

      - `AgentActor object`

        An agent acting under its own identity rather than a user's.

        - `type: optional "agent_actor"`

          default: agent_actor

        - `agent_id: string`

          The agent's ID, such as "cagt_01HX...".

      - `AdminAPIKeyActor object`

        - `type: optional "admin_api_key_actor"`

          default: admin_api_key_actor

        - `admin_api_key_id: string`

        - `ip_address: string`

        - `user_agent: string`

      - `ServiceAccountActor object`

        - `type: optional "service_account_actor"`

          default: service_account_actor

        - `ip_address: string`

        - `service_account_id: string`

        - `user_agent: string`

      - `ScimDirectorySyncActor object`

        - `type: optional "scim_directory_sync_actor"`

          default: scim_directory_sync_actor

        - `directory_id: string`

        - `workos_event_id: string`

        - `idp_connection_type: optional string or null`

      - `FederatedIdentityActor object`

        A federated external workload authenticated via a verified OIDC token.

        Carries the verified issuer, subject, and audience claims from the
        presented JWT.

        - `type: optional "federated_identity_actor"`

          default: federated_identity_actor

        - `issuer: string`

        - `subject: string`

        - `audience: optional array of string`

        - `ip_address: optional string or null`

        - `user_agent: optional string or null`

      - `FederatedActor object`

        An external identity asserted by a trusted provider — a cloud-provider
        gateway or a customer-registered federation issuer — acting without an
        Anthropic-provisioned account or service account.

        - `type: optional "federated_actor"`

          default: federated_actor

        - `provider: Aws or Azure or Gcp or Oidc`

          - `Aws object`

            Asserting party: the AWS account the organization is bound to.

            - `type: optional "aws"`

              default: aws

            - `account_id: string`

            - `signed_principal: string`

              The AWS-signed ARN of the IAM principal that requested the token.

          - `Azure object`

            Asserting party: the Azure subscription the organization is bound to.

            - `type: optional "azure"`

              default: azure

            - `subscription_id: string`

          - `Gcp object`

            Asserting party: the GCP project the organization is bound to.

            - `type: optional "gcp"`

              default: gcp

            - `project_number: string`

          - `Oidc object`

            Asserting party: a customer-registered OIDC federation issuer.

            - `type: optional "oidc"`

              default: oidc

            - `issuer: optional string or null`

              The federation issuer's URL. Null when the presented credential failed verification.

        - `ip_address: optional string or null`

        - `subject: optional string or null`

          The provider's verified identifier for the caller; its form depends on the provider.

        - `user_agent: optional string or null`

      - `AttestedDeviceActor object`

        An attested mobile device authenticated via Apple App Attest.

        - `type: optional "attested_device_actor"`

          default: attested_device_actor

        - `external_client_id: string`

        - `kid_hash: string`

        - `ip_address: optional string or null`

        - `user_agent: optional string or null`

    - `id: optional string`

      Unique identifier for the activity, e.g. `activity_abcd1234`.

    - `created_at: optional string`

      When this activity occurred.

      format: date-time

    - `organization_id: optional string or null`

      ID of the organization this activity is associated with.

    - `organization_uuid: optional string or null`

      Organization UUID where the activity occurred. Null when the activity is not tied to an organization (for example, login and logout events or calls to the Compliance API).
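
    Because `organization_uuid` can be null or absent on a sign-out, code that groups these activities needs a bucket for entries with no organization. This is a minimal sketch; the `countByOrganization` helper, the `"unscoped"` key, and the sample values are hypothetical.

    ```typescript
    // Only the fields this sketch reads from a UserLoggedOut activity.
    interface UserLoggedOut {
      type?: "user_logged_out";
      id?: string;
      organization_uuid?: string | null;
    }

    // Hypothetical helper: counts sign-outs per organization UUID.
    function countByOrganization(activities: UserLoggedOut[]): Record<string, number> {
      const counts: Record<string, number> = {};
      for (const activity of activities) {
        // "unscoped" is a made-up key for activities not tied to an organization.
        const key = activity.organization_uuid ?? "unscoped";
        counts[key] = (counts[key] ?? 0) + 1;
      }
      return counts;
    }

    // Hypothetical sample data.
    const signOuts: UserLoggedOut[] = [
      { id: "activity_1", organization_uuid: null },
      { id: "activity_2", organization_uuid: "org-uuid-a" },
      { id: "activity_3" },
    ];

    console.log(JSON.stringify(countByOrganization(signOuts))); // {"unscoped":2,"org-uuid-a":1}
    ```

    A key restricted to one organization returns that organization's copies of a sign-out, and those copies carry the organization's UUID.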

  - `LtiLaunchInitiated object`

    A Learning Tools Interoperability (LTI) launch was initiated.

    - `type: optional "lti_launch_initiated"`

      default: lti_launch_initiated

    - `actor: APIActor or UserActor or UnauthenticatedUserActor or 9 more`

      - `APIActor object`

        - `type: optional "api_actor"`

          default: api_actor

        - `api_key_id: string`

        - `ip_address: string`

        - `user_agent: string`

      - `UserActor object`

        - `type: optional "user_actor"`

          default: user_actor

        - `email_address: string`

          format: email

        - `ip_address: string`

        - `user_agent: string`

        - `user_id: string`

      - `UnauthenticatedUserActor object`

        - `type: optional "unauthenticated_user_actor"`

          default: unauthenticated_user_actor

        - `ip_address: string`

        - `user_agent: string`

        - `unauthenticated_email_address: optional string or null`

          format: email

      - `AnthropicActor object`

        - `type: optional "anthropic_actor"`

          default: anthropic_actor

        - `email_address: optional string or null`

          format: email

      - `SystemActor object`

        Automated background processing performed by Anthropic systems, acting
        without a user or customer credential.

        - `type: optional "system_actor"`

          default: system_actor

        - `service: optional string or null`

          Name of the automated process that performed the action, when known.

      - `AgentActor object`

        An agent acting under its own identity rather than a user's.

        - `type: optional "agent_actor"`

          default: agent_actor

        - `agent_id: string`

          The agent's ID, such as "cagt_01HX...".

      - `AdminAPIKeyActor object`

        - `type: optional "admin_api_key_actor"`

          default: admin_api_key_actor

        - `admin_api_key_id: string`

        - `ip_address: string`

        - `user_agent: string`

      - `ServiceAccountActor object`

        - `type: optional "service_account_actor"`

          default: service_account_actor

        - `ip_address: string`

        - `service_account_id: string`

        - `user_agent: string`

      - `ScimDirectorySyncActor object`

        - `type: optional "scim_directory_sync_actor"`

          default: scim_directory_sync_actor

        - `directory_id: string`

        - `workos_event_id: string`

        - `idp_connection_type: optional string or null`

      - `FederatedIdentityActor object`

        A federated external workload authenticated via a verified OIDC token.

        Carries the verified issuer, subject, and audience claims from the
        presented JWT.

        - `type: optional "federated_identity_actor"`

          default: federated_identity_actor

        - `issuer: string`

        - `subject: string`

        - `audience: optional array of string`

        - `ip_address: optional string or null`

        - `user_agent: optional string or null`

      - `FederatedActor object`

        An external identity asserted by a trusted provider — a cloud-provider
        gateway or a customer-registered federation issuer — acting without an
        Anthropic-provisioned account or service account.

        - `type: optional "federated_actor"`

          default: federated_actor

        - `provider: Aws or Azure or Gcp or Oidc`

          - `Aws object`

            Asserting party: the AWS account the organization is bound to.

            - `type: optional "aws"`

              default: aws

            - `account_id: string`

            - `signed_principal: string`

              The AWS-signed ARN of the IAM principal that requested the token.

          - `Azure object`

            Asserting party: the Azure subscription the organization is bound to.

            - `type: optional "azure"`

              default: azure

            - `subscription_id: string`

          - `Gcp object`

            Asserting party: the GCP project the organization is bound to.

            - `type: optional "gcp"`

              default: gcp

            - `project_number: string`

          - `Oidc object`

            Asserting party: a customer-registered OIDC federation issuer.

            - `type: optional "oidc"`

              default: oidc

            - `issuer: optional string or null`

              The federation issuer's URL. Null when the presented credential failed verification.

        - `ip_address: optional string or null`

        - `subject: optional string or null`

          The provider's verified identifier for the caller; its form depends on the provider.

        - `user_agent: optional string or null`

      - `AttestedDeviceActor object`

        An attested mobile device authenticated via Apple App Attest.

        - `type: optional "attested_device_actor"`

          default: attested_device_actor

        - `external_client_id: string`

        - `kid_hash: string`

        - `ip_address: optional string or null`

        - `user_agent: optional string or null`

    - `id: optional string`

      Unique identifier for the activity, e.g. `activity_abcd1234`.

    - `created_at: optional string`

      When this activity occurred.

      format: date-time

    - `organization_id: optional string or null`

      ID of the organization this activity is associated with.

    - `organization_uuid: optional string or null`

      Organization UUID where the activity occurred. Null when the activity is not tied to an organization (for example, login and logout events or calls to the Compliance API).
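
    To retrieve only this activity, pass its `type` value in the `activity_types[]` query parameter. This is a minimal sketch that builds the request path, assuming array values are sent as a repeated parameter and the brackets are percent-encoded. The `buildActivitiesPath` helper is hypothetical, and host and authentication are left out.

    ```typescript
    // Hypothetical helper: builds the request path for a filtered activity query.
    // Assumption: array values are sent by repeating `activity_types[]`.
    function buildActivitiesPath(activityTypes: string[], limit: number): string {
      const key = encodeURIComponent("activity_types[]");
      const params = activityTypes.map((t) => `${key}=${encodeURIComponent(t)}`);
      params.push(`limit=${limit}`);
      return `/v1/compliance/activities?${params.join("&")}`;
    }

    // /v1/compliance/activities?activity_types%5B%5D=lti_launch_initiated&limit=100
    console.log(buildActivitiesPath(["lti_launch_initiated"], 100));
    ```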

  - `LtiLaunchSuccess object`

    An LTI launch completed successfully.

    - `type: optional "lti_launch_success"`

      default: lti_launch_success

    - `actor: APIActor or UserActor or UnauthenticatedUserActor or 9 more`

      - `APIActor object`

        - `type: optional "api_actor"`

          default: api_actor

        - `api_key_id: string`

        - `ip_address: string`

        - `user_agent: string`

      - `UserActor object`

        - `type: optional "user_actor"`

          default: user_actor

        - `email_address: string`

          format: email

        - `ip_address: string`

        - `user_agent: string`

        - `user_id: string`

      - `UnauthenticatedUserActor object`

        - `type: optional "unauthenticated_user_actor"`

          default: unauthenticated_user_actor

        - `ip_address: string`

        - `user_agent: string`

        - `unauthenticated_email_address: optional string or null`

          format: email

      - `AnthropicActor object`

        - `type: optional "anthropic_actor"`

          default: anthropic_actor

        - `email_address: optional string or null`

          format: email

      - `SystemActor object`

        Automated background processing performed by Anthropic systems, acting
        without a user or customer credential.

        - `type: optional "system_actor"`

          default: system_actor

        - `service: optional string or null`

          Name of the automated process that performed the action, when known.

      - `AgentActor object`

        An agent acting under its own identity rather than a user's.

        - `type: optional "agent_actor"`

          default: agent_actor

        - `agent_id: string`

          The agent's ID, such as "cagt_01HX...".

      - `AdminAPIKeyActor object`

        - `type: optional "admin_api_key_actor"`

          default: admin_api_key_actor

        - `admin_api_key_id: string`

        - `ip_address: string`

        - `user_agent: string`

      - `ServiceAccountActor object`

        - `type: optional "service_account_actor"`

          default: service_account_actor

        - `ip_address: string`

        - `service_account_id: string`

        - `user_agent: string`

      - `ScimDirectorySyncActor object`

        - `type: optional "scim_directory_sync_actor"`

          default: scim_directory_sync_actor

        - `directory_id: string`

        - `workos_event_id: string`

        - `idp_connection_type: optional string or null`

      - `FederatedIdentityActor object`

        A federated external workload authenticated via a verified OIDC token.

        Carries the verified issuer, subject, and audience claims from the
        presented JWT.

        - `type: optional "federated_identity_actor"`

          default: federated_identity_actor

        - `issuer: string`

        - `subject: string`

        - `audience: optional array of string`

        - `ip_address: optional string or null`

        - `user_agent: optional string or null`

      - `FederatedActor object`

        An external identity asserted by a trusted provider — a cloud-provider
        gateway or a customer-registered federation issuer — acting without an
        Anthropic-provisioned account or service account.

        - `type: optional "federated_actor"`

          default: federated_actor

        - `provider: Aws or Azure or Gcp or Oidc`

          - `Aws object`

            Asserting party: the AWS account the organization is bound to.

            - `type: optional "aws"`

              default: aws

            - `account_id: string`

            - `signed_principal: string`

              The AWS-signed ARN of the IAM principal that requested the token.

          - `Azure object`

            Asserting party: the Azure subscription the organization is bound to.

            - `type: optional "azure"`

              default: azure

            - `subscription_id: string`

          - `Gcp object`

            Asserting party: the GCP project the organization is bound to.

            - `type: optional "gcp"`

              default: gcp

            - `project_number: string`

          - `Oidc object`

            Asserting party: a customer-registered OIDC federation issuer.

            - `type: optional "oidc"`

              default: oidc

            - `issuer: optional string or null`

              The federation issuer's URL. Null when the presented credential failed verification.

        - `ip_address: optional string or null`

        - `subject: optional string or null`

          The provider's verified identifier for the caller; its form depends on the provider.

        - `user_agent: optional string or null`

      - `AttestedDeviceActor object`

        An attested mobile device authenticated via Apple App Attest.

        - `type: optional "attested_device_actor"`

          default: attested_device_actor

        - `external_client_id: string`

        - `kid_hash: string`

        - `ip_address: optional string or null`

        - `user_agent: optional string or null`

    - `id: optional string`

      Unique identifier for the activity, e.g. `activity_abcd1234`.

    - `created_at: optional string`

      When this activity occurred.

      format: date-time

    - `organization_id: optional string or null`

      ID of the organization this activity is associated with.

    - `organization_uuid: optional string or null`

      Organization UUID where the activity occurred. Null when the activity is not tied to an organization (for example, login and logout events or calls to the Compliance API).
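
    Neither `LtiLaunchInitiated` nor `LtiLaunchSuccess` lists a field that links one launch to the other, so the two can be compared in aggregate rather than pair by pair. This is a minimal sketch, assuming each successful launch has a matching initiation within the same set of activities. The `launchCompletionRate` helper and the sample data are hypothetical.

    ```typescript
    // Only the discriminator is needed for aggregate counts.
    interface TypedActivity {
      type?: string;
    }

    // Hypothetical helper: successes divided by initiations, or null if none were initiated.
    // Assumption: both halves of each launch fall inside the given activities.
    function launchCompletionRate(activities: TypedActivity[]): number | null {
      const initiated = activities.filter((a) => a.type === "lti_launch_initiated").length;
      const succeeded = activities.filter((a) => a.type === "lti_launch_success").length;
      return initiated === 0 ? null : succeeded / initiated;
    }

    // Hypothetical sample data.
    const launches: TypedActivity[] = [
      { type: "lti_launch_initiated" },
      { type: "lti_launch_initiated" },
      { type: "lti_launch_success" },
    ];

    console.log(launchCompletionRate(launches)); // 0.5
    ```

    A launch that starts before the queried window and completes inside it skews the ratio, so treat the result as an estimate.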

  - `LtiPlatformCreated object`

    Anthropic staff created an LTI platform integration on behalf of an organization.

    - `type: optional "lti_platform_created"`

      default: lti_platform_created

    - `actor: APIActor or UserActor or UnauthenticatedUserActor or 9 more`

      - `APIActor object`

        - `type: optional "api_actor"`

          default: api_actor

        - `api_key_id: string`

        - `ip_address: string`

        - `user_agent: string`

      - `UserActor object`

        - `type: optional "user_actor"`

          default: user_actor

        - `email_address: string`

          format: email

        - `ip_address: string`

        - `user_agent: string`

        - `user_id: string`

      - `UnauthenticatedUserActor object`

        - `type: optional "unauthenticated_user_actor"`

          default: unauthenticated_user_actor

        - `ip_address: string`

        - `user_agent: string`

        - `unauthenticated_email_address: optional string or null`

          format: email

      - `AnthropicActor object`

        - `type: optional "anthropic_actor"`

          default: anthropic_actor

        - `email_address: optional string or null`

          format: email

      - `SystemActor object`

        Automated background processing performed by Anthropic systems, acting
        without a user or customer credential.

        - `type: optional "system_actor"`

          default: system_actor

        - `service: optional string or null`

          Name of the automated process that performed the action, when known.

      - `AgentActor object`

        An agent acting under its own identity rather than a user's.

        - `type: optional "agent_actor"`

          default: agent_actor

        - `agent_id: string`

          The agent's ID, such as "cagt_01HX...".

      - `AdminAPIKeyActor object`

        - `type: optional "admin_api_key_actor"`

          default: admin_api_key_actor

        - `admin_api_key_id: string`

        - `ip_address: string`

        - `user_agent: string`

      - `ServiceAccountActor object`

        - `type: optional "service_account_actor"`

          default: service_account_actor

        - `ip_address: string`

        - `service_account_id: string`

        - `user_agent: string`

      - `ScimDirectorySyncActor object`

        - `type: optional "scim_directory_sync_actor"`

          default: scim_directory_sync_actor

        - `directory_id: string`

        - `workos_event_id: string`

        - `idp_connection_type: optional string or null`

      - `FederatedIdentityActor object`

        A federated external workload authenticated via a verified OIDC token.

        Carries the verified issuer, subject, and audience claims from the
        presented JWT.

        - `type: optional "federated_identity_actor"`

          default: federated_identity_actor

        - `issuer: string`

        - `subject: string`

        - `audience: optional array of string`

        - `ip_address: optional string or null`

        - `user_agent: optional string or null`

      - `FederatedActor object`

        An external identity asserted by a trusted provider — a cloud-provider
        gateway or a customer-registered federation issuer — acting without an
        Anthropic-provisioned account or service account.

        - `type: optional "federated_actor"`

          default: federated_actor

        - `provider: Aws or Azure or Gcp or Oidc`

          - `Aws object`

            Asserting party: the AWS account the organization is bound to.

            - `type: optional "aws"`

              default: aws

            - `account_id: string`

            - `signed_principal: string`

              The AWS-signed ARN of the IAM principal that requested the token.

          - `Azure object`

            Asserting party: the Azure subscription the organization is bound to.

            - `type: optional "azure"`

              default: azure

            - `subscription_id: string`

          - `Gcp object`

            Asserting party: the GCP project the organization is bound to.

            - `type: optional "gcp"`

              default: gcp

            - `project_number: string`

          - `Oidc object`

            Asserting party: a customer-registered OIDC federation issuer.

            - `type: optional "oidc"`

              default: oidc

            - `issuer: optional string or null`

              The federation issuer's URL. Null when the presented credential failed verification.

        - `ip_address: optional string or null`

        - `subject: optional string or null`

          The provider's verified identifier for the caller; its form depends on the provider.

        - `user_agent: optional string or null`

      - `AttestedDeviceActor object`

        An attested mobile device authenticated via Apple App Attest.

        - `type: optional "attested_device_actor"`

          default: attested_device_actor

        - `external_client_id: string`

        - `kid_hash: string`

        - `ip_address: optional string or null`

        - `user_agent: optional string or null`

    - `lti_platform_id: string`

      UUID of the LTI platform.

    - `lti_platform_issuer: string`

      Issuer URL of the LTI platform.

    - `id: optional string`

      Unique identifier for the activity, e.g. `activity_abcd1234`.

    - `created_at: optional string`

      When this activity occurred.

      format: date-time

    - `organization_id: optional string or null`

      ID of the organization this activity is associated with.

    - `organization_uuid: optional string or null`

      Organization UUID where the activity occurred. Null when the activity is not tied to an organization (for example, login and logout events or calls to the Compliance API).
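
    The required fields of this object are `actor`, `lti_platform_id`, and `lti_platform_issuer`, which a runtime check can confirm before the values are used. This is a minimal sketch that rejects a value without `type` (the schema marks it optional). The `isLtiPlatformCreated` guard and the sample values are hypothetical, and the actor's inner shape is not validated.

    ```typescript
    // Required fields of LtiPlatformCreated, plus the discriminator.
    interface LtiPlatformCreated {
      type: "lti_platform_created";
      actor: object;
      lti_platform_id: string;
      lti_platform_issuer: string;
    }

    // Hypothetical type guard. Returns false when the optional `type` is absent.
    function isLtiPlatformCreated(value: unknown): value is LtiPlatformCreated {
      if (typeof value !== "object" || value === null) return false;
      const record = value as Record<string, unknown>;
      return (
        record.type === "lti_platform_created" &&
        typeof record.actor === "object" &&
        record.actor !== null &&
        typeof record.lti_platform_id === "string" &&
        typeof record.lti_platform_issuer === "string"
      );
    }

    // Hypothetical sample activity.
    const createdSample: unknown = {
      type: "lti_platform_created",
      actor: { type: "anthropic_actor", email_address: null },
      lti_platform_id: "platform-uuid-a",
      lti_platform_issuer: "https://lms.example.com",
    };

    console.log(isLtiPlatformCreated(createdSample)); // true
    ```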

  - `LtiPlatformUpdated object`

    Anthropic staff updated an LTI platform integration on behalf of an organization.

    - `type: optional "lti_platform_updated"`

      default: lti_platform_updated

    - `actor: APIActor or UserActor or UnauthenticatedUserActor or 9 more`

      - `APIActor object`

        - `type: optional "api_actor"`

          default: api_actor

        - `api_key_id: string`

        - `ip_address: string`

        - `user_agent: string`

      - `UserActor object`

        - `type: optional "user_actor"`

          default: user_actor

        - `email_address: string`

          format: email

        - `ip_address: string`

        - `user_agent: string`

        - `user_id: string`

      - `UnauthenticatedUserActor object`

        - `type: optional "unauthenticated_user_actor"`

          default: unauthenticated_user_actor

        - `ip_address: string`

        - `user_agent: string`

        - `unauthenticated_email_address: optional string or null`

          format: email

      - `AnthropicActor object`

        - `type: optional "anthropic_actor"`

          default: anthropic_actor

        - `email_address: optional string or null`

          format: email

      - `SystemActor object`

        Automated background processing performed by Anthropic systems, acting
        without a user or customer credential.

        - `type: optional "system_actor"`

          default: system_actor

        - `service: optional string or null`

          Name of the automated process that performed the action, when known.

      - `AgentActor object`

        An agent acting under its own identity rather than a user's.

        - `type: optional "agent_actor"`

          default: agent_actor

        - `agent_id: string`

          The agent's ID, such as "cagt_01HX...".

      - `AdminAPIKeyActor object`

        - `type: optional "admin_api_key_actor"`

          default: admin_api_key_actor

        - `admin_api_key_id: string`

        - `ip_address: string`

        - `user_agent: string`

      - `ServiceAccountActor object`

        - `type: optional "service_account_actor"`

          default: service_account_actor

        - `ip_address: string`

        - `service_account_id: string`

        - `user_agent: string`

      - `ScimDirectorySyncActor object`

        - `type: optional "scim_directory_sync_actor"`

          default: scim_directory_sync_actor

        - `directory_id: string`

        - `workos_event_id: string`

        - `idp_connection_type: optional string or null`

      - `FederatedIdentityActor object`

        A federated external workload authenticated via a verified OIDC token.

        Carries the verified issuer, subject, and audience claims from the
        presented JWT.

        - `type: optional "federated_identity_actor"`

          default: federated_identity_actor

        - `issuer: string`

        - `subject: string`

        - `audience: optional array of string`

        - `ip_address: optional string or null`

        - `user_agent: optional string or null`

      - `FederatedActor object`

        An external identity asserted by a trusted provider — a cloud-provider
        gateway or a customer-registered federation issuer — acting without an
        Anthropic-provisioned account or service account.

        - `type: optional "federated_actor"`

          default: federated_actor

        - `provider: Aws or Azure or Gcp or Oidc`

          - `Aws object`

            Asserting party: the AWS account the organization is bound to.

            - `type: optional "aws"`

              default: aws

            - `account_id: string`

            - `signed_principal: string`

              The AWS-signed ARN of the IAM principal that requested the token.

          - `Azure object`

            Asserting party: the Azure subscription the organization is bound to.

            - `type: optional "azure"`

              default: azure

            - `subscription_id: string`

          - `Gcp object`

            Asserting party: the GCP project the organization is bound to.

            - `type: optional "gcp"`

              default: gcp

            - `project_number: string`

          - `Oidc object`

            Asserting party: a customer-registered OIDC federation issuer.

            - `type: optional "oidc"`

              default: oidc

            - `issuer: optional string or null`

              The federation issuer's URL. Null when the presented credential failed verification.

        - `ip_address: optional string or null`

        - `subject: optional string or null`

          The provider's verified identifier for the caller; its form depends on the provider.

        - `user_agent: optional string or null`

      - `AttestedDeviceActor object`

        An attested mobile device authenticated via Apple App Attest.

        - `type: optional "attested_device_actor"`

          default: attested_device_actor

        - `external_client_id: string`

        - `kid_hash: string`

        - `ip_address: optional string or null`

        - `user_agent: optional string or null`

    - `lti_platform_id: string`

      UUID of the LTI platform.

    - `id: optional string`

      Unique identifier for the activity, e.g. `activity_abcd1234`.

    - `created_at: optional string`

      When this activity occurred.

      format: date-time

    - `lti_platform_issuer: optional string or null`

      Issuer URL of the LTI platform.

    - `organization_id: optional string or null`

      ID of the organization this activity is associated with.

    - `organization_uuid: optional string or null`

      Organization UUID where the activity occurred. Null when the activity is not tied to an organization (for example, login and logout events or calls to the Compliance API).
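
    `lti_platform_issuer` is required on `LtiPlatformCreated` but optional and nullable here. One way to track the last known issuer per platform is to replay both activity types in `created_at` order. This is a minimal sketch that skips a null or absent issuer on an update (the schema does not say what it means). The `latestIssuers` helper and the sample values are hypothetical.

    ```typescript
    // Fields shared by the created and updated platform activities.
    interface LtiPlatformActivity {
      lti_platform_id: string;
      lti_platform_issuer?: string | null;
      created_at?: string;
    }

    // Activities without a timestamp sort first.
    const timeOf = (a: LtiPlatformActivity): number =>
      a.created_at ? Date.parse(a.created_at) : 0;

    // Hypothetical helper: last known issuer URL per platform UUID.
    function latestIssuers(activities: LtiPlatformActivity[]): Record<string, string> {
      const issuers: Record<string, string> = {};
      // Copy before sorting so the caller's array is not reordered.
      const ordered = activities.slice().sort((a, b) => timeOf(a) - timeOf(b));
      for (const activity of ordered) {
        // Skip activities with a null or absent issuer.
        if (activity.lti_platform_issuer != null) {
          issuers[activity.lti_platform_id] = activity.lti_platform_issuer;
        }
      }
      return issuers;
    }

    // Hypothetical sample data, deliberately out of order.
    const platformHistory: LtiPlatformActivity[] = [
      { lti_platform_id: "p1", lti_platform_issuer: null, created_at: "2025-03-01T00:00:00Z" },
      { lti_platform_id: "p1", lti_platform_issuer: "https://b.example.com", created_at: "2025-02-01T00:00:00Z" },
      { lti_platform_id: "p1", lti_platform_issuer: "https://a.example.com", created_at: "2025-01-01T00:00:00Z" },
    ];

    console.log(latestIssuers(platformHistory)["p1"]); // https://b.example.com
    ```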

  - `MagicLinkLoginFailed object`

    A magic link sign-in attempt failed.

    - `type: optional "magic_link_login_failed"`

      default: magic_link_login_failed

    - `actor: APIActor or UserActor or UnauthenticatedUserActor or 9 more`

      - `APIActor object`

        - `type: optional "api_actor"`

          default: api_actor

        - `api_key_id: string`

        - `ip_address: string`

        - `user_agent: string`

      - `UserActor object`

        - `type: optional "user_actor"`

          default: user_actor

        - `email_address: string`

          format: email

        - `ip_address: string`

        - `user_agent: string`

        - `user_id: string`

      - `UnauthenticatedUserActor object`

        - `type: optional "unauthenticated_user_actor"`

          default: unauthenticated_user_actor

        - `ip_address: string`

        - `user_agent: string`

        - `unauthenticated_email_address: optional string or null`

          format: email

      - `AnthropicActor object`

        - `type: optional "anthropic_actor"`

          default: anthropic_actor

        - `email_address: optional string or null`

          format: email

      - `SystemActor object`

        Automated background processing performed by Anthropic systems, acting
        without a user or customer credential.

        - `type: optional "system_actor"`

          default: system_actor

        - `service: optional string or null`

          Name of the automated process that performed the action, when known.

      - `AgentActor object`

        An agent acting under its own identity rather than a user's.

        - `type: optional "agent_actor"`

          default: agent_actor

        - `agent_id: string`

          The agent's ID, such as "cagt_01HX...".

      - `AdminAPIKeyActor object`

        - `type: optional "admin_api_key_actor"`

          default: admin_api_key_actor

        - `admin_api_key_id: string`

        - `ip_address: string`

        - `user_agent: string`

      - `ServiceAccountActor object`

        - `type: optional "service_account_actor"`

          default: service_account_actor

        - `ip_address: string`

        - `service_account_id: string`

        - `user_agent: string`

      - `ScimDirectorySyncActor object`

        - `type: optional "scim_directory_sync_actor"`

          default: scim_directory_sync_actor

        - `directory_id: string`

        - `workos_event_id: string`

        - `idp_connection_type: optional string or null`

      - `FederatedIdentityActor object`

        A federated external workload authenticated via a verified OIDC token.

        Carries the verified issuer, subject, and audience claims from the
        presented JWT.

        - `type: optional "federated_identity_actor"`

          default: federated_identity_actor

        - `issuer: string`

        - `subject: string`

        - `audience: optional array of string`

        - `ip_address: optional string or null`

        - `user_agent: optional string or null`

      - `FederatedActor object`

        An external identity asserted by a trusted provider — a cloud-provider
        gateway or a customer-registered federation issuer — acting without an
        Anthropic-provisioned account or service account.

        - `type: optional "federated_actor"`

          default: federated_actor

        - `provider: Aws or Azure or Gcp or Oidc`

          - `Aws object`

            Asserting party: the AWS account the organization is bound to.

            - `type: optional "aws"`

              default: aws

            - `account_id: string`

            - `signed_principal: string`

              The AWS-signed ARN of the IAM principal that requested the token.

          - `Azure object`

            Asserting party: the Azure subscription the organization is bound to.

            - `type: optional "azure"`

              default: azure

            - `subscription_id: string`

          - `Gcp object`

            Asserting party: the GCP project the organization is bound to.

            - `type: optional "gcp"`

              default: gcp

            - `project_number: string`

          - `Oidc object`

            Asserting party: a customer-registered OIDC federation issuer.

            - `type: optional "oidc"`

              default: oidc

            - `issuer: optional string or null`

              The federation issuer's URL. Null when the presented credential failed verification.

        - `ip_address: optional string or null`

        - `subject: optional string or null`

          The provider's verified identifier for the caller; its form depends on the provider.

        - `user_agent: optional string or null`

      - `AttestedDeviceActor object`

        An attested mobile device authenticated via Apple App Attest.

        - `type: optional "attested_device_actor"`

          default: attested_device_actor

        - `external_client_id: string`

        - `kid_hash: string`

        - `ip_address: optional string or null`

        - `user_agent: optional string or null`

    - `id: optional string`

      Unique identifier for the activity, e.g. `activity_abcd1234`.

    - `created_at: optional string`

      When this activity occurred.

      format: date-time

    - `organization_id: optional string or null`

      ID of the organization this activity is associated with.

    - `organization_uuid: optional string or null`

      Organization UUID where the activity occurred. Null when the activity is not tied to an organization (for example, login and logout events or calls to the Compliance API).
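
    The actor variants carry different identifying fields, so a consumer generally has to branch on `actor.type`. The sketch below counts `magic_link_login_failed` activities per source, assuming `type` is populated on each activity and actor. The helper names (`failureKey`, `countFailedMagicLinks`), the flattened `Actor` shape, and the sample values are hypothetical.

    ```typescript
    // Assumption: a flattened subset of the actor fields; other fields are omitted.
    interface Actor {
      type?: string;
      email_address?: string | null;
      unauthenticated_email_address?: string | null;
      ip_address?: string | null;
    }

    interface Activity {
      type?: string;
      actor: Actor;
    }

    // Hypothetical helper: prefer an email address, then fall back to the IP address.
    function failureKey(actor: Actor): string {
      if (actor.type === "unauthenticated_user_actor" && actor.unauthenticated_email_address) {
        return actor.unauthenticated_email_address;
      }
      if (actor.type === "user_actor" && actor.email_address) {
        return actor.email_address;
      }
      return actor.ip_address ? "ip:" + actor.ip_address : "unknown";
    }

    // Hypothetical helper: tally failed magic link sign-ins, ignoring other activity types.
    function countFailedMagicLinks(activities: Activity[]): Record<string, number> {
      const tally: Record<string, number> = {};
      for (const activity of activities) {
        if (activity.type !== "magic_link_login_failed") continue;
        const key = failureKey(activity.actor);
        tally[key] = (tally[key] ?? 0) + 1;
      }
      return tally;
    }

    // Illustrative sample data only.
    const anonymous: Actor = {
      type: "unauthenticated_user_actor",
      ip_address: "203.0.113.7",
      unauthenticated_email_address: null,
    };
    const failureCounts = countFailedMagicLinks([
      { type: "magic_link_login_failed", actor: anonymous },
      { type: "magic_link_login_failed", actor: anonymous },
      { type: "magic_link_login_initiated", actor: anonymous },
    ]);
    // failureCounts is { "ip:203.0.113.7": 2 }
    ```

    The IP fallback matters because `unauthenticated_email_address` can be null or absent.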

  - `MagicLinkLoginInitiated object`

    A user requested a magic link sign-in email.

    - `type: optional "magic_link_login_initiated"`

      default: magic_link_login_initiated

    - `actor: APIActor or UserActor or UnauthenticatedUserActor or 9 more`

      - `APIActor object`

        - `type: optional "api_actor"`

          default: api_actor

        - `api_key_id: string`

        - `ip_address: string`

        - `user_agent: string`

      - `UserActor object`

        - `type: optional "user_actor"`

          default: user_actor

        - `email_address: string`

          format: email

        - `ip_address: string`

        - `user_agent: string`

        - `user_id: string`

      - `UnauthenticatedUserActor object`

        - `type: optional "unauthenticated_user_actor"`

          default: unauthenticated_user_actor

        - `ip_address: string`

        - `user_agent: string`

        - `unauthenticated_email_address: optional string or null`

          format: email

      - `AnthropicActor object`

        - `type: optional "anthropic_actor"`

          default: anthropic_actor

        - `email_address: optional string or null`

          format: email

      - `SystemActor object`

        Automated background processing performed by Anthropic systems, acting
        without a user or customer credential.

        - `type: optional "system_actor"`

          default: system_actor

        - `service: optional string or null`

          Name of the automated process that performed the action, when known.

      - `AgentActor object`

        An agent acting under its own identity rather than a user's.

        - `type: optional "agent_actor"`

          default: agent_actor

        - `agent_id: string`

          The agent's ID, such as "cagt_01HX...".

      - `AdminAPIKeyActor object`

        - `type: optional "admin_api_key_actor"`

          default: admin_api_key_actor

        - `admin_api_key_id: string`

        - `ip_address: string`

        - `user_agent: string`

      - `ServiceAccountActor object`

        - `type: optional "service_account_actor"`

          default: service_account_actor

        - `ip_address: string`

        - `service_account_id: string`

        - `user_agent: string`

      - `ScimDirectorySyncActor object`

        - `type: optional "scim_directory_sync_actor"`

          default: scim_directory_sync_actor

        - `directory_id: string`

        - `workos_event_id: string`

        - `idp_connection_type: optional string or null`

      - `FederatedIdentityActor object`

        A federated external workload authenticated via a verified OIDC token.

        Carries the verified issuer, subject, and audience claims from the
        presented JWT.

        - `type: optional "federated_identity_actor"`

          default: federated_identity_actor

        - `issuer: string`

        - `subject: string`

        - `audience: optional array of string`

        - `ip_address: optional string or null`

        - `user_agent: optional string or null`

      - `FederatedActor object`

        An external identity asserted by a trusted provider — a cloud-provider
        gateway or a customer-registered federation issuer — acting without an
        Anthropic-provisioned account or service account.

        - `type: optional "federated_actor"`

          default: federated_actor

        - `provider: Aws or Azure or Gcp or Oidc`

          - `Aws object`

            Asserting party: the AWS account the organization is bound to.

            - `type: optional "aws"`

              default: aws

            - `account_id: string`

            - `signed_principal: string`

              The AWS-signed ARN of the IAM principal that requested the token.

          - `Azure object`

            Asserting party: the Azure subscription the organization is bound to.

            - `type: optional "azure"`

              default: azure

            - `subscription_id: string`

          - `Gcp object`

            Asserting party: the GCP project the organization is bound to.

            - `type: optional "gcp"`

              default: gcp

            - `project_number: string`

          - `Oidc object`

            Asserting party: a customer-registered OIDC federation issuer.

            - `type: optional "oidc"`

              default: oidc

            - `issuer: optional string or null`

              The federation issuer's URL. Null when the presented credential failed verification.

        - `ip_address: optional string or null`

        - `subject: optional string or null`

          The provider's verified identifier for the caller; its form depends on the provider.

        - `user_agent: optional string or null`

      - `AttestedDeviceActor object`

        An attested mobile device authenticated via Apple App Attest.

        - `type: optional "attested_device_actor"`

          default: attested_device_actor

        - `external_client_id: string`

        - `kid_hash: string`

        - `ip_address: optional string or null`

        - `user_agent: optional string or null`

    - `id: optional string`

      Unique identifier for the activity, e.g. `activity_abcd1234`.

    - `created_at: optional string`

      When this activity occurred.

      format: date-time

    - `organization_id: optional string or null`

      ID of the organization this activity is associated with.

    - `organization_uuid: optional string or null`

      Organization UUID where the activity occurred. Null when the activity is not tied to an organization (for example, login and logout events or calls to the Compliance API).
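
    To review magic link requests alongside their outcomes, you can filter on the three magic link activity types with `activity_types[]`. This is a minimal sketch that only builds the request path, assuming the array parameter is sent by repeating the key once per value; the helper name `buildActivitiesPath` is hypothetical, and authentication and paging are left out.

    ```typescript
    // Hypothetical helper. Assumption: array values are sent as repeated query keys.
    function buildActivitiesPath(activityTypes: string[]): string {
      // Percent-encode the brackets in the parameter name.
      const key = encodeURIComponent("activity_types[]");
      const query = activityTypes
        .map((activityType) => key + "=" + encodeURIComponent(activityType))
        .join("&");
      // Omit the "?" when no filter is requested.
      return "/v1/compliance/activities" + (query ? "?" + query : "");
    }

    const magicLinkPath = buildActivitiesPath([
      "magic_link_login_initiated",
      "magic_link_login_failed",
      "magic_link_login_succeeded",
    ]);
    ```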

  - `MagicLinkLoginSucceeded object`

    A user successfully signed in using a magic link sent by email.

    - `type: optional "magic_link_login_succeeded"`

      default: magic_link_login_succeeded

    - `actor: APIActor or UserActor or UnauthenticatedUserActor or 9 more`

      - `APIActor object`

        - `type: optional "api_actor"`

          default: api_actor

        - `api_key_id: string`

        - `ip_address: string`

        - `user_agent: string`

      - `UserActor object`

        - `type: optional "user_actor"`

          default: user_actor

        - `email_address: string`

          format: email

        - `ip_address: string`

        - `user_agent: string`

        - `user_id: string`

      - `UnauthenticatedUserActor object`

        - `type: optional "unauthenticated_user_actor"`

          default: unauthenticated_user_actor

        - `ip_address: string`

        - `user_agent: string`

        - `unauthenticated_email_address: optional string or null`

          format: email

      - `AnthropicActor object`

        - `type: optional "anthropic_actor"`

          default: anthropic_actor

        - `email_address: optional string or null`

          format: email

      - `SystemActor object`

        Automated background processing performed by Anthropic systems, acting
        without a user or customer credential.

        - `type: optional "system_actor"`

          default: system_actor

        - `service: optional string or null`

          Name of the automated process that performed the action, when known.

      - `AgentActor object`

        An agent acting under its own identity rather than a user's.

        - `type: optional "agent_actor"`

          default: agent_actor

        - `agent_id: string`

          The agent's ID, such as "cagt_01HX...".

      - `AdminAPIKeyActor object`

        - `type: optional "admin_api_key_actor"`

          default: admin_api_key_actor

        - `admin_api_key_id: string`

        - `ip_address: string`

        - `user_agent: string`

      - `ServiceAccountActor object`

        - `type: optional "service_account_actor"`

          default: service_account_actor

        - `ip_address: string`

        - `service_account_id: string`

        - `user_agent: string`

      - `ScimDirectorySyncActor object`

        - `type: optional "scim_directory_sync_actor"`

          default: scim_directory_sync_actor

        - `directory_id: string`

        - `workos_event_id: string`

        - `idp_connection_type: optional string or null`

      - `FederatedIdentityActor object`

        A federated external workload authenticated via a verified OIDC token.

        Carries the verified issuer, subject, and audience claims from the
        presented JWT.

        - `type: optional "federated_identity_actor"`

          default: federated_identity_actor

        - `issuer: string`

        - `subject: string`

        - `audience: optional array of string`

        - `ip_address: optional string or null`

        - `user_agent: optional string or null`

      - `FederatedActor object`

        An external identity asserted by a trusted provider — a cloud-provider
        gateway or a customer-registered federation issuer — acting without an
        Anthropic-provisioned account or service account.

        - `type: optional "federated_actor"`

          default: federated_actor

        - `provider: Aws or Azure or Gcp or Oidc`

          - `Aws object`

            Asserting party: the AWS account the organization is bound to.

            - `type: optional "aws"`

              default: aws

            - `account_id: string`

            - `signed_principal: string`

              The AWS-signed ARN of the IAM principal that requested the token.

          - `Azure object`

            Asserting party: the Azure subscription the organization is bound to.

            - `type: optional "azure"`

              default: azure

            - `subscription_id: string`

          - `Gcp object`

            Asserting party: the GCP project the organization is bound to.

            - `type: optional "gcp"`

              default: gcp

            - `project_number: string`

          - `Oidc object`

            Asserting party: a customer-registered OIDC federation issuer.

            - `type: optional "oidc"`

              default: oidc

            - `issuer: optional string or null`

              The federation issuer's URL. Null when the presented credential failed verification.

        - `ip_address: optional string or null`

        - `subject: optional string or null`

          The provider's verified identifier for the caller; its form depends on the provider.

        - `user_agent: optional string or null`

      - `AttestedDeviceActor object`

        An attested mobile device authenticated via Apple App Attest.

        - `type: optional "attested_device_actor"`

          default: attested_device_actor

        - `external_client_id: string`

        - `kid_hash: string`

        - `ip_address: optional string or null`

        - `user_agent: optional string or null`

    - `id: optional string`

      Unique identifier for the activity, e.g. `activity_abcd1234`.

    - `auth_method: optional "magic_link" or "unspecified" or null`

      The method the user used to authenticate. May be absent on activities recorded before this field was introduced.

      - `"magic_link"`

      - `"unspecified"`

    - `created_at: optional string`

      When this activity occurred.

      format: date-time

    - `mfa_method: optional "not_used" or "unspecified" or null`

      The second authentication factor used during this login, if any. `null` when the second-factor status is not recorded on this event. For example, authentication may have been delegated to an external identity provider whose second factor is not visible to Anthropic, or this event may be one step of a multistep login whose MFA is reported on another activity. May be absent on activities recorded before this field was introduced.

      - `"not_used"`

      - `"unspecified"`

    - `organization_id: optional string or null`

      ID of the organization this activity is associated with.

    - `organization_uuid: optional string or null`

      Organization UUID where the activity occurred. Null when the activity is not tied to an organization (for example, login and logout events or calls to the Compliance API).
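
    For `mfa_method`, an absent field, `null`, and `"not_used"` mean different things, so a truthiness check would blur them together. The sketch below keeps them apart, assuming `"not_used"` means no second factor was used; the function name `mfaStatus` and its labels are hypothetical.

    ```typescript
    // Only the field needed for this check is modeled.
    interface MagicLinkLoginSucceeded {
      mfa_method?: "not_used" | "unspecified" | null;
    }

    // Hypothetical helper that maps each case to a distinct label.
    function mfaStatus(activity: MagicLinkLoginSucceeded): string {
      // Absent: may be an activity recorded before the field was introduced.
      if (activity.mfa_method === undefined) return "field absent";
      // Null: the status is not recorded on this particular event.
      if (activity.mfa_method === null) return "not recorded";
      // Assumption: "not_used" means the login had no second factor.
      return activity.mfa_method === "not_used" ? "no second factor" : "unspecified";
    }

    mfaStatus({ mfa_method: null }); // "not recorded"
    ```

    Under that assumption, a report of sign-ins without MFA would count only the `"not_used"` case, since a `null` value may hide a second factor handled elsewhere.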

  - `ManagedOrganizationSetupCompleted object`

    Managed (AWS Marketplace) organization setup was completed.

    - `type: optional "managed_organization_setup_completed"`

      default: managed_organization_setup_completed

    - `actor: APIActor or UserActor or UnauthenticatedUserActor or 9 more`

      - `APIActor object`

        - `type: optional "api_actor"`

          default: api_actor

        - `api_key_id: string`

        - `ip_address: string`

        - `user_agent: string`

      - `UserActor object`

        - `type: optional "user_actor"`

          default: user_actor

        - `email_address: string`

          format: email

        - `ip_address: string`

        - `user_agent: string`

        - `user_id: string`

      - `UnauthenticatedUserActor object`

        - `type: optional "unauthenticated_user_actor"`

          default: unauthenticated_user_actor

        - `ip_address: string`

        - `user_agent: string`

        - `unauthenticated_email_address: optional string or null`

          format: email

      - `AnthropicActor object`

        - `type: optional "anthropic_actor"`

          default: anthropic_actor

        - `email_address: optional string or null`

          format: email

      - `SystemActor object`

        Automated background processing performed by Anthropic systems, acting
        without a user or customer credential.

        - `type: optional "system_actor"`

          default: system_actor

        - `service: optional string or null`

          Name of the automated process that performed the action, when known.

      - `AgentActor object`

        An agent acting under its own identity rather than a user's.

        - `type: optional "agent_actor"`

          default: agent_actor

        - `agent_id: string`

          The agent's ID, such as "cagt_01HX...".

      - `AdminAPIKeyActor object`

        - `type: optional "admin_api_key_actor"`

          default: admin_api_key_actor

        - `admin_api_key_id: string`

        - `ip_address: string`

        - `user_agent: string`

      - `ServiceAccountActor object`

        - `type: optional "service_account_actor"`

          default: service_account_actor

        - `ip_address: string`

        - `service_account_id: string`

        - `user_agent: string`

      - `ScimDirectorySyncActor object`

        - `type: optional "scim_directory_sync_actor"`

          default: scim_directory_sync_actor

        - `directory_id: string`

        - `workos_event_id: string`

        - `idp_connection_type: optional string or null`

      - `FederatedIdentityActor object`

        A federated external workload authenticated via a verified OIDC token.

        Carries the verified issuer, subject, and audience claims from the
        presented JWT.

        - `type: optional "federated_identity_actor"`

          default: federated_identity_actor

        - `issuer: string`

        - `subject: string`

        - `audience: optional array of string`

        - `ip_address: optional string or null`

        - `user_agent: optional string or null`

      - `FederatedActor object`

        An external identity asserted by a trusted provider — a cloud-provider
        gateway or a customer-registered federation issuer — acting without an
        Anthropic-provisioned account or service account.

        - `type: optional "federated_actor"`

          default: federated_actor

        - `provider: Aws or Azure or Gcp or Oidc`

          - `Aws object`

            Asserting party: the AWS account the organization is bound to.

            - `type: optional "aws"`

              default: aws

            - `account_id: string`

            - `signed_principal: string`

              The AWS-signed ARN of the IAM principal that requested the token.

          - `Azure object`

            Asserting party: the Azure subscription the organization is bound to.

            - `type: optional "azure"`

              default: azure

            - `subscription_id: string`

          - `Gcp object`

            Asserting party: the GCP project the organization is bound to.

            - `type: optional "gcp"`

              default: gcp

            - `project_number: string`

          - `Oidc object`

            Asserting party: a customer-registered OIDC federation issuer.

            - `type: optional "oidc"`

              default: oidc

            - `issuer: optional string or null`

              The federation issuer's URL. Null when the presented credential failed verification.

        - `ip_address: optional string or null`

        - `subject: optional string or null`

          The provider's verified identifier for the caller; its form depends on the provider.

        - `user_agent: optional string or null`

      - `AttestedDeviceActor object`

        An attested mobile device authenticated via Apple App Attest.

        - `type: optional "attested_device_actor"`

          default: attested_device_actor

        - `external_client_id: string`

        - `kid_hash: string`

        - `ip_address: optional string or null`

        - `user_agent: optional string or null`

    - `id: optional string`

      Unique identifier for the activity, e.g. `activity_abcd1234`.

    - `created_at: optional string`

      When this activity occurred.

      format: date-time

    - `organization_id: optional string or null`

      ID of the organization this activity is associated with.

    - `organization_uuid: optional string or null`

      Organization UUID where the activity occurred. Null when the activity is not tied to an organization (for example, login and logout events or calls to the Compliance API).
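
    When the actor is a `FederatedActor`, the field that identifies the asserting party depends on the `provider` variant. Because `type` is optional, one way to tell the variants apart is by their required fields, as in this sketch. The helper name `assertingParty`, its output format, and the sample values are hypothetical.

    ```typescript
    // The four provider variants, mirroring the schema fields.
    type Provider =
      | { type?: "aws"; account_id: string; signed_principal: string }
      | { type?: "azure"; subscription_id: string }
      | { type?: "gcp"; project_number: string }
      | { type?: "oidc"; issuer?: string | null };

    // Hypothetical helper: narrow on required fields so a missing `type` is tolerated.
    function assertingParty(provider: Provider): string {
      if ("account_id" in provider) return "aws:" + provider.account_id;
      if ("subscription_id" in provider) return "azure:" + provider.subscription_id;
      if ("project_number" in provider) return "gcp:" + provider.project_number;
      // OIDC has no required fields; `issuer` is null when verification failed.
      return provider.issuer ? "oidc:" + provider.issuer : "oidc:(no verified issuer)";
    }

    // Illustrative sample value only.
    assertingParty({ type: "gcp", project_number: "123456789012" }); // "gcp:123456789012"
    ```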

  - `MarketplaceCreated object`

    An admin created an organization marketplace.

    - `type: optional "marketplace_created"`

      default: marketplace_created

    - `actor: APIActor or UserActor or UnauthenticatedUserActor or 9 more`

      - `APIActor object`

        - `type: optional "api_actor"`

          default: api_actor

        - `api_key_id: string`

        - `ip_address: string`

        - `user_agent: string`

      - `UserActor object`

        - `type: optional "user_actor"`

          default: user_actor

        - `email_address: string`

          format: email

        - `ip_address: string`

        - `user_agent: string`

        - `user_id: string`

      - `UnauthenticatedUserActor object`

        - `type: optional "unauthenticated_user_actor"`

          default: unauthenticated_user_actor

        - `ip_address: string`

        - `user_agent: string`

        - `unauthenticated_email_address: optional string or null`

          format: email

      - `AnthropicActor object`

        - `type: optional "anthropic_actor"`

          default: anthropic_actor

        - `email_address: optional string or null`

          format: email

      - `SystemActor object`

        Automated background processing performed by Anthropic systems, acting
        without a user or customer credential.

        - `type: optional "system_actor"`

          default: system_actor

        - `service: optional string or null`

          Name of the automated process that performed the action, when known.

      - `AgentActor object`

        An agent acting under its own identity rather than a user's.

        - `type: optional "agent_actor"`

          default: agent_actor

        - `agent_id: string`

          The agent's ID, such as "cagt_01HX...".

      - `AdminAPIKeyActor object`

        - `type: optional "admin_api_key_actor"`

          default: admin_api_key_actor

        - `admin_api_key_id: string`

        - `ip_address: string`

        - `user_agent: string`

      - `ServiceAccountActor object`

        - `type: optional "service_account_actor"`

          default: service_account_actor

        - `ip_address: string`

        - `service_account_id: string`

        - `user_agent: string`

      - `ScimDirectorySyncActor object`

        - `type: optional "scim_directory_sync_actor"`

          default: scim_directory_sync_actor

        - `directory_id: string`

        - `workos_event_id: string`

        - `idp_connection_type: optional string or null`

      - `FederatedIdentityActor object`

        A federated external workload authenticated via a verified OIDC token.

        Carries the verified issuer, subject, and audience claims from the
        presented JWT.

        - `type: optional "federated_identity_actor"`

          default: federated_identity_actor

        - `issuer: string`

        - `subject: string`

        - `audience: optional array of string`

        - `ip_address: optional string or null`

        - `user_agent: optional string or null`

      - `FederatedActor object`

        An external identity asserted by a trusted provider — a cloud-provider
        gateway or a customer-registered federation issuer — acting without an
        Anthropic-provisioned account or service account.

        - `type: optional "federated_actor"`

          default: federated_actor

        - `provider: Aws or Azure or Gcp or Oidc`

          - `Aws object`

            Asserting party: the AWS account the organization is bound to.

            - `type: optional "aws"`

              default: aws

            - `account_id: string`

            - `signed_principal: string`

              The AWS-signed ARN of the IAM principal that requested the token.

          - `Azure object`

            Asserting party: the Azure subscription the organization is bound to.

            - `type: optional "azure"`

              default: azure

            - `subscription_id: string`

          - `Gcp object`

            Asserting party: the GCP project the organization is bound to.

            - `type: optional "gcp"`

              default: gcp

            - `project_number: string`

          - `Oidc object`

            Asserting party: a customer-registered OIDC federation issuer.

            - `type: optional "oidc"`

              default: oidc

            - `issuer: optional string or null`

              The federation issuer's URL. Null when the presented credential failed verification.

        - `ip_address: optional string or null`

        - `subject: optional string or null`

          The provider's verified identifier for the caller; its form depends on the provider.

        - `user_agent: optional string or null`

      - `AttestedDeviceActor object`

        An attested mobile device authenticated via Apple App Attest.

        - `type: optional "attested_device_actor"`

          default: attested_device_actor

        - `external_client_id: string`

        - `kid_hash: string`

        - `ip_address: optional string or null`

        - `user_agent: optional string or null`

    - `marketplace_id: string`

      Tagged ID of the marketplace.

    - `id: optional string`

      Unique identifier for the activity, e.g. `activity_abcd1234`.

    - `attestations: optional array of object`

      Legal attestations given with this change, such as "safe_for_phi"; empty when the request carried none.

      - `type: string`

        Attestation type, such as "safe_for_phi" (acceptance of the HIPAA notice shown for the change).

      - `content_hash: string`

        Digest identifying the version of the legal text that was accepted, as reported by the actor's client (not verified against a known document).

    - `created_at: optional string`

      When this activity occurred.

      format: date-time

    - `default_installation_preference: optional string or null`

      Default installation preference the marketplace was created with (`required`, `auto_install`, `available`, or `not_available`). Applies to the marketplace's plugins that have no preference of their own. Absent when none was set.

    - `organization_id: optional string or null`

      ID of the organization this activity is associated with.

    - `organization_uuid: optional string or null`

      Organization UUID where the activity occurred. Null when the activity is not tied to an organization (for example, login and logout events or calls to the Compliance API).
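
    The following sketch shows one way to read the two marketplace-specific optional fields: applying the default preference only when a plugin has none of its own, and collecting the digests for a given attestation type. The helper names, the `pluginPreference` argument (assumed to come from elsewhere, since it is not part of this activity), and the sample values are hypothetical.

    ```typescript
    interface Attestation {
      type: string;
      content_hash: string;
    }

    // Only the fields used below are modeled.
    interface MarketplaceCreated {
      marketplace_id: string;
      attestations?: Attestation[];
      default_installation_preference?: string | null;
    }

    // Hypothetical helper: a plugin's own preference wins over the marketplace default.
    // Assumption: pluginPreference is looked up outside this activity.
    function effectivePreference(
      activity: MarketplaceCreated,
      pluginPreference: string | null,
    ): string | null {
      return pluginPreference ?? activity.default_installation_preference ?? null;
    }

    // Hypothetical helper: client-reported digests for one attestation type.
    function attestationHashes(activity: MarketplaceCreated, attestationType: string): string[] {
      return (activity.attestations ?? [])
        .filter((attestation) => attestation.type === attestationType)
        .map((attestation) => attestation.content_hash);
    }

    // Illustrative sample data only.
    const created: MarketplaceCreated = {
      marketplace_id: "example-marketplace-id",
      attestations: [{ type: "safe_for_phi", content_hash: "example-digest" }],
      default_installation_preference: "available",
    };
    effectivePreference(created, null); // "available"
    attestationHashes(created, "safe_for_phi"); // ["example-digest"]
    ```

    Because `content_hash` is not verified against a known document, treat it as the client's claim about which version was accepted.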

  - `MarketplaceDeleted object`

    An admin deleted an organization marketplace.

    - `type: optional "marketplace_deleted"`

      default: marketplace_deleted

    - `actor: APIActor or UserActor or UnauthenticatedUserActor or 9 more`

      - `APIActor object`

        - `type: optional "api_actor"`

          default: api_actor

        - `api_key_id: string`

        - `ip_address: string`

        - `user_agent: string`

      - `UserActor object`

        - `type: optional "user_actor"`

          default: user_actor

        - `email_address: string`

          format: email

        - `ip_address: string`

        - `user_agent: string`

        - `user_id: string`

      - `UnauthenticatedUserActor object`

        - `type: optional "unauthenticated_user_actor"`

          default: unauthenticated_user_actor

        - `ip_address: string`

        - `user_agent: string`

        - `unauthenticated_email_address: optional string or null`

          format: email

      - `AnthropicActor object`

        - `type: optional "anthropic_actor"`

          default: anthropic_actor

        - `email_address: optional string or null`

          format: email

      - `SystemActor object`

        Automated background processing performed by Anthropic systems, acting
        without a user or customer credential.

        - `type: optional "system_actor"`

          default: system_actor

        - `service: optional string or null`

          Name of the automated process that performed the action, when known.

      - `AgentActor object`

        An agent acting under its own identity rather than a user's.

        - `type: optional "agent_actor"`

          default: agent_actor

        - `agent_id: string`

          The agent's ID, such as "cagt_01HX...".

      - `AdminAPIKeyActor object`

        - `type: optional "admin_api_key_actor"`

          default: admin_api_key_actor

        - `admin_api_key_id: string`

        - `ip_address: string`

        - `user_agent: string`

      - `ServiceAccountActor object`

        - `type: optional "service_account_actor"`

          default: service_account_actor

        - `ip_address: string`

        - `service_account_id: string`

        - `user_agent: string`

      - `ScimDirectorySyncActor object`

        - `type: optional "scim_directory_sync_actor"`

          default: scim_directory_sync_actor

        - `directory_id: string`

        - `workos_event_id: string`

        - `idp_connection_type: optional string or null`

      - `FederatedIdentityActor object`

        A federated external workload authenticated via a verified OIDC token.

        Carries the verified issuer, subject, and audience claims from the
        presented JWT.

        - `type: optional "federated_identity_actor"`

          default: federated_identity_actor

        - `issuer: string`

        - `subject: string`

        - `audience: optional array of string`

        - `ip_address: optional string or null`

        - `user_agent: optional string or null`

      - `FederatedActor object`

        An external identity asserted by a trusted provider (a cloud-provider
        gateway or a customer-registered federation issuer) that acts without an
        Anthropic-provisioned account or service account.

        - `type: optional "federated_actor"`

          default: federated_actor

        - `provider: Aws or Azure or Gcp or Oidc`

          - `Aws object`

            Asserting party: the AWS account the organization is bound to.

            - `type: optional "aws"`

              default: aws

            - `account_id: string`

            - `signed_principal: string`

              The AWS-signed ARN of the IAM principal that requested the token.

          - `Azure object`

            Asserting party: the Azure subscription the organization is bound to.

            - `type: optional "azure"`

              default: azure

            - `subscription_id: string`

          - `Gcp object`

            Asserting party: the GCP project the organization is bound to.

            - `type: optional "gcp"`

              default: gcp

            - `project_number: string`

          - `Oidc object`

            Asserting party: a customer-registered OIDC federation issuer.

            - `type: optional "oidc"`

              default: oidc

            - `issuer: optional string or null`

              The federation issuer's URL. Null when the presented credential failed verification.

        - `ip_address: optional string or null`

        - `subject: optional string or null`

          The provider's verified identifier for the caller; its form depends on the provider.

        - `user_agent: optional string or null`

      - `AttestedDeviceActor object`

        An attested mobile device authenticated via Apple App Attest.

        - `type: optional "attested_device_actor"`

          default: attested_device_actor

        - `external_client_id: string`

        - `kid_hash: string`

        - `ip_address: optional string or null`

        - `user_agent: optional string or null`

    - `marketplace_id: string`

      Tagged ID of the marketplace.

    - `id: optional string`

      Unique identifier for the activity, e.g. `activity_abcd1234`.

    - `created_at: optional string`

      When this activity occurred.

      format: date-time

    - `organization_id: optional string or null`

      ID of the organization this activity is associated with.

    - `organization_uuid: optional string or null`

      Organization UUID where the activity occurred. Null when the activity is not tied to an organization (for example, login and logout events or calls to the Compliance API).
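
    Actor variants carry different fields, so a consumer usually branches on `type`. A minimal sketch follows; the helper name `actorLabel`, the label format, and the choice of identifying field per variant are for illustration only.

    ```typescript
    // One identifying field per actor type. `anthropic_actor` is left out because its `email_address` is always null.
    const ID_FIELD: Record<string, string> = {
      api_actor: "api_key_id",
      user_actor: "user_id",
      unauthenticated_user_actor: "unauthenticated_email_address",
      system_actor: "service",
      agent_actor: "agent_id",
      admin_api_key_actor: "admin_api_key_id",
      service_account_actor: "service_account_id",
      scim_directory_sync_actor: "directory_id",
      federated_identity_actor: "subject",
      federated_actor: "subject",
      attested_device_actor: "external_client_id",
    };

    // Hypothetical helper: builds a "<type>:<identifier>" label for log output.
    function actorLabel(actor: Record<string, unknown>): string {
      const actorType = typeof actor.type === "string" ? actor.type : "unknown_actor";
      const field: string | undefined = ID_FIELD[actorType];
      const value = field === undefined ? undefined : actor[field];
      // Some identifying fields are optional or null, so fall back to "unknown".
      return `${actorType}:${typeof value === "string" ? value : "unknown"}`;
    }

    console.log(actorLabel({ type: "system_actor", service: null })); // system_actor:unknown
    ```

    Falling back instead of throwing keeps the consumer working if it meets an actor type it does not recognize.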

  - `MarketplaceManagerRoleAssigned object`

    An admin allowed an RBAC custom role to manage an organization plugin marketplace.

    - `type: optional "marketplace_manager_role_assigned"`

      default: marketplace_manager_role_assigned

    - `actor: APIActor or UserActor or UnauthenticatedUserActor or 9 more`

      - `APIActor object`

        - `type: optional "api_actor"`

          default: api_actor

        - `api_key_id: string`

        - `ip_address: string`

        - `user_agent: string`

      - `UserActor object`

        - `type: optional "user_actor"`

          default: user_actor

        - `email_address: string`

          format: email

        - `ip_address: string`

        - `user_agent: string`

        - `user_id: string`

      - `UnauthenticatedUserActor object`

        - `type: optional "unauthenticated_user_actor"`

          default: unauthenticated_user_actor

        - `ip_address: string`

        - `user_agent: string`

        - `unauthenticated_email_address: optional string or null`

          format: email

      - `AnthropicActor object`

        - `type: optional "anthropic_actor"`

          default: anthropic_actor

        - `email_address: optional string or null`

          format: email

      - `SystemActor object`

        Automated background processing performed by Anthropic systems, acting
        without a user or customer credential.

        - `type: optional "system_actor"`

          default: system_actor

        - `service: optional string or null`

          Name of the automated process that performed the action, when known.

      - `AgentActor object`

        An agent acting under its own identity rather than a user's.

        - `type: optional "agent_actor"`

          default: agent_actor

        - `agent_id: string`

          The agent's ID, such as "cagt_01HX...".

      - `AdminAPIKeyActor object`

        - `type: optional "admin_api_key_actor"`

          default: admin_api_key_actor

        - `admin_api_key_id: string`

        - `ip_address: string`

        - `user_agent: string`

      - `ServiceAccountActor object`

        - `type: optional "service_account_actor"`

          default: service_account_actor

        - `ip_address: string`

        - `service_account_id: string`

        - `user_agent: string`

      - `ScimDirectorySyncActor object`

        - `type: optional "scim_directory_sync_actor"`

          default: scim_directory_sync_actor

        - `directory_id: string`

        - `workos_event_id: string`

        - `idp_connection_type: optional string or null`

      - `FederatedIdentityActor object`

        A federated external workload authenticated via a verified OIDC token.

        Carries the verified issuer, subject, and audience claims from the
        presented JWT.

        - `type: optional "federated_identity_actor"`

          default: federated_identity_actor

        - `issuer: string`

        - `subject: string`

        - `audience: optional array of string`

        - `ip_address: optional string or null`

        - `user_agent: optional string or null`

      - `FederatedActor object`

        An external identity asserted by a trusted provider (a cloud-provider
        gateway or a customer-registered federation issuer) that acts without an
        Anthropic-provisioned account or service account.

        - `type: optional "federated_actor"`

          default: federated_actor

        - `provider: Aws or Azure or Gcp or Oidc`

          - `Aws object`

            Asserting party: the AWS account the organization is bound to.

            - `type: optional "aws"`

              default: aws

            - `account_id: string`

            - `signed_principal: string`

              The AWS-signed ARN of the IAM principal that requested the token.

          - `Azure object`

            Asserting party: the Azure subscription the organization is bound to.

            - `type: optional "azure"`

              default: azure

            - `subscription_id: string`

          - `Gcp object`

            Asserting party: the GCP project the organization is bound to.

            - `type: optional "gcp"`

              default: gcp

            - `project_number: string`

          - `Oidc object`

            Asserting party: a customer-registered OIDC federation issuer.

            - `type: optional "oidc"`

              default: oidc

            - `issuer: optional string or null`

              The federation issuer's URL. Null when the presented credential failed verification.

        - `ip_address: optional string or null`

        - `subject: optional string or null`

          The provider's verified identifier for the caller; its form depends on the provider.

        - `user_agent: optional string or null`

      - `AttestedDeviceActor object`

        An attested mobile device authenticated via Apple App Attest.

        - `type: optional "attested_device_actor"`

          default: attested_device_actor

        - `external_client_id: string`

        - `kid_hash: string`

        - `ip_address: optional string or null`

        - `user_agent: optional string or null`

    - `marketplace_id: string`

      Tagged ID of the marketplace the role may now manage.

    - `role_id: string`

      Tagged ID of the role.

    - `id: optional string`

      Unique identifier for the activity, e.g. `activity_abcd1234`.

    - `created_at: optional string`

      When this activity occurred.

      format: date-time

    - `organization_id: optional string or null`

      ID of the organization this activity is associated with.

    - `organization_uuid: optional string or null`

      Organization UUID where the activity occurred. Null when the activity is not tied to an organization (for example, login and logout events or calls to the Compliance API).
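
    A client can check the required fields before treating an item as this activity. This is a minimal sketch; the schema marks `type` as optional, so the guard rejects an item without it. The guard name `isRoleAssigned` and all sample values are hypothetical placeholders.

    ```typescript
    // Only the discriminator and the required fields are modeled here.
    interface RoleAssigned {
      type: "marketplace_manager_role_assigned";
      actor: object;
      marketplace_id: string;
      role_id: string;
    }

    // Hypothetical type guard. Returns false when the optional `type` is missing.
    function isRoleAssigned(value: unknown): value is RoleAssigned {
      if (typeof value !== "object" || value === null) return false;
      const item = value as Record<string, unknown>;
      return (
        item.type === "marketplace_manager_role_assigned" &&
        typeof item.actor === "object" &&
        item.actor !== null &&
        typeof item.marketplace_id === "string" &&
        typeof item.role_id === "string"
      );
    }

    // Placeholder values; real tagged IDs use their own format.
    const sampleAssignment: unknown = {
      type: "marketplace_manager_role_assigned",
      actor: {
        type: "admin_api_key_actor",
        admin_api_key_id: "key_example",
        ip_address: "203.0.113.7",
        user_agent: "example-client/1.0",
      },
      marketplace_id: "marketplace_example",
      role_id: "role_example",
    };

    console.log(isRoleAssigned(sampleAssignment)); // true
    ```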

  - `MarketplaceManagerRoleUnassigned object`

    An admin stopped an RBAC custom role from managing an organization plugin marketplace.

    - `type: optional "marketplace_manager_role_unassigned"`

      default: marketplace_manager_role_unassigned

    - `actor: APIActor or UserActor or UnauthenticatedUserActor or 9 more`

      - `APIActor object`

        - `type: optional "api_actor"`

          default: api_actor

        - `api_key_id: string`

        - `ip_address: string`

        - `user_agent: string`

      - `UserActor object`

        - `type: optional "user_actor"`

          default: user_actor

        - `email_address: string`

          format: email

        - `ip_address: string`

        - `user_agent: string`

        - `user_id: string`

      - `UnauthenticatedUserActor object`

        - `type: optional "unauthenticated_user_actor"`

          default: unauthenticated_user_actor

        - `ip_address: string`

        - `user_agent: string`

        - `unauthenticated_email_address: optional string or null`

          format: email

      - `AnthropicActor object`

        - `type: optional "anthropic_actor"`

          default: anthropic_actor

        - `email_address: optional string or null`

          format: email

      - `SystemActor object`

        Automated background processing performed by Anthropic systems, acting
        without a user or customer credential.

        - `type: optional "system_actor"`

          default: system_actor

        - `service: optional string or null`

          Name of the automated process that performed the action, when known.

      - `AgentActor object`

        An agent acting under its own identity rather than a user's.

        - `type: optional "agent_actor"`

          default: agent_actor

        - `agent_id: string`

          The agent's ID, such as "cagt_01HX...".

      - `AdminAPIKeyActor object`

        - `type: optional "admin_api_key_actor"`

          default: admin_api_key_actor

        - `admin_api_key_id: string`

        - `ip_address: string`

        - `user_agent: string`

      - `ServiceAccountActor object`

        - `type: optional "service_account_actor"`

          default: service_account_actor

        - `ip_address: string`

        - `service_account_id: string`

        - `user_agent: string`

      - `ScimDirectorySyncActor object`

        - `type: optional "scim_directory_sync_actor"`

          default: scim_directory_sync_actor

        - `directory_id: string`

        - `workos_event_id: string`

        - `idp_connection_type: optional string or null`

      - `FederatedIdentityActor object`

        A federated external workload authenticated via a verified OIDC token.

        Carries the verified issuer, subject, and audience claims from the
        presented JWT.

        - `type: optional "federated_identity_actor"`

          default: federated_identity_actor

        - `issuer: string`

        - `subject: string`

        - `audience: optional array of string`

        - `ip_address: optional string or null`

        - `user_agent: optional string or null`

      - `FederatedActor object`

        An external identity asserted by a trusted provider (a cloud-provider
        gateway or a customer-registered federation issuer) that acts without an
        Anthropic-provisioned account or service account.

        - `type: optional "federated_actor"`

          default: federated_actor

        - `provider: Aws or Azure or Gcp or Oidc`

          - `Aws object`

            Asserting party: the AWS account the organization is bound to.

            - `type: optional "aws"`

              default: aws

            - `account_id: string`

            - `signed_principal: string`

              The AWS-signed ARN of the IAM principal that requested the token.

          - `Azure object`

            Asserting party: the Azure subscription the organization is bound to.

            - `type: optional "azure"`

              default: azure

            - `subscription_id: string`

          - `Gcp object`

            Asserting party: the GCP project the organization is bound to.

            - `type: optional "gcp"`

              default: gcp

            - `project_number: string`

          - `Oidc object`

            Asserting party: a customer-registered OIDC federation issuer.

            - `type: optional "oidc"`

              default: oidc

            - `issuer: optional string or null`

              The federation issuer's URL. Null when the presented credential failed verification.

        - `ip_address: optional string or null`

        - `subject: optional string or null`

          The provider's verified identifier for the caller; its form depends on the provider.

        - `user_agent: optional string or null`

      - `AttestedDeviceActor object`

        An attested mobile device authenticated via Apple App Attest.

        - `type: optional "attested_device_actor"`

          default: attested_device_actor

        - `external_client_id: string`

        - `kid_hash: string`

        - `ip_address: optional string or null`

        - `user_agent: optional string or null`

    - `marketplace_id: string`

      Tagged ID of the marketplace the role no longer manages.

    - `role_id: string`

      Tagged ID of the role.

    - `id: optional string`

      Unique identifier for the activity, e.g. `activity_abcd1234`.

    - `created_at: optional string`

      When this activity occurred.

      format: date-time

    - `organization_id: optional string or null`

      ID of the organization this activity is associated with.

    - `organization_uuid: optional string or null`

      Organization UUID where the activity occurred. Null when the activity is not tied to an organization (for example, login and logout events or calls to the Compliance API).
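
    Replaying assigned and unassigned activities in time order gives an approximate view of which roles manage each marketplace. The schema marks `type` and `created_at` as optional, so this sketch skips activities that lack either one, and it expects input that covers the full history; the helper name `currentManagerRoles` and the sample IDs are hypothetical.

    ```typescript
    interface RoleActivity {
      type?: "marketplace_manager_role_assigned" | "marketplace_manager_role_unassigned";
      marketplace_id: string;
      role_id: string;
      created_at?: string; // Optional in the schema.
    }

    // Hypothetical helper: maps each marketplace ID to the role IDs that manage it.
    function currentManagerRoles(activities: RoleActivity[]): Record<string, string[]> {
      // Skip activities without `type` or `created_at`, then sort oldest-first so later activities override earlier ones.
      const ordered = activities
        .filter((activity) => activity.type !== undefined && activity.created_at !== undefined)
        .sort((a, b) => Date.parse(a.created_at ?? "") - Date.parse(b.created_at ?? ""));
      const roles: Record<string, string[]> = {};
      for (const activity of ordered) {
        // Drop the role first so a repeated assignment is not listed twice.
        const others = (roles[activity.marketplace_id] ?? []).filter(
          (id) => id !== activity.role_id,
        );
        roles[activity.marketplace_id] =
          activity.type === "marketplace_manager_role_assigned"
            ? others.concat(activity.role_id)
            : others;
      }
      return roles;
    }

    // Placeholder data, deliberately out of order.
    const roleLog: RoleActivity[] = [
      { type: "marketplace_manager_role_unassigned", marketplace_id: "m1", role_id: "r1", created_at: "2025-01-03T00:00:00Z" },
      { type: "marketplace_manager_role_assigned", marketplace_id: "m1", role_id: "r1", created_at: "2025-01-01T00:00:00Z" },
      { type: "marketplace_manager_role_assigned", marketplace_id: "m1", role_id: "r2", created_at: "2025-01-02T00:00:00Z" },
    ];

    console.log(JSON.stringify(currentManagerRoles(roleLog))); // {"m1":["r2"]}
    ```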

  - `MarketplaceUpdated object`

    An admin updated an organization marketplace.

    - `type: optional "marketplace_updated"`

      default: marketplace_updated

    - `actor: APIActor or UserActor or UnauthenticatedUserActor or 9 more`

      - `APIActor object`

        - `type: optional "api_actor"`

          default: api_actor

        - `api_key_id: string`

        - `ip_address: string`

        - `user_agent: string`

      - `UserActor object`

        - `type: optional "user_actor"`

          default: user_actor

        - `email_address: string`

          format: email

        - `ip_address: string`

        - `user_agent: string`

        - `user_id: string`

      - `UnauthenticatedUserActor object`

        - `type: optional "unauthenticated_user_actor"`

          default: unauthenticated_user_actor

        - `ip_address: string`

        - `user_agent: string`

        - `unauthenticated_email_address: optional string or null`

          format: email

      - `AnthropicActor object`

        - `type: optional "anthropic_actor"`

          default: anthropic_actor

        - `email_address: optional string or null`

          format: email

      - `SystemActor object`

        Automated background processing performed by Anthropic systems, acting
        without a user or customer credential.

        - `type: optional "system_actor"`

          default: system_actor

        - `service: optional string or null`

          Name of the automated process that performed the action, when known.

      - `AgentActor object`

        An agent acting under its own identity rather than a user's.

        - `type: optional "agent_actor"`

          default: agent_actor

        - `agent_id: string`

          The agent's ID, such as "cagt_01HX...".

      - `AdminAPIKeyActor object`

        - `type: optional "admin_api_key_actor"`

          default: admin_api_key_actor

        - `admin_api_key_id: string`

        - `ip_address: string`

        - `user_agent: string`

      - `ServiceAccountActor object`

        - `type: optional "service_account_actor"`

          default: service_account_actor

        - `ip_address: string`

        - `service_account_id: string`

        - `user_agent: string`

      - `ScimDirectorySyncActor object`

        - `type: optional "scim_directory_sync_actor"`

          default: scim_directory_sync_actor

        - `directory_id: string`

        - `workos_event_id: string`

        - `idp_connection_type: optional string or null`

      - `FederatedIdentityActor object`

        A federated external workload authenticated via a verified OIDC token.

        Carries the verified issuer, subject, and audience claims from the
        presented JWT.

        - `type: optional "federated_identity_actor"`

          default: federated_identity_actor

        - `issuer: string`

        - `subject: string`

        - `audience: optional array of string`

        - `ip_address: optional string or null`

        - `user_agent: optional string or null`

      - `FederatedActor object`

        An external identity asserted by a trusted provider (a cloud-provider
        gateway or a customer-registered federation issuer) that acts without an
        Anthropic-provisioned account or service account.

        - `type: optional "federated_actor"`

          default: federated_actor

        - `provider: Aws or Azure or Gcp or Oidc`

          - `Aws object`

            Asserting party: the AWS account the organization is bound to.

            - `type: optional "aws"`

              default: aws

            - `account_id: string`

            - `signed_principal: string`

              The AWS-signed ARN of the IAM principal that requested the token.

          - `Azure object`

            Asserting party: the Azure subscription the organization is bound to.

            - `type: optional "azure"`

              default: azure

            - `subscription_id: string`

          - `Gcp object`

            Asserting party: the GCP project the organization is bound to.

            - `type: optional "gcp"`

              default: gcp

            - `project_number: string`

          - `Oidc object`

            Asserting party: a customer-registered OIDC federation issuer.

            - `type: optional "oidc"`

              default: oidc

            - `issuer: optional string or null`

              The federation issuer's URL. Null when the presented credential failed verification.

        - `ip_address: optional string or null`

        - `subject: optional string or null`

          The provider's verified identifier for the caller; its form depends on the provider.

        - `user_agent: optional string or null`

      - `AttestedDeviceActor object`

        An attested mobile device authenticated via Apple App Attest.

        - `type: optional "attested_device_actor"`

          default: attested_device_actor

        - `external_client_id: string`

        - `kid_hash: string`

        - `ip_address: optional string or null`

        - `user_agent: optional string or null`

    - `marketplace_id: string`

      Tagged ID of the marketplace.

    - `id: optional string`

      Unique identifier for the activity, e.g. `activity_abcd1234`.

    - `attestations: optional array of object`

      Legal attestations given with this change, such as "safe_for_phi"; empty when the request carried none.

      - `type: string`

        Attestation type, such as "safe_for_phi" (acceptance of the HIPAA notice shown for the change).

      - `content_hash: string`

        Digest identifying the version of the legal text that was accepted, as reported by the actor's client. The digest is not verified against a known document.

    - `created_at: optional string`

      When this activity occurred.

      format: date-time

    - `organization_id: optional string or null`

      ID of the organization this activity is associated with.

    - `organization_uuid: optional string or null`

      Organization UUID where the activity occurred. Null when the activity is not tied to an organization (for example, login and logout events or calls to the Compliance API).

    - `updates: optional array of object`

      The setting changes applied in this update; empty when the update changed no recorded setting (such as a sync).

      - `type: "default_installation_preference" or "unspecified"`

        The marketplace setting that changed.

        - `"default_installation_preference"`

        - `"unspecified"`

      - `current_value: string`

        Setting value immediately after this change; empty when the setting is no longer set.

      - `previous_value: string`

        Setting value immediately before this change; empty when the setting was not set.
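
    Empty values carry meaning here: an empty `updates` array means no recorded setting changed, and an empty string means the setting is not set. One way to render this for an audit log is sketched here; the helper name `describeUpdates`, the output wording, and the value `example_value` are assumptions.

    ```typescript
    interface SettingUpdate {
      type: "default_installation_preference" | "unspecified";
      previous_value: string;
      current_value: string;
    }

    // Hypothetical helper: returns one readable line per setting change.
    function describeUpdates(activity: { updates?: SettingUpdate[] }): string[] {
      // Assumption: a missing array is treated the same as an empty one.
      const updates = activity.updates ?? [];
      if (updates.length === 0) return ["no recorded setting changed"];
      // An empty string means the setting has no value on that side of the change.
      const show = (value: string): string => (value === "" ? "(not set)" : value);
      return updates.map(
        (u) => `${u.type}: ${show(u.previous_value)} -> ${show(u.current_value)}`,
      );
    }

    const updateLines = describeUpdates({
      updates: [
        // "example_value" is a placeholder, not a documented setting value.
        { type: "default_installation_preference", previous_value: "", current_value: "example_value" },
      ],
    });
    console.log(updateLines[0]); // default_installation_preference: (not set) -> example_value
    ```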

  - `MarketplaceWebhookDeleted object`

    An admin removed the GitHub push webhook for a marketplace.

    - `type: optional "marketplace_webhook_deleted"`

      default: marketplace_webhook_deleted

    - `actor: APIActor or UserActor or UnauthenticatedUserActor or 9 more`

      - `APIActor object`

        - `type: optional "api_actor"`

          default: api_actor

        - `api_key_id: string`

        - `ip_address: string`

        - `user_agent: string`

      - `UserActor object`

        - `type: optional "user_actor"`

          default: user_actor

        - `email_address: string`

          format: email

        - `ip_address: string`

        - `user_agent: string`

        - `user_id: string`

      - `UnauthenticatedUserActor object`

        - `type: optional "unauthenticated_user_actor"`

          default: unauthenticated_user_actor

        - `ip_address: string`

        - `user_agent: string`

        - `unauthenticated_email_address: optional string or null`

          format: email

      - `AnthropicActor object`

        - `type: optional "anthropic_actor"`

          default: anthropic_actor

        - `email_address: optional string or null`

          format: email

      - `SystemActor object`

        Automated background processing performed by Anthropic systems, acting
        without a user or customer credential.

        - `type: optional "system_actor"`

          default: system_actor

        - `service: optional string or null`

          Name of the automated process that performed the action, when known.

      - `AgentActor object`

        An agent acting under its own identity rather than a user's.

        - `type: optional "agent_actor"`

          default: agent_actor

        - `agent_id: string`

          The agent's ID, such as "cagt_01HX...".

      - `AdminAPIKeyActor object`

        - `type: optional "admin_api_key_actor"`

          default: admin_api_key_actor

        - `admin_api_key_id: string`

        - `ip_address: string`

        - `user_agent: string`

      - `ServiceAccountActor object`

        - `type: optional "service_account_actor"`

          default: service_account_actor

        - `ip_address: string`

        - `service_account_id: string`

        - `user_agent: string`

      - `ScimDirectorySyncActor object`

        - `type: optional "scim_directory_sync_actor"`

          default: scim_directory_sync_actor

        - `directory_id: string`

        - `workos_event_id: string`

        - `idp_connection_type: optional string or null`

      - `FederatedIdentityActor object`

        A federated external workload authenticated via a verified OIDC token.

        Carries the verified issuer, subject, and audience claims from the
        presented JWT.

        - `type: optional "federated_identity_actor"`

          default: federated_identity_actor

        - `issuer: string`

        - `subject: string`

        - `audience: optional array of string`

        - `ip_address: optional string or null`

        - `user_agent: optional string or null`

      - `FederatedActor object`

        An external identity asserted by a trusted provider (a cloud-provider
        gateway or a customer-registered federation issuer) that acts without an
        Anthropic-provisioned account or service account.

        - `type: optional "federated_actor"`

          default: federated_actor

        - `provider: Aws or Azure or Gcp or Oidc`

          - `Aws object`

            Asserting party: the AWS account the organization is bound to.

            - `type: optional "aws"`

              default: aws

            - `account_id: string`

            - `signed_principal: string`

              The AWS-signed ARN of the IAM principal that requested the token.

          - `Azure object`

            Asserting party: the Azure subscription the organization is bound to.

            - `type: optional "azure"`

              default: azure

            - `subscription_id: string`

          - `Gcp object`

            Asserting party: the GCP project the organization is bound to.

            - `type: optional "gcp"`

              default: gcp

            - `project_number: string`

          - `Oidc object`

            Asserting party: a customer-registered OIDC federation issuer.

            - `type: optional "oidc"`

              default: oidc

            - `issuer: optional string or null`

              The federation issuer's URL. Null when the presented credential failed verification.

        - `ip_address: optional string or null`

        - `subject: optional string or null`

          The provider's verified identifier for the caller; its form depends on the provider.

        - `user_agent: optional string or null`

      - `AttestedDeviceActor object`

        An attested mobile device authenticated via Apple App Attest.

        - `type: optional "attested_device_actor"`

          default: attested_device_actor

        - `external_client_id: string`

        - `kid_hash: string`

        - `ip_address: optional string or null`

        - `user_agent: optional string or null`

    - `marketplace_id: string`

      Tagged ID of the marketplace.

    - `id: optional string`

      Unique identifier for the activity, e.g. `activity_abcd1234`.

    - `created_at: optional string`

      When this activity occurred.

      format: date-time

    - `organization_id: optional string or null`

      ID of the organization this activity is associated with.

    - `organization_uuid: optional string or null`

      Organization UUID where the activity occurred. Null when the activity is not tied to an organization (for example, login and logout events or calls to the Compliance API).
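
    When the actor is a `FederatedActor`, its `provider` field names the asserting party. The four provider shapes can be modeled as a discriminated union, as in this minimal sketch; the schema marks `type` as optional, and the helper name `assertingParty` and its output format are hypothetical.

    ```typescript
    // `type` is optional in the schema; when present, it acts as the discriminator.
    type FederatedProvider =
      | { type?: "aws"; account_id: string; signed_principal: string }
      | { type?: "azure"; subscription_id: string }
      | { type?: "gcp"; project_number: string }
      | { type?: "oidc"; issuer?: string | null };

    // Hypothetical helper: names the party that asserted the identity.
    function assertingParty(provider: FederatedProvider): string {
      switch (provider.type) {
        case "aws":
          return `AWS account ${provider.account_id}`;
        case "azure":
          return `Azure subscription ${provider.subscription_id}`;
        case "gcp":
          return `GCP project ${provider.project_number}`;
        case "oidc":
          // A null issuer means the presented credential failed verification.
          if (provider.issuer === null) return "OIDC issuer (verification failed)";
          return `OIDC issuer ${provider.issuer ?? "(not provided)"}`;
        default:
          return "Unknown provider";
      }
    }

    console.log(assertingParty({ type: "oidc", issuer: null })); // OIDC issuer (verification failed)
    ```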

  - `MarketplaceWebhookProvisioned object`

    An admin provisioned a GitHub push webhook for a marketplace.

    - `type: optional "marketplace_webhook_provisioned"`

      default: marketplace_webhook_provisioned

    - `actor: APIActor or UserActor or UnauthenticatedUserActor or 9 more`

      - `APIActor object`

        - `type: optional "api_actor"`

          default: api_actor

        - `api_key_id: string`

        - `ip_address: string`

        - `user_agent: string`

      - `UserActor object`

        - `type: optional "user_actor"`

          default: user_actor

        - `email_address: string`

          format: email

        - `ip_address: string`

        - `user_agent: string`

        - `user_id: string`

      - `UnauthenticatedUserActor object`

        - `type: optional "unauthenticated_user_actor"`

          default: unauthenticated_user_actor

        - `ip_address: string`

        - `user_agent: string`

        - `unauthenticated_email_address: optional string or null`

          format: email

      - `AnthropicActor object`

        - `type: optional "anthropic_actor"`

          default: anthropic_actor

        - `email_address: optional string or null`

          format: email

      - `SystemActor object`

        Automated background processing performed by Anthropic systems, acting
        without a user or customer credential.

        - `type: optional "system_actor"`

          default: system_actor

        - `service: optional string or null`

          Name of the automated process that performed the action, when known.

      - `AgentActor object`

        An agent acting under its own identity rather than a user's.

        - `type: optional "agent_actor"`

          default: agent_actor

        - `agent_id: string`

          The agent's ID, such as "cagt_01HX...".

      - `AdminAPIKeyActor object`

        - `type: optional "admin_api_key_actor"`

          default: admin_api_key_actor

        - `admin_api_key_id: string`

        - `ip_address: string`

        - `user_agent: string`

      - `ServiceAccountActor object`

        - `type: optional "service_account_actor"`

          default: service_account_actor

        - `ip_address: string`

        - `service_account_id: string`

        - `user_agent: string`

      - `ScimDirectorySyncActor object`

        - `type: optional "scim_directory_sync_actor"`

          default: scim_directory_sync_actor

        - `directory_id: string`

        - `workos_event_id: string`

        - `idp_connection_type: optional string or null`

      - `FederatedIdentityActor object`

        A federated external workload authenticated via a verified OIDC token.

        Carries the verified issuer, subject, and audience claims from the
        presented JWT.

        - `type: optional "federated_identity_actor"`

          default: federated_identity_actor

        - `issuer: string`

        - `subject: string`

        - `audience: optional array of string`

        - `ip_address: optional string or null`

        - `user_agent: optional string or null`

      - `FederatedActor object`

        An external identity asserted by a trusted provider (a cloud-provider
        gateway or a customer-registered federation issuer) that acts without an
        Anthropic-provisioned account or service account.

        - `type: optional "federated_actor"`

          default: federated_actor

        - `provider: Aws or Azure or Gcp or Oidc`

          - `Aws object`

            Asserting party: the AWS account the organization is bound to.

            - `type: optional "aws"`

              default: aws

            - `account_id: string`

            - `signed_principal: string`

              The AWS-signed ARN of the IAM principal that requested the token.

          - `Azure object`

            Asserting party: the Azure subscription the organization is bound to.

            - `type: optional "azure"`

              default: azure

            - `subscription_id: string`

          - `Gcp object`

            Asserting party: the GCP project the organization is bound to.

            - `type: optional "gcp"`

              default: gcp

            - `project_number: string`

          - `Oidc object`

            Asserting party: a customer-registered OIDC federation issuer.

            - `type: optional "oidc"`

              default: oidc

            - `issuer: optional string or null`

              The federation issuer's URL. Null when the presented credential failed verification.

        - `ip_address: optional string or null`

        - `subject: optional string or null`

          The provider's verified identifier for the caller; its form depends on the provider.

        - `user_agent: optional string or null`

      - `AttestedDeviceActor object`

        An attested mobile device authenticated via Apple App Attest.

        - `type: optional "attested_device_actor"`

          default: attested_device_actor

        - `external_client_id: string`

        - `kid_hash: string`

        - `ip_address: optional string or null`

        - `user_agent: optional string or null`

    - `marketplace_id: string`

      Tagged ID of the marketplace.

    - `id: optional string`

      Unique identifier for the activity, e.g. `activity_abcd1234`.

    - `created_at: optional string`

      When this activity occurred.

      format: date-time

    - `github_webhook_id: optional number or null`

      GitHub-assigned webhook ID returned by the hooks API.

    - `organization_id: optional string or null`

      ID of the organization this activity is associated with.

    - `organization_uuid: optional string or null`

      Organization UUID where the activity occurred. Null when the activity is not tied to an organization (for example, login and logout events or calls to the Compliance API).
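
    The `provider` field of a `FederatedActor` is a union whose variants identify the asserting party with different fields. A minimal sketch of how a client might branch on it follows. The schema marks `type` optional with a default on each provider, and the `assertingParty` helper and its label format are hypothetical.

    ```typescript
    // `type` is optional in the schema; when present, it acts as the discriminant.
    type FederatedProvider =
      | { type?: "aws"; account_id: string; signed_principal: string }
      | { type?: "azure"; subscription_id: string }
      | { type?: "gcp"; project_number: string }
      | { type?: "oidc"; issuer?: string | null };

    // Hypothetical helper: returns a short label for the asserting party.
    function assertingParty(provider: FederatedProvider): string {
      switch (provider.type) {
        case "aws":
          return `aws:${provider.account_id}`;
        case "azure":
          return `azure:${provider.subscription_id}`;
        case "gcp":
          return `gcp:${provider.project_number}`;
        case "oidc":
          // A null issuer means the presented credential failed verification.
          if (provider.issuer === null) return "oidc:unverified";
          // The field is optional, so it may also be missing entirely.
          if (provider.issuer === undefined) return "oidc:unknown";
          return `oidc:${provider.issuer}`;
        default:
          return "unknown";
      }
    }
    ```

    Keeping `null` separate from a missing `issuer` preserves the failed-verification signal instead of folding it into a generic fallback.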

  - `McpDirectoryServerCreated object`

    The organization created a draft MCP directory listing.

    - `type: optional "mcp_directory_server_created"`

      default: mcp_directory_server_created

    - `actor: APIActor or UserActor or UnauthenticatedUserActor or 9 more`

      - `APIActor object`

        - `type: optional "api_actor"`

          default: api_actor

        - `api_key_id: string`

        - `ip_address: string`

        - `user_agent: string`

      - `UserActor object`

        - `type: optional "user_actor"`

          default: user_actor

        - `email_address: string`

          format: email

        - `ip_address: string`

        - `user_agent: string`

        - `user_id: string`

      - `UnauthenticatedUserActor object`

        - `type: optional "unauthenticated_user_actor"`

          default: unauthenticated_user_actor

        - `ip_address: string`

        - `user_agent: string`

        - `unauthenticated_email_address: optional string or null`

          format: email

      - `AnthropicActor object`

        - `type: optional "anthropic_actor"`

          default: anthropic_actor

        - `email_address: optional string or null`

          format: email

      - `SystemActor object`

        Automated background processing performed by Anthropic systems, acting
        without a user or customer credential.

        - `type: optional "system_actor"`

          default: system_actor

        - `service: optional string or null`

          Name of the automated process that performed the action, when known.

      - `AgentActor object`

        An agent acting under its own identity rather than a user's.

        - `type: optional "agent_actor"`

          default: agent_actor

        - `agent_id: string`

          The agent's ID, such as "cagt_01HX...".

      - `AdminAPIKeyActor object`

        - `type: optional "admin_api_key_actor"`

          default: admin_api_key_actor

        - `admin_api_key_id: string`

        - `ip_address: string`

        - `user_agent: string`

      - `ServiceAccountActor object`

        - `type: optional "service_account_actor"`

          default: service_account_actor

        - `ip_address: string`

        - `service_account_id: string`

        - `user_agent: string`

      - `ScimDirectorySyncActor object`

        - `type: optional "scim_directory_sync_actor"`

          default: scim_directory_sync_actor

        - `directory_id: string`

        - `workos_event_id: string`

        - `idp_connection_type: optional string or null`

      - `FederatedIdentityActor object`

        A federated external workload authenticated via a verified OIDC token.

        Carries the verified issuer, subject, and audience claims from the
        presented JWT.

        - `type: optional "federated_identity_actor"`

          default: federated_identity_actor

        - `issuer: string`

        - `subject: string`

        - `audience: optional array of string`

        - `ip_address: optional string or null`

        - `user_agent: optional string or null`

      - `FederatedActor object`

        An external identity asserted by a trusted provider — a cloud-provider
        gateway or a customer-registered federation issuer — acting without an
        Anthropic-provisioned account or service account.

        - `type: optional "federated_actor"`

          default: federated_actor

        - `provider: Aws or Azure or Gcp or Oidc`

          - `Aws object`

            Asserting party: the AWS account the organization is bound to.

            - `type: optional "aws"`

              default: aws

            - `account_id: string`

            - `signed_principal: string`

              The AWS-signed ARN of the IAM principal that requested the token.

          - `Azure object`

            Asserting party: the Azure subscription the organization is bound to.

            - `type: optional "azure"`

              default: azure

            - `subscription_id: string`

          - `Gcp object`

            Asserting party: the GCP project the organization is bound to.

            - `type: optional "gcp"`

              default: gcp

            - `project_number: string`

          - `Oidc object`

            Asserting party: a customer-registered OIDC federation issuer.

            - `type: optional "oidc"`

              default: oidc

            - `issuer: optional string or null`

              The federation issuer's URL. Null when the presented credential failed verification.

        - `ip_address: optional string or null`

        - `subject: optional string or null`

          The provider's verified identifier for the caller; its form depends on the provider.

        - `user_agent: optional string or null`

      - `AttestedDeviceActor object`

        An attested mobile device authenticated via Apple App Attest.

        - `type: optional "attested_device_actor"`

          default: attested_device_actor

        - `external_client_id: string`

        - `kid_hash: string`

        - `ip_address: optional string or null`

        - `user_agent: optional string or null`

    - `mcp_directory_server_id: string`

      Tagged ID of the MCP directory listing.

    - `id: optional string`

      Unique identifier for the activity, e.g. `activity_abcd1234`.

    - `created_at: optional string`

      When this activity occurred.

      format: date-time

    - `organization_id: optional string or null`

      ID of the organization this activity is associated with.

    - `organization_uuid: optional string or null`

      Organization UUID where the activity occurred. Null when the activity is not tied to an organization (for example, login and logout events or calls to the Compliance API).
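
    The `actor` variants carry different fields, so a report that shows who acted needs a per-type lookup. One possible sketch is below. The choice of identifying field per type, the `ACTOR_ID_FIELD` table, and the `actorLabel` helper are for illustration only.

    ```typescript
    // `type` is optional in the schema.
    interface ActorRecord {
      type?: string;
      [field: string]: unknown;
    }

    // Hypothetical mapping from actor type to the field chosen to identify it.
    // `anthropic_actor` is left out because its `email_address` is always null.
    const ACTOR_ID_FIELD: Record<string, string | undefined> = {
      api_actor: "api_key_id",
      user_actor: "user_id",
      unauthenticated_user_actor: "unauthenticated_email_address",
      system_actor: "service",
      agent_actor: "agent_id",
      admin_api_key_actor: "admin_api_key_id",
      service_account_actor: "service_account_id",
      scim_directory_sync_actor: "directory_id",
      federated_identity_actor: "subject",
      federated_actor: "subject",
      attested_device_actor: "external_client_id",
    };

    // Hypothetical helper: returns "type:identifier", or just the type when the
    // type is not in the table or the chosen field is null or missing.
    function actorLabel(actor: ActorRecord): string {
      const actorType = actor.type ?? "unknown";
      const field = ACTOR_ID_FIELD[actorType];
      const value = field === undefined ? undefined : actor[field];
      return typeof value === "string" ? `${actorType}:${value}` : actorType;
    }
    ```

    The result is a display label rather than a unique key: a federated `subject`, for example, should be read together with its issuer or provider.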

  - `McpDirectoryServerDeleted object`

    The organization deleted its MCP directory listing.

    - `type: optional "mcp_directory_server_deleted"`

      default: mcp_directory_server_deleted

    - `actor: APIActor or UserActor or UnauthenticatedUserActor or 9 more`

      - `APIActor object`

        - `type: optional "api_actor"`

          default: api_actor

        - `api_key_id: string`

        - `ip_address: string`

        - `user_agent: string`

      - `UserActor object`

        - `type: optional "user_actor"`

          default: user_actor

        - `email_address: string`

          format: email

        - `ip_address: string`

        - `user_agent: string`

        - `user_id: string`

      - `UnauthenticatedUserActor object`

        - `type: optional "unauthenticated_user_actor"`

          default: unauthenticated_user_actor

        - `ip_address: string`

        - `user_agent: string`

        - `unauthenticated_email_address: optional string or null`

          format: email

      - `AnthropicActor object`

        - `type: optional "anthropic_actor"`

          default: anthropic_actor

        - `email_address: optional string or null`

          format: email

      - `SystemActor object`

        Automated background processing performed by Anthropic systems, acting
        without a user or customer credential.

        - `type: optional "system_actor"`

          default: system_actor

        - `service: optional string or null`

          Name of the automated process that performed the action, when known.

      - `AgentActor object`

        An agent acting under its own identity rather than a user's.

        - `type: optional "agent_actor"`

          default: agent_actor

        - `agent_id: string`

          The agent's ID, such as "cagt_01HX...".

      - `AdminAPIKeyActor object`

        - `type: optional "admin_api_key_actor"`

          default: admin_api_key_actor

        - `admin_api_key_id: string`

        - `ip_address: string`

        - `user_agent: string`

      - `ServiceAccountActor object`

        - `type: optional "service_account_actor"`

          default: service_account_actor

        - `ip_address: string`

        - `service_account_id: string`

        - `user_agent: string`

      - `ScimDirectorySyncActor object`

        - `type: optional "scim_directory_sync_actor"`

          default: scim_directory_sync_actor

        - `directory_id: string`

        - `workos_event_id: string`

        - `idp_connection_type: optional string or null`

      - `FederatedIdentityActor object`

        A federated external workload authenticated via a verified OIDC token.

        Carries the verified issuer, subject, and audience claims from the
        presented JWT.

        - `type: optional "federated_identity_actor"`

          default: federated_identity_actor

        - `issuer: string`

        - `subject: string`

        - `audience: optional array of string`

        - `ip_address: optional string or null`

        - `user_agent: optional string or null`

      - `FederatedActor object`

        An external identity asserted by a trusted provider — a cloud-provider
        gateway or a customer-registered federation issuer — acting without an
        Anthropic-provisioned account or service account.

        - `type: optional "federated_actor"`

          default: federated_actor

        - `provider: Aws or Azure or Gcp or Oidc`

          - `Aws object`

            Asserting party: the AWS account the organization is bound to.

            - `type: optional "aws"`

              default: aws

            - `account_id: string`

            - `signed_principal: string`

              The AWS-signed ARN of the IAM principal that requested the token.

          - `Azure object`

            Asserting party: the Azure subscription the organization is bound to.

            - `type: optional "azure"`

              default: azure

            - `subscription_id: string`

          - `Gcp object`

            Asserting party: the GCP project the organization is bound to.

            - `type: optional "gcp"`

              default: gcp

            - `project_number: string`

          - `Oidc object`

            Asserting party: a customer-registered OIDC federation issuer.

            - `type: optional "oidc"`

              default: oidc

            - `issuer: optional string or null`

              The federation issuer's URL. Null when the presented credential failed verification.

        - `ip_address: optional string or null`

        - `subject: optional string or null`

          The provider's verified identifier for the caller; its form depends on the provider.

        - `user_agent: optional string or null`

      - `AttestedDeviceActor object`

        An attested mobile device authenticated via Apple App Attest.

        - `type: optional "attested_device_actor"`

          default: attested_device_actor

        - `external_client_id: string`

        - `kid_hash: string`

        - `ip_address: optional string or null`

        - `user_agent: optional string or null`

    - `mcp_directory_server_id: string`

      Tagged ID of the MCP directory listing.

    - `id: optional string`

      Unique identifier for the activity, e.g. `activity_abcd1234`.

    - `created_at: optional string`

      When this activity occurred.

      format: date-time

    - `organization_id: optional string or null`

      ID of the organization this activity is associated with.

    - `organization_uuid: optional string or null`

      Organization UUID where the activity occurred. Null when the activity is not tied to an organization (for example, login and logout events or calls to the Compliance API).
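
    To fetch only listing creations and deletions, a client can pass these `type` values to the `activity_types[]` query parameter. The sketch below builds the request path only. It assumes the array is encoded by repeating the parameter once per value, and `activitiesPath` is a hypothetical helper.

    ```typescript
    // Hypothetical helper: builds the request path for a set of activity types.
    // Assumption: array parameters are sent as one repeated key per value.
    function activitiesPath(activityTypes: string[]): string {
      const base = "/v1/compliance/activities";
      if (activityTypes.length === 0) return base;
      const key = encodeURIComponent("activity_types[]");
      const pairs = activityTypes.map((t) => `${key}=${encodeURIComponent(t)}`);
      return `${base}?${pairs.join("&")}`;
    }

    // Path that selects only listing creations and deletions.
    const listingPath = activitiesPath([
      "mcp_directory_server_created",
      "mcp_directory_server_deleted",
    ]);
    ```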

  - `McpDirectoryServerPublished object`

    The organization published its approved MCP directory listing.

    - `type: optional "mcp_directory_server_published"`

      default: mcp_directory_server_published

    - `actor: APIActor or UserActor or UnauthenticatedUserActor or 9 more`

      - `APIActor object`

        - `type: optional "api_actor"`

          default: api_actor

        - `api_key_id: string`

        - `ip_address: string`

        - `user_agent: string`

      - `UserActor object`

        - `type: optional "user_actor"`

          default: user_actor

        - `email_address: string`

          format: email

        - `ip_address: string`

        - `user_agent: string`

        - `user_id: string`

      - `UnauthenticatedUserActor object`

        - `type: optional "unauthenticated_user_actor"`

          default: unauthenticated_user_actor

        - `ip_address: string`

        - `user_agent: string`

        - `unauthenticated_email_address: optional string or null`

          format: email

      - `AnthropicActor object`

        - `type: optional "anthropic_actor"`

          default: anthropic_actor

        - `email_address: optional string or null`

          format: email

      - `SystemActor object`

        Automated background processing performed by Anthropic systems, acting
        without a user or customer credential.

        - `type: optional "system_actor"`

          default: system_actor

        - `service: optional string or null`

          Name of the automated process that performed the action, when known.

      - `AgentActor object`

        An agent acting under its own identity rather than a user's.

        - `type: optional "agent_actor"`

          default: agent_actor

        - `agent_id: string`

          The agent's ID, such as "cagt_01HX...".

      - `AdminAPIKeyActor object`

        - `type: optional "admin_api_key_actor"`

          default: admin_api_key_actor

        - `admin_api_key_id: string`

        - `ip_address: string`

        - `user_agent: string`

      - `ServiceAccountActor object`

        - `type: optional "service_account_actor"`

          default: service_account_actor

        - `ip_address: string`

        - `service_account_id: string`

        - `user_agent: string`

      - `ScimDirectorySyncActor object`

        - `type: optional "scim_directory_sync_actor"`

          default: scim_directory_sync_actor

        - `directory_id: string`

        - `workos_event_id: string`

        - `idp_connection_type: optional string or null`

      - `FederatedIdentityActor object`

        A federated external workload authenticated via a verified OIDC token.

        Carries the verified issuer, subject, and audience claims from the
        presented JWT.

        - `type: optional "federated_identity_actor"`

          default: federated_identity_actor

        - `issuer: string`

        - `subject: string`

        - `audience: optional array of string`

        - `ip_address: optional string or null`

        - `user_agent: optional string or null`

      - `FederatedActor object`

        An external identity asserted by a trusted provider — a cloud-provider
        gateway or a customer-registered federation issuer — acting without an
        Anthropic-provisioned account or service account.

        - `type: optional "federated_actor"`

          default: federated_actor

        - `provider: Aws or Azure or Gcp or Oidc`

          - `Aws object`

            Asserting party: the AWS account the organization is bound to.

            - `type: optional "aws"`

              default: aws

            - `account_id: string`

            - `signed_principal: string`

              The AWS-signed ARN of the IAM principal that requested the token.

          - `Azure object`

            Asserting party: the Azure subscription the organization is bound to.

            - `type: optional "azure"`

              default: azure

            - `subscription_id: string`

          - `Gcp object`

            Asserting party: the GCP project the organization is bound to.

            - `type: optional "gcp"`

              default: gcp

            - `project_number: string`

          - `Oidc object`

            Asserting party: a customer-registered OIDC federation issuer.

            - `type: optional "oidc"`

              default: oidc

            - `issuer: optional string or null`

              The federation issuer's URL. Null when the presented credential failed verification.

        - `ip_address: optional string or null`

        - `subject: optional string or null`

          The provider's verified identifier for the caller; its form depends on the provider.

        - `user_agent: optional string or null`

      - `AttestedDeviceActor object`

        An attested mobile device authenticated via Apple App Attest.

        - `type: optional "attested_device_actor"`

          default: attested_device_actor

        - `external_client_id: string`

        - `kid_hash: string`

        - `ip_address: optional string or null`

        - `user_agent: optional string or null`

    - `mcp_directory_server_id: string`

      Tagged ID of the MCP directory listing.

    - `mcp_directory_server_name: string`

      Display name of the MCP directory listing.

    - `id: optional string`

      Unique identifier for the activity, e.g. `activity_abcd1234`.

    - `created_at: optional string`

      When this activity occurred.

      format: date-time

    - `organization_id: optional string or null`

      ID of the organization this activity is associated with.

    - `organization_uuid: optional string or null`

      Organization UUID where the activity occurred. Null when the activity is not tied to an organization (for example, login and logout events or calls to the Compliance API).
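
    The published activity carries `mcp_directory_server_name`, while the created and deleted activities carry only the ID. A client that wants readable names could collect them from publish activities, as in this sketch. The `latestListingNames` helper is hypothetical.

    ```typescript
    interface ListingActivity {
      type?: string;
      mcp_directory_server_id: string;
      mcp_directory_server_name?: string;
      created_at?: string; // date-time string
    }

    // Hypothetical helper: maps each listing ID to the name in its latest publish activity.
    function latestListingNames(activities: ListingActivity[]): Record<string, string> {
      const names: Record<string, string> = {};
      const seenAt: Record<string, number> = {};
      for (const activity of activities) {
        const displayName = activity.mcp_directory_server_name;
        if (activity.type !== "mcp_directory_server_published" || displayName === undefined) {
          continue;
        }
        // `created_at` is optional, so this helper treats an activity without it as the oldest.
        const at = activity.created_at ? Date.parse(activity.created_at) : -Infinity;
        const id = activity.mcp_directory_server_id;
        if (!(id in names) || at > seenAt[id]) {
          names[id] = displayName;
          seenAt[id] = at;
        }
      }
      return names;
    }
    ```

    A listing with no publish activity in the input has no entry in the result, so callers should fall back to showing the ID.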

  - `McpDirectoryServerUpdated object`

    The organization changed its MCP directory listing.

    - `type: optional "mcp_directory_server_updated"`

      default: mcp_directory_server_updated

    - `action: "credential_cleared" or "credential_rotated" or "credential_set" or 4 more`

      What changed. Values may be added over time.

      - `"credential_cleared"`

        A stored credential was removed. When it isn't known what was stored before, this can also mean a removal of something that wasn't there.

      - `"credential_rotated"`

        A stored credential was replaced. When it isn't known what was stored before, this can also mean a credential stored for the first time.

      - `"credential_set"`

        A sign-in credential was stored for the listing. When it isn't known what was stored before, this can also mean a client ID that was already there.

      - `"edited"`

        The listing, or the information kept for its review, was saved. Most edits to a published listing then wait for review.

      - `"pending_edit_discarded"`

        An edit that was not yet published was discarded.

      - `"submitted"`

        A draft listing was sent for review.

      - `"unspecified"`

    - `actor: APIActor or UserActor or UnauthenticatedUserActor or 9 more`

      - `APIActor object`

        - `type: optional "api_actor"`

          default: api_actor

        - `api_key_id: string`

        - `ip_address: string`

        - `user_agent: string`

      - `UserActor object`

        - `type: optional "user_actor"`

          default: user_actor

        - `email_address: string`

          format: email

        - `ip_address: string`

        - `user_agent: string`

        - `user_id: string`

      - `UnauthenticatedUserActor object`

        - `type: optional "unauthenticated_user_actor"`

          default: unauthenticated_user_actor

        - `ip_address: string`

        - `user_agent: string`

        - `unauthenticated_email_address: optional string or null`

          format: email

      - `AnthropicActor object`

        - `type: optional "anthropic_actor"`

          default: anthropic_actor

        - `email_address: optional string or null`

          format: email

      - `SystemActor object`

        Automated background processing performed by Anthropic systems, acting
        without a user or customer credential.

        - `type: optional "system_actor"`

          default: system_actor

        - `service: optional string or null`

          Name of the automated process that performed the action, when known.

      - `AgentActor object`

        An agent acting under its own identity rather than a user's.

        - `type: optional "agent_actor"`

          default: agent_actor

        - `agent_id: string`

          The agent's ID, such as "cagt_01HX...".

      - `AdminAPIKeyActor object`

        - `type: optional "admin_api_key_actor"`

          default: admin_api_key_actor

        - `admin_api_key_id: string`

        - `ip_address: string`

        - `user_agent: string`

      - `ServiceAccountActor object`

        - `type: optional "service_account_actor"`

          default: service_account_actor

        - `ip_address: string`

        - `service_account_id: string`

        - `user_agent: string`

      - `ScimDirectorySyncActor object`

        - `type: optional "scim_directory_sync_actor"`

          default: scim_directory_sync_actor

        - `directory_id: string`

        - `workos_event_id: string`

        - `idp_connection_type: optional string or null`

      - `FederatedIdentityActor object`

        A federated external workload authenticated via a verified OIDC token.

        Carries the verified issuer, subject, and audience claims from the
        presented JWT.

        - `type: optional "federated_identity_actor"`

          default: federated_identity_actor

        - `issuer: string`

        - `subject: string`

        - `audience: optional array of string`

        - `ip_address: optional string or null`

        - `user_agent: optional string or null`

      - `FederatedActor object`

        An external identity asserted by a trusted provider — a cloud-provider
        gateway or a customer-registered federation issuer — acting without an
        Anthropic-provisioned account or service account.

        - `type: optional "federated_actor"`

          default: federated_actor

        - `provider: Aws or Azure or Gcp or Oidc`

          - `Aws object`

            Asserting party: the AWS account the organization is bound to.

            - `type: optional "aws"`

              default: aws

            - `account_id: string`

            - `signed_principal: string`

              The AWS-signed ARN of the IAM principal that requested the token.

          - `Azure object`

            Asserting party: the Azure subscription the organization is bound to.

            - `type: optional "azure"`

              default: azure

            - `subscription_id: string`

          - `Gcp object`

            Asserting party: the GCP project the organization is bound to.

            - `type: optional "gcp"`

              default: gcp

            - `project_number: string`

          - `Oidc object`

            Asserting party: a customer-registered OIDC federation issuer.

            - `type: optional "oidc"`

              default: oidc

            - `issuer: optional string or null`

              The federation issuer's URL. Null when the presented credential failed verification.

        - `ip_address: optional string or null`

        - `subject: optional string or null`

          The provider's verified identifier for the caller; its form depends on the provider.

        - `user_agent: optional string or null`

      - `AttestedDeviceActor object`

        An attested mobile device authenticated via Apple App Attest.

        - `type: optional "attested_device_actor"`

          default: attested_device_actor

        - `external_client_id: string`

        - `kid_hash: string`

        - `ip_address: optional string or null`

        - `user_agent: optional string or null`

    - `mcp_directory_server_id: string`

      Tagged ID of the MCP directory listing.

    - `id: optional string`

      Unique identifier for the activity, e.g. `activity_abcd1234`.

    - `created_at: optional string`

      When this activity occurred.

      format: date-time

    - `credential_types: optional array of "client_id" or "client_secret" or "header" or "unspecified"`

      For a credential action, the kinds of credential that changed. Values, client IDs and header names aren't recorded.

      - `"client_id"`

      - `"client_secret"`

      - `"header"`

      - `"unspecified"`

    - `organization_id: optional string or null`

      ID of the organization this activity is associated with.

    - `organization_uuid: optional string or null`

      Organization UUID where the activity occurred. Null when the activity is not tied to an organization (for example, login and logout events or calls to the Compliance API).
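
    Because new `action` values may be added over time, a client should tolerate values it does not recognize. A minimal sketch of summarizing an update follows; the `summarizeUpdate` helper and its wording are hypothetical.

    ```typescript
    interface ListingUpdate {
      // Typed as a plain string because new values may be added over time.
      action: string;
      credential_types?: string[];
    }

    // Hypothetical helper: returns a one-line summary of a listing update.
    function summarizeUpdate(update: ListingUpdate): string {
      switch (update.action) {
        case "credential_set":
        case "credential_rotated":
        case "credential_cleared": {
          // Only the kinds of credential are recorded, never their values.
          const kinds = (update.credential_types || []).join(", ") || "unknown kind";
          return `${update.action} (${kinds})`;
        }
        case "edited":
          return "listing saved";
        case "submitted":
          return "draft sent for review";
        case "pending_edit_discarded":
          return "unpublished edit discarded";
        default:
          // Covers "unspecified" and any value this client does not know yet.
          return `other change: ${update.action}`;
      }
    }
    ```

    The three credential actions share one branch because they don't reliably reveal the prior state: `credential_rotated`, for instance, can also mean a credential stored for the first time.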

  - `McpServerCreated object`

    An MCP server was added to the organization.

    - `type: optional "mcp_server_created"`

      default: mcp_server_created

    - `actor: APIActor or UserActor or UnauthenticatedUserActor or 9 more`

      - `APIActor object`

        - `type: optional "api_actor"`

          default: api_actor

        - `api_key_id: string`

        - `ip_address: string`

        - `user_agent: string`

      - `UserActor object`

        - `type: optional "user_actor"`

          default: user_actor

        - `email_address: string`

          format: email

        - `ip_address: string`

        - `user_agent: string`

        - `user_id: string`

      - `UnauthenticatedUserActor object`

        - `type: optional "unauthenticated_user_actor"`

          default: unauthenticated_user_actor

        - `ip_address: string`

        - `user_agent: string`

        - `unauthenticated_email_address: optional string or null`

          format: email

      - `AnthropicActor object`

        - `type: optional "anthropic_actor"`

          default: anthropic_actor

        - `email_address: optional string or null`

          format: email

      - `SystemActor object`

        Automated background processing performed by Anthropic systems, acting
        without a user or customer credential.

        - `type: optional "system_actor"`

          default: system_actor

        - `service: optional string or null`

          Name of the automated process that performed the action, when known.

      - `AgentActor object`

        An agent acting under its own identity rather than a user's.

        - `type: optional "agent_actor"`

          default: agent_actor

        - `agent_id: string`

          The agent's ID, such as "cagt_01HX...".

      - `AdminAPIKeyActor object`

        - `type: optional "admin_api_key_actor"`

          default: admin_api_key_actor

        - `admin_api_key_id: string`

        - `ip_address: string`

        - `user_agent: string`

      - `ServiceAccountActor object`

        - `type: optional "service_account_actor"`

          default: service_account_actor

        - `ip_address: string`

        - `service_account_id: string`

        - `user_agent: string`

      - `ScimDirectorySyncActor object`

        - `type: optional "scim_directory_sync_actor"`

          default: scim_directory_sync_actor

        - `directory_id: string`

        - `workos_event_id: string`

        - `idp_connection_type: optional string or null`

      - `FederatedIdentityActor object`

        A federated external workload authenticated via a verified OIDC token.

        Carries the verified issuer, subject, and audience claims from the
        presented JWT.

        - `type: optional "federated_identity_actor"`

          default: federated_identity_actor

        - `issuer: string`

        - `subject: string`

        - `audience: optional array of string`

        - `ip_address: optional string or null`

        - `user_agent: optional string or null`

      - `FederatedActor object`

        An external identity asserted by a trusted provider — a cloud-provider
        gateway or a customer-registered federation issuer — acting without an
        Anthropic-provisioned account or service account.

        - `type: optional "federated_actor"`

          default: federated_actor

        - `provider: Aws or Azure or Gcp or Oidc`

          - `Aws object`

            Asserting party: the AWS account the organization is bound to.

            - `type: optional "aws"`

              default: aws

            - `account_id: string`

            - `signed_principal: string`

              The AWS-signed ARN of the IAM principal that requested the token.

          - `Azure object`

            Asserting party: the Azure subscription the organization is bound to.

            - `type: optional "azure"`

              default: azure

            - `subscription_id: string`

          - `Gcp object`

            Asserting party: the GCP project the organization is bound to.

            - `type: optional "gcp"`

              default: gcp

            - `project_number: string`

          - `Oidc object`

            Asserting party: a customer-registered OIDC federation issuer.

            - `type: optional "oidc"`

              default: oidc

            - `issuer: optional string or null`

              The federation issuer's URL. Null when the presented credential failed verification.

        - `ip_address: optional string or null`

        - `subject: optional string or null`

          The provider's verified identifier for the caller; its form depends on the provider.

        - `user_agent: optional string or null`

      - `AttestedDeviceActor object`

        An attested mobile device authenticated via Apple App Attest.

        - `type: optional "attested_device_actor"`

          default: attested_device_actor

        - `external_client_id: string`

        - `kid_hash: string`

        - `ip_address: optional string or null`

        - `user_agent: optional string or null`

    - `mcp_server_id: string`

      Tagged ID of the MCP server.

    - `mcp_server_name: string`

      Display name of the MCP server.

    - `id: optional string`

      Unique identifier for the activity, e.g. `activity_abcd1234`.

    - `attestations: optional array of object`

      Legal attestations given with this change, such as `safe_for_phi`. Empty when the request carried none.

      - `type: string`

        Attestation type, such as `safe_for_phi` (acceptance of the HIPAA notice shown for the change).

      - `content_hash: string`

        Digest that identifies the version of the legal text that was accepted. The value is reported by the actor's client and is not verified against a known document.

    - `auth_method_type: optional "no_auth" or "oauth" or "static_headers" or "unspecified" or null`

      How the connector authenticates, when the request declared it. Absent otherwise.

      - `"no_auth"`

      - `"oauth"`

      - `"static_headers"`

      - `"unspecified"`

    - `created_at: optional string`

      When this activity occurred.

      format: date-time

    - `header_count: optional number or null`

      How many request headers the request declared, when it declared an auth method or no auth. Absent otherwise.

    - `organization_id: optional string or null`

      ID of the organization this activity is associated with.

    - `organization_uuid: optional string or null`

      Organization UUID where the activity occurred. Null when the activity is not tied to an organization (for example, login and logout events or calls to the Compliance API).
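
    Several of these fields can be absent or null, so a consumer needs to handle both cases. A minimal sketch, assuming the activity has already been parsed from JSON; `ConnectorAuthFields`, `describeAuth`, and `attestationHashes` are hypothetical names, not part of the API.

    ```typescript
    // Hypothetical subset of the activity: only the fields these helpers read.
    interface ConnectorAuthFields {
      attestations?: { type: string; content_hash: string }[];
      auth_method_type?: "no_auth" | "oauth" | "static_headers" | "unspecified" | null;
      header_count?: number | null;
    }

    // Hypothetical helper: one-line summary of the declared auth method.
    function describeAuth(activity: ConnectorAuthFields): string {
      // `== null` matches both an absent field and an explicit null.
      if (activity.auth_method_type == null) {
        return "auth method not declared";
      }
      if (activity.header_count == null) {
        return activity.auth_method_type;
      }
      return `${activity.auth_method_type} (headers: ${activity.header_count})`;
    }

    // Hypothetical helper: digests reported for one attestation type.
    // These are client-reported values, not verified against a known document.
    function attestationHashes(activity: ConnectorAuthFields, type: string): string[] {
      return (activity.attestations ?? [])
        .filter((attestation) => attestation.type === type)
        .map((attestation) => attestation.content_hash);
    }
    ```

    The null check on `header_count` keeps a declared count of `0` distinct from a missing count.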

  - `McpServerDeleted object`

    An MCP server was removed from the organization.

    - `type: optional "mcp_server_deleted"`

      default: mcp_server_deleted

    - `actor: APIActor or UserActor or UnauthenticatedUserActor or 9 more`

      - `APIActor object`

        - `type: optional "api_actor"`

          default: api_actor

        - `api_key_id: string`

        - `ip_address: string`

        - `user_agent: string`

      - `UserActor object`

        - `type: optional "user_actor"`

          default: user_actor

        - `email_address: string`

          format: email

        - `ip_address: string`

        - `user_agent: string`

        - `user_id: string`

      - `UnauthenticatedUserActor object`

        - `type: optional "unauthenticated_user_actor"`

          default: unauthenticated_user_actor

        - `ip_address: string`

        - `user_agent: string`

        - `unauthenticated_email_address: optional string or null`

          format: email

      - `AnthropicActor object`

        - `type: optional "anthropic_actor"`

          default: anthropic_actor

        - `email_address: optional string or null`

          format: email

      - `SystemActor object`

        Automated background processing performed by Anthropic systems, acting
        without a user or customer credential.

        - `type: optional "system_actor"`

          default: system_actor

        - `service: optional string or null`

          Name of the automated process that performed the action, when known.

      - `AgentActor object`

        An agent acting under its own identity rather than a user's.

        - `type: optional "agent_actor"`

          default: agent_actor

        - `agent_id: string`

          The agent's ID, such as "cagt_01HX...".

      - `AdminAPIKeyActor object`

        - `type: optional "admin_api_key_actor"`

          default: admin_api_key_actor

        - `admin_api_key_id: string`

        - `ip_address: string`

        - `user_agent: string`

      - `ServiceAccountActor object`

        - `type: optional "service_account_actor"`

          default: service_account_actor

        - `ip_address: string`

        - `service_account_id: string`

        - `user_agent: string`

      - `ScimDirectorySyncActor object`

        - `type: optional "scim_directory_sync_actor"`

          default: scim_directory_sync_actor

        - `directory_id: string`

        - `workos_event_id: string`

        - `idp_connection_type: optional string or null`

      - `FederatedIdentityActor object`

        A federated external workload authenticated via a verified OIDC token.

        Carries the verified issuer, subject, and audience claims from the
        presented JWT.

        - `type: optional "federated_identity_actor"`

          default: federated_identity_actor

        - `issuer: string`

        - `subject: string`

        - `audience: optional array of string`

        - `ip_address: optional string or null`

        - `user_agent: optional string or null`

      - `FederatedActor object`

        An external identity asserted by a trusted provider (a cloud-provider
        gateway or a customer-registered federation issuer), acting without an
        Anthropic-provisioned account or service account.

        - `type: optional "federated_actor"`

          default: federated_actor

        - `provider: Aws or Azure or Gcp or Oidc`

          - `Aws object`

            Asserting party: the AWS account the organization is bound to.

            - `type: optional "aws"`

              default: aws

            - `account_id: string`

            - `signed_principal: string`

              The AWS-signed ARN of the IAM principal that requested the token.

          - `Azure object`

            Asserting party: the Azure subscription the organization is bound to.

            - `type: optional "azure"`

              default: azure

            - `subscription_id: string`

          - `Gcp object`

            Asserting party: the GCP project the organization is bound to.

            - `type: optional "gcp"`

              default: gcp

            - `project_number: string`

          - `Oidc object`

            Asserting party: a customer-registered OIDC federation issuer.

            - `type: optional "oidc"`

              default: oidc

            - `issuer: optional string or null`

              The federation issuer's URL. Null when the presented credential failed verification.

        - `ip_address: optional string or null`

        - `subject: optional string or null`

          The provider's verified identifier for the caller; its form depends on the provider.

        - `user_agent: optional string or null`

      - `AttestedDeviceActor object`

        An attested mobile device authenticated via Apple App Attest.

        - `type: optional "attested_device_actor"`

          default: attested_device_actor

        - `external_client_id: string`

        - `kid_hash: string`

        - `ip_address: optional string or null`

        - `user_agent: optional string or null`

    - `mcp_server_id: string`

      Tagged ID of the MCP server.

    - `mcp_server_name: string`

      Display name of the MCP server.

    - `id: optional string`

      Unique identifier for the activity, e.g. 'activity_abcd1234'.

    - `created_at: optional string`

      When this activity occurred.

      format: date-time

    - `organization_id: optional string or null`

      ID of the organization this activity is associated with.

    - `organization_uuid: optional string or null`

      Organization UUID where the activity occurred. Null when the activity is not tied to an organization (for example, login and logout events or calls to the Compliance API).
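
    The `actor` variants identify the caller through different fields, so reporting who removed a server means branching on `type`. A minimal sketch of one way to do that; `Actor`, `ID_FIELD`, and `actorLabel` are hypothetical names, and the identifying field per variant is this example's own pick from the fields listed above.

    ```typescript
    // Hypothetical loose shape covering every actor variant.
    type Actor = { type?: string; [field: string]: unknown };

    // The field this example uses as the label for each actor type.
    // anthropic_actor is left out because its email_address is always null.
    const ID_FIELD: Record<string, string> = {
      api_actor: "api_key_id",
      user_actor: "email_address",
      unauthenticated_user_actor: "unauthenticated_email_address",
      system_actor: "service",
      agent_actor: "agent_id",
      admin_api_key_actor: "admin_api_key_id",
      service_account_actor: "service_account_id",
      scim_directory_sync_actor: "directory_id",
      federated_identity_actor: "subject",
      federated_actor: "subject",
      attested_device_actor: "external_client_id",
    };

    // Hypothetical helper: returns "type:identifier", or just the type when
    // the identifying field is absent, null, or the type is not in the table.
    function actorLabel(actor: Actor): string {
      const kind = actor.type ?? "unknown_actor";
      const field: string | undefined = ID_FIELD[kind];
      const value = field === undefined ? undefined : actor[field];
      return typeof value === "string" ? `${kind}:${value}` : kind;
    }
    ```

    The fallback matters because `type` is optional and some identifying fields, such as `service` on a `SystemActor` and `subject` on a `FederatedActor`, can be null.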

  - `McpServerManagedAuthIssuerRegistered object`

    An administrator asked an MCP server's authorization server to trust an identity issuer for the organization's enterprise managed authorization (auto-connect). The event is recorded whether the server accepted the request, refused it, or gave no clear answer. Most attempts that ended before Claude tried to send the request are not recorded (for example, when the administrator declined at the authorization server's sign-in page). In rare cases, an attempt that got further may also go unrecorded.

    - `type: optional "mcp_server_managed_auth_issuer_registered"`

      default: mcp_server_managed_auth_issuer_registered

    - `actor: APIActor or UserActor or UnauthenticatedUserActor or 9 more`

      - `APIActor object`

        - `type: optional "api_actor"`

          default: api_actor

        - `api_key_id: string`

        - `ip_address: string`

        - `user_agent: string`

      - `UserActor object`

        - `type: optional "user_actor"`

          default: user_actor

        - `email_address: string`

          format: email

        - `ip_address: string`

        - `user_agent: string`

        - `user_id: string`

      - `UnauthenticatedUserActor object`

        - `type: optional "unauthenticated_user_actor"`

          default: unauthenticated_user_actor

        - `ip_address: string`

        - `user_agent: string`

        - `unauthenticated_email_address: optional string or null`

          format: email

      - `AnthropicActor object`

        - `type: optional "anthropic_actor"`

          default: anthropic_actor

        - `email_address: optional string or null`

          format: email

      - `SystemActor object`

        Automated background processing performed by Anthropic systems, acting
        without a user or customer credential.

        - `type: optional "system_actor"`

          default: system_actor

        - `service: optional string or null`

          Name of the automated process that performed the action, when known.

      - `AgentActor object`

        An agent acting under its own identity rather than a user's.

        - `type: optional "agent_actor"`

          default: agent_actor

        - `agent_id: string`

          The agent's ID, such as "cagt_01HX...".

      - `AdminAPIKeyActor object`

        - `type: optional "admin_api_key_actor"`

          default: admin_api_key_actor

        - `admin_api_key_id: string`

        - `ip_address: string`

        - `user_agent: string`

      - `ServiceAccountActor object`

        - `type: optional "service_account_actor"`

          default: service_account_actor

        - `ip_address: string`

        - `service_account_id: string`

        - `user_agent: string`

      - `ScimDirectorySyncActor object`

        - `type: optional "scim_directory_sync_actor"`

          default: scim_directory_sync_actor

        - `directory_id: string`

        - `workos_event_id: string`

        - `idp_connection_type: optional string or null`

      - `FederatedIdentityActor object`

        A federated external workload authenticated via a verified OIDC token.

        Carries the verified issuer, subject, and audience claims from the
        presented JWT.

        - `type: optional "federated_identity_actor"`

          default: federated_identity_actor

        - `issuer: string`

        - `subject: string`

        - `audience: optional array of string`

        - `ip_address: optional string or null`

        - `user_agent: optional string or null`

      - `FederatedActor object`

        An external identity asserted by a trusted provider (a cloud-provider
        gateway or a customer-registered federation issuer), acting without an
        Anthropic-provisioned account or service account.

        - `type: optional "federated_actor"`

          default: federated_actor

        - `provider: Aws or Azure or Gcp or Oidc`

          - `Aws object`

            Asserting party: the AWS account the organization is bound to.

            - `type: optional "aws"`

              default: aws

            - `account_id: string`

            - `signed_principal: string`

              The AWS-signed ARN of the IAM principal that requested the token.

          - `Azure object`

            Asserting party: the Azure subscription the organization is bound to.

            - `type: optional "azure"`

              default: azure

            - `subscription_id: string`

          - `Gcp object`

            Asserting party: the GCP project the organization is bound to.

            - `type: optional "gcp"`

              default: gcp

            - `project_number: string`

          - `Oidc object`

            Asserting party: a customer-registered OIDC federation issuer.

            - `type: optional "oidc"`

              default: oidc

            - `issuer: optional string or null`

              The federation issuer's URL. Null when the presented credential failed verification.

        - `ip_address: optional string or null`

        - `subject: optional string or null`

          The provider's verified identifier for the caller; its form depends on the provider.

        - `user_agent: optional string or null`

      - `AttestedDeviceActor object`

        An attested mobile device authenticated via Apple App Attest.

        - `type: optional "attested_device_actor"`

          default: attested_device_actor

        - `external_client_id: string`

        - `kid_hash: string`

        - `ip_address: optional string or null`

        - `user_agent: optional string or null`

    - `managed_auth_mode: string`

      The managed-authorization mode of the request: "claude" (Claude-issued auth, where Claude issues the identity assertions) or "sso" (IdP-managed auth, where the organization's identity provider issues them).

    - `mcp_server_id: string`

      Tagged ID of the MCP server, for example "mcpsrv_01Ab...".

    - `outcome: "refused" or "success" or "unconfirmed" or "unspecified"`

      How the request ended.

      - `"refused"`

        The authorization server answered with a refusal.

      - `"success"`

        The authorization server accepted the issuer.

      - `"unconfirmed"`

        No clear answer came back, so the issuer may or may not be trusted. To find out, ask the connected service behind the MCP server.

      - `"unspecified"`

        Never emitted.

    - `result_code: string`

      A more specific code for how the request ended. Values may be added over time; treat an unrecognized value according to outcome.

      With outcome "success":

      - `"success"`

      With outcome "refused":

      - `"access_denied"`

        Error code returned by the authorization server: it refused the request as not permitted.

      - `"issuer_in_use"`

        Error code returned by the authorization server: it reported that the issuer is already registered.

      - `"authorization_server_rejected"`

        Any other refusal.

      With outcome "unconfirmed":

      - `"authorization_server_unavailable"`

        The authorization server could not be reached, did not answer in time, answered with a server error, or sent an answer too long to read.

      - `"authorization_server_redirected"`

        The authorization server answered with a redirect, which is not followed.

      - `"authorization_server_invalid_response"`

        The authorization server's answer could not be understood.

      - `"internal_error"`

        An error occurred at Anthropic, so it is not known whether the request was sent.

    - `id: optional string`

      Unique identifier for the activity, e.g. 'activity_abcd1234'.

    - `correlation_id: optional string or null`

      An opaque identifier customers can quote when contacting Anthropic support about this request.

    - `created_at: optional string`

      When this activity occurred.

      format: date-time

    - `identity_assertion_issuer: optional string or null`

      The issuer the authorization server was asked to trust: Claude's issuer for the organization in "claude" mode, or the issuer of the organization's identity provider in "sso" mode. Always present when outcome is "success"; otherwise present only when the request may have reached the authorization server.

    - `mcp_server_name: optional string or null`

      The MCP server's display name at the time of the request, when available.

    - `organization_id: optional string or null`

      ID of the organization this activity is associated with.

    - `organization_uuid: optional string or null`

      Organization UUID where the activity occurred. Null when the activity is not tied to an organization (for example, login and logout events or calls to the Compliance API).
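
    Because `result_code` values may be added over time, one approach is to branch on `outcome` first and use `result_code` only to refine the result. A minimal sketch; `IssuerRegistered`, `NextStep`, and `nextStep` are hypothetical names, and the follow-up actions are assumptions for illustration.

    ```typescript
    // Hypothetical subset of the activity.
    interface IssuerRegistered {
      outcome: "refused" | "success" | "unconfirmed" | "unspecified";
      result_code: string;
    }

    // Assumed follow-up actions; not defined by the API.
    type NextStep =
      | "none"
      | "check_existing_registration"
      | "review_refusal"
      | "ask_connected_service";

    function nextStep(activity: IssuerRegistered): NextStep {
      switch (activity.outcome) {
        case "success":
          return "none";
        case "refused":
          // Every code other than "issuer_in_use", including unrecognized
          // ones, is handled as a plain refusal.
          return activity.result_code === "issuer_in_use"
            ? "check_existing_registration"
            : "review_refusal";
        default:
          // "unconfirmed" (and the never-emitted "unspecified"): the issuer
          // may or may not be trusted.
          return "ask_connected_service";
      }
    }
    ```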

  - `McpServerManagedAuthTokenExchanged object`

    A user attempted to obtain an access token for an MCP server via enterprise managed authorization (auto-connect). This event reports the outcomes of attempted token exchanges. Repeated failures with the same cause may be reported only once until the cause changes. Requests refused before a token exchange is attempted are not reported, except for the "connector_scope_not_granted" and "identity_assertion_refused" failures described under error_type.

    - `type: optional "mcp_server_managed_auth_token_exchanged"`

      default: mcp_server_managed_auth_token_exchanged

    - `actor: APIActor or UserActor or UnauthenticatedUserActor or 9 more`

      - `APIActor object`

        - `type: optional "api_actor"`

          default: api_actor

        - `api_key_id: string`

        - `ip_address: string`

        - `user_agent: string`

      - `UserActor object`

        - `type: optional "user_actor"`

          default: user_actor

        - `email_address: string`

          format: email

        - `ip_address: string`

        - `user_agent: string`

        - `user_id: string`

      - `UnauthenticatedUserActor object`

        - `type: optional "unauthenticated_user_actor"`

          default: unauthenticated_user_actor

        - `ip_address: string`

        - `user_agent: string`

        - `unauthenticated_email_address: optional string or null`

          format: email

      - `AnthropicActor object`

        - `type: optional "anthropic_actor"`

          default: anthropic_actor

        - `email_address: optional string or null`

          format: email

      - `SystemActor object`

        Automated background processing performed by Anthropic systems, acting
        without a user or customer credential.

        - `type: optional "system_actor"`

          default: system_actor

        - `service: optional string or null`

          Name of the automated process that performed the action, when known.

      - `AgentActor object`

        An agent acting under its own identity rather than a user's.

        - `type: optional "agent_actor"`

          default: agent_actor

        - `agent_id: string`

          The agent's ID, such as "cagt_01HX...".

      - `AdminAPIKeyActor object`

        - `type: optional "admin_api_key_actor"`

          default: admin_api_key_actor

        - `admin_api_key_id: string`

        - `ip_address: string`

        - `user_agent: string`

      - `ServiceAccountActor object`

        - `type: optional "service_account_actor"`

          default: service_account_actor

        - `ip_address: string`

        - `service_account_id: string`

        - `user_agent: string`

      - `ScimDirectorySyncActor object`

        - `type: optional "scim_directory_sync_actor"`

          default: scim_directory_sync_actor

        - `directory_id: string`

        - `workos_event_id: string`

        - `idp_connection_type: optional string or null`

      - `FederatedIdentityActor object`

        A federated external workload authenticated via a verified OIDC token.

        Carries the verified issuer, subject, and audience claims from the
        presented JWT.

        - `type: optional "federated_identity_actor"`

          default: federated_identity_actor

        - `issuer: string`

        - `subject: string`

        - `audience: optional array of string`

        - `ip_address: optional string or null`

        - `user_agent: optional string or null`

      - `FederatedActor object`

        An external identity asserted by a trusted provider (a cloud-provider
        gateway or a customer-registered federation issuer), acting without an
        Anthropic-provisioned account or service account.

        - `type: optional "federated_actor"`

          default: federated_actor

        - `provider: Aws or Azure or Gcp or Oidc`

          - `Aws object`

            Asserting party: the AWS account the organization is bound to.

            - `type: optional "aws"`

              default: aws

            - `account_id: string`

            - `signed_principal: string`

              The AWS-signed ARN of the IAM principal that requested the token.

          - `Azure object`

            Asserting party: the Azure subscription the organization is bound to.

            - `type: optional "azure"`

              default: azure

            - `subscription_id: string`

          - `Gcp object`

            Asserting party: the GCP project the organization is bound to.

            - `type: optional "gcp"`

              default: gcp

            - `project_number: string`

          - `Oidc object`

            Asserting party: a customer-registered OIDC federation issuer.

            - `type: optional "oidc"`

              default: oidc

            - `issuer: optional string or null`

              The federation issuer's URL. Null when the presented credential failed verification.

        - `ip_address: optional string or null`

        - `subject: optional string or null`

          The provider's verified identifier for the caller; its form depends on the provider.

        - `user_agent: optional string or null`

      - `AttestedDeviceActor object`

        An attested mobile device authenticated via Apple App Attest.

        - `type: optional "attested_device_actor"`

          default: attested_device_actor

        - `external_client_id: string`

        - `kid_hash: string`

        - `ip_address: optional string or null`

        - `user_agent: optional string or null`

    - `managed_auth_mode: string`

      The managed-authorization mode used for the exchange: "claude" (Claude-issued auth, where Claude issues the identity assertion) or "sso" (IdP-managed auth, where the organization's identity provider issues it).

    - `mcp_server_id: string`

      ID of the MCP server the exchange was attempted for, e.g. "mcpsrv_01Ab...".

    - `id: optional string`

      Unique identifier for the activity, e.g. 'activity_abcd1234'.

    - `assertion_jti: optional string or null`

      The JWT ID of the identity assertion presented to the authorization server, when one was issued. Use it to cross-reference the logs of the identity provider or the authorization server.

    - `authorization_server_issuer: optional string or null`

      The issuer identifier of the authorization server the exchange was attempted against.

    - `correlation_id: optional string or null`

      An opaque identifier customers can quote when contacting Anthropic support about this exchange.

    - `created_at: optional string`

      When this activity occurred.

      format: date-time

    - `error_subtype: optional string or null`

      A more specific classification of the failure, when available. Values may be added over time; treat an unrecognized value as a generic failure.

      For authorization-server rejections, this is the OAuth error code the server returned (for example "invalid_grant"). For identity-provider rejections, this is the error code the identity provider returned. For refused identity assertions, which occur with Claude-issued auth unless noted, this is a reason code:

      - `"not_org_member"`

        The user's membership in the organization could not be confirmed.

      - `"email_missing"`

        The user's account has no email address.

      - `"email_unsupported"`

        The user's email address has a non-ASCII character.

      - `"audience_not_pinned"`

        No authorization server is confirmed for the MCP server, for example because its URL was changed; see authorization_server_issuer on mcp_server_managed_auth_updated.

      - `"audience_changed"`

        The authorization server's issuer identifier is no longer the confirmed one.

      - `"audience_invalid"`

        Claude does not issue assertions for that issuer identifier, for example because it is not a plain https URL on a public host name.

      - `"audience_anthropic_host"`

        That issuer identifier is on a host that Anthropic controls.

      - `"connector_on_tunnel"`

        Managed authorization is not available at the MCP server's URL, for example because the server is reached through an MCP tunnel. This can also occur with IdP-managed auth.

    - `error_type: optional string or null`

      A short classification of why the exchange failed, when outcome is "failure". Values include "authorization_server_rejected", "authorization_server_unavailable", "identity_provider_rejected", "sso_session_invalid", "sso_connection_unsupported", "connector_scope_not_granted", and "identity_assertion_refused". Values may be added over time; treat an unrecognized value as a generic failure.

      Two of these values are refusals made before a token exchange was attempted:

      - `"connector_scope_not_granted"`

        The organization's role configuration grants no scopes on this connector.

      - `"identity_assertion_refused"`

        No identity assertion could be issued for this user and server (for example, the user's membership in the organization could not be confirmed, or the MCP server's authorization server is not the one an administrator confirmed). Reported when access the user already had could not be renewed and, depending on the reason, when first connecting. error_subtype names the reason.

    - `mcp_server_name: optional string or null`

      The MCP server's display name at the time of the exchange, when available.

    - `organization_id: optional string or null`

      ID of the organization this activity is associated with.

    - `organization_uuid: optional string or null`

      Organization UUID where the activity occurred. Null when the activity is not tied to an organization (for example, login and logout events or calls to the Compliance API).

    - `outcome: optional string or null`

      Whether the token exchange succeeded ("success") or failed ("failure").
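
    The `outcome`, `error_type`, and `error_subtype` fields can be combined to separate refusals made before an exchange from failures during one. A minimal sketch; `TokenExchanged`, `ExchangeSummary`, `summarizeExchange`, and the status labels are hypothetical names chosen for illustration.

    ```typescript
    // Hypothetical subset of the activity.
    interface TokenExchanged {
      outcome?: string | null;
      error_type?: string | null;
      error_subtype?: string | null;
    }

    // Hypothetical status labels; not defined by the API.
    interface ExchangeSummary {
      status: "success" | "refused_before_exchange" | "exchange_failed" | "generic_failure" | "unknown";
      detail: string | null;
    }

    // Refusals made before a token exchange was attempted.
    const PRE_EXCHANGE_ERRORS = ["connector_scope_not_granted", "identity_assertion_refused"];

    // The remaining documented error types.
    const EXCHANGE_ERRORS = [
      "authorization_server_rejected",
      "authorization_server_unavailable",
      "identity_provider_rejected",
      "sso_session_invalid",
      "sso_connection_unsupported",
    ];

    function summarizeExchange(activity: TokenExchanged): ExchangeSummary {
      if (activity.outcome === "success") {
        return { status: "success", detail: null };
      }
      if (activity.outcome !== "failure") {
        return { status: "unknown", detail: null }; // outcome absent, null, or unrecognized
      }
      const errorType = activity.error_type ?? "";
      // Prefer the more specific subtype when one is available.
      const detail = activity.error_subtype ?? activity.error_type ?? null;
      if (PRE_EXCHANGE_ERRORS.indexOf(errorType) !== -1) {
        return { status: "refused_before_exchange", detail };
      }
      if (EXCHANGE_ERRORS.indexOf(errorType) !== -1) {
        return { status: "exchange_failed", detail };
      }
      return { status: "generic_failure", detail }; // missing or unrecognized error_type
    }
    ```

    Since repeated failures with the same cause may be reported only once, a count of these events is not a count of failed attempts.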

  - `McpServerManagedAuthUpdated object`

    An MCP server's enterprise managed authorization (auto-connect) settings were set, changed, or cleared, including when they were supplied while the server was being added or edited. Fields without a "previous_" prefix describe the settings after the change and are null when the server has no managed authorization settings afterwards. Fields with a "previous_" prefix describe the settings before the change and are null when the server had none before (always the case for a newly added server).
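
    Comparing each field with its "previous_" counterpart shows what a change touched. A minimal sketch covering three such pairs, plus the three meanings of `allowed_scopes`; `ManagedAuthUpdated`, `ScopePolicy`, `changedFields`, and `scopePolicyAfter` are hypothetical names, and treating an absent field as null is an assumption.

    ```typescript
    // Hypothetical subset of the activity.
    interface ManagedAuthUpdated {
      managed_auth_mode?: string | null;
      allowed_scopes?: string | null;
      previous_allowed_scopes?: string | null;
      authorization_server_issuer?: string | null;
      previous_authorization_server_issuer?: string | null;
      built_in_roles_included?: boolean | null;
      previous_built_in_roles_included?: boolean | null;
    }

    // Names of the fields whose value differs from the "previous_" value.
    // Assumption: absent equals null. Scope lists are compared as raw strings,
    // so a reordered list counts as a change.
    function changedFields(a: ManagedAuthUpdated): string[] {
      const pairs: [string, unknown, unknown][] = [
        ["allowed_scopes", a.previous_allowed_scopes, a.allowed_scopes],
        [
          "authorization_server_issuer",
          a.previous_authorization_server_issuer,
          a.authorization_server_issuer,
        ],
        ["built_in_roles_included", a.previous_built_in_roles_included, a.built_in_roles_included],
      ];
      return pairs
        .filter(([, before, after]) => (before ?? null) !== (after ?? null))
        .map(([field]) => field);
    }

    type ScopePolicy =
      | { kind: "no_settings" }
      | { kind: "unrestricted" }
      | { kind: "restricted"; scopes: string[] };

    // A null allowed_scopes is ambiguous on its own; managed_auth_mode is null
    // when no managed authorization settings exist after the change.
    function scopePolicyAfter(a: ManagedAuthUpdated): ScopePolicy {
      if (a.managed_auth_mode == null) {
        return { kind: "no_settings" };
      }
      if (a.allowed_scopes == null) {
        return { kind: "unrestricted" };
      }
      // An empty string yields an empty list: the restriction permits no scopes.
      const scopes = a.allowed_scopes.split(" ").filter((scope) => scope !== "");
      return { kind: "restricted", scopes };
    }
    ```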

    - `type: optional "mcp_server_managed_auth_updated"`

      default: mcp_server_managed_auth_updated

    - `actor: APIActor or UserActor or UnauthenticatedUserActor or 9 more`

      - `APIActor object`

        - `type: optional "api_actor"`

          default: api_actor

        - `api_key_id: string`

        - `ip_address: string`

        - `user_agent: string`

      - `UserActor object`

        - `type: optional "user_actor"`

          default: user_actor

        - `email_address: string`

          format: email

        - `ip_address: string`

        - `user_agent: string`

        - `user_id: string`

      - `UnauthenticatedUserActor object`

        - `type: optional "unauthenticated_user_actor"`

          default: unauthenticated_user_actor

        - `ip_address: string`

        - `user_agent: string`

        - `unauthenticated_email_address: optional string or null`

          format: email

      - `AnthropicActor object`

        - `type: optional "anthropic_actor"`

          default: anthropic_actor

        - `email_address: optional string or null`

          format: email

      - `SystemActor object`

        Automated background processing performed by Anthropic systems, acting
        without a user or customer credential.

        - `type: optional "system_actor"`

          default: system_actor

        - `service: optional string or null`

          Name of the automated process that performed the action, when known.

      - `AgentActor object`

        An agent acting under its own identity rather than a user's.

        - `type: optional "agent_actor"`

          default: agent_actor

        - `agent_id: string`

          The agent's ID, such as "cagt_01HX...".

      - `AdminAPIKeyActor object`

        - `type: optional "admin_api_key_actor"`

          default: admin_api_key_actor

        - `admin_api_key_id: string`

        - `ip_address: string`

        - `user_agent: string`

      - `ServiceAccountActor object`

        - `type: optional "service_account_actor"`

          default: service_account_actor

        - `ip_address: string`

        - `service_account_id: string`

        - `user_agent: string`

      - `ScimDirectorySyncActor object`

        - `type: optional "scim_directory_sync_actor"`

          default: scim_directory_sync_actor

        - `directory_id: string`

        - `workos_event_id: string`

        - `idp_connection_type: optional string or null`

      - `FederatedIdentityActor object`

        A federated external workload authenticated via a verified OIDC token.

        Carries the verified issuer, subject, and audience claims from the
        presented JWT.

        - `type: optional "federated_identity_actor"`

          default: federated_identity_actor

        - `issuer: string`

        - `subject: string`

        - `audience: optional array of string`

        - `ip_address: optional string or null`

        - `user_agent: optional string or null`

      - `FederatedActor object`

        An external identity asserted by a trusted provider (a cloud-provider
        gateway or a customer-registered federation issuer), acting without an
        Anthropic-provisioned account or service account.

        - `type: optional "federated_actor"`

          default: federated_actor

        - `provider: Aws or Azure or Gcp or Oidc`

          - `Aws object`

            Asserting party: the AWS account the organization is bound to.

            - `type: optional "aws"`

              default: aws

            - `account_id: string`

            - `signed_principal: string`

              The AWS-signed ARN of the IAM principal that requested the token.

          - `Azure object`

            Asserting party: the Azure subscription the organization is bound to.

            - `type: optional "azure"`

              default: azure

            - `subscription_id: string`

          - `Gcp object`

            Asserting party: the GCP project the organization is bound to.

            - `type: optional "gcp"`

              default: gcp

            - `project_number: string`

          - `Oidc object`

            Asserting party: a customer-registered OIDC federation issuer.

            - `type: optional "oidc"`

              default: oidc

            - `issuer: optional string or null`

              The federation issuer's URL. Null when the presented credential failed verification.

        - `ip_address: optional string or null`

        - `subject: optional string or null`

          The provider's verified identifier for the caller; its form depends on the provider.

        - `user_agent: optional string or null`

      - `AttestedDeviceActor object`

        An attested mobile device authenticated via Apple App Attest.

        - `type: optional "attested_device_actor"`

          default: attested_device_actor

        - `external_client_id: string`

        - `kid_hash: string`

        - `ip_address: optional string or null`

        - `user_agent: optional string or null`

    - `mcp_server_id: string`

      Tagged ID of the MCP server.

    - `mcp_server_name: string`

      Display name of the MCP server.

    - `id: optional string`

      Unique identifier for the activity, e.g. 'activity_abcd1234'.

    - `allowed_scopes: optional string or null`

      The OAuth scopes managed authorization may request for the server after the change, as a space-delimited list. Null when no scope restriction is configured (or the server has no managed authorization settings); an empty string when the restriction permits no scopes.

    - `authorization_server_issuer: optional string or null`

      The issuer identifier of the authorization server an administrator has confirmed for the server's managed authorization, after the change. Used with Claude-issued auth (managed_auth_mode "claude"), where identity assertions for the server are issued only to this authorization server. Null when none is confirmed. This is always the case in other modes. With Claude-issued auth it is the case, for example, after the server's URL changes, until an administrator confirms an authorization server again.

    - `built_in_roles_included: optional boolean or null`

      Whether, after the change, managed authorization extends to members who hold one of the organization's built-in roles (such as User, Admin, or Owner) rather than a custom role, in addition to members whose custom role grants it. This field describes whom managed authorization reaches and is reported on every change, regardless of how built-in role access is configured.

    - `created_at: optional string`

      When this activity occurred.

      format: date-time

    - `individual_auth_enabled: optional boolean or null`

      Whether members may authorize the server individually, through their own sign-in and consent, after the change.

    - `managed_auth_enabled: optional boolean or null`

      Whether managed authorization is enabled for the server after the change, so that members whose role permits it are authorized with an identity assertion issued on their behalf; managed_auth_mode says who issues it.

    - `managed_auth_mode: optional string or null`

      The managed authorization mode after the change, which determines who issues the identity assertion presented on members' behalf: "claude" (Claude-issued auth) means Claude, and "sso" (IdP-managed auth) means the organization's identity provider. Recorded whenever managed authorization settings exist, whether or not managed authorization is enabled; null when the server has no managed authorization settings after the change.

    - `mcp_server_url: optional string or null`

      Origin of the MCP server at the time of the change: scheme, host, and port, with the default port omitted. The path is never included. Null when not available and on activities recorded before this field was limited to the origin.

    - `organization_id: optional string or null`

      ID of the organization this activity is associated with.

    - `organization_uuid: optional string or null`

      Organization UUID where the activity occurred. Null when the activity is not tied to an organization (for example, login and logout events or calls to the Compliance API).

    - `partner_tenant_id: optional string or null`

      The organization's tenant ID at the connected service behind the MCP server after the change, as set by an administrator in the Tenant ID field of the server's managed authorization setup. Used with Claude-issued auth (`managed_auth_mode` is "claude"), where it is included in identity assertions so the connected service can route them to the organization's tenant. Null when none is set, which is always the case in other modes.

    - `previous_allowed_scopes: optional string or null`

      The OAuth scope restriction before the change, as a space-delimited list; null when no scope restriction was configured.

    - `previous_authorization_server_issuer: optional string or null`

      The confirmed authorization server issuer before the change; null when none was confirmed.

    - `previous_built_in_roles_included: optional boolean or null`

      Whether managed authorization extended to members holding one of the organization's built-in roles before the change.

    - `previous_individual_auth_enabled: optional boolean or null`

      Whether members could authorize the server individually before the change.

    - `previous_managed_auth_enabled: optional boolean or null`

      Whether managed authorization was enabled for the server before the change.

    - `previous_partner_tenant_id: optional string or null`

      The tenant ID at the connected service before the change; null when none was set.
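
Each `previous_*` field above pairs with a field describing the state after the change, so the two can be compared to see what changed. The following is a minimal sketch of that comparison, assuming an absent field can be treated as null and that scope order is not significant. It keeps the documented distinction between a null `allowed_scopes` (no restriction) and an empty string (no scopes permitted). The helper names and sample values are hypothetical.

```python
from typing import Any, Optional

# Fields documented with a matching previous_* counterpart.
PAIRED_FIELDS = (
    "allowed_scopes",
    "authorization_server_issuer",
    "built_in_roles_included",
    "individual_auth_enabled",
    "managed_auth_enabled",
    "partner_tenant_id",
)


def parse_scopes(value: Optional[str]) -> Optional[frozenset]:
    """Hypothetical helper: None means unrestricted, an empty set means no scopes."""
    if value is None:
        return None
    # Assumption: scope order does not matter, so scopes are compared as a set.
    return frozenset(value.split())


def changed_fields(activity: dict[str, Any]) -> dict[str, tuple]:
    """Hypothetical helper: map each changed field to a (before, after) pair."""
    changes = {}
    for field in PAIRED_FIELDS:
        # Assumption: an absent optional field is equivalent to null.
        before = activity.get(f"previous_{field}")
        after = activity.get(field)
        if field == "allowed_scopes":
            before, after = parse_scopes(before), parse_scopes(after)
        if before != after:
            changes[field] = (before, after)
    return changes


# Hypothetical activity fragment.
sample = {
    "previous_allowed_scopes": None,
    "allowed_scopes": "",
    "previous_managed_auth_enabled": False,
    "managed_auth_enabled": True,
}
print(changed_fields(sample))
```

`managed_auth_mode` is left out of the comparison because this activity lists no `previous_*` field for it.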

  - `McpServerUpdated object`

    An MCP server's configuration was updated.

    - `type: optional "mcp_server_updated"`

      default: mcp_server_updated

    - `actor: APIActor or UserActor or UnauthenticatedUserActor or 9 more`

      - `APIActor object`

        - `type: optional "api_actor"`

          default: api_actor

        - `api_key_id: string`

        - `ip_address: string`

        - `user_agent: string`

      - `UserActor object`

        - `type: optional "user_actor"`

          default: user_actor

        - `email_address: string`

          format: email

        - `ip_address: string`

        - `user_agent: string`

        - `user_id: string`

      - `UnauthenticatedUserActor object`

        - `type: optional "unauthenticated_user_actor"`

          default: unauthenticated_user_actor

        - `ip_address: string`

        - `user_agent: string`

        - `unauthenticated_email_address: optional string or null`

          format: email

      - `AnthropicActor object`

        - `type: optional "anthropic_actor"`

          default: anthropic_actor

        - `email_address: optional string or null`

          format: email

      - `SystemActor object`

        Automated background processing performed by Anthropic systems, acting
        without a user or customer credential.

        - `type: optional "system_actor"`

          default: system_actor

        - `service: optional string or null`

          Name of the automated process that performed the action, when known.

      - `AgentActor object`

        An agent acting under its own identity rather than a user's.

        - `type: optional "agent_actor"`

          default: agent_actor

        - `agent_id: string`

          The agent's ID, such as "cagt_01HX...".

      - `AdminAPIKeyActor object`

        - `type: optional "admin_api_key_actor"`

          default: admin_api_key_actor

        - `admin_api_key_id: string`

        - `ip_address: string`

        - `user_agent: string`

      - `ServiceAccountActor object`

        - `type: optional "service_account_actor"`

          default: service_account_actor

        - `ip_address: string`

        - `service_account_id: string`

        - `user_agent: string`

      - `ScimDirectorySyncActor object`

        - `type: optional "scim_directory_sync_actor"`

          default: scim_directory_sync_actor

        - `directory_id: string`

        - `workos_event_id: string`

        - `idp_connection_type: optional string or null`

      - `FederatedIdentityActor object`

        A federated external workload authenticated via a verified OIDC token.

        Carries the verified issuer, subject, and audience claims from the
        presented JWT.

        - `type: optional "federated_identity_actor"`

          default: federated_identity_actor

        - `issuer: string`

        - `subject: string`

        - `audience: optional array of string`

        - `ip_address: optional string or null`

        - `user_agent: optional string or null`

      - `FederatedActor object`

        An external identity asserted by a trusted provider (a cloud-provider
        gateway or a customer-registered federation issuer), acting without an
        Anthropic-provisioned account or service account.

        - `type: optional "federated_actor"`

          default: federated_actor

        - `provider: Aws or Azure or Gcp or Oidc`

          - `Aws object`

            Asserting party: the AWS account the organization is bound to.

            - `type: optional "aws"`

              default: aws

            - `account_id: string`

            - `signed_principal: string`

              The AWS-signed ARN of the IAM principal that requested the token.

          - `Azure object`

            Asserting party: the Azure subscription the organization is bound to.

            - `type: optional "azure"`

              default: azure

            - `subscription_id: string`

          - `Gcp object`

            Asserting party: the GCP project the organization is bound to.

            - `type: optional "gcp"`

              default: gcp

            - `project_number: string`

          - `Oidc object`

            Asserting party: a customer-registered OIDC federation issuer.

            - `type: optional "oidc"`

              default: oidc

            - `issuer: optional string or null`

              The federation issuer's URL. Null when the presented credential failed verification.

        - `ip_address: optional string or null`

        - `subject: optional string or null`

          The provider's verified identifier for the caller; its form depends on the provider.

        - `user_agent: optional string or null`

      - `AttestedDeviceActor object`

        An attested mobile device authenticated via Apple App Attest.

        - `type: optional "attested_device_actor"`

          default: attested_device_actor

        - `external_client_id: string`

        - `kid_hash: string`

        - `ip_address: optional string or null`

        - `user_agent: optional string or null`

    - `mcp_server_id: string`

      Tagged ID of the MCP server.

    - `mcp_server_name: string`

      Display name of the MCP server.

    - `id: optional string`

      Unique identifier for the activity, e.g. `activity_abcd1234`.

    - `attestations: optional array of object`

      Legal attestations given with this change, such as "safe_for_phi"; empty when the request carried none.

      - `type: string`

        Attestation type, such as "safe_for_phi" (acceptance of the HIPAA notice shown for the change).

      - `content_hash: string`

        Digest of the legal text that was accepted, identifying its version, as the actor's client reported it (not verified against a known document).

    - `created_at: optional string`

      When this activity occurred.

      format: date-time

    - `organization_id: optional string or null`

      ID of the organization this activity is associated with.

    - `organization_uuid: optional string or null`

      Organization UUID where the activity occurred. Null when the activity is not tied to an organization (for example, login and logout events or calls to the Compliance API).
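
The `actor` field is a union whose variants are distinguished by `type`, and each variant identifies the caller through different fields. One way to reduce an actor to a single display label is sketched here. Which field to show for each variant is an assumption, as are the label format, the helper name, and the sample values.

```python
from typing import Any

# Assumption: the field chosen to represent each actor variant.
ACTOR_ID_FIELDS = {
    "api_actor": "api_key_id",
    "user_actor": "email_address",
    "unauthenticated_user_actor": "unauthenticated_email_address",
    "anthropic_actor": "email_address",
    "system_actor": "service",
    "agent_actor": "agent_id",
    "admin_api_key_actor": "admin_api_key_id",
    "service_account_actor": "service_account_id",
    "scim_directory_sync_actor": "directory_id",
    "federated_identity_actor": "subject",
    "attested_device_actor": "external_client_id",
}

# Assumption: the field chosen for each federated_actor provider variant.
PROVIDER_ID_FIELDS = {
    "aws": "signed_principal",
    "azure": "subscription_id",
    "gcp": "project_number",
    "oidc": "issuer",
}


def describe_actor(actor: dict[str, Any]) -> str:
    """Hypothetical helper: return a 'type:identifier' label for an actor."""
    kind = actor.get("type", "unknown")
    if kind == "federated_actor":
        provider = actor["provider"]
        field = PROVIDER_ID_FIELDS.get(provider.get("type"), "")
        # Prefer the verified subject; fall back to the provider's identifier.
        identifier = actor.get("subject") or provider.get(field)
    else:
        # Unrecognized types have no mapped field and yield no identifier.
        identifier = actor.get(ACTOR_ID_FIELDS.get(kind, ""))
    return f"{kind}:{identifier or '(none)'}"


# Hypothetical actor values.
print(describe_actor({"type": "user_actor", "email_address": "a@example.com"}))
print(describe_actor({"type": "system_actor", "service": None}))
```

Several identifying fields, such as `service` and `unauthenticated_email_address`, can be null, which is why the label has a placeholder.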

  - `McpToolPolicyUpdated object`

    The permission restriction for an MCP tool was set or cleared.

    - `type: optional "mcp_tool_policy_updated"`

      default: mcp_tool_policy_updated

    - `actor: APIActor or UserActor or UnauthenticatedUserActor or 9 more`

      - `APIActor object`

        - `type: optional "api_actor"`

          default: api_actor

        - `api_key_id: string`

        - `ip_address: string`

        - `user_agent: string`

      - `UserActor object`

        - `type: optional "user_actor"`

          default: user_actor

        - `email_address: string`

          format: email

        - `ip_address: string`

        - `user_agent: string`

        - `user_id: string`

      - `UnauthenticatedUserActor object`

        - `type: optional "unauthenticated_user_actor"`

          default: unauthenticated_user_actor

        - `ip_address: string`

        - `user_agent: string`

        - `unauthenticated_email_address: optional string or null`

          format: email

      - `AnthropicActor object`

        - `type: optional "anthropic_actor"`

          default: anthropic_actor

        - `email_address: optional string or null`

          format: email

      - `SystemActor object`

        Automated background processing performed by Anthropic systems, acting
        without a user or customer credential.

        - `type: optional "system_actor"`

          default: system_actor

        - `service: optional string or null`

          Name of the automated process that performed the action, when known.

      - `AgentActor object`

        An agent acting under its own identity rather than a user's.

        - `type: optional "agent_actor"`

          default: agent_actor

        - `agent_id: string`

          The agent's ID, such as "cagt_01HX...".

      - `AdminAPIKeyActor object`

        - `type: optional "admin_api_key_actor"`

          default: admin_api_key_actor

        - `admin_api_key_id: string`

        - `ip_address: string`

        - `user_agent: string`

      - `ServiceAccountActor object`

        - `type: optional "service_account_actor"`

          default: service_account_actor

        - `ip_address: string`

        - `service_account_id: string`

        - `user_agent: string`

      - `ScimDirectorySyncActor object`

        - `type: optional "scim_directory_sync_actor"`

          default: scim_directory_sync_actor

        - `directory_id: string`

        - `workos_event_id: string`

        - `idp_connection_type: optional string or null`

      - `FederatedIdentityActor object`

        A federated external workload authenticated via a verified OIDC token.

        Carries the verified issuer, subject, and audience claims from the
        presented JWT.

        - `type: optional "federated_identity_actor"`

          default: federated_identity_actor

        - `issuer: string`

        - `subject: string`

        - `audience: optional array of string`

        - `ip_address: optional string or null`

        - `user_agent: optional string or null`

      - `FederatedActor object`

        An external identity asserted by a trusted provider (a cloud-provider
        gateway or a customer-registered federation issuer), acting without an
        Anthropic-provisioned account or service account.

        - `type: optional "federated_actor"`

          default: federated_actor

        - `provider: Aws or Azure or Gcp or Oidc`

          - `Aws object`

            Asserting party: the AWS account the organization is bound to.

            - `type: optional "aws"`

              default: aws

            - `account_id: string`

            - `signed_principal: string`

              The AWS-signed ARN of the IAM principal that requested the token.

          - `Azure object`

            Asserting party: the Azure subscription the organization is bound to.

            - `type: optional "azure"`

              default: azure

            - `subscription_id: string`

          - `Gcp object`

            Asserting party: the GCP project the organization is bound to.

            - `type: optional "gcp"`

              default: gcp

            - `project_number: string`

          - `Oidc object`

            Asserting party: a customer-registered OIDC federation issuer.

            - `type: optional "oidc"`

              default: oidc

            - `issuer: optional string or null`

              The federation issuer's URL. Null when the presented credential failed verification.

        - `ip_address: optional string or null`

        - `subject: optional string or null`

          The provider's verified identifier for the caller; its form depends on the provider.

        - `user_agent: optional string or null`

      - `AttestedDeviceActor object`

        An attested mobile device authenticated via Apple App Attest.

        - `type: optional "attested_device_actor"`

          default: attested_device_actor

        - `external_client_id: string`

        - `kid_hash: string`

        - `ip_address: optional string or null`

        - `user_agent: optional string or null`

    - `mcp_server_id: string`

      Tagged ID of the MCP server.

    - `mcp_server_name: string`

      Display name of the MCP server.

    - `tool_name: string`

      Tool name, or `*` for the server-wide default.

    - `id: optional string`

      Unique identifier for the activity, e.g. `activity_abcd1234`.

    - `action: optional "reenabled" or "unspecified" or null`

      Set to "reenabled" when the change lifted the organization-wide block that a HIPAA configuration places on the server; unset for any other restriction change.

      - `"reenabled"`

      - `"unspecified"`

    - `attestations: optional array of object`

      Legal attestations given with this change, such as "safe_for_phi"; empty when the request carried none (an attestation is not requested again for a server that already carries one).

      - `type: string`

        Attestation type, such as "safe_for_phi" (acceptance of the HIPAA notice shown for the change).

      - `content_hash: string`

        Digest of the legal text that was accepted, identifying its version, as the actor's client reported it (not verified against a known document).

    - `created_at: optional string`

      When this activity occurred.

      format: date-time

    - `max_permission: optional string or null`

      The new `max_permission` value (`allow`, `ask`, or `blocked`), or null when the restriction was cleared.

    - `organization_id: optional string or null`

      ID of the organization this activity is associated with.

    - `organization_uuid: optional string or null`

      Organization UUID where the activity occurred. Null when the activity is not tied to an organization (for example, login and logout events or calls to the Compliance API).
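
Because each `mcp_tool_policy_updated` activity either sets or clears one restriction, replaying them in time order can approximate the latest recorded restriction per tool. This sketch expects the full history for one organization as input. Because `created_at` and `max_permission` are optional, it skips activities that lack either field. The helper names and sample records are hypothetical.

```python
from datetime import datetime
from typing import Any, Iterable


def parse_time(value: str) -> datetime:
    """Hypothetical helper: parse a date-time string, accepting a 'Z' suffix."""
    return datetime.fromisoformat(value.replace("Z", "+00:00"))


def replay_policies(activities: Iterable[dict[str, Any]]) -> dict[tuple, str]:
    """Hypothetical helper: latest max_permission per (server, tool) pair."""
    # created_at and max_permission are optional, so skip activities without them.
    updates = [
        a
        for a in activities
        if a.get("type") == "mcp_tool_policy_updated"
        and "created_at" in a
        and "max_permission" in a
    ]
    updates.sort(key=lambda a: parse_time(a["created_at"]))
    policies = {}
    for update in updates:
        key = (update["mcp_server_id"], update["tool_name"])
        permission = update["max_permission"]
        if permission is None:
            policies.pop(key, None)  # Null clears the restriction.
        else:
            policies[key] = permission
    return policies


# Hypothetical records, deliberately out of order.
base = {"type": "mcp_tool_policy_updated", "mcp_server_id": "server-1"}
records = [
    {**base, "tool_name": "search", "max_permission": None,
     "created_at": "2025-01-03T00:00:00Z"},
    {**base, "tool_name": "*", "max_permission": "ask",
     "created_at": "2025-01-01T00:00:00Z"},
    {**base, "tool_name": "search", "max_permission": "blocked",
     "created_at": "2025-01-02T00:00:00Z"},
]
print(replay_policies(records))
```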

  - `MeetingAssistantAccessFailed object`

    A request to start or stop the Claude Meetings assistant was refused.

    - `type: optional "meeting_assistant_access_failed"`

      default: meeting_assistant_access_failed

    - `actor: APIActor or UserActor or UnauthenticatedUserActor or 9 more`

      - `APIActor object`

        - `type: optional "api_actor"`

          default: api_actor

        - `api_key_id: string`

        - `ip_address: string`

        - `user_agent: string`

      - `UserActor object`

        - `type: optional "user_actor"`

          default: user_actor

        - `email_address: string`

          format: email

        - `ip_address: string`

        - `user_agent: string`

        - `user_id: string`

      - `UnauthenticatedUserActor object`

        - `type: optional "unauthenticated_user_actor"`

          default: unauthenticated_user_actor

        - `ip_address: string`

        - `user_agent: string`

        - `unauthenticated_email_address: optional string or null`

          format: email

      - `AnthropicActor object`

        - `type: optional "anthropic_actor"`

          default: anthropic_actor

        - `email_address: optional string or null`

          format: email

      - `SystemActor object`

        Automated background processing performed by Anthropic systems, acting
        without a user or customer credential.

        - `type: optional "system_actor"`

          default: system_actor

        - `service: optional string or null`

          Name of the automated process that performed the action, when known.

      - `AgentActor object`

        An agent acting under its own identity rather than a user's.

        - `type: optional "agent_actor"`

          default: agent_actor

        - `agent_id: string`

          The agent's ID, such as "cagt_01HX...".

      - `AdminAPIKeyActor object`

        - `type: optional "admin_api_key_actor"`

          default: admin_api_key_actor

        - `admin_api_key_id: string`

        - `ip_address: string`

        - `user_agent: string`

      - `ServiceAccountActor object`

        - `type: optional "service_account_actor"`

          default: service_account_actor

        - `ip_address: string`

        - `service_account_id: string`

        - `user_agent: string`

      - `ScimDirectorySyncActor object`

        - `type: optional "scim_directory_sync_actor"`

          default: scim_directory_sync_actor

        - `directory_id: string`

        - `workos_event_id: string`

        - `idp_connection_type: optional string or null`

      - `FederatedIdentityActor object`

        A federated external workload authenticated via a verified OIDC token.

        Carries the verified issuer, subject, and audience claims from the
        presented JWT.

        - `type: optional "federated_identity_actor"`

          default: federated_identity_actor

        - `issuer: string`

        - `subject: string`

        - `audience: optional array of string`

        - `ip_address: optional string or null`

        - `user_agent: optional string or null`

      - `FederatedActor object`

        An external identity asserted by a trusted provider (a cloud-provider
        gateway or a customer-registered federation issuer), acting without an
        Anthropic-provisioned account or service account.

        - `type: optional "federated_actor"`

          default: federated_actor

        - `provider: Aws or Azure or Gcp or Oidc`

          - `Aws object`

            Asserting party: the AWS account the organization is bound to.

            - `type: optional "aws"`

              default: aws

            - `account_id: string`

            - `signed_principal: string`

              The AWS-signed ARN of the IAM principal that requested the token.

          - `Azure object`

            Asserting party: the Azure subscription the organization is bound to.

            - `type: optional "azure"`

              default: azure

            - `subscription_id: string`

          - `Gcp object`

            Asserting party: the GCP project the organization is bound to.

            - `type: optional "gcp"`

              default: gcp

            - `project_number: string`

          - `Oidc object`

            Asserting party: a customer-registered OIDC federation issuer.

            - `type: optional "oidc"`

              default: oidc

            - `issuer: optional string or null`

              The federation issuer's URL. Null when the presented credential failed verification.

        - `ip_address: optional string or null`

        - `subject: optional string or null`

          The provider's verified identifier for the caller; its form depends on the provider.

        - `user_agent: optional string or null`

      - `AttestedDeviceActor object`

        An attested mobile device authenticated via Apple App Attest.

        - `type: optional "attested_device_actor"`

          default: attested_device_actor

        - `external_client_id: string`

        - `kid_hash: string`

        - `ip_address: optional string or null`

        - `user_agent: optional string or null`

    - `reason: "external_attendees" or "feature_disabled" or "not_authorized" or 3 more`

      Why the request was refused.

      - `"external_attendees"`

      - `"feature_disabled"`

      - `"not_authorized"`

      - `"restricted_org"`

      - `"unspecified"`

      - `"unverifiable"`

    - `id: optional string`

      Unique identifier for the activity, e.g. `activity_abcd1234`.

    - `created_at: optional string`

      When this activity occurred.

      format: date-time

    - `organization_id: optional string or null`

      ID of the organization this activity is associated with.

    - `organization_uuid: optional string or null`

      Organization UUID where the activity occurred. Null when the activity is not tied to an organization (for example, login and logout events or calls to the Compliance API).
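
The `reason` values lend themselves to a simple summary of why requests were refused. A minimal sketch follows, assuming the activities have already been fetched and that any value outside the documented list should be counted separately under a hypothetical `other` bucket. The helper name and sample records are also hypothetical.

```python
from collections import Counter
from typing import Any, Iterable

# The reason values documented for meeting_assistant_access_failed.
KNOWN_REASONS = {
    "external_attendees",
    "feature_disabled",
    "not_authorized",
    "restricted_org",
    "unspecified",
    "unverifiable",
}


def count_refusals(activities: Iterable[dict[str, Any]]) -> Counter:
    """Hypothetical helper: tally refused requests by reason."""
    counts = Counter()
    for activity in activities:
        if activity.get("type") != "meeting_assistant_access_failed":
            continue  # Ignore other activity types in the same page.
        reason = activity["reason"]
        # Assumption: undocumented values go to a separate 'other' bucket.
        counts[reason if reason in KNOWN_REASONS else "other"] += 1
    return counts


# Hypothetical records.
records = [
    {"type": "meeting_assistant_access_failed", "reason": "not_authorized"},
    {"type": "meeting_assistant_access_failed", "reason": "not_authorized"},
    {"type": "meeting_assistant_access_failed", "reason": "unverifiable"},
    {"type": "meeting_assistant_started"},
]
print(count_refusals(records).most_common())
```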

  - `MeetingAssistantStarted object`

    The Claude Meetings assistant was started for a meeting on a member's behalf. It joins as a separate participant and writes its notes to a Claude project.

    - `type: optional "meeting_assistant_started"`

      default: meeting_assistant_started

    - `actor: APIActor or UserActor or UnauthenticatedUserActor or 9 more`

      - `APIActor object`

        - `type: optional "api_actor"`

          default: api_actor

        - `api_key_id: string`

        - `ip_address: string`

        - `user_agent: string`

      - `UserActor object`

        - `type: optional "user_actor"`

          default: user_actor

        - `email_address: string`

          format: email

        - `ip_address: string`

        - `user_agent: string`

        - `user_id: string`

      - `UnauthenticatedUserActor object`

        - `type: optional "unauthenticated_user_actor"`

          default: unauthenticated_user_actor

        - `ip_address: string`

        - `user_agent: string`

        - `unauthenticated_email_address: optional string or null`

          format: email

      - `AnthropicActor object`

        - `type: optional "anthropic_actor"`

          default: anthropic_actor

        - `email_address: optional string or null`

          format: email

      - `SystemActor object`

        Automated background processing performed by Anthropic systems, acting
        without a user or customer credential.

        - `type: optional "system_actor"`

          default: system_actor

        - `service: optional string or null`

          Name of the automated process that performed the action, when known.

      - `AgentActor object`

        An agent acting under its own identity rather than a user's.

        - `type: optional "agent_actor"`

          default: agent_actor

        - `agent_id: string`

          The agent's ID, such as "cagt_01HX...".

      - `AdminAPIKeyActor object`

        - `type: optional "admin_api_key_actor"`

          default: admin_api_key_actor

        - `admin_api_key_id: string`

        - `ip_address: string`

        - `user_agent: string`

      - `ServiceAccountActor object`

        - `type: optional "service_account_actor"`

          default: service_account_actor

        - `ip_address: string`

        - `service_account_id: string`

        - `user_agent: string`

      - `ScimDirectorySyncActor object`

        - `type: optional "scim_directory_sync_actor"`

          default: scim_directory_sync_actor

        - `directory_id: string`

        - `workos_event_id: string`

        - `idp_connection_type: optional string or null`

      - `FederatedIdentityActor object`

        A federated external workload authenticated via a verified OIDC token.

        Carries the verified issuer, subject, and audience claims from the
        presented JWT.

        - `type: optional "federated_identity_actor"`

          default: federated_identity_actor

        - `issuer: string`

        - `subject: string`

        - `audience: optional array of string`

        - `ip_address: optional string or null`

        - `user_agent: optional string or null`

      - `FederatedActor object`

        An external identity asserted by a trusted provider (a cloud-provider
        gateway or a customer-registered federation issuer), acting without an
        Anthropic-provisioned account or service account.

        - `type: optional "federated_actor"`

          default: federated_actor

        - `provider: Aws or Azure or Gcp or Oidc`

          - `Aws object`

            Asserting party: the AWS account the organization is bound to.

            - `type: optional "aws"`

              default: aws

            - `account_id: string`

            - `signed_principal: string`

              The AWS-signed ARN of the IAM principal that requested the token.

          - `Azure object`

            Asserting party: the Azure subscription the organization is bound to.

            - `type: optional "azure"`

              default: azure

            - `subscription_id: string`

          - `Gcp object`

            Asserting party: the GCP project the organization is bound to.

            - `type: optional "gcp"`

              default: gcp

            - `project_number: string`

          - `Oidc object`

            Asserting party: a customer-registered OIDC federation issuer.

            - `type: optional "oidc"`

              default: oidc

            - `issuer: optional string or null`

              The federation issuer's URL. Null when the presented credential failed verification.

        - `ip_address: optional string or null`

        - `subject: optional string or null`

          The provider's verified identifier for the caller; its form depends on the provider.

        - `user_agent: optional string or null`

      - `AttestedDeviceActor object`

        An attested mobile device authenticated via Apple App Attest.

        - `type: optional "attested_device_actor"`

          default: attested_device_actor

        - `external_client_id: string`

        - `kid_hash: string`

        - `ip_address: optional string or null`

        - `user_agent: optional string or null`

    - `attested_internal: boolean`

      Whether the member's app stated that everyone in the meeting belongs to the organization, either because the member confirmed it or because the app checked the invitation. Always false for `scheduled` starts and for starts the app sent on its own.

    - `invite_audience: "has_external" or "not_checked" or "unknown" or 2 more`

      What the calendar invitation said about who was invited: `verified_internal`, `has_external`, `unknown` or `not_checked`.

      - `"has_external"`

      - `"not_checked"`

      - `"unknown"`

      - `"unspecified"`

      - `"verified_internal"`

    - `meeting_assistant_id: string`

      Tagged ID of this run of the meeting assistant, e.g. "mtas_01HX...".

    - `start_path: "scheduled" or "session" or "unspecified"`

      How the assistant was asked to join: `session` (sent from the member's own app) or `scheduled` (joined from the member's calendar).

      - `"scheduled"`

      - `"session"`

      - `"unspecified"`

    - `id: optional string`

      Unique identifier for the activity, e.g. `activity_abcd1234`.

    - `claude_project_id: optional string or null`

      Tagged ID of the Claude project the meeting's notes are written to, e.g. "claude_proj_01HX..."; absent when the start failed before the assistant was tied to a project.

    - `created_at: optional string`

      When this activity occurred.

      format: date-time

    - `meeting_digest: optional string or null`

      Keyed hash of the meeting's code or ID. For a given code or ID, the value is the same on every record of this organization that carries it. This record does not carry the meeting link.

    - `organization_id: optional string or null`

      ID of the organization this activity is associated with.

    - `organization_uuid: optional string or null`

      Organization UUID where the activity occurred. Null when the activity is not tied to an organization (for example, login and logout events or calls to the Compliance API).
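
Since `meeting_digest` is stable for a given meeting code or ID within one organization, it can group starts that refer to the same meeting without exposing the link. The sketch below groups starts that way and applies a hypothetical review rule built from `invite_audience` and `attested_internal`. The rule is an assumption for illustration, not behavior of the service, and the helper names and sample records are hypothetical.

```python
from collections import defaultdict
from typing import Any, Iterable


def needs_review(activity: dict[str, Any]) -> bool:
    """Hypothetical rule: flag starts not shown to be internal-only."""
    audience = activity["invite_audience"]
    if audience == "has_external":
        return True
    if audience == "verified_internal":
        return False
    # Remaining values (not_checked, unknown, unspecified) rely on the attestation.
    return not activity["attested_internal"]


def flagged_by_meeting(activities: Iterable[dict[str, Any]]) -> dict[tuple, list]:
    """Hypothetical helper: assistant run IDs to review, grouped by meeting."""
    groups = defaultdict(list)
    for activity in activities:
        if activity.get("type") != "meeting_assistant_started":
            continue
        digest = activity.get("meeting_digest")
        if digest is None or not needs_review(activity):
            continue  # Skip records that cannot be grouped or are not flagged.
        # The digest is only documented as stable within one organization.
        key = (activity.get("organization_uuid"), digest)
        groups[key].append(activity["meeting_assistant_id"])
    return dict(groups)


# Hypothetical records.
base = {"type": "meeting_assistant_started", "organization_uuid": "org-1",
        "meeting_digest": "digest-1"}
records = [
    {**base, "meeting_assistant_id": "run-1",
     "invite_audience": "has_external", "attested_internal": False},
    {**base, "meeting_assistant_id": "run-2",
     "invite_audience": "not_checked", "attested_internal": True},
]
print(flagged_by_meeting(records))
```

Because `attested_internal` is always false for `scheduled` starts, this rule flags any scheduled start whose invitation was not `verified_internal`.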

  - `MeetingAssistantStopped object`

    The Claude Meetings assistant was stopped by a member or by the service.

    - `type: optional "meeting_assistant_stopped"`

      default: meeting_assistant_stopped

    - `actor: APIActor or UserActor or UnauthenticatedUserActor or 9 more`

      - `APIActor object`

        - `type: optional "api_actor"`

          default: api_actor

        - `api_key_id: string`

        - `ip_address: string`

        - `user_agent: string`

      - `UserActor object`

        - `type: optional "user_actor"`

          default: user_actor

        - `email_address: string`

          format: email

        - `ip_address: string`

        - `user_agent: string`

        - `user_id: string`

      - `UnauthenticatedUserActor object`

        - `type: optional "unauthenticated_user_actor"`

          default: unauthenticated_user_actor

        - `ip_address: string`

        - `user_agent: string`

        - `unauthenticated_email_address: optional string or null`

          format: email

      - `AnthropicActor object`

        - `type: optional "anthropic_actor"`

          default: anthropic_actor

        - `email_address: optional string or null`

          format: email

      - `SystemActor object`

        Automated background processing performed by Anthropic systems, acting
        without a user or customer credential.

        - `type: optional "system_actor"`

          default: system_actor

        - `service: optional string or null`

          Name of the automated process that performed the action, when known.

      - `AgentActor object`

        An agent acting under its own identity rather than a user's.

        - `type: optional "agent_actor"`

          default: agent_actor

        - `agent_id: string`

          The agent's ID, such as "cagt_01HX...".

      - `AdminAPIKeyActor object`

        - `type: optional "admin_api_key_actor"`

          default: admin_api_key_actor

        - `admin_api_key_id: string`

        - `ip_address: string`

        - `user_agent: string`

      - `ServiceAccountActor object`

        - `type: optional "service_account_actor"`

          default: service_account_actor

        - `ip_address: string`

        - `service_account_id: string`

        - `user_agent: string`

      - `ScimDirectorySyncActor object`

        - `type: optional "scim_directory_sync_actor"`

          default: scim_directory_sync_actor

        - `directory_id: string`

        - `workos_event_id: string`

        - `idp_connection_type: optional string or null`

      - `FederatedIdentityActor object`

        A federated external workload authenticated via a verified OIDC token.

        Carries the verified issuer, subject, and audience claims from the
        presented JWT.

        - `type: optional "federated_identity_actor"`

          default: federated_identity_actor

        - `issuer: string`

        - `subject: string`

        - `audience: optional array of string`

        - `ip_address: optional string or null`

        - `user_agent: optional string or null`

      - `FederatedActor object`

        An external identity asserted by a trusted provider (a cloud-provider
        gateway or a customer-registered federation issuer), acting without an
        Anthropic-provisioned account or service account.

        - `type: optional "federated_actor"`

          default: federated_actor

        - `provider: Aws or Azure or Gcp or Oidc`

          - `Aws object`

            Asserting party: the AWS account the organization is bound to.

            - `type: optional "aws"`

              default: aws

            - `account_id: string`

            - `signed_principal: string`

              The AWS-signed ARN of the IAM principal that requested the token.

          - `Azure object`

            Asserting party: the Azure subscription the organization is bound to.

            - `type: optional "azure"`

              default: azure

            - `subscription_id: string`

          - `Gcp object`

            Asserting party: the GCP project the organization is bound to.

            - `type: optional "gcp"`

              default: gcp

            - `project_number: string`

          - `Oidc object`

            Asserting party: a customer-registered OIDC federation issuer.

            - `type: optional "oidc"`

              default: oidc

            - `issuer: optional string or null`

              The federation issuer's URL. Null when the presented credential failed verification.

        - `ip_address: optional string or null`

        - `subject: optional string or null`

          The provider's verified identifier for the caller; its form depends on the provider.

        - `user_agent: optional string or null`

      - `AttestedDeviceActor object`

        An attested mobile device authenticated via Apple App Attest.

        - `type: optional "attested_device_actor"`

          default: attested_device_actor

        - `external_client_id: string`

        - `kid_hash: string`

        - `ip_address: optional string or null`

        - `user_agent: optional string or null`

    - `meeting_assistant_id: string`

      Tagged ID of the run of the meeting assistant that was stopped, e.g. "mtas_01HX...".

    - `id: optional string`

      Unique identifier for the activity, e.g. "activity_abcd1234".

    - `cause: optional "asked_to_leave" or "participants_not_verified" or "service_ended" or "unspecified" or null`

      Why the service stopped the assistant: `asked_to_leave` when someone in the call asked it to leave, `participants_not_verified` when it found someone outside the organization or could not read the participant list, `service_ended` for any other service-side reason, or `unspecified` for a reason that has no published value yet. Absent when a member stopped the assistant from the app.

      - `"asked_to_leave"`

      - `"participants_not_verified"`

      - `"service_ended"`

      - `"unspecified"`

    - `claude_project_id: optional string or null`

      Tagged ID of the Claude project the meeting's notes are written to, e.g. "claude_proj_01HX..."; absent when the assistant had not yet been tied to a project.

    - `created_at: optional string`

      When this activity occurred.

      format: date-time

    - `meeting_digest: optional string or null`

      Keyed hash of the meeting's code or ID, as on `meeting_assistant_started`.

    - `organization_id: optional string or null`

      Organization ID this activity is associated with.

    - `organization_uuid: optional string or null`

      Organization UUID where the activity occurred. Null when the activity is not tied to an organization (for example, login and logout events or calls to the Compliance API).
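
    Because an absent `cause` carries meaning, a client should handle it separately from `unspecified`. The following is a minimal sketch; the names `StoppedActivity` and `describeStop` are hypothetical.

    ```typescript
    // Hypothetical names; only the fields this example needs are modeled.
    type StopCause =
      | "asked_to_leave"
      | "participants_not_verified"
      | "service_ended"
      | "unspecified";

    interface StoppedActivity {
      meeting_assistant_id: string;
      cause?: StopCause | null;
    }

    function describeStop(activity: StoppedActivity): string {
      if (activity.cause === undefined) {
        return "stopped by a member from the app";
      }
      if (activity.cause === null) {
        return "stopped, no cause given";
      }
      switch (activity.cause) {
        case "asked_to_leave":
          return "someone in the call asked it to leave";
        case "participants_not_verified":
          return "outside participant found, or participant list unreadable";
        case "service_ended":
          return "stopped by the service for another reason";
        default:
          // Covers `unspecified` and any value this code does not know about.
          return "stopped for a reason with no published value yet";
      }
    }
    ```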

  - `MeetingAssistantUpdated object`

    The Claude Meetings assistant joined, failed to join, or left a meeting; was asked to pause or resume; or was told whether to treat an external guest as a colleague in the meeting.

    - `type: optional "meeting_assistant_updated"`

      default: meeting_assistant_updated

    - `action: "ended" or "guest_trust_removed" or "guest_trusted" or 5 more`

      What changed: `joined`, `join_failed`, `ended`, `paused`, `resumed`, `guest_trusted`, `guest_trust_removed`, or `unspecified`. `paused` and `resumed` record the request, which may not take effect. When someone in the meeting asked the assistant itself to pause, the actor of `paused` is the system.

      - `"ended"`

      - `"guest_trust_removed"`

      - `"guest_trusted"`

      - `"join_failed"`

      - `"joined"`

      - `"paused"`

      - `"resumed"`

      - `"unspecified"`

    - `actor: APIActor or UserActor or UnauthenticatedUserActor or 9 more`

      - `APIActor object`

        - `type: optional "api_actor"`

          default: api_actor

        - `api_key_id: string`

        - `ip_address: string`

        - `user_agent: string`

      - `UserActor object`

        - `type: optional "user_actor"`

          default: user_actor

        - `email_address: string`

          format: email

        - `ip_address: string`

        - `user_agent: string`

        - `user_id: string`

      - `UnauthenticatedUserActor object`

        - `type: optional "unauthenticated_user_actor"`

          default: unauthenticated_user_actor

        - `ip_address: string`

        - `user_agent: string`

        - `unauthenticated_email_address: optional string or null`

          format: email

      - `AnthropicActor object`

        - `type: optional "anthropic_actor"`

          default: anthropic_actor

        - `email_address: optional string or null`

          format: email

      - `SystemActor object`

        Automated background processing performed by Anthropic systems, acting
        without a user or customer credential.

        - `type: optional "system_actor"`

          default: system_actor

        - `service: optional string or null`

          Name of the automated process that performed the action, when known.

      - `AgentActor object`

        An agent acting under its own identity rather than a user's.

        - `type: optional "agent_actor"`

          default: agent_actor

        - `agent_id: string`

          The agent's ID, such as "cagt_01HX...".

      - `AdminAPIKeyActor object`

        - `type: optional "admin_api_key_actor"`

          default: admin_api_key_actor

        - `admin_api_key_id: string`

        - `ip_address: string`

        - `user_agent: string`

      - `ServiceAccountActor object`

        - `type: optional "service_account_actor"`

          default: service_account_actor

        - `ip_address: string`

        - `service_account_id: string`

        - `user_agent: string`

      - `ScimDirectorySyncActor object`

        - `type: optional "scim_directory_sync_actor"`

          default: scim_directory_sync_actor

        - `directory_id: string`

        - `workos_event_id: string`

        - `idp_connection_type: optional string or null`

      - `FederatedIdentityActor object`

        A federated external workload authenticated via a verified OIDC token.

        Carries the verified issuer, subject, and audience claims from the
        presented JWT.

        - `type: optional "federated_identity_actor"`

          default: federated_identity_actor

        - `issuer: string`

        - `subject: string`

        - `audience: optional array of string`

        - `ip_address: optional string or null`

        - `user_agent: optional string or null`

      - `FederatedActor object`

        An external identity asserted by a trusted provider (a cloud-provider
        gateway or a customer-registered federation issuer), acting without an
        Anthropic-provisioned account or service account.

        - `type: optional "federated_actor"`

          default: federated_actor

        - `provider: Aws or Azure or Gcp or Oidc`

          - `Aws object`

            Asserting party: the AWS account the organization is bound to.

            - `type: optional "aws"`

              default: aws

            - `account_id: string`

            - `signed_principal: string`

              The AWS-signed ARN of the IAM principal that requested the token.

          - `Azure object`

            Asserting party: the Azure subscription the organization is bound to.

            - `type: optional "azure"`

              default: azure

            - `subscription_id: string`

          - `Gcp object`

            Asserting party: the GCP project the organization is bound to.

            - `type: optional "gcp"`

              default: gcp

            - `project_number: string`

          - `Oidc object`

            Asserting party: a customer-registered OIDC federation issuer.

            - `type: optional "oidc"`

              default: oidc

            - `issuer: optional string or null`

              The federation issuer's URL. Null when the presented credential failed verification.

        - `ip_address: optional string or null`

        - `subject: optional string or null`

          The provider's verified identifier for the caller; its form depends on the provider.

        - `user_agent: optional string or null`

      - `AttestedDeviceActor object`

        An attested mobile device authenticated via Apple App Attest.

        - `type: optional "attested_device_actor"`

          default: attested_device_actor

        - `external_client_id: string`

        - `kid_hash: string`

        - `ip_address: optional string or null`

        - `user_agent: optional string or null`

    - `meeting_assistant_id: string`

      Tagged ID of this run of the meeting assistant, e.g. "mtas_01HX...".

    - `id: optional string`

      Unique identifier for the activity, e.g. "activity_abcd1234".

    - `claude_project_id: optional string or null`

      Tagged ID of the Claude project the meeting's notes are written to, e.g. "claude_proj_01HX..."; absent when the assistant was not tied to a project.

    - `created_at: optional string`

      When this activity occurred.

      format: date-time

    - `join_failure_reason: optional "assistant_error" or "audio_check_failed" or "not_admitted" or 4 more or null`

      Why the assistant did not join; set only when `action` is `join_failed`.

      - `"assistant_error"`

      - `"audio_check_failed"`

      - `"not_admitted"`

      - `"stopped_before_join"`

      - `"unspecified"`

      - `"verification_challenge"`

      - `"wrong_account"`

    - `leave_cause: optional "asked_to_leave" or "meeting_ended" or "meeting_idle" or 6 more or null`

      Why the assistant left; set only when `action` is `ended`.

      - `"asked_to_leave"`

      - `"meeting_ended"`

      - `"meeting_idle"`

      - `"notice_not_posted"`

      - `"participants_not_verified"`

      - `"removed_by_host"`

      - `"service_ended"`

      - `"stop_requested"`

      - `"unspecified"`

    - `meeting_digest: optional string or null`

      Keyed hash of the meeting's code or ID, as on `meeting_assistant_started`.

    - `organization_id: optional string or null`

      Organization ID this activity is associated with.

    - `organization_uuid: optional string or null`

      Organization UUID where the activity occurred. Null when the activity is not tied to an organization (for example, login and logout events or calls to the Compliance API).

    - `trusted_guest_id: optional string or null`

      Tagged ID of the guest, as on `meeting_trusted_guest_added`. Set only when `action` is `guest_trusted` or `guest_trust_removed`, and absent for a guest who has no lasting ID, such as someone who joined by phone.
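
    The fields `join_failure_reason`, `leave_cause`, and `trusted_guest_id` are each set only for particular values of `action`, so it is natural to branch on `action` before reading them. A minimal sketch follows; the names `AssistantUpdate` and `summarizeUpdate` and the wording of the summaries are hypothetical.

    ```typescript
    // Hypothetical names; only the fields this example needs are modeled.
    interface AssistantUpdate {
      action: string;
      join_failure_reason?: string | null;
      leave_cause?: string | null;
      trusted_guest_id?: string | null;
    }

    function summarizeUpdate(update: AssistantUpdate): string {
      switch (update.action) {
        case "join_failed":
          return `join failed: ${update.join_failure_reason ?? "no reason given"}`;
        case "ended":
          return `left: ${update.leave_cause ?? "no reason given"}`;
        case "guest_trusted":
        case "guest_trust_removed":
          // Guests without a lasting ID (such as phone callers) have no trusted_guest_id.
          return `${update.action}: ${update.trusted_guest_id ?? "guest without a lasting ID"}`;
        case "paused":
        case "resumed":
          // These record a request, which may not have taken effect.
          return `${update.action} (requested)`;
        default:
          // `joined`, `unspecified`, and unknown values have no action-specific field here.
          return update.action;
      }
    }
    ```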

  - `MeetingNotesDistributed object`

    The Claude Meetings assistant's notes were distributed after the meeting, or could not be distributed.

    - `type: optional "meeting_notes_distributed"`

      default: meeting_notes_distributed

    - `actor: APIActor or UserActor or UnauthenticatedUserActor or 9 more`

      - `APIActor object`

        - `type: optional "api_actor"`

          default: api_actor

        - `api_key_id: string`

        - `ip_address: string`

        - `user_agent: string`

      - `UserActor object`

        - `type: optional "user_actor"`

          default: user_actor

        - `email_address: string`

          format: email

        - `ip_address: string`

        - `user_agent: string`

        - `user_id: string`

      - `UnauthenticatedUserActor object`

        - `type: optional "unauthenticated_user_actor"`

          default: unauthenticated_user_actor

        - `ip_address: string`

        - `user_agent: string`

        - `unauthenticated_email_address: optional string or null`

          format: email

      - `AnthropicActor object`

        - `type: optional "anthropic_actor"`

          default: anthropic_actor

        - `email_address: optional string or null`

          format: email

      - `SystemActor object`

        Automated background processing performed by Anthropic systems, acting
        without a user or customer credential.

        - `type: optional "system_actor"`

          default: system_actor

        - `service: optional string or null`

          Name of the automated process that performed the action, when known.

      - `AgentActor object`

        An agent acting under its own identity rather than a user's.

        - `type: optional "agent_actor"`

          default: agent_actor

        - `agent_id: string`

          The agent's ID, such as "cagt_01HX...".

      - `AdminAPIKeyActor object`

        - `type: optional "admin_api_key_actor"`

          default: admin_api_key_actor

        - `admin_api_key_id: string`

        - `ip_address: string`

        - `user_agent: string`

      - `ServiceAccountActor object`

        - `type: optional "service_account_actor"`

          default: service_account_actor

        - `ip_address: string`

        - `service_account_id: string`

        - `user_agent: string`

      - `ScimDirectorySyncActor object`

        - `type: optional "scim_directory_sync_actor"`

          default: scim_directory_sync_actor

        - `directory_id: string`

        - `workos_event_id: string`

        - `idp_connection_type: optional string or null`

      - `FederatedIdentityActor object`

        A federated external workload authenticated via a verified OIDC token.

        Carries the verified issuer, subject, and audience claims from the
        presented JWT.

        - `type: optional "federated_identity_actor"`

          default: federated_identity_actor

        - `issuer: string`

        - `subject: string`

        - `audience: optional array of string`

        - `ip_address: optional string or null`

        - `user_agent: optional string or null`

      - `FederatedActor object`

        An external identity asserted by a trusted provider (a cloud-provider
        gateway or a customer-registered federation issuer), acting without an
        Anthropic-provisioned account or service account.

        - `type: optional "federated_actor"`

          default: federated_actor

        - `provider: Aws or Azure or Gcp or Oidc`

          - `Aws object`

            Asserting party: the AWS account the organization is bound to.

            - `type: optional "aws"`

              default: aws

            - `account_id: string`

            - `signed_principal: string`

              The AWS-signed ARN of the IAM principal that requested the token.

          - `Azure object`

            Asserting party: the Azure subscription the organization is bound to.

            - `type: optional "azure"`

              default: azure

            - `subscription_id: string`

          - `Gcp object`

            Asserting party: the GCP project the organization is bound to.

            - `type: optional "gcp"`

              default: gcp

            - `project_number: string`

          - `Oidc object`

            Asserting party: a customer-registered OIDC federation issuer.

            - `type: optional "oidc"`

              default: oidc

            - `issuer: optional string or null`

              The federation issuer's URL. Null when the presented credential failed verification.

        - `ip_address: optional string or null`

        - `subject: optional string or null`

          The provider's verified identifier for the caller; its form depends on the provider.

        - `user_agent: optional string or null`

      - `AttestedDeviceActor object`

        An attested mobile device authenticated via Apple App Attest.

        - `type: optional "attested_device_actor"`

          default: attested_device_actor

        - `external_client_id: string`

        - `kid_hash: string`

        - `ip_address: optional string or null`

        - `user_agent: optional string or null`

    - `claude_project_id: string`

      Tagged ID of the Claude project the meeting's notes are written to, e.g. "claude_proj_01HX..."; the same project the meeting's other records name.

    - `destination: "email" or "unspecified"`

      Where the notes were sent.

      - `"email"`

      - `"unspecified"`

    - `meeting_assistant_id: string`

      Tagged ID of the run of the meeting assistant whose notes these are, e.g. "mtas_01HX...".

    - `outcome: "failed" or "not_sent" or "sent" or "unspecified"`

      Whether the notes were sent.

      - `"failed"`

      - `"not_sent"`

      - `"sent"`

      - `"unspecified"`

    - `visibility: "owner_only" or "recipients" or "unspecified"`

      Who the notes were addressed to.

      - `"owner_only"`

      - `"recipients"`

      - `"unspecified"`

    - `id: optional string`

      Unique identifier for the activity, e.g. "activity_abcd1234".

    - `created_at: optional string`

      When this activity occurred.

      format: date-time

    - `organization_id: optional string or null`

      Organization ID this activity is associated with.

    - `organization_uuid: optional string or null`

      Organization UUID where the activity occurred. Null when the activity is not tied to an organization (for example, login and logout events or calls to the Compliance API).

    - `recipient_count: optional number or null`

      How many people the notes were sent to.
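
    `outcome` and `visibility` can be read together: `outcome` says whether the notes were sent, and `visibility` says who they were addressed to. The sketch below picks out the runs where `outcome` is `sent` and `visibility` is `recipients`. The names `NotesDistributed`, `SharedNotes`, and `notesSentToRecipients` are hypothetical.

    ```typescript
    // Hypothetical names; only the fields this example needs are modeled.
    interface NotesDistributed {
      meeting_assistant_id: string;
      outcome: "failed" | "not_sent" | "sent" | "unspecified";
      visibility: "owner_only" | "recipients" | "unspecified";
      recipient_count?: number | null;
    }

    interface SharedNotes {
      runId: string;
      recipientCount: number | null; // null when the activity gives no count
    }

    function notesSentToRecipients(activities: NotesDistributed[]): SharedNotes[] {
      return activities
        .filter((a) => a.outcome === "sent" && a.visibility === "recipients")
        .map((a) => ({
          runId: a.meeting_assistant_id,
          recipientCount: a.recipient_count ?? null,
        }));
    }
    ```

    Keeping a missing `recipient_count` as `null` avoids reporting an unknown count as zero.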

  - `MeetingTrustedGuestAdded object`

    A member added an external guest to their list of trusted guests for meetings.

    - `type: optional "meeting_trusted_guest_added"`

      default: meeting_trusted_guest_added

    - `actor: APIActor or UserActor or UnauthenticatedUserActor or 9 more`

      - `APIActor object`

        - `type: optional "api_actor"`

          default: api_actor

        - `api_key_id: string`

        - `ip_address: string`

        - `user_agent: string`

      - `UserActor object`

        - `type: optional "user_actor"`

          default: user_actor

        - `email_address: string`

          format: email

        - `ip_address: string`

        - `user_agent: string`

        - `user_id: string`

      - `UnauthenticatedUserActor object`

        - `type: optional "unauthenticated_user_actor"`

          default: unauthenticated_user_actor

        - `ip_address: string`

        - `user_agent: string`

        - `unauthenticated_email_address: optional string or null`

          format: email

      - `AnthropicActor object`

        - `type: optional "anthropic_actor"`

          default: anthropic_actor

        - `email_address: optional string or null`

          format: email

      - `SystemActor object`

        Automated background processing performed by Anthropic systems, acting
        without a user or customer credential.

        - `type: optional "system_actor"`

          default: system_actor

        - `service: optional string or null`

          Name of the automated process that performed the action, when known.

      - `AgentActor object`

        An agent acting under its own identity rather than a user's.

        - `type: optional "agent_actor"`

          default: agent_actor

        - `agent_id: string`

          The agent's ID, such as "cagt_01HX...".

      - `AdminAPIKeyActor object`

        - `type: optional "admin_api_key_actor"`

          default: admin_api_key_actor

        - `admin_api_key_id: string`

        - `ip_address: string`

        - `user_agent: string`

      - `ServiceAccountActor object`

        - `type: optional "service_account_actor"`

          default: service_account_actor

        - `ip_address: string`

        - `service_account_id: string`

        - `user_agent: string`

      - `ScimDirectorySyncActor object`

        - `type: optional "scim_directory_sync_actor"`

          default: scim_directory_sync_actor

        - `directory_id: string`

        - `workos_event_id: string`

        - `idp_connection_type: optional string or null`

      - `FederatedIdentityActor object`

        A federated external workload authenticated via a verified OIDC token.

        Carries the verified issuer, subject, and audience claims from the
        presented JWT.

        - `type: optional "federated_identity_actor"`

          default: federated_identity_actor

        - `issuer: string`

        - `subject: string`

        - `audience: optional array of string`

        - `ip_address: optional string or null`

        - `user_agent: optional string or null`

      - `FederatedActor object`

        An external identity asserted by a trusted provider (a cloud-provider
        gateway or a customer-registered federation issuer), acting without an
        Anthropic-provisioned account or service account.

        - `type: optional "federated_actor"`

          default: federated_actor

        - `provider: Aws or Azure or Gcp or Oidc`

          - `Aws object`

            Asserting party: the AWS account the organization is bound to.

            - `type: optional "aws"`

              default: aws

            - `account_id: string`

            - `signed_principal: string`

              The AWS-signed ARN of the IAM principal that requested the token.

          - `Azure object`

            Asserting party: the Azure subscription the organization is bound to.

            - `type: optional "azure"`

              default: azure

            - `subscription_id: string`

          - `Gcp object`

            Asserting party: the GCP project the organization is bound to.

            - `type: optional "gcp"`

              default: gcp

            - `project_number: string`

          - `Oidc object`

            Asserting party: a customer-registered OIDC federation issuer.

            - `type: optional "oidc"`

              default: oidc

            - `issuer: optional string or null`

              The federation issuer's URL. Null when the presented credential failed verification.

        - `ip_address: optional string or null`

        - `subject: optional string or null`

          The provider's verified identifier for the caller; its form depends on the provider.

        - `user_agent: optional string or null`

      - `AttestedDeviceActor object`

        An attested mobile device authenticated via Apple App Attest.

        - `type: optional "attested_device_actor"`

          default: attested_device_actor

        - `external_client_id: string`

        - `kid_hash: string`

        - `ip_address: optional string or null`

        - `user_agent: optional string or null`

    - `trusted_guest_id: string`

      Tagged ID of the guest, e.g. "mttg_01HX..."; the same for every record of that guest in this organization.

    - `id: optional string`

      Unique identifier for the activity, e.g. "activity_abcd1234".

    - `created_at: optional string`

      When this activity occurred.

      format: date-time

    - `organization_id: optional string or null`

      Organization ID this activity is associated with.

    - `organization_uuid: optional string or null`

      Organization UUID where the activity occurred. Null when the activity is not tied to an organization (for example, login and logout events or calls to the Compliance API).
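
    The `actor` field is a union whose variants can be told apart by `type`, and `FederatedActor` nests a second union in `provider`. A minimal sketch of turning an actor into a display label, covering only some of the variants; the `actorLabel` and `providerLabel` helpers and the label format are hypothetical.

    ```typescript
    // Partial model of the unions above; helper names and label format are hypothetical.
    type FederatedProvider =
      | { type?: "aws"; account_id: string; signed_principal: string }
      | { type?: "azure"; subscription_id: string }
      | { type?: "gcp"; project_number: string }
      | { type?: "oidc"; issuer?: string | null };

    type ActivityActor =
      | { type?: "user_actor"; email_address: string; user_id: string }
      | { type?: "api_actor"; api_key_id: string }
      | { type?: "system_actor"; service?: string | null }
      | { type?: "agent_actor"; agent_id: string }
      | { type?: "federated_actor"; provider: FederatedProvider };

    function providerLabel(provider: FederatedProvider): string {
      switch (provider.type) {
        case "aws":
          return `aws:${provider.signed_principal}`;
        case "azure":
          return `azure:${provider.subscription_id}`;
        case "gcp":
          return `gcp:${provider.project_number}`;
        case "oidc":
          // The issuer is null when the credential failed verification.
          return `oidc:${provider.issuer ?? "unverified"}`;
        default:
          return "unknown provider";
      }
    }

    function actorLabel(actor: ActivityActor): string {
      switch (actor.type) {
        case "user_actor":
          return `user:${actor.email_address}`;
        case "api_actor":
          return `api_key:${actor.api_key_id}`;
        case "system_actor":
          return `system:${actor.service ?? "unknown service"}`;
        case "agent_actor":
          return `agent:${actor.agent_id}`;
        case "federated_actor":
          return `federated:${providerLabel(actor.provider)}`;
        default:
          // Missing `type`, or a variant not modeled above.
          return "unknown actor";
      }
    }
    ```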

  - `MeetingTrustedGuestRemoved object`

    A member removed an external guest from their list of trusted guests for meetings.

    - `type: optional "meeting_trusted_guest_removed"`

      default: meeting_trusted_guest_removed

    - `actor: APIActor or UserActor or UnauthenticatedUserActor or 9 more`

      - `APIActor object`

        - `type: optional "api_actor"`

          default: api_actor

        - `api_key_id: string`

        - `ip_address: string`

        - `user_agent: string`

      - `UserActor object`

        - `type: optional "user_actor"`

          default: user_actor

        - `email_address: string`

          format: email

        - `ip_address: string`

        - `user_agent: string`

        - `user_id: string`

      - `UnauthenticatedUserActor object`

        - `type: optional "unauthenticated_user_actor"`

          default: unauthenticated_user_actor

        - `ip_address: string`

        - `user_agent: string`

        - `unauthenticated_email_address: optional string or null`

          format: email

      - `AnthropicActor object`

        - `type: optional "anthropic_actor"`

          default: anthropic_actor

        - `email_address: optional string or null`

          format: email

      - `SystemActor object`

        Automated background processing performed by Anthropic systems, acting
        without a user or customer credential.

        - `type: optional "system_actor"`

          default: system_actor

        - `service: optional string or null`

          Name of the automated process that performed the action, when known.

      - `AgentActor object`

        An agent acting under its own identity rather than a user's.

        - `type: optional "agent_actor"`

          default: agent_actor

        - `agent_id: string`

          The agent's ID, such as "cagt_01HX...".

      - `AdminAPIKeyActor object`

        - `type: optional "admin_api_key_actor"`

          default: admin_api_key_actor

        - `admin_api_key_id: string`

        - `ip_address: string`

        - `user_agent: string`

      - `ServiceAccountActor object`

        - `type: optional "service_account_actor"`

          default: service_account_actor

        - `ip_address: string`

        - `service_account_id: string`

        - `user_agent: string`

      - `ScimDirectorySyncActor object`

        - `type: optional "scim_directory_sync_actor"`

          default: scim_directory_sync_actor

        - `directory_id: string`

        - `workos_event_id: string`

        - `idp_connection_type: optional string or null`

      - `FederatedIdentityActor object`

        A federated external workload authenticated via a verified OIDC token.

        Carries the verified issuer, subject, and audience claims from the
        presented JWT.

        - `type: optional "federated_identity_actor"`

          default: federated_identity_actor

        - `issuer: string`

        - `subject: string`

        - `audience: optional array of string`

        - `ip_address: optional string or null`

        - `user_agent: optional string or null`

      - `FederatedActor object`

        An external identity asserted by a trusted provider (a cloud-provider
        gateway or a customer-registered federation issuer), acting without an
        Anthropic-provisioned account or service account.

        - `type: optional "federated_actor"`

          default: federated_actor

        - `provider: Aws or Azure or Gcp or Oidc`

          - `Aws object`

            Asserting party: the AWS account the organization is bound to.

            - `type: optional "aws"`

              default: aws

            - `account_id: string`

            - `signed_principal: string`

              The AWS-signed ARN of the IAM principal that requested the token.

          - `Azure object`

            Asserting party: the Azure subscription the organization is bound to.

            - `type: optional "azure"`

              default: azure

            - `subscription_id: string`

          - `Gcp object`

            Asserting party: the GCP project the organization is bound to.

            - `type: optional "gcp"`

              default: gcp

            - `project_number: string`

          - `Oidc object`

            Asserting party: a customer-registered OIDC federation issuer.

            - `type: optional "oidc"`

              default: oidc

            - `issuer: optional string or null`

              The federation issuer's URL. Null when the presented credential failed verification.

        - `ip_address: optional string or null`

        - `subject: optional string or null`

          The provider's verified identifier for the caller; its form depends on the provider.

        - `user_agent: optional string or null`

      - `AttestedDeviceActor object`

        An attested mobile device authenticated via Apple App Attest.

        - `type: optional "attested_device_actor"`

          default: attested_device_actor

        - `external_client_id: string`

        - `kid_hash: string`

        - `ip_address: optional string or null`

        - `user_agent: optional string or null`

    - `trusted_guest_id: string`

      Tagged ID of the guest, as on `meeting_trusted_guest_added`.

    - `id: optional string`

      Unique identifier for the activity, e.g. "activity_abcd1234".

    - `created_at: optional string`

      When this activity occurred.

      format: date-time

    - `organization_id: optional string or null`

      Organization ID this activity is associated with.

    - `organization_uuid: optional string or null`

      Organization UUID where the activity occurred. Null when the activity is not tied to an organization (for example, login and logout events or calls to the Compliance API).
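
    Because `trusted_guest_id` stays the same for a guest within an organization, added and removed activities can be replayed in time order to estimate each member's trusted-guest list. This is a minimal sketch, assuming the member appears as a `UserActor`, all activities come from one organization, and the input covers the full history. The names `GuestActivity` and `replayTrustedGuests` are hypothetical.

    ```typescript
    // Hypothetical names; only the fields this example needs are modeled.
    interface GuestActivity {
      type: "meeting_trusted_guest_added" | "meeting_trusted_guest_removed";
      actor: { user_id?: string };
      trusted_guest_id: string;
      created_at?: string;
    }

    // Returns a map from member user_id to the guest IDs that member currently trusts.
    // Assumption: the input is one organization's complete history of these activities.
    function replayTrustedGuests(activities: GuestActivity[]): Record<string, string[]> {
      // Skip records that cannot be ordered or attributed, then sort oldest first.
      const ordered = activities
        .filter((a) => a.created_at !== undefined && a.actor.user_id !== undefined)
        .sort((a, b) => Date.parse(a.created_at!) - Date.parse(b.created_at!));

      const lists: Record<string, string[]> = {};
      for (const a of ordered) {
        const member = a.actor.user_id!;
        // Drop the guest first so a repeated add does not create a duplicate.
        const others = (lists[member] ?? []).filter((id) => id !== a.trusted_guest_id);
        lists[member] =
          a.type === "meeting_trusted_guest_added" ? others.concat(a.trusted_guest_id) : others;
      }
      return lists;
    }
    ```

    Sorting on `created_at` keeps the result independent of the order in which pages were fetched.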

  - `OrgAnalyticsAPICapabilityUpdated object`

    The organization's `analytics_api` capability was enabled or disabled.

    - `type: optional "org_analytics_api_capability_updated"`

      default: org_analytics_api_capability_updated

    - `actor: APIActor or UserActor or UnauthenticatedUserActor or 9 more`

      - `APIActor object`

        - `type: optional "api_actor"`

          default: api_actor

        - `api_key_id: string`

        - `ip_address: string`

        - `user_agent: string`

      - `UserActor object`

        - `type: optional "user_actor"`

          default: user_actor

        - `email_address: string`

          format: email

        - `ip_address: string`

        - `user_agent: string`

        - `user_id: string`

      - `UnauthenticatedUserActor object`

        - `type: optional "unauthenticated_user_actor"`

          default: unauthenticated_user_actor

        - `ip_address: string`

        - `user_agent: string`

        - `unauthenticated_email_address: optional string or null`

          format: email

      - `AnthropicActor object`

        - `type: optional "anthropic_actor"`

          default: anthropic_actor

        - `email_address: optional string or null`

          format: email

      - `SystemActor object`

        Automated background processing performed by Anthropic systems, acting
        without a user or customer credential.

        - `type: optional "system_actor"`

          default: system_actor

        - `service: optional string or null`

          Name of the automated process that performed the action, when known.

      - `AgentActor object`

        An agent acting under its own identity rather than a user's.

        - `type: optional "agent_actor"`

          default: agent_actor

        - `agent_id: string`

          The agent's ID, such as "cagt_01HX...".

      - `AdminAPIKeyActor object`

        - `type: optional "admin_api_key_actor"`

          default: admin_api_key_actor

        - `admin_api_key_id: string`

        - `ip_address: string`

        - `user_agent: string`

      - `ServiceAccountActor object`

        - `type: optional "service_account_actor"`

          default: service_account_actor

        - `ip_address: string`

        - `service_account_id: string`

        - `user_agent: string`

      - `ScimDirectorySyncActor object`

        - `type: optional "scim_directory_sync_actor"`

          default: scim_directory_sync_actor

        - `directory_id: string`

        - `workos_event_id: string`

        - `idp_connection_type: optional string or null`

      - `FederatedIdentityActor object`

        A federated external workload authenticated via a verified OIDC token.

        Carries the verified issuer, subject, and audience claims from the
        presented JWT.

        - `type: optional "federated_identity_actor"`

          default: federated_identity_actor

        - `issuer: string`

        - `subject: string`

        - `audience: optional array of string`

        - `ip_address: optional string or null`

        - `user_agent: optional string or null`

      - `FederatedActor object`

        An external identity asserted by a trusted provider — a cloud-provider
        gateway or a customer-registered federation issuer — acting without an
        Anthropic-provisioned account or service account.

        - `type: optional "federated_actor"`

          default: federated_actor

        - `provider: Aws or Azure or Gcp or Oidc`

          - `Aws object`

            Asserting party: the AWS account the organization is bound to.

            - `type: optional "aws"`

              default: aws

            - `account_id: string`

            - `signed_principal: string`

              The AWS-signed ARN of the IAM principal that requested the token.

          - `Azure object`

            Asserting party: the Azure subscription the organization is bound to.

            - `type: optional "azure"`

              default: azure

            - `subscription_id: string`

          - `Gcp object`

            Asserting party: the GCP project the organization is bound to.

            - `type: optional "gcp"`

              default: gcp

            - `project_number: string`

          - `Oidc object`

            Asserting party: a customer-registered OIDC federation issuer.

            - `type: optional "oidc"`

              default: oidc

            - `issuer: optional string or null`

              The federation issuer's URL. Null when the presented credential failed verification.

        - `ip_address: optional string or null`

        - `subject: optional string or null`

          The provider's verified identifier for the caller; its form depends on the provider.

        - `user_agent: optional string or null`

      - `AttestedDeviceActor object`

        An attested mobile device authenticated via Apple App Attest.

        - `type: optional "attested_device_actor"`

          default: attested_device_actor

        - `external_client_id: string`

        - `kid_hash: string`

        - `ip_address: optional string or null`

        - `user_agent: optional string or null`

    - `id: optional string`

      Unique identifier for the activity, e.g. 'activity_abcd1234'.

    - `created_at: optional string`

      When this activity occurred.

      format: date-time

    - `current_value: optional boolean or null`

      Whether the analytics API capability is enabled immediately after this change.

    - `organization_id: optional string or null`

      ID of the organization this activity is associated with.

    - `organization_uuid: optional string or null`

      Organization UUID where the activity occurred. Null when the activity is not tied to an organization (for example, login and logout events or calls to the Compliance API).

    - `previous_value: optional boolean or null`

      Whether the analytics API capability was enabled immediately before this change.
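
    A single activity type covers both enabling and disabling, so the direction has to be read from `previous_value` and `current_value`, either of which can be absent or null. A minimal sketch follows; the names `AnalyticsCapabilityUpdate`, `Transition`, and `classifyChange` are hypothetical, and trusting `current_value` when `previous_value` is missing is an assumption.

    ```typescript
    // Hypothetical type: only the fields of this activity that the sketch reads.
    interface AnalyticsCapabilityUpdate {
      previous_value?: boolean | null;
      current_value?: boolean | null;
    }

    type Transition = "enabled" | "disabled" | "unchanged" | "unknown";

    // Hypothetical helper: reports the direction of the change.
    function classifyChange(activity: AnalyticsCapabilityUpdate): Transition {
      // Normalize absent fields to null so both cases are handled alike.
      const before = activity.previous_value ?? null;
      const after = activity.current_value ?? null;

      // Without the resulting value, the direction cannot be determined.
      if (after === null) return "unknown";
      if (before === after) return "unchanged";

      // Assumption: a missing previous value does not invalidate the new one.
      return after ? "enabled" : "disabled";
    }
    ```

    Returning `"unknown"` avoids reporting a null `current_value` as a disabled capability.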

  - `OrgBanAppealSubmitted object`

    A member asked Anthropic to review a ban on the organization.

    - `type: optional "org_ban_appeal_submitted"`

      default: org_ban_appeal_submitted

    - `actor: APIActor or UserActor or UnauthenticatedUserActor or 9 more`

      - `APIActor object`

        - `type: optional "api_actor"`

          default: api_actor

        - `api_key_id: string`

        - `ip_address: string`

        - `user_agent: string`

      - `UserActor object`

        - `type: optional "user_actor"`

          default: user_actor

        - `email_address: string`

          format: email

        - `ip_address: string`

        - `user_agent: string`

        - `user_id: string`

      - `UnauthenticatedUserActor object`

        - `type: optional "unauthenticated_user_actor"`

          default: unauthenticated_user_actor

        - `ip_address: string`

        - `user_agent: string`

        - `unauthenticated_email_address: optional string or null`

          format: email

      - `AnthropicActor object`

        - `type: optional "anthropic_actor"`

          default: anthropic_actor

        - `email_address: optional string or null`

          format: email

      - `SystemActor object`

        Automated background processing performed by Anthropic systems, acting
        without a user or customer credential.

        - `type: optional "system_actor"`

          default: system_actor

        - `service: optional string or null`

          Name of the automated process that performed the action, when known.

      - `AgentActor object`

        An agent acting under its own identity rather than a user's.

        - `type: optional "agent_actor"`

          default: agent_actor

        - `agent_id: string`

          The agent's ID, such as "cagt_01HX...".

      - `AdminAPIKeyActor object`

        - `type: optional "admin_api_key_actor"`

          default: admin_api_key_actor

        - `admin_api_key_id: string`

        - `ip_address: string`

        - `user_agent: string`

      - `ServiceAccountActor object`

        - `type: optional "service_account_actor"`

          default: service_account_actor

        - `ip_address: string`

        - `service_account_id: string`

        - `user_agent: string`

      - `ScimDirectorySyncActor object`

        - `type: optional "scim_directory_sync_actor"`

          default: scim_directory_sync_actor

        - `directory_id: string`

        - `workos_event_id: string`

        - `idp_connection_type: optional string or null`

      - `FederatedIdentityActor object`

        A federated external workload authenticated via a verified OIDC token.

        Carries the verified issuer, subject, and audience claims from the
        presented JWT.

        - `type: optional "federated_identity_actor"`

          default: federated_identity_actor

        - `issuer: string`

        - `subject: string`

        - `audience: optional array of string`

        - `ip_address: optional string or null`

        - `user_agent: optional string or null`

      - `FederatedActor object`

        An external identity asserted by a trusted provider — a cloud-provider
        gateway or a customer-registered federation issuer — acting without an
        Anthropic-provisioned account or service account.

        - `type: optional "federated_actor"`

          default: federated_actor

        - `provider: Aws or Azure or Gcp or Oidc`

          - `Aws object`

            Asserting party: the AWS account the organization is bound to.

            - `type: optional "aws"`

              default: aws

            - `account_id: string`

            - `signed_principal: string`

              The AWS-signed ARN of the IAM principal that requested the token.

          - `Azure object`

            Asserting party: the Azure subscription the organization is bound to.

            - `type: optional "azure"`

              default: azure

            - `subscription_id: string`

          - `Gcp object`

            Asserting party: the GCP project the organization is bound to.

            - `type: optional "gcp"`

              default: gcp

            - `project_number: string`

          - `Oidc object`

            Asserting party: a customer-registered OIDC federation issuer.

            - `type: optional "oidc"`

              default: oidc

            - `issuer: optional string or null`

              The federation issuer's URL. Null when the presented credential failed verification.

        - `ip_address: optional string or null`

        - `subject: optional string or null`

          The provider's verified identifier for the caller; its form depends on the provider.

        - `user_agent: optional string or null`

      - `AttestedDeviceActor object`

        An attested mobile device authenticated via Apple App Attest.

        - `type: optional "attested_device_actor"`

          default: attested_device_actor

        - `external_client_id: string`

        - `kid_hash: string`

        - `ip_address: optional string or null`

        - `user_agent: optional string or null`

    - `id: optional string`

      Unique identifier for the activity, e.g. 'activity_abcd1234'.

    - `created_at: optional string`

      When this activity occurred.

      format: date-time

    - `organization_id: optional string or null`

      ID of the organization this activity is associated with.

    - `organization_uuid: optional string or null`

      Organization UUID where the activity occurred. Null when the activity is not tied to an organization (for example, login and logout events or calls to the Compliance API).
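
    The `actor` field is a union of twelve object shapes, each with its own `type` value and identifying fields. One way to model it is a discriminated union, sketched here with a subset of each shape's fields. The names `Actor` and `actorIdentifier` are hypothetical, the choice of identifying field per actor is a judgment call, and the sketch marks `type` optional, as the schema does.

    ```typescript
    // Hypothetical type: a subset of the documented fields for each actor.
    type Actor =
      | { type?: "api_actor"; api_key_id: string }
      | { type?: "user_actor"; user_id: string }
      | { type?: "unauthenticated_user_actor"; unauthenticated_email_address?: string | null }
      | { type?: "anthropic_actor"; email_address?: string | null }
      | { type?: "system_actor"; service?: string | null }
      | { type?: "agent_actor"; agent_id: string }
      | { type?: "admin_api_key_actor"; admin_api_key_id: string }
      | { type?: "service_account_actor"; service_account_id: string }
      | { type?: "scim_directory_sync_actor"; directory_id: string }
      | { type?: "federated_identity_actor"; subject: string }
      | { type?: "federated_actor"; subject?: string | null }
      | { type?: "attested_device_actor"; external_client_id: string };

    // Hypothetical helper: picks one identifying field per actor type,
    // or null when that field is optional and was not supplied, or `type` is missing.
    function actorIdentifier(actor: Actor): string | null {
      switch (actor.type) {
        case "api_actor":
          return actor.api_key_id;
        case "user_actor":
          return actor.user_id;
        case "unauthenticated_user_actor":
          return actor.unauthenticated_email_address ?? null;
        case "anthropic_actor":
          return actor.email_address ?? null;
        case "system_actor":
          return actor.service ?? null;
        case "agent_actor":
          return actor.agent_id;
        case "admin_api_key_actor":
          return actor.admin_api_key_id;
        case "service_account_actor":
          return actor.service_account_id;
        case "scim_directory_sync_actor":
          return actor.directory_id;
        case "federated_identity_actor":
          return actor.subject;
        case "federated_actor":
          return actor.subject ?? null;
        case "attested_device_actor":
          return actor.external_client_id;
        default:
          return null;
      }
    }
    ```

    Switching on `type` lets the compiler narrow each branch to the fields that actor actually carries.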

  - `OrgBulkDeleteInitiated object`

    Organization bulk deletion was initiated.

    - `type: optional "org_bulk_delete_initiated"`

      default: org_bulk_delete_initiated

    - `actor: APIActor or UserActor or UnauthenticatedUserActor or 9 more`

      - `APIActor object`

        - `type: optional "api_actor"`

          default: api_actor

        - `api_key_id: string`

        - `ip_address: string`

        - `user_agent: string`

      - `UserActor object`

        - `type: optional "user_actor"`

          default: user_actor

        - `email_address: string`

          format: email

        - `ip_address: string`

        - `user_agent: string`

        - `user_id: string`

      - `UnauthenticatedUserActor object`

        - `type: optional "unauthenticated_user_actor"`

          default: unauthenticated_user_actor

        - `ip_address: string`

        - `user_agent: string`

        - `unauthenticated_email_address: optional string or null`

          format: email

      - `AnthropicActor object`

        - `type: optional "anthropic_actor"`

          default: anthropic_actor

        - `email_address: optional string or null`

          format: email

      - `SystemActor object`

        Automated background processing performed by Anthropic systems, acting
        without a user or customer credential.

        - `type: optional "system_actor"`

          default: system_actor

        - `service: optional string or null`

          Name of the automated process that performed the action, when known.

      - `AgentActor object`

        An agent acting under its own identity rather than a user's.

        - `type: optional "agent_actor"`

          default: agent_actor

        - `agent_id: string`

          The agent's ID, such as "cagt_01HX...".

      - `AdminAPIKeyActor object`

        - `type: optional "admin_api_key_actor"`

          default: admin_api_key_actor

        - `admin_api_key_id: string`

        - `ip_address: string`

        - `user_agent: string`

      - `ServiceAccountActor object`

        - `type: optional "service_account_actor"`

          default: service_account_actor

        - `ip_address: string`

        - `service_account_id: string`

        - `user_agent: string`

      - `ScimDirectorySyncActor object`

        - `type: optional "scim_directory_sync_actor"`

          default: scim_directory_sync_actor

        - `directory_id: string`

        - `workos_event_id: string`

        - `idp_connection_type: optional string or null`

      - `FederatedIdentityActor object`

        A federated external workload authenticated via a verified OIDC token.

        Carries the verified issuer, subject, and audience claims from the
        presented JWT.

        - `type: optional "federated_identity_actor"`

          default: federated_identity_actor

        - `issuer: string`

        - `subject: string`

        - `audience: optional array of string`

        - `ip_address: optional string or null`

        - `user_agent: optional string or null`

      - `FederatedActor object`

        An external identity asserted by a trusted provider — a cloud-provider
        gateway or a customer-registered federation issuer — acting without an
        Anthropic-provisioned account or service account.

        - `type: optional "federated_actor"`

          default: federated_actor

        - `provider: Aws or Azure or Gcp or Oidc`

          - `Aws object`

            Asserting party: the AWS account the organization is bound to.

            - `type: optional "aws"`

              default: aws

            - `account_id: string`

            - `signed_principal: string`

              The AWS-signed ARN of the IAM principal that requested the token.

          - `Azure object`

            Asserting party: the Azure subscription the organization is bound to.

            - `type: optional "azure"`

              default: azure

            - `subscription_id: string`

          - `Gcp object`

            Asserting party: the GCP project the organization is bound to.

            - `type: optional "gcp"`

              default: gcp

            - `project_number: string`

          - `Oidc object`

            Asserting party: a customer-registered OIDC federation issuer.

            - `type: optional "oidc"`

              default: oidc

            - `issuer: optional string or null`

              The federation issuer's URL. Null when the presented credential failed verification.

        - `ip_address: optional string or null`

        - `subject: optional string or null`

          The provider's verified identifier for the caller; its form depends on the provider.

        - `user_agent: optional string or null`

      - `AttestedDeviceActor object`

        An attested mobile device authenticated via Apple App Attest.

        - `type: optional "attested_device_actor"`

          default: attested_device_actor

        - `external_client_id: string`

        - `kid_hash: string`

        - `ip_address: optional string or null`

        - `user_agent: optional string or null`

    - `id: optional string`

      Unique identifier for the activity, e.g. 'activity_abcd1234'.

    - `created_at: optional string`

      When this activity occurred.

      format: date-time

    - `organization_id: optional string or null`

      ID of the organization this activity is associated with.

    - `organization_uuid: optional string or null`

      Organization UUID where the activity occurred. Null when the activity is not tied to an organization (for example, login and logout events or calls to the Compliance API).
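
    To retrieve only activities of this type, its `type` value can be passed in the `activity_types[]` query parameter. The sketch below only builds the request path. The helper name `activitiesPath` is hypothetical, and repeating the parameter once per value is an assumption about how the array is serialized.

    ```typescript
    // Hypothetical helper: builds the path for GET /v1/compliance/activities
    // filtered to the given activity types.
    function activitiesPath(activityTypes: string[]): string {
      const params = new URLSearchParams();
      for (const activityType of activityTypes) {
        // Assumption: multiple values are sent by repeating the parameter.
        params.append("activity_types[]", activityType);
      }
      // URLSearchParams percent-encodes the brackets in the parameter name.
      const query = params.toString();
      return query ? `/v1/compliance/activities?${query}` : "/v1/compliance/activities";
    }

    const bulkDeletePath = activitiesPath(["org_bulk_delete_initiated"]);
    ```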

  - `OrgCapabilityGrantAdded object`

    A capability grant was added to a workspace, a role, or a cloud account linked in the Verification Portal.

    - `type: optional "org_capability_grant_added"`

      default: org_capability_grant_added

    - `actor: APIActor or UserActor or UnauthenticatedUserActor or 9 more`

      - `APIActor object`

        - `type: optional "api_actor"`

          default: api_actor

        - `api_key_id: string`

        - `ip_address: string`

        - `user_agent: string`

      - `UserActor object`

        - `type: optional "user_actor"`

          default: user_actor

        - `email_address: string`

          format: email

        - `ip_address: string`

        - `user_agent: string`

        - `user_id: string`

      - `UnauthenticatedUserActor object`

        - `type: optional "unauthenticated_user_actor"`

          default: unauthenticated_user_actor

        - `ip_address: string`

        - `user_agent: string`

        - `unauthenticated_email_address: optional string or null`

          format: email

      - `AnthropicActor object`

        - `type: optional "anthropic_actor"`

          default: anthropic_actor

        - `email_address: optional string or null`

          format: email

      - `SystemActor object`

        Automated background processing performed by Anthropic systems, acting
        without a user or customer credential.

        - `type: optional "system_actor"`

          default: system_actor

        - `service: optional string or null`

          Name of the automated process that performed the action, when known.

      - `AgentActor object`

        An agent acting under its own identity rather than a user's.

        - `type: optional "agent_actor"`

          default: agent_actor

        - `agent_id: string`

          The agent's ID, such as "cagt_01HX...".

      - `AdminAPIKeyActor object`

        - `type: optional "admin_api_key_actor"`

          default: admin_api_key_actor

        - `admin_api_key_id: string`

        - `ip_address: string`

        - `user_agent: string`

      - `ServiceAccountActor object`

        - `type: optional "service_account_actor"`

          default: service_account_actor

        - `ip_address: string`

        - `service_account_id: string`

        - `user_agent: string`

      - `ScimDirectorySyncActor object`

        - `type: optional "scim_directory_sync_actor"`

          default: scim_directory_sync_actor

        - `directory_id: string`

        - `workos_event_id: string`

        - `idp_connection_type: optional string or null`

      - `FederatedIdentityActor object`

        A federated external workload authenticated via a verified OIDC token.

        Carries the verified issuer, subject, and audience claims from the
        presented JWT.

        - `type: optional "federated_identity_actor"`

          default: federated_identity_actor

        - `issuer: string`

        - `subject: string`

        - `audience: optional array of string`

        - `ip_address: optional string or null`

        - `user_agent: optional string or null`

      - `FederatedActor object`

        An external identity asserted by a trusted provider — a cloud-provider
        gateway or a customer-registered federation issuer — acting without an
        Anthropic-provisioned account or service account.

        - `type: optional "federated_actor"`

          default: federated_actor

        - `provider: Aws or Azure or Gcp or Oidc`

          - `Aws object`

            Asserting party: the AWS account the organization is bound to.

            - `type: optional "aws"`

              default: aws

            - `account_id: string`

            - `signed_principal: string`

              The AWS-signed ARN of the IAM principal that requested the token.

          - `Azure object`

            Asserting party: the Azure subscription the organization is bound to.

            - `type: optional "azure"`

              default: azure

            - `subscription_id: string`

          - `Gcp object`

            Asserting party: the GCP project the organization is bound to.

            - `type: optional "gcp"`

              default: gcp

            - `project_number: string`

          - `Oidc object`

            Asserting party: a customer-registered OIDC federation issuer.

            - `type: optional "oidc"`

              default: oidc

            - `issuer: optional string or null`

              The federation issuer's URL. Null when the presented credential failed verification.

        - `ip_address: optional string or null`

        - `subject: optional string or null`

          The provider's verified identifier for the caller; its form depends on the provider.

        - `user_agent: optional string or null`

      - `AttestedDeviceActor object`

        An attested mobile device authenticated via Apple App Attest.

        - `type: optional "attested_device_actor"`

          default: attested_device_actor

        - `external_client_id: string`

        - `kid_hash: string`

        - `ip_address: optional string or null`

        - `user_agent: optional string or null`

    - `grant_type: string`

      The type of capability grant that was added.

    - `principal_id: string`

      The principal the grant was added to: the tagged ID of a workspace or role, an AWS account ID, or a Google Cloud project number.

    - `principal_type: "aws_account" or "google_cloud_project" or "rbac_role" or 2 more`

      The kind of principal the grant was added to (values may be added over time).

      - `"aws_account"`

      - `"google_cloud_project"`

      - `"rbac_role"`

      - `"unspecified"`

      - `"workspace"`

    - `id: optional string`

      Unique identifier for the activity, e.g. 'activity_abcd1234'.

    - `created_at: optional string`

      When this activity occurred.

      format: date-time

    - `organization_id: optional string or null`

      ID of the organization this activity is associated with.

    - `organization_uuid: optional string or null`

      Organization UUID where the activity occurred. Null when the activity is not tied to an organization (for example, login and logout events or calls to the Compliance API).
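
    The meaning of `principal_id` depends on `principal_type`, and new `principal_type` values may be added over time. A minimal sketch of tolerant handling follows; the names `GrantPrincipal` and `describePrincipal` and the label wording are hypothetical.

    ```typescript
    // Hypothetical type: principal_type is a plain string because the set of
    // values may grow beyond those documented today.
    interface GrantPrincipal {
      principal_type: string;
      principal_id: string;
    }

    // Hypothetical helper: labels principal_id according to principal_type.
    function describePrincipal(grant: GrantPrincipal): string {
      switch (grant.principal_type) {
        case "aws_account":
          return `AWS account ${grant.principal_id}`;
        case "google_cloud_project":
          return `Google Cloud project number ${grant.principal_id}`;
        case "rbac_role":
          return `role ${grant.principal_id}`;
        case "workspace":
          return `workspace ${grant.principal_id}`;
        default:
          // Covers "unspecified" and any value added later, without throwing.
          return `principal ${grant.principal_id} (${grant.principal_type})`;
      }
    }
    ```

    The `default` branch keeps the raw type in the label, so an unrecognized value is still visible rather than dropped.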

  - `OrgCapabilityGrantRemoved object`

    A capability grant was removed from a workspace, a role, or a cloud account linked in the Verification Portal.

    - `type: optional "org_capability_grant_removed"`

      default: org_capability_grant_removed

    - `actor: APIActor or UserActor or UnauthenticatedUserActor or 9 more`

      - `APIActor object`

        - `type: optional "api_actor"`

          default: api_actor

        - `api_key_id: string`

        - `ip_address: string`

        - `user_agent: string`

      - `UserActor object`

        - `type: optional "user_actor"`

          default: user_actor

        - `email_address: string`

          format: email

        - `ip_address: string`

        - `user_agent: string`

        - `user_id: string`

      - `UnauthenticatedUserActor object`

        - `type: optional "unauthenticated_user_actor"`

          default: unauthenticated_user_actor

        - `ip_address: string`

        - `user_agent: string`

        - `unauthenticated_email_address: optional string or null`

          format: email

      - `AnthropicActor object`

        - `type: optional "anthropic_actor"`

          default: anthropic_actor

        - `email_address: optional string or null`

          format: email

      - `SystemActor object`

        Automated background processing performed by Anthropic systems, acting
        without a user or customer credential.

        - `type: optional "system_actor"`

          default: system_actor

        - `service: optional string or null`

          Name of the automated process that performed the action, when known.

      - `AgentActor object`

        An agent acting under its own identity rather than a user's.

        - `type: optional "agent_actor"`

          default: agent_actor

        - `agent_id: string`

          The agent's ID, such as "cagt_01HX...".

      - `AdminAPIKeyActor object`

        - `type: optional "admin_api_key_actor"`

          default: admin_api_key_actor

        - `admin_api_key_id: string`

        - `ip_address: string`

        - `user_agent: string`

      - `ServiceAccountActor object`

        - `type: optional "service_account_actor"`

          default: service_account_actor

        - `ip_address: string`

        - `service_account_id: string`

        - `user_agent: string`

      - `ScimDirectorySyncActor object`

        - `type: optional "scim_directory_sync_actor"`

          default: scim_directory_sync_actor

        - `directory_id: string`

        - `workos_event_id: string`

        - `idp_connection_type: optional string or null`

      - `FederatedIdentityActor object`

        A federated external workload authenticated via a verified OIDC token.

        Carries the verified issuer, subject, and audience claims from the
        presented JWT.

        - `type: optional "federated_identity_actor"`

          default: federated_identity_actor

        - `issuer: string`

        - `subject: string`

        - `audience: optional array of string`

        - `ip_address: optional string or null`

        - `user_agent: optional string or null`

      - `FederatedActor object`

        An external identity asserted by a trusted provider — a cloud-provider
        gateway or a customer-registered federation issuer — acting without an
        Anthropic-provisioned account or service account.

        - `type: optional "federated_actor"`

          default: federated_actor

        - `provider: Aws or Azure or Gcp or Oidc`

          - `Aws object`

            Asserting party: the AWS account the organization is bound to.

            - `type: optional "aws"`

              default: aws

            - `account_id: string`

            - `signed_principal: string`

              The AWS-signed ARN of the IAM principal that requested the token.

          - `Azure object`

            Asserting party: the Azure subscription the organization is bound to.

            - `type: optional "azure"`

              default: azure

            - `subscription_id: string`

          - `Gcp object`

            Asserting party: the GCP project the organization is bound to.

            - `type: optional "gcp"`

              default: gcp

            - `project_number: string`

          - `Oidc object`

            Asserting party: a customer-registered OIDC federation issuer.

            - `type: optional "oidc"`

              default: oidc

            - `issuer: optional string or null`

              The federation issuer's URL. Null when the presented credential failed verification.

        - `ip_address: optional string or null`

        - `subject: optional string or null`

          The provider's verified identifier for the caller; its form depends on the provider.

        - `user_agent: optional string or null`

      - `AttestedDeviceActor object`

        An attested mobile device authenticated via Apple App Attest.

        - `type: optional "attested_device_actor"`

          default: attested_device_actor

        - `external_client_id: string`

        - `kid_hash: string`

        - `ip_address: optional string or null`

        - `user_agent: optional string or null`

    - `grant_type: string`

      The type of capability grant that was removed.

    - `principal_id: string`

      The principal the grant was removed from: the tagged ID of a workspace or role, an AWS account ID, or a Google Cloud project number.

    - `principal_type: "aws_account" or "google_cloud_project" or "rbac_role" or 2 more`

      The kind of principal the grant was removed from (values may be added over time).

      - `"aws_account"`

      - `"google_cloud_project"`

      - `"rbac_role"`

      - `"unspecified"`

      - `"workspace"`

    - `id: optional string`

      Unique identifier for the activity, e.g. 'activity_abcd1234'.

    - `created_at: optional string`

      When this activity occurred.

      format: date-time

    - `organization_id: optional string or null`

      ID of the organization this activity is associated with.

    - `organization_uuid: optional string or null`

      Organization UUID where the activity occurred. Null when the activity is not tied to an organization (for example, login and logout events or calls to the Compliance API).
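
    Because `org_capability_grant_added` and `org_capability_grant_removed` carry the same `grant_type`, `principal_type`, and `principal_id` fields, replaying them in time order shows which combinations of those fields were added and not removed afterward within a set of activities. In this sketch, `GrantActivity` and `remainingGrants` are hypothetical names, and activities without `type` or `created_at` (both optional) are skipped.

    ```typescript
    // Hypothetical type: the fields shared by the added and removed activities.
    // `type` and `created_at` are optional.
    interface GrantActivity {
      type?: "org_capability_grant_added" | "org_capability_grant_removed";
      grant_type: string;
      principal_type: string;
      principal_id: string;
      created_at?: string;
    }

    // Hypothetical helper: replays activities oldest first and returns the
    // keys of grants that were added and not removed afterward.
    function remainingGrants(activities: GrantActivity[]): Set<string> {
      // Filtering returns a new array, so the caller's array is left unchanged.
      const ordered = activities
        .filter((a) => a.type !== undefined && a.created_at !== undefined)
        .sort((a, b) => Date.parse(a.created_at!) - Date.parse(b.created_at!));

      const active = new Set<string>();
      for (const activity of ordered) {
        // The helper keys each activity by these three fields.
        const key = JSON.stringify([
          activity.principal_type,
          activity.principal_id,
          activity.grant_type,
        ]);
        if (activity.type === "org_capability_grant_added") {
          active.add(key);
        } else {
          active.delete(key);
        }
      }
      return active;
    }
    ```

    The result reflects only the activities passed in, so a grant added before the earliest of them does not appear.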

  - `OrgChatCoworkUnifiedDisabled object`

    The organization's setting for the unified Chat and Cowork experience was turned off.

    - `type: optional "org_chat_cowork_unified_disabled"`

      default: org_chat_cowork_unified_disabled

    - `actor: APIActor or UserActor or UnauthenticatedUserActor or 9 more`

      - `APIActor object`

        - `type: optional "api_actor"`

          default: api_actor

        - `api_key_id: string`

        - `ip_address: string`

        - `user_agent: string`

      - `UserActor object`

        - `type: optional "user_actor"`

          default: user_actor

        - `email_address: string`

          format: email

        - `ip_address: string`

        - `user_agent: string`

        - `user_id: string`

      - `UnauthenticatedUserActor object`

        - `type: optional "unauthenticated_user_actor"`

          default: unauthenticated_user_actor

        - `ip_address: string`

        - `user_agent: string`

        - `unauthenticated_email_address: optional string or null`

          format: email

      - `AnthropicActor object`

        - `type: optional "anthropic_actor"`

          default: anthropic_actor

        - `email_address: optional string or null`

          format: email

      - `SystemActor object`

        Automated background processing performed by Anthropic systems, acting
        without a user or customer credential.

        - `type: optional "system_actor"`

          default: system_actor

        - `service: optional string or null`

          Name of the automated process that performed the action, when known.

      - `AgentActor object`

        An agent acting under its own identity rather than a user's.

        - `type: optional "agent_actor"`

          default: agent_actor

        - `agent_id: string`

          The agent's ID, such as "cagt_01HX...".

      - `AdminAPIKeyActor object`

        - `type: optional "admin_api_key_actor"`

          default: admin_api_key_actor

        - `admin_api_key_id: string`

        - `ip_address: string`

        - `user_agent: string`

      - `ServiceAccountActor object`

        - `type: optional "service_account_actor"`

          default: service_account_actor

        - `ip_address: string`

        - `service_account_id: string`

        - `user_agent: string`

      - `ScimDirectorySyncActor object`

        - `type: optional "scim_directory_sync_actor"`

          default: scim_directory_sync_actor

        - `directory_id: string`

        - `workos_event_id: string`

        - `idp_connection_type: optional string or null`

      - `FederatedIdentityActor object`

        A federated external workload authenticated via a verified OIDC token.

        Carries the verified issuer, subject, and audience claims from the
        presented JWT.

        - `type: optional "federated_identity_actor"`

          default: federated_identity_actor

        - `issuer: string`

        - `subject: string`

        - `audience: optional array of string`

        - `ip_address: optional string or null`

        - `user_agent: optional string or null`

      - `FederatedActor object`

        An external identity asserted by a trusted provider — a cloud-provider
        gateway or a customer-registered federation issuer — acting without an
        Anthropic-provisioned account or service account.

        - `type: optional "federated_actor"`

          default: federated_actor

        - `provider: Aws or Azure or Gcp or Oidc`

          - `Aws object`

            Asserting party: the AWS account the organization is bound to.

            - `type: optional "aws"`

              default: aws

            - `account_id: string`

            - `signed_principal: string`

              The AWS-signed ARN of the IAM principal that requested the token.

          - `Azure object`

            Asserting party: the Azure subscription the organization is bound to.

            - `type: optional "azure"`

              default: azure

            - `subscription_id: string`

          - `Gcp object`

            Asserting party: the GCP project the organization is bound to.

            - `type: optional "gcp"`

              default: gcp

            - `project_number: string`

          - `Oidc object`

            Asserting party: a customer-registered OIDC federation issuer.

            - `type: optional "oidc"`

              default: oidc

            - `issuer: optional string or null`

              The federation issuer's URL. Null when the presented credential failed verification.

        - `ip_address: optional string or null`

        - `subject: optional string or null`

          The provider's verified identifier for the caller; its form depends on the provider.

        - `user_agent: optional string or null`

      - `AttestedDeviceActor object`

        An attested mobile device authenticated via Apple App Attest.

        - `type: optional "attested_device_actor"`

          default: attested_device_actor

        - `external_client_id: string`

        - `kid_hash: string`

        - `ip_address: optional string or null`

        - `user_agent: optional string or null`

    - `id: optional string`

      Unique identifier for the activity, e.g. `activity_abcd1234`.

    - `created_at: optional string`

      When this activity occurred.

      format: date-time

    - `current_value: optional boolean or null`

      Value of the setting immediately after this change.

    - `organization_id: optional string or null`

      ID of the organization this activity is associated with.

    - `organization_uuid: optional string or null`

      UUID of the organization where the activity occurred. Null when the activity is not tied to an organization (for example, login and logout events or calls to the Compliance API).

    - `previous_value: optional boolean or null`

      Value of the setting immediately before this change.
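
    The `provider` field of `FederatedActor` is a union of four variants, and its `type` tag is optional. A minimal sketch of identifying the asserting party, assuming a client narrows on each variant's required field rather than on `type`; the function name `assertingParty` and the output labels are hypothetical, not part of the API.

    ```typescript
    // Shapes mirror the `provider` variants listed for FederatedActor.
    type Aws = { type?: "aws"; account_id: string; signed_principal: string };
    type Azure = { type?: "azure"; subscription_id: string };
    type Gcp = { type?: "gcp"; project_number: string };
    type Oidc = { type?: "oidc"; issuer?: string | null };
    type Provider = Aws | Azure | Gcp | Oidc;

    // Hypothetical helper; the label format is an assumption for illustration.
    function assertingParty(provider: Provider): string {
      // Each cloud variant has a required field that no other variant defines.
      if ("account_id" in provider) return `aws:${provider.account_id}`;
      if ("subscription_id" in provider) return `azure:${provider.subscription_id}`;
      if ("project_number" in provider) return `gcp:${provider.project_number}`;
      // Only Oidc remains. A null issuer means the credential failed verification.
      if (provider.issuer === null) return "oidc:verification-failed";
      return `oidc:${provider.issuer ?? "unknown"}`;
    }
    ```

    Checking `issuer === null` separately keeps a failed verification distinct from an `issuer` field that was simply omitted.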

  - `OrgChatCoworkUnifiedEnabled object`

    The organization's setting for the unified Chat and Cowork experience was turned on.

    - `type: optional "org_chat_cowork_unified_enabled"`

      default: org_chat_cowork_unified_enabled

    - `actor: APIActor or UserActor or UnauthenticatedUserActor or 9 more`

      - `APIActor object`

        - `type: optional "api_actor"`

          default: api_actor

        - `api_key_id: string`

        - `ip_address: string`

        - `user_agent: string`

      - `UserActor object`

        - `type: optional "user_actor"`

          default: user_actor

        - `email_address: string`

          format: email

        - `ip_address: string`

        - `user_agent: string`

        - `user_id: string`

      - `UnauthenticatedUserActor object`

        - `type: optional "unauthenticated_user_actor"`

          default: unauthenticated_user_actor

        - `ip_address: string`

        - `user_agent: string`

        - `unauthenticated_email_address: optional string or null`

          format: email

      - `AnthropicActor object`

        - `type: optional "anthropic_actor"`

          default: anthropic_actor

        - `email_address: optional string or null`

          format: email

      - `SystemActor object`

        Automated background processing performed by Anthropic systems, acting
        without a user or customer credential.

        - `type: optional "system_actor"`

          default: system_actor

        - `service: optional string or null`

          Name of the automated process that performed the action, when known.

      - `AgentActor object`

        An agent acting under its own identity rather than a user's.

        - `type: optional "agent_actor"`

          default: agent_actor

        - `agent_id: string`

          The agent's ID, such as "cagt_01HX...".

      - `AdminAPIKeyActor object`

        - `type: optional "admin_api_key_actor"`

          default: admin_api_key_actor

        - `admin_api_key_id: string`

        - `ip_address: string`

        - `user_agent: string`

      - `ServiceAccountActor object`

        - `type: optional "service_account_actor"`

          default: service_account_actor

        - `ip_address: string`

        - `service_account_id: string`

        - `user_agent: string`

      - `ScimDirectorySyncActor object`

        - `type: optional "scim_directory_sync_actor"`

          default: scim_directory_sync_actor

        - `directory_id: string`

        - `workos_event_id: string`

        - `idp_connection_type: optional string or null`

      - `FederatedIdentityActor object`

        A federated external workload authenticated via a verified OIDC token.

        Carries the verified issuer, subject, and audience claims from the
        presented JWT.

        - `type: optional "federated_identity_actor"`

          default: federated_identity_actor

        - `issuer: string`

        - `subject: string`

        - `audience: optional array of string`

        - `ip_address: optional string or null`

        - `user_agent: optional string or null`

      - `FederatedActor object`

        An external identity asserted by a trusted provider — a cloud-provider
        gateway or a customer-registered federation issuer — acting without an
        Anthropic-provisioned account or service account.

        - `type: optional "federated_actor"`

          default: federated_actor

        - `provider: Aws or Azure or Gcp or Oidc`

          - `Aws object`

            Asserting party: the AWS account the organization is bound to.

            - `type: optional "aws"`

              default: aws

            - `account_id: string`

            - `signed_principal: string`

              The AWS-signed ARN of the IAM principal that requested the token.

          - `Azure object`

            Asserting party: the Azure subscription the organization is bound to.

            - `type: optional "azure"`

              default: azure

            - `subscription_id: string`

          - `Gcp object`

            Asserting party: the GCP project the organization is bound to.

            - `type: optional "gcp"`

              default: gcp

            - `project_number: string`

          - `Oidc object`

            Asserting party: a customer-registered OIDC federation issuer.

            - `type: optional "oidc"`

              default: oidc

            - `issuer: optional string or null`

              The federation issuer's URL. Null when the presented credential failed verification.

        - `ip_address: optional string or null`

        - `subject: optional string or null`

          The provider's verified identifier for the caller; its form depends on the provider.

        - `user_agent: optional string or null`

      - `AttestedDeviceActor object`

        An attested mobile device authenticated via Apple App Attest.

        - `type: optional "attested_device_actor"`

          default: attested_device_actor

        - `external_client_id: string`

        - `kid_hash: string`

        - `ip_address: optional string or null`

        - `user_agent: optional string or null`

    - `id: optional string`

      Unique identifier for the activity, e.g. `activity_abcd1234`.

    - `created_at: optional string`

      When this activity occurred.

      format: date-time

    - `current_value: optional boolean or null`

      Value of the setting immediately after this change.

    - `organization_id: optional string or null`

      ID of the organization this activity is associated with.

    - `organization_uuid: optional string or null`

      UUID of the organization where the activity occurred. Null when the activity is not tied to an organization (for example, login and logout events or calls to the Compliance API).

    - `previous_value: optional boolean or null`

      Value of the setting immediately before this change.
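
    Both `previous_value` and `current_value` can be a boolean, null, or absent. A minimal sketch of rendering the transition for an audit log, assuming `true` means the setting is on; the helper names and the sample values are hypothetical.

    ```typescript
    // Subset of the fields on a boolean setting-change activity.
    interface SettingChange {
      type?: string;
      previous_value?: boolean | null;
      current_value?: boolean | null;
    }

    // Hypothetical helper. Assumption: true maps to "on", false to "off".
    function formatValue(value: boolean | null | undefined): string {
      if (value === null || value === undefined) return "unknown";
      return value ? "on" : "off";
    }

    // Hypothetical helper that renders "before -> after".
    function describeChange(change: SettingChange): string {
      return `${formatValue(change.previous_value)} -> ${formatValue(change.current_value)}`;
    }

    // Illustrative values, not a captured API response.
    const sample: SettingChange = {
      type: "org_chat_cowork_unified_enabled",
      previous_value: false,
      current_value: true,
    };
    console.log(describeChange(sample)); // prints "off -> on"
    ```

    Treating null and absent values as "unknown" avoids reporting a missing value as "off".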

  - `OrgClaudeCodeDataSharingDisabled object`

    Claude Code data sharing was disabled for the organization.

    - `type: optional "org_claude_code_data_sharing_disabled"`

      default: org_claude_code_data_sharing_disabled

    - `actor: APIActor or UserActor or UnauthenticatedUserActor or 9 more`

      - `APIActor object`

        - `type: optional "api_actor"`

          default: api_actor

        - `api_key_id: string`

        - `ip_address: string`

        - `user_agent: string`

      - `UserActor object`

        - `type: optional "user_actor"`

          default: user_actor

        - `email_address: string`

          format: email

        - `ip_address: string`

        - `user_agent: string`

        - `user_id: string`

      - `UnauthenticatedUserActor object`

        - `type: optional "unauthenticated_user_actor"`

          default: unauthenticated_user_actor

        - `ip_address: string`

        - `user_agent: string`

        - `unauthenticated_email_address: optional string or null`

          format: email

      - `AnthropicActor object`

        - `type: optional "anthropic_actor"`

          default: anthropic_actor

        - `email_address: optional string or null`

          format: email

      - `SystemActor object`

        Automated background processing performed by Anthropic systems, acting
        without a user or customer credential.

        - `type: optional "system_actor"`

          default: system_actor

        - `service: optional string or null`

          Name of the automated process that performed the action, when known.

      - `AgentActor object`

        An agent acting under its own identity rather than a user's.

        - `type: optional "agent_actor"`

          default: agent_actor

        - `agent_id: string`

          The agent's ID, such as "cagt_01HX...".

      - `AdminAPIKeyActor object`

        - `type: optional "admin_api_key_actor"`

          default: admin_api_key_actor

        - `admin_api_key_id: string`

        - `ip_address: string`

        - `user_agent: string`

      - `ServiceAccountActor object`

        - `type: optional "service_account_actor"`

          default: service_account_actor

        - `ip_address: string`

        - `service_account_id: string`

        - `user_agent: string`

      - `ScimDirectorySyncActor object`

        - `type: optional "scim_directory_sync_actor"`

          default: scim_directory_sync_actor

        - `directory_id: string`

        - `workos_event_id: string`

        - `idp_connection_type: optional string or null`

      - `FederatedIdentityActor object`

        A federated external workload authenticated via a verified OIDC token.

        Carries the verified issuer, subject, and audience claims from the
        presented JWT.

        - `type: optional "federated_identity_actor"`

          default: federated_identity_actor

        - `issuer: string`

        - `subject: string`

        - `audience: optional array of string`

        - `ip_address: optional string or null`

        - `user_agent: optional string or null`

      - `FederatedActor object`

        An external identity asserted by a trusted provider — a cloud-provider
        gateway or a customer-registered federation issuer — acting without an
        Anthropic-provisioned account or service account.

        - `type: optional "federated_actor"`

          default: federated_actor

        - `provider: Aws or Azure or Gcp or Oidc`

          - `Aws object`

            Asserting party: the AWS account the organization is bound to.

            - `type: optional "aws"`

              default: aws

            - `account_id: string`

            - `signed_principal: string`

              The AWS-signed ARN of the IAM principal that requested the token.

          - `Azure object`

            Asserting party: the Azure subscription the organization is bound to.

            - `type: optional "azure"`

              default: azure

            - `subscription_id: string`

          - `Gcp object`

            Asserting party: the GCP project the organization is bound to.

            - `type: optional "gcp"`

              default: gcp

            - `project_number: string`

          - `Oidc object`

            Asserting party: a customer-registered OIDC federation issuer.

            - `type: optional "oidc"`

              default: oidc

            - `issuer: optional string or null`

              The federation issuer's URL. Null when the presented credential failed verification.

        - `ip_address: optional string or null`

        - `subject: optional string or null`

          The provider's verified identifier for the caller; its form depends on the provider.

        - `user_agent: optional string or null`

      - `AttestedDeviceActor object`

        An attested mobile device authenticated via Apple App Attest.

        - `type: optional "attested_device_actor"`

          default: attested_device_actor

        - `external_client_id: string`

        - `kid_hash: string`

        - `ip_address: optional string or null`

        - `user_agent: optional string or null`

    - `id: optional string`

      Unique identifier for the activity, e.g. `activity_abcd1234`.

    - `created_at: optional string`

      When this activity occurred.

      format: date-time

    - `current_value: optional boolean or null`

      Value of the setting immediately after this change.

    - `organization_id: optional string or null`

      ID of the organization this activity is associated with.

    - `organization_uuid: optional string or null`

      UUID of the organization where the activity occurred. Null when the activity is not tied to an organization (for example, login and logout events or calls to the Compliance API).

    - `previous_value: optional boolean or null`

      Value of the setting immediately before this change.
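
    The twelve `actor` variants carry different fields. A minimal sketch of producing one display label per actor; the choice of field for each variant, the `actorLabel` name, and the label format are assumptions for illustration.

    ```typescript
    // Loose view of an actor: an optional type tag plus variant-specific fields.
    type Actor = { type?: string; [field: string]: unknown };

    // Assumption: which documented field best identifies each variant.
    const ID_FIELD: Record<string, string | undefined> = {
      api_actor: "api_key_id",
      user_actor: "user_id",
      unauthenticated_user_actor: "unauthenticated_email_address",
      anthropic_actor: undefined, // its email_address is always null
      system_actor: "service",
      agent_actor: "agent_id",
      admin_api_key_actor: "admin_api_key_id",
      service_account_actor: "service_account_id",
      scim_directory_sync_actor: "directory_id",
      federated_identity_actor: "subject",
      federated_actor: "subject",
      attested_device_actor: "external_client_id",
    };

    // Hypothetical helper: "type:id" when an ID is present, otherwise the type alone.
    function actorLabel(actor: Actor): string {
      const kind = actor.type ?? "unknown_actor";
      const field = ID_FIELD[kind];
      const value = field === undefined ? undefined : actor[field];
      return typeof value === "string" ? `${kind}:${value}` : kind;
    }
    ```

    Several of these fields are optional or nullable (for example, `service` on `SystemActor`), so the sketch falls back to the bare type when no string value is present.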

  - `OrgClaudeCodeDataSharingEnabled object`

    Claude Code data sharing was enabled for the organization.

    - `type: optional "org_claude_code_data_sharing_enabled"`

      default: org_claude_code_data_sharing_enabled

    - `actor: APIActor or UserActor or UnauthenticatedUserActor or 9 more`

      - `APIActor object`

        - `type: optional "api_actor"`

          default: api_actor

        - `api_key_id: string`

        - `ip_address: string`

        - `user_agent: string`

      - `UserActor object`

        - `type: optional "user_actor"`

          default: user_actor

        - `email_address: string`

          format: email

        - `ip_address: string`

        - `user_agent: string`

        - `user_id: string`

      - `UnauthenticatedUserActor object`

        - `type: optional "unauthenticated_user_actor"`

          default: unauthenticated_user_actor

        - `ip_address: string`

        - `user_agent: string`

        - `unauthenticated_email_address: optional string or null`

          format: email

      - `AnthropicActor object`

        - `type: optional "anthropic_actor"`

          default: anthropic_actor

        - `email_address: optional string or null`

          format: email

      - `SystemActor object`

        Automated background processing performed by Anthropic systems, acting
        without a user or customer credential.

        - `type: optional "system_actor"`

          default: system_actor

        - `service: optional string or null`

          Name of the automated process that performed the action, when known.

      - `AgentActor object`

        An agent acting under its own identity rather than a user's.

        - `type: optional "agent_actor"`

          default: agent_actor

        - `agent_id: string`

          The agent's ID, such as "cagt_01HX...".

      - `AdminAPIKeyActor object`

        - `type: optional "admin_api_key_actor"`

          default: admin_api_key_actor

        - `admin_api_key_id: string`

        - `ip_address: string`

        - `user_agent: string`

      - `ServiceAccountActor object`

        - `type: optional "service_account_actor"`

          default: service_account_actor

        - `ip_address: string`

        - `service_account_id: string`

        - `user_agent: string`

      - `ScimDirectorySyncActor object`

        - `type: optional "scim_directory_sync_actor"`

          default: scim_directory_sync_actor

        - `directory_id: string`

        - `workos_event_id: string`

        - `idp_connection_type: optional string or null`

      - `FederatedIdentityActor object`

        A federated external workload authenticated via a verified OIDC token.

        Carries the verified issuer, subject, and audience claims from the
        presented JWT.

        - `type: optional "federated_identity_actor"`

          default: federated_identity_actor

        - `issuer: string`

        - `subject: string`

        - `audience: optional array of string`

        - `ip_address: optional string or null`

        - `user_agent: optional string or null`

      - `FederatedActor object`

        An external identity asserted by a trusted provider — a cloud-provider
        gateway or a customer-registered federation issuer — acting without an
        Anthropic-provisioned account or service account.

        - `type: optional "federated_actor"`

          default: federated_actor

        - `provider: Aws or Azure or Gcp or Oidc`

          - `Aws object`

            Asserting party: the AWS account the organization is bound to.

            - `type: optional "aws"`

              default: aws

            - `account_id: string`

            - `signed_principal: string`

              The AWS-signed ARN of the IAM principal that requested the token.

          - `Azure object`

            Asserting party: the Azure subscription the organization is bound to.

            - `type: optional "azure"`

              default: azure

            - `subscription_id: string`

          - `Gcp object`

            Asserting party: the GCP project the organization is bound to.

            - `type: optional "gcp"`

              default: gcp

            - `project_number: string`

          - `Oidc object`

            Asserting party: a customer-registered OIDC federation issuer.

            - `type: optional "oidc"`

              default: oidc

            - `issuer: optional string or null`

              The federation issuer's URL. Null when the presented credential failed verification.

        - `ip_address: optional string or null`

        - `subject: optional string or null`

          The provider's verified identifier for the caller; its form depends on the provider.

        - `user_agent: optional string or null`

      - `AttestedDeviceActor object`

        An attested mobile device authenticated via Apple App Attest.

        - `type: optional "attested_device_actor"`

          default: attested_device_actor

        - `external_client_id: string`

        - `kid_hash: string`

        - `ip_address: optional string or null`

        - `user_agent: optional string or null`

    - `id: optional string`

      Unique identifier for the activity, e.g. `activity_abcd1234`.

    - `created_at: optional string`

      When this activity occurred.

      format: date-time

    - `current_value: optional boolean or null`

      Value of the setting immediately after this change.

    - `organization_id: optional string or null`

      ID of the organization this activity is associated with.

    - `organization_uuid: optional string or null`

      UUID of the organization where the activity occurred. Null when the activity is not tied to an organization (for example, login and logout events or calls to the Compliance API).

    - `previous_value: optional boolean or null`

      Value of the setting immediately before this change.
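
    Enabling and disabling data sharing are recorded as two separate activity types, so tracking the setting means requesting both. A minimal sketch of building the request path, assuming these `type` values are accepted by `activity_types[]` and that multiple values are sent as repeated query keys; `activitiesPath` is a hypothetical helper, and authentication is omitted.

    ```typescript
    // Hypothetical helper. Assumption: array filters use repeated `activity_types[]` keys.
    function activitiesPath(activityTypes: string[]): string {
      const params = new URLSearchParams();
      for (const activityType of activityTypes) {
        params.append("activity_types[]", activityType);
      }
      // URLSearchParams percent-encodes the brackets as %5B%5D.
      return `/v1/compliance/activities?${params.toString()}`;
    }

    const dataSharingPath = activitiesPath([
      "org_claude_code_data_sharing_disabled",
      "org_claude_code_data_sharing_enabled",
    ]);
    console.log(dataSharingPath);
    ```

    This filter cannot be combined with `exclude_activity_types[]`, and the caller still needs to page until `has_more` is `false`.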

  - `OrgClaudeCodeDesktopDisabled object`

    Claude Code Desktop was disabled for the organization.

    - `type: optional "org_claude_code_desktop_disabled"`

      default: org_claude_code_desktop_disabled

    - `actor: APIActor or UserActor or UnauthenticatedUserActor or 9 more`

      - `APIActor object`

        - `type: optional "api_actor"`

          default: api_actor

        - `api_key_id: string`

        - `ip_address: string`

        - `user_agent: string`

      - `UserActor object`

        - `type: optional "user_actor"`

          default: user_actor

        - `email_address: string`

          format: email

        - `ip_address: string`

        - `user_agent: string`

        - `user_id: string`

      - `UnauthenticatedUserActor object`

        - `type: optional "unauthenticated_user_actor"`

          default: unauthenticated_user_actor

        - `ip_address: string`

        - `user_agent: string`

        - `unauthenticated_email_address: optional string or null`

          format: email

      - `AnthropicActor object`

        - `type: optional "anthropic_actor"`

          default: anthropic_actor

        - `email_address: optional string or null`

          format: email

      - `SystemActor object`

        Automated background processing performed by Anthropic systems, acting
        without a user or customer credential.

        - `type: optional "system_actor"`

          default: system_actor

        - `service: optional string or null`

          Name of the automated process that performed the action, when known.

      - `AgentActor object`

        An agent acting under its own identity rather than a user's.

        - `type: optional "agent_actor"`

          default: agent_actor

        - `agent_id: string`

          The agent's ID, such as "cagt_01HX...".

      - `AdminAPIKeyActor object`

        - `type: optional "admin_api_key_actor"`

          default: admin_api_key_actor

        - `admin_api_key_id: string`

        - `ip_address: string`

        - `user_agent: string`

      - `ServiceAccountActor object`

        - `type: optional "service_account_actor"`

          default: service_account_actor

        - `ip_address: string`

        - `service_account_id: string`

        - `user_agent: string`

      - `ScimDirectorySyncActor object`

        - `type: optional "scim_directory_sync_actor"`

          default: scim_directory_sync_actor

        - `directory_id: string`

        - `workos_event_id: string`

        - `idp_connection_type: optional string or null`

      - `FederatedIdentityActor object`

        A federated external workload authenticated via a verified OIDC token.

        Carries the verified issuer, subject, and audience claims from the
        presented JWT.

        - `type: optional "federated_identity_actor"`

          default: federated_identity_actor

        - `issuer: string`

        - `subject: string`

        - `audience: optional array of string`

        - `ip_address: optional string or null`

        - `user_agent: optional string or null`

      - `FederatedActor object`

        An external identity asserted by a trusted provider — a cloud-provider
        gateway or a customer-registered federation issuer — acting without an
        Anthropic-provisioned account or service account.

        - `type: optional "federated_actor"`

          default: federated_actor

        - `provider: Aws or Azure or Gcp or Oidc`

          - `Aws object`

            Asserting party: the AWS account the organization is bound to.

            - `type: optional "aws"`

              default: aws

            - `account_id: string`

            - `signed_principal: string`

              The AWS-signed ARN of the IAM principal that requested the token.

          - `Azure object`

            Asserting party: the Azure subscription the organization is bound to.

            - `type: optional "azure"`

              default: azure

            - `subscription_id: string`

          - `Gcp object`

            Asserting party: the GCP project the organization is bound to.

            - `type: optional "gcp"`

              default: gcp

            - `project_number: string`

          - `Oidc object`

            Asserting party: a customer-registered OIDC federation issuer.

            - `type: optional "oidc"`

              default: oidc

            - `issuer: optional string or null`

              The federation issuer's URL. Null when the presented credential failed verification.

        - `ip_address: optional string or null`

        - `subject: optional string or null`

          The provider's verified identifier for the caller; its form depends on the provider.

        - `user_agent: optional string or null`

      - `AttestedDeviceActor object`

        An attested mobile device authenticated via Apple App Attest.

        - `type: optional "attested_device_actor"`

          default: attested_device_actor

        - `external_client_id: string`

        - `kid_hash: string`

        - `ip_address: optional string or null`

        - `user_agent: optional string or null`

    - `id: optional string`

      Unique identifier for the activity, e.g. `activity_abcd1234`.

    - `created_at: optional string`

      When this activity occurred.

      format: date-time

    - `current_value: optional boolean or null`

      Value of the setting immediately after this change.

    - `organization_id: optional string or null`

      ID of the organization this activity is associated with.

    - `organization_uuid: optional string or null`

      UUID of the organization where the activity occurred. Null when the activity is not tied to an organization (for example, login and logout events or calls to the Compliance API).

    - `previous_value: optional boolean or null`

      Value of the setting immediately before this change.
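
    The `ip_address` field is required on some actors (such as `UserActor`), optional or null on others (such as `FederatedActor`), and not defined on `AnthropicActor`, `SystemActor`, `AgentActor`, or `ScimDirectorySyncActor`. A minimal sketch of counting activities by source address that tolerates all three cases; the type and function names are hypothetical.

    ```typescript
    // Hypothetical minimal view of an activity: only the actor's address matters here.
    interface ActivityWithActor {
      actor: { type?: string; ip_address?: string | null };
    }

    // Hypothetical helper: count activities per IP, skipping actors without one.
    function countByIp(activities: ActivityWithActor[]): Record<string, number> {
      const counts: Record<string, number> = {};
      for (const activity of activities) {
        const ip = activity.actor.ip_address;
        // Covers both a null value and a variant that has no ip_address field.
        if (ip === null || ip === undefined) continue;
        counts[ip] = (counts[ip] ?? 0) + 1;
      }
      return counts;
    }
    ```

    The totals can be lower than the number of activities, because actors without an address are left out.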

  - `OrgClaudeCodeDesktopEnabled object`

    Claude Code Desktop was enabled for the organization.

    - `type: optional "org_claude_code_desktop_enabled"`

      default: org_claude_code_desktop_enabled

    - `actor: APIActor or UserActor or UnauthenticatedUserActor or 9 more`

      - `APIActor object`

        - `type: optional "api_actor"`

          default: api_actor

        - `api_key_id: string`

        - `ip_address: string`

        - `user_agent: string`

      - `UserActor object`

        - `type: optional "user_actor"`

          default: user_actor

        - `email_address: string`

          format: email

        - `ip_address: string`

        - `user_agent: string`

        - `user_id: string`

      - `UnauthenticatedUserActor object`

        - `type: optional "unauthenticated_user_actor"`

          default: unauthenticated_user_actor

        - `ip_address: string`

        - `user_agent: string`

        - `unauthenticated_email_address: optional string or null`

          format: email

      - `AnthropicActor object`

        - `type: optional "anthropic_actor"`

          default: anthropic_actor

        - `email_address: optional string or null`

          format: email

      - `SystemActor object`

        Automated background processing performed by Anthropic systems, acting
        without a user or customer credential.

        - `type: optional "system_actor"`

          default: system_actor

        - `service: optional string or null`

          Name of the automated process that performed the action, when known.

      - `AgentActor object`

        An agent acting under its own identity rather than a user's.

        - `type: optional "agent_actor"`

          default: agent_actor

        - `agent_id: string`

          The agent's ID, such as "cagt_01HX...".

      - `AdminAPIKeyActor object`

        - `type: optional "admin_api_key_actor"`

          default: admin_api_key_actor

        - `admin_api_key_id: string`

        - `ip_address: string`

        - `user_agent: string`

      - `ServiceAccountActor object`

        - `type: optional "service_account_actor"`

          default: service_account_actor

        - `ip_address: string`

        - `service_account_id: string`

        - `user_agent: string`

      - `ScimDirectorySyncActor object`

        - `type: optional "scim_directory_sync_actor"`

          default: scim_directory_sync_actor

        - `directory_id: string`

        - `workos_event_id: string`

        - `idp_connection_type: optional string or null`

      - `FederatedIdentityActor object`

        A federated external workload authenticated via a verified OIDC token.

        Carries the verified issuer, subject, and audience claims from the
        presented JWT.

        - `type: optional "federated_identity_actor"`

          default: federated_identity_actor

        - `issuer: string`

        - `subject: string`

        - `audience: optional array of string`

        - `ip_address: optional string or null`

        - `user_agent: optional string or null`

      - `FederatedActor object`

        An external identity asserted by a trusted provider — a cloud-provider
        gateway or a customer-registered federation issuer — acting without an
        Anthropic-provisioned account or service account.

        - `type: optional "federated_actor"`

          default: federated_actor

        - `provider: Aws or Azure or Gcp or Oidc`

          - `Aws object`

            Asserting party: the AWS account the organization is bound to.

            - `type: optional "aws"`

              default: aws

            - `account_id: string`

            - `signed_principal: string`

              The AWS-signed ARN of the IAM principal that requested the token.

          - `Azure object`

            Asserting party: the Azure subscription the organization is bound to.

            - `type: optional "azure"`

              default: azure

            - `subscription_id: string`

          - `Gcp object`

            Asserting party: the GCP project the organization is bound to.

            - `type: optional "gcp"`

              default: gcp

            - `project_number: string`

          - `Oidc object`

            Asserting party: a customer-registered OIDC federation issuer.

            - `type: optional "oidc"`

              default: oidc

            - `issuer: optional string or null`

              The federation issuer's URL. Null when the presented credential failed verification.

        - `ip_address: optional string or null`

        - `subject: optional string or null`

          The provider's verified identifier for the caller; its form depends on the provider.

        - `user_agent: optional string or null`

      - `AttestedDeviceActor object`

        An attested mobile device authenticated via Apple App Attest.

        - `type: optional "attested_device_actor"`

          default: attested_device_actor

        - `external_client_id: string`

        - `kid_hash: string`

        - `ip_address: optional string or null`

        - `user_agent: optional string or null`

    - `id: optional string`

      Unique identifier for the activity, e.g. `activity_abcd1234`.

    - `created_at: optional string`

      When this activity occurred.

      format: date-time

    - `current_value: optional boolean or null`

      Value of the setting immediately after this change.

    - `organization_id: optional string or null`

      ID of the organization this activity is associated with.

    - `organization_uuid: optional string or null`

      UUID of the organization where the activity occurred. Null when the activity is not tied to an organization (for example, login and logout events or calls to the Compliance API).

    - `previous_value: optional boolean or null`

      Value of the setting immediately before this change.
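
    The enabled and disabled activities together describe a setting's history. A minimal sketch of finding the most recently recorded Claude Code Desktop state per organization, using the activity `type` to tell whether it was enabled or disabled; the names `DesktopActivity` and `latestDesktopState` are hypothetical.

    ```typescript
    // Hypothetical subset of the two Claude Code Desktop activity shapes.
    interface DesktopActivity {
      type?: "org_claude_code_desktop_enabled" | "org_claude_code_desktop_disabled";
      created_at?: string;
      organization_id?: string | null;
    }

    // Hypothetical helper: keeps the newest known state for each organization.
    function latestDesktopState(activities: DesktopActivity[]): Record<string, boolean> {
      const state: Record<string, boolean> = {};
      const seenAt: Record<string, number | undefined> = {};
      for (const activity of activities) {
        const org = activity.organization_id;
        if (!org || !activity.created_at) continue;
        const at = Date.parse(activity.created_at);
        if (isNaN(at)) continue;
        // The activity type says whether Claude Code Desktop was enabled or disabled.
        if (activity.type === undefined) continue;
        const enabled = activity.type === "org_claude_code_desktop_enabled";
        const previous = seenAt[org];
        if (previous === undefined || at > previous) {
          seenAt[org] = at;
          state[org] = enabled;
        }
      }
      return state;
    }
    ```

    Comparing parsed `created_at` values avoids relying on the order in which activities are returned. The result reflects only the activities passed in, so an organization with no recorded change does not appear.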

  - `OrgClaudeCodeManagedSettingsAssignmentDeactivated object`

    A group with an assigned Claude Code managed-settings profile was deleted, so the profile no longer applies through that group.

    - `type: optional "org_claude_code_managed_settings_assignment_deactivated"`

      default: org_claude_code_managed_settings_assignment_deactivated

    - `actor: APIActor or UserActor or UnauthenticatedUserActor or 9 more`

      - `APIActor object`

        - `type: optional "api_actor"`

          default: api_actor

        - `api_key_id: string`

        - `ip_address: string`

        - `user_agent: string`

      - `UserActor object`

        - `type: optional "user_actor"`

          default: user_actor

        - `email_address: string`

          format: email

        - `ip_address: string`

        - `user_agent: string`

        - `user_id: string`

      - `UnauthenticatedUserActor object`

        - `type: optional "unauthenticated_user_actor"`

          default: unauthenticated_user_actor

        - `ip_address: string`

        - `user_agent: string`

        - `unauthenticated_email_address: optional string or null`

          format: email

      - `AnthropicActor object`

        - `type: optional "anthropic_actor"`

          default: anthropic_actor

        - `email_address: optional string or null`

          format: email

      - `SystemActor object`

        Automated background processing performed by Anthropic systems, acting
        without a user or customer credential.

        - `type: optional "system_actor"`

          default: system_actor

        - `service: optional string or null`

          Name of the automated process that performed the action, when known.

      - `AgentActor object`

        An agent acting under its own identity rather than a user's.

        - `type: optional "agent_actor"`

          default: agent_actor

        - `agent_id: string`

          The agent's ID, such as "cagt_01HX...".

      - `AdminAPIKeyActor object`

        - `type: optional "admin_api_key_actor"`

          default: admin_api_key_actor

        - `admin_api_key_id: string`

        - `ip_address: string`

        - `user_agent: string`

      - `ServiceAccountActor object`

        - `type: optional "service_account_actor"`

          default: service_account_actor

        - `ip_address: string`

        - `service_account_id: string`

        - `user_agent: string`

      - `ScimDirectorySyncActor object`

        - `type: optional "scim_directory_sync_actor"`

          default: scim_directory_sync_actor

        - `directory_id: string`

        - `workos_event_id: string`

        - `idp_connection_type: optional string or null`

      - `FederatedIdentityActor object`

        A federated external workload authenticated via a verified OIDC token.

        Carries the verified issuer, subject, and audience claims from the
        presented JWT.

        - `type: optional "federated_identity_actor"`

          default: federated_identity_actor

        - `issuer: string`

        - `subject: string`

        - `audience: optional array of string`

        - `ip_address: optional string or null`

        - `user_agent: optional string or null`

      - `FederatedActor object`

        An external identity asserted by a trusted provider (a cloud-provider
        gateway or a customer-registered federation issuer), acting without an
        Anthropic-provisioned account or service account.

        - `type: optional "federated_actor"`

          default: federated_actor

        - `provider: Aws or Azure or Gcp or Oidc`

          - `Aws object`

            Asserting party: the AWS account the organization is bound to.

            - `type: optional "aws"`

              default: aws

            - `account_id: string`

            - `signed_principal: string`

              The AWS-signed ARN of the IAM principal that requested the token.

          - `Azure object`

            Asserting party: the Azure subscription the organization is bound to.

            - `type: optional "azure"`

              default: azure

            - `subscription_id: string`

          - `Gcp object`

            Asserting party: the GCP project the organization is bound to.

            - `type: optional "gcp"`

              default: gcp

            - `project_number: string`

          - `Oidc object`

            Asserting party: a customer-registered OIDC federation issuer.

            - `type: optional "oidc"`

              default: oidc

            - `issuer: optional string or null`

              The federation issuer's URL. Null when the presented credential failed verification.

        - `ip_address: optional string or null`

        - `subject: optional string or null`

          The provider's verified identifier for the caller; its form depends on the provider.

        - `user_agent: optional string or null`

      - `AttestedDeviceActor object`

        An attested mobile device authenticated via Apple App Attest.

        - `type: optional "attested_device_actor"`

          default: attested_device_actor

        - `external_client_id: string`

        - `kid_hash: string`

        - `ip_address: optional string or null`

        - `user_agent: optional string or null`

    - `group_id: string`

      Tagged ID (`rbac_group_...`) of the deleted group.

    - `profile_id: string`

      Tagged ID (`cmsp_...`) of the profile that was assigned to the group.

    - `id: optional string`

      Unique identifier for the activity, e.g. `activity_abcd1234`.

    - `created_at: optional string`

      When this activity occurred.

      format: date-time

    - `organization_id: optional string or null`

      ID of the organization this activity is associated with.

    - `organization_uuid: optional string or null`

      Organization UUID where the activity occurred. Null when the activity is not tied to an organization (for example, login and logout events or calls to the Compliance API).

    - `rank: optional number or null`

      The group's place in the ranked list of assignments, where 0 is first.
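
    The `actor` variants carry different identifying fields, and a `rank` of 0 is a valid value rather than an absent one. The sketch below shows one way to turn this activity into an audit line under those constraints. The helper and type names, the choice of which field identifies each actor type, and the sample IDs are assumptions for illustration.

    ```typescript
    // Loose hypothetical actor shape: `type` selects the variant.
    interface ActivityActor {
      type?: string;
      [field: string]: unknown;
    }

    interface AssignmentDeactivated {
      actor: ActivityActor;
      group_id: string;
      profile_id: string;
      rank?: number | null;
    }

    // Assumption: the field chosen for each actor type is the most useful label.
    const ACTOR_ID_FIELD: Record<string, string | undefined> = {
      api_actor: "api_key_id",
      user_actor: "user_id",
      unauthenticated_user_actor: "unauthenticated_email_address",
      anthropic_actor: undefined, // its email_address is always null
      system_actor: "service",
      agent_actor: "agent_id",
      admin_api_key_actor: "admin_api_key_id",
      service_account_actor: "service_account_id",
      scim_directory_sync_actor: "directory_id",
      federated_identity_actor: "subject",
      federated_actor: "subject",
      attested_device_actor: "external_client_id",
    };

    // Returns "type:id", or just the type when the identifying field is absent.
    function actorLabel(actor: ActivityActor): string {
      const kind = actor.type ?? "unknown_actor";
      const field = ACTOR_ID_FIELD[kind];
      const value = field === undefined ? undefined : actor[field];
      return typeof value === "string" ? `${kind}:${value}` : kind;
    }

    function summarize(activity: AssignmentDeactivated): string {
      // Compare against null explicitly: a truthiness check would drop rank 0.
      const place = activity.rank == null ? "rank unknown" : `rank ${activity.rank}`;
      return `${activity.profile_id} no longer applies through ${activity.group_id} (${place}, ${actorLabel(activity.actor)})`;
    }

    // Placeholder IDs, not real identifiers.
    const auditLine = summarize({
      actor: { type: "user_actor", user_id: "user_example" },
      group_id: "rbac_group_example",
      profile_id: "cmsp_example",
      rank: 0,
    });
    // "cmsp_example no longer applies through rbac_group_example (rank 0, user_actor:user_example)"
    ```

    Falling back to the bare type keeps the label usable when an optional field such as `service` is `null`.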

  - `OrgClaudeCodeManagedSettingsAssignmentsUpdated object`

    The organization's Claude Code group-based managed-settings assignment list was replaced. The list consists of the ranked mapping of user groups to settings profiles and an optional catch-all profile for users who are in none of the listed groups.

    - `type: optional "org_claude_code_managed_settings_assignments_updated"`

      default: org_claude_code_managed_settings_assignments_updated

    - `actor: APIActor or UserActor or UnauthenticatedUserActor or 9 more`

      - `APIActor object`

        - `type: optional "api_actor"`

          default: api_actor

        - `api_key_id: string`

        - `ip_address: string`

        - `user_agent: string`

      - `UserActor object`

        - `type: optional "user_actor"`

          default: user_actor

        - `email_address: string`

          format: email

        - `ip_address: string`

        - `user_agent: string`

        - `user_id: string`

      - `UnauthenticatedUserActor object`

        - `type: optional "unauthenticated_user_actor"`

          default: unauthenticated_user_actor

        - `ip_address: string`

        - `user_agent: string`

        - `unauthenticated_email_address: optional string or null`

          format: email

      - `AnthropicActor object`

        - `type: optional "anthropic_actor"`

          default: anthropic_actor

        - `email_address: optional string or null`

          format: email

      - `SystemActor object`

        Automated background processing performed by Anthropic systems, acting
        without a user or customer credential.

        - `type: optional "system_actor"`

          default: system_actor

        - `service: optional string or null`

          Name of the automated process that performed the action, when known.

      - `AgentActor object`

        An agent acting under its own identity rather than a user's.

        - `type: optional "agent_actor"`

          default: agent_actor

        - `agent_id: string`

          The agent's ID, such as "cagt_01HX...".

      - `AdminAPIKeyActor object`

        - `type: optional "admin_api_key_actor"`

          default: admin_api_key_actor

        - `admin_api_key_id: string`

        - `ip_address: string`

        - `user_agent: string`

      - `ServiceAccountActor object`

        - `type: optional "service_account_actor"`

          default: service_account_actor

        - `ip_address: string`

        - `service_account_id: string`

        - `user_agent: string`

      - `ScimDirectorySyncActor object`

        - `type: optional "scim_directory_sync_actor"`

          default: scim_directory_sync_actor

        - `directory_id: string`

        - `workos_event_id: string`

        - `idp_connection_type: optional string or null`

      - `FederatedIdentityActor object`

        A federated external workload authenticated via a verified OIDC token.

        Carries the verified issuer, subject, and audience claims from the
        presented JWT.

        - `type: optional "federated_identity_actor"`

          default: federated_identity_actor

        - `issuer: string`

        - `subject: string`

        - `audience: optional array of string`

        - `ip_address: optional string or null`

        - `user_agent: optional string or null`

      - `FederatedActor object`

        An external identity asserted by a trusted provider (a cloud-provider
        gateway or a customer-registered federation issuer), acting without an
        Anthropic-provisioned account or service account.

        - `type: optional "federated_actor"`

          default: federated_actor

        - `provider: Aws or Azure or Gcp or Oidc`

          - `Aws object`

            Asserting party: the AWS account the organization is bound to.

            - `type: optional "aws"`

              default: aws

            - `account_id: string`

            - `signed_principal: string`

              The AWS-signed ARN of the IAM principal that requested the token.

          - `Azure object`

            Asserting party: the Azure subscription the organization is bound to.

            - `type: optional "azure"`

              default: azure

            - `subscription_id: string`

          - `Gcp object`

            Asserting party: the GCP project the organization is bound to.

            - `type: optional "gcp"`

              default: gcp

            - `project_number: string`

          - `Oidc object`

            Asserting party: a customer-registered OIDC federation issuer.

            - `type: optional "oidc"`

              default: oidc

            - `issuer: optional string or null`

              The federation issuer's URL. Null when the presented credential failed verification.

        - `ip_address: optional string or null`

        - `subject: optional string or null`

          The provider's verified identifier for the caller; its form depends on the provider.

        - `user_agent: optional string or null`

      - `AttestedDeviceActor object`

        An attested mobile device authenticated via Apple App Attest.

        - `type: optional "attested_device_actor"`

          default: attested_device_actor

        - `external_client_id: string`

        - `kid_hash: string`

        - `ip_address: optional string or null`

        - `user_agent: optional string or null`

    - `id: optional string`

      Unique identifier for the activity, e.g. `activity_abcd1234`.

    - `catch_all_profile_id: optional string or null`

      Tagged ID (`cmsp_...`) of the profile applied to users who are in none of the listed groups; unset when the list has no catch-all.

    - `created_at: optional string`

      When this activity occurred.

      format: date-time

    - `current_list_etag: optional string or null`

      The assignment list's version tag immediately after this change.

    - `organization_id: optional string or null`

      ID of the organization this activity is associated with.

    - `organization_uuid: optional string or null`

      Organization UUID where the activity occurred. Null when the activity is not tied to an organization (for example, login and logout events or calls to the Compliance API).

    - `previous_list_etag: optional string or null`

      The assignment list's version tag immediately before this change.

    - `ranked: optional array of object`

      The new group-to-profile assignments, in rank order.

      - `group_id: string`

        Tagged ID (`rbac_group_...`) of the user group.

      - `profile_id: string`

        Tagged ID (`cmsp_...`) of the settings profile.

  - `OrgClaudeCodeManagedSettingsModeUpdated object`

    The organization's Claude Code managed-settings serving mode was switched between the single organization-wide settings document and group-based profiles.

    - `type: optional "org_claude_code_managed_settings_mode_updated"`

      default: org_claude_code_managed_settings_mode_updated

    - `actor: APIActor or UserActor or UnauthenticatedUserActor or 9 more`

      - `APIActor object`

        - `type: optional "api_actor"`

          default: api_actor

        - `api_key_id: string`

        - `ip_address: string`

        - `user_agent: string`

      - `UserActor object`

        - `type: optional "user_actor"`

          default: user_actor

        - `email_address: string`

          format: email

        - `ip_address: string`

        - `user_agent: string`

        - `user_id: string`

      - `UnauthenticatedUserActor object`

        - `type: optional "unauthenticated_user_actor"`

          default: unauthenticated_user_actor

        - `ip_address: string`

        - `user_agent: string`

        - `unauthenticated_email_address: optional string or null`

          format: email

      - `AnthropicActor object`

        - `type: optional "anthropic_actor"`

          default: anthropic_actor

        - `email_address: optional string or null`

          format: email

      - `SystemActor object`

        Automated background processing performed by Anthropic systems, acting
        without a user or customer credential.

        - `type: optional "system_actor"`

          default: system_actor

        - `service: optional string or null`

          Name of the automated process that performed the action, when known.

      - `AgentActor object`

        An agent acting under its own identity rather than a user's.

        - `type: optional "agent_actor"`

          default: agent_actor

        - `agent_id: string`

          The agent's ID, such as "cagt_01HX...".

      - `AdminAPIKeyActor object`

        - `type: optional "admin_api_key_actor"`

          default: admin_api_key_actor

        - `admin_api_key_id: string`

        - `ip_address: string`

        - `user_agent: string`

      - `ServiceAccountActor object`

        - `type: optional "service_account_actor"`

          default: service_account_actor

        - `ip_address: string`

        - `service_account_id: string`

        - `user_agent: string`

      - `ScimDirectorySyncActor object`

        - `type: optional "scim_directory_sync_actor"`

          default: scim_directory_sync_actor

        - `directory_id: string`

        - `workos_event_id: string`

        - `idp_connection_type: optional string or null`

      - `FederatedIdentityActor object`

        A federated external workload authenticated via a verified OIDC token.

        Carries the verified issuer, subject, and audience claims from the
        presented JWT.

        - `type: optional "federated_identity_actor"`

          default: federated_identity_actor

        - `issuer: string`

        - `subject: string`

        - `audience: optional array of string`

        - `ip_address: optional string or null`

        - `user_agent: optional string or null`

      - `FederatedActor object`

        An external identity asserted by a trusted provider (a cloud-provider
        gateway or a customer-registered federation issuer), acting without an
        Anthropic-provisioned account or service account.

        - `type: optional "federated_actor"`

          default: federated_actor

        - `provider: Aws or Azure or Gcp or Oidc`

          - `Aws object`

            Asserting party: the AWS account the organization is bound to.

            - `type: optional "aws"`

              default: aws

            - `account_id: string`

            - `signed_principal: string`

              The AWS-signed ARN of the IAM principal that requested the token.

          - `Azure object`

            Asserting party: the Azure subscription the organization is bound to.

            - `type: optional "azure"`

              default: azure

            - `subscription_id: string`

          - `Gcp object`

            Asserting party: the GCP project the organization is bound to.

            - `type: optional "gcp"`

              default: gcp

            - `project_number: string`

          - `Oidc object`

            Asserting party: a customer-registered OIDC federation issuer.

            - `type: optional "oidc"`

              default: oidc

            - `issuer: optional string or null`

              The federation issuer's URL. Null when the presented credential failed verification.

        - `ip_address: optional string or null`

        - `subject: optional string or null`

          The provider's verified identifier for the caller; its form depends on the provider.

        - `user_agent: optional string or null`

      - `AttestedDeviceActor object`

        An attested mobile device authenticated via Apple App Attest.

        - `type: optional "attested_device_actor"`

          default: attested_device_actor

        - `external_client_id: string`

        - `kid_hash: string`

        - `ip_address: optional string or null`

        - `user_agent: optional string or null`

    - `current_mode: "group_based" or "org_level" or "unspecified"`

      The serving mode immediately after this change.

      - `"group_based"`

      - `"org_level"`

      - `"unspecified"`

    - `previous_mode: "group_based" or "org_level" or "unspecified"`

      The serving mode immediately before this change.

      - `"group_based"`

      - `"org_level"`

      - `"unspecified"`

    - `id: optional string`

      Unique identifier for the activity, e.g. `activity_abcd1234`.

    - `created_at: optional string`

      When this activity occurred.

      format: date-time

    - `organization_id: optional string or null`

      ID of the organization this activity is associated with.

    - `organization_uuid: optional string or null`

      Organization UUID where the activity occurred. Null when the activity is not tied to an organization (for example, login and logout events or calls to the Compliance API).
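
    Since each record holds both `previous_mode` and `current_mode`, a set of these activities can be replayed to estimate the serving mode at a given time. This is a minimal sketch, assuming the input contains every mode change for one organization. `ModeChange`, `modeAt`, and the sample timestamps are hypothetical.

    ```typescript
    type ServingMode = "group_based" | "org_level" | "unspecified";

    // Hypothetical type covering only the fields used here.
    interface ModeChange {
      previous_mode: ServingMode;
      current_mode: ServingMode;
      created_at?: string;
    }

    // Hypothetical helper. Assumption: `changes` is the complete history for one organization.
    function modeAt(changes: ModeChange[], when: Date): ServingMode | undefined {
      // Records without a timestamp cannot be ordered, so they are skipped.
      const dated = changes
        .filter((change) => change.created_at !== undefined)
        .map((change) => ({ change, time: Date.parse(change.created_at as string) }))
        .sort((a, b) => a.time - b.time);
      if (dated.length === 0) return undefined;

      // Before the first change, the mode is that change's previous_mode.
      let mode: ServingMode = dated[0].change.previous_mode;
      for (const { change, time } of dated) {
        if (time > when.getTime()) break;
        mode = change.current_mode;
      }
      return mode;
    }

    // Placeholder records, deliberately out of order.
    const modeChanges: ModeChange[] = [
      { previous_mode: "group_based", current_mode: "org_level", created_at: "2025-03-01T00:00:00Z" },
      { previous_mode: "org_level", current_mode: "group_based", created_at: "2025-01-01T00:00:00Z" },
    ];

    const februaryMode = modeAt(modeChanges, new Date("2025-02-01T00:00:00Z")); // "group_based"
    ```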

  - `OrgClaudeCodeManagedSettingsProfileCreated object`

    A Claude Code managed-settings profile was created for the organization. Profile contents are referenced by identifier and version; the settings document itself is not part of the activity record.

    - `type: optional "org_claude_code_managed_settings_profile_created"`

      default: org_claude_code_managed_settings_profile_created

    - `actor: APIActor or UserActor or UnauthenticatedUserActor or 9 more`

      - `APIActor object`

        - `type: optional "api_actor"`

          default: api_actor

        - `api_key_id: string`

        - `ip_address: string`

        - `user_agent: string`

      - `UserActor object`

        - `type: optional "user_actor"`

          default: user_actor

        - `email_address: string`

          format: email

        - `ip_address: string`

        - `user_agent: string`

        - `user_id: string`

      - `UnauthenticatedUserActor object`

        - `type: optional "unauthenticated_user_actor"`

          default: unauthenticated_user_actor

        - `ip_address: string`

        - `user_agent: string`

        - `unauthenticated_email_address: optional string or null`

          format: email

      - `AnthropicActor object`

        - `type: optional "anthropic_actor"`

          default: anthropic_actor

        - `email_address: optional string or null`

          format: email

      - `SystemActor object`

        Automated background processing performed by Anthropic systems, acting
        without a user or customer credential.

        - `type: optional "system_actor"`

          default: system_actor

        - `service: optional string or null`

          Name of the automated process that performed the action, when known.

      - `AgentActor object`

        An agent acting under its own identity rather than a user's.

        - `type: optional "agent_actor"`

          default: agent_actor

        - `agent_id: string`

          The agent's ID, such as "cagt_01HX...".

      - `AdminAPIKeyActor object`

        - `type: optional "admin_api_key_actor"`

          default: admin_api_key_actor

        - `admin_api_key_id: string`

        - `ip_address: string`

        - `user_agent: string`

      - `ServiceAccountActor object`

        - `type: optional "service_account_actor"`

          default: service_account_actor

        - `ip_address: string`

        - `service_account_id: string`

        - `user_agent: string`

      - `ScimDirectorySyncActor object`

        - `type: optional "scim_directory_sync_actor"`

          default: scim_directory_sync_actor

        - `directory_id: string`

        - `workos_event_id: string`

        - `idp_connection_type: optional string or null`

      - `FederatedIdentityActor object`

        A federated external workload authenticated via a verified OIDC token.

        Carries the verified issuer, subject, and audience claims from the
        presented JWT.

        - `type: optional "federated_identity_actor"`

          default: federated_identity_actor

        - `issuer: string`

        - `subject: string`

        - `audience: optional array of string`

        - `ip_address: optional string or null`

        - `user_agent: optional string or null`

      - `FederatedActor object`

        An external identity asserted by a trusted provider (a cloud-provider
        gateway or a customer-registered federation issuer), acting without an
        Anthropic-provisioned account or service account.

        - `type: optional "federated_actor"`

          default: federated_actor

        - `provider: Aws or Azure or Gcp or Oidc`

          - `Aws object`

            Asserting party: the AWS account the organization is bound to.

            - `type: optional "aws"`

              default: aws

            - `account_id: string`

            - `signed_principal: string`

              The AWS-signed ARN of the IAM principal that requested the token.

          - `Azure object`

            Asserting party: the Azure subscription the organization is bound to.

            - `type: optional "azure"`

              default: azure

            - `subscription_id: string`

          - `Gcp object`

            Asserting party: the GCP project the organization is bound to.

            - `type: optional "gcp"`

              default: gcp

            - `project_number: string`

          - `Oidc object`

            Asserting party: a customer-registered OIDC federation issuer.

            - `type: optional "oidc"`

              default: oidc

            - `issuer: optional string or null`

              The federation issuer's URL. Null when the presented credential failed verification.

        - `ip_address: optional string or null`

        - `subject: optional string or null`

          The provider's verified identifier for the caller; its form depends on the provider.

        - `user_agent: optional string or null`

      - `AttestedDeviceActor object`

        An attested mobile device authenticated via Apple App Attest.

        - `type: optional "attested_device_actor"`

          default: attested_device_actor

        - `external_client_id: string`

        - `kid_hash: string`

        - `ip_address: optional string or null`

        - `user_agent: optional string or null`

    - `current_version: number`

      The profile's initial version number.

    - `profile_id: string`

      Tagged ID (`cmsp_...`) of the created profile.

    - `id: optional string`

      Unique identifier for the activity, e.g. `activity_abcd1234`.

    - `attestations: optional array of object`

      Legal attestations given with this change, such as "safe_for_phi"; empty when the request carried none.

      - `type: string`

        Attestation type, such as "safe_for_phi" (acceptance of the HIPAA notice shown for the change).

      - `content_hash: string`

        Digest identifying the version of the legal text that was accepted. The value is reported by the actor's client and is not verified against a known document.

    - `created_at: optional string`

      When this activity occurred.

      format: date-time

    - `organization_id: optional string or null`

      ID of the organization this activity is associated with.

    - `organization_uuid: optional string or null`

      Organization UUID where the activity occurred. Null when the activity is not tied to an organization (for example, login and logout events or calls to the Compliance API).
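
    Because `content_hash` is client-reported and unverified, a reviewer may want to compare it against digests they already recognize. The sketch below flags attestations that do not match, assuming you maintain your own list of recognized digests per attestation type. It treats digests as opaque strings; `unrecognizedAttestations`, the type names, and the sample digests are hypothetical.

    ```typescript
    interface ProfileAttestation {
      type: string;
      content_hash: string;
    }

    // Hypothetical type covering only the field used here.
    interface ProfileCreated {
      attestations?: ProfileAttestation[];
    }

    // Hypothetical helper. Assumption: `knownHashes` is a list you maintain,
    // mapping each attestation type to the digests you recognize.
    function unrecognizedAttestations(
      activity: ProfileCreated,
      knownHashes: Record<string, string[] | undefined>,
    ): ProfileAttestation[] {
      // An omitted `attestations` field is handled like an empty array.
      return (activity.attestations ?? []).filter(
        (item) => !(knownHashes[item.type] ?? []).includes(item.content_hash),
      );
    }

    // Placeholder digests; the real format is not specified here.
    const flagged = unrecognizedAttestations(
      {
        attestations: [
          { type: "safe_for_phi", content_hash: "digest_known" },
          { type: "safe_for_phi", content_hash: "digest_other" },
        ],
      },
      { safe_for_phi: ["digest_known"] },
    );
    // flagged holds only the "digest_other" entry
    ```

    A match shows only that the client reported a recognized digest, not that the text was displayed.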

  - `OrgClaudeCodeManagedSettingsProfileDeleted object`

    A Claude Code managed-settings profile was deleted.

    - `type: optional "org_claude_code_managed_settings_profile_deleted"`

      default: org_claude_code_managed_settings_profile_deleted

    - `actor: APIActor or UserActor or UnauthenticatedUserActor or 9 more`

      - `APIActor object`

        - `type: optional "api_actor"`

          default: api_actor

        - `api_key_id: string`

        - `ip_address: string`

        - `user_agent: string`

      - `UserActor object`

        - `type: optional "user_actor"`

          default: user_actor

        - `email_address: string`

          format: email

        - `ip_address: string`

        - `user_agent: string`

        - `user_id: string`

      - `UnauthenticatedUserActor object`

        - `type: optional "unauthenticated_user_actor"`

          default: unauthenticated_user_actor

        - `ip_address: string`

        - `user_agent: string`

        - `unauthenticated_email_address: optional string or null`

          format: email

      - `AnthropicActor object`

        - `type: optional "anthropic_actor"`

          default: anthropic_actor

        - `email_address: optional string or null`

          format: email

      - `SystemActor object`

        Automated background processing performed by Anthropic systems, acting
        without a user or customer credential.

        - `type: optional "system_actor"`

          default: system_actor

        - `service: optional string or null`

          Name of the automated process that performed the action, when known.

      - `AgentActor object`

        An agent acting under its own identity rather than a user's.

        - `type: optional "agent_actor"`

          default: agent_actor

        - `agent_id: string`

          The agent's ID, such as "cagt_01HX...".

      - `AdminAPIKeyActor object`

        - `type: optional "admin_api_key_actor"`

          default: admin_api_key_actor

        - `admin_api_key_id: string`

        - `ip_address: string`

        - `user_agent: string`

      - `ServiceAccountActor object`

        - `type: optional "service_account_actor"`

          default: service_account_actor

        - `ip_address: string`

        - `service_account_id: string`

        - `user_agent: string`

      - `ScimDirectorySyncActor object`

        - `type: optional "scim_directory_sync_actor"`

          default: scim_directory_sync_actor

        - `directory_id: string`

        - `workos_event_id: string`

        - `idp_connection_type: optional string or null`

      - `FederatedIdentityActor object`

        A federated external workload authenticated via a verified OIDC token.

        Carries the verified issuer, subject, and audience claims from the
        presented JWT.

        - `type: optional "federated_identity_actor"`

          default: federated_identity_actor

        - `issuer: string`

        - `subject: string`

        - `audience: optional array of string`

        - `ip_address: optional string or null`

        - `user_agent: optional string or null`

      - `FederatedActor object`

        An external identity asserted by a trusted provider (a cloud-provider
        gateway or a customer-registered federation issuer), acting without an
        Anthropic-provisioned account or service account.

        - `type: optional "federated_actor"`

          default: federated_actor

        - `provider: Aws or Azure or Gcp or Oidc`

          - `Aws object`

            Asserting party: the AWS account the organization is bound to.

            - `type: optional "aws"`

              default: aws

            - `account_id: string`

            - `signed_principal: string`

              The AWS-signed ARN of the IAM principal that requested the token.

          - `Azure object`

            Asserting party: the Azure subscription the organization is bound to.

            - `type: optional "azure"`

              default: azure

            - `subscription_id: string`

          - `Gcp object`

            Asserting party: the GCP project the organization is bound to.

            - `type: optional "gcp"`

              default: gcp

            - `project_number: string`

          - `Oidc object`

            Asserting party: a customer-registered OIDC federation issuer.

            - `type: optional "oidc"`

              default: oidc

            - `issuer: optional string or null`

              The federation issuer's URL. Null when the presented credential failed verification.

        - `ip_address: optional string or null`

        - `subject: optional string or null`

          The provider's verified identifier for the caller; its form depends on the provider.

        - `user_agent: optional string or null`

      - `AttestedDeviceActor object`

        An attested mobile device authenticated via Apple App Attest.

        - `type: optional "attested_device_actor"`

          default: attested_device_actor

        - `external_client_id: string`

        - `kid_hash: string`

        - `ip_address: optional string or null`

        - `user_agent: optional string or null`

    - `current_version: number`

      The version number recorded by the deletion.

    - `previous_version: number`

      The profile's last live version number before the deletion.

    - `profile_id: string`

      Tagged ID (`cmsp_...`) of the deleted profile.

    - `id: optional string`

      Unique identifier for the activity, e.g. `activity_abcd1234`.

    - `created_at: optional string`

      When this activity occurred.

      format: date-time

    - `organization_id: optional string or null`

      ID of the organization this activity is associated with.

    - `organization_uuid: optional string or null`

      Organization UUID where the activity occurred. Null when the activity is not tied to an organization (for example, login and logout events or calls to the Compliance API).
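
    Since `previous_version` is the last live version, it can be compared with the latest version a consumer has seen for the same `profile_id`. This is a minimal sketch, assuming you track that latest version yourself from earlier profile activities. `ProfileDeleted`, `checkDeletion`, and the sample values are hypothetical.

    ```typescript
    // Hypothetical type covering only the fields used here.
    interface ProfileDeleted {
      profile_id: string;
      previous_version: number;
      current_version: number;
    }

    type DeletionCheck = "consistent" | "mismatch" | "untracked";

    // Hypothetical helper. Assumption: `lastSeen` maps each profile ID to the
    // most recent version you observed before this deletion.
    function checkDeletion(lastSeen: Map<string, number>, deletion: ProfileDeleted): DeletionCheck {
      const seen = lastSeen.get(deletion.profile_id);
      if (seen === undefined) return "untracked";
      // Compare with previous_version: current_version belongs to the deletion itself.
      return seen === deletion.previous_version ? "consistent" : "mismatch";
    }

    // Placeholder ID and version numbers.
    const lastSeenVersions = new Map<string, number>([["cmsp_example", 2]]);
    const deletionResult = checkDeletion(lastSeenVersions, {
      profile_id: "cmsp_example",
      previous_version: 3,
      current_version: 4,
    }); // "mismatch"
    ```

    A mismatch may indicate that an intermediate activity was missed, for example because paging stopped before `has_more` was `false`.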

  - `OrgClaudeCodeManagedSettingsProfileUpdated object`

    A Claude Code managed-settings profile was updated (renamed, or its settings document replaced). Profile contents are referenced by identifier and version; the settings document itself is not part of the activity record.

    - `type: optional "org_claude_code_managed_settings_profile_updated"`

      default: org_claude_code_managed_settings_profile_updated

    - `actor: APIActor or UserActor or UnauthenticatedUserActor or 9 more`

      - `APIActor object`

        - `type: optional "api_actor"`

          default: api_actor

        - `api_key_id: string`

        - `ip_address: string`

        - `user_agent: string`

      - `UserActor object`

        - `type: optional "user_actor"`

          default: user_actor

        - `email_address: string`

          format: email

        - `ip_address: string`

        - `user_agent: string`

        - `user_id: string`

      - `UnauthenticatedUserActor object`

        - `type: optional "unauthenticated_user_actor"`

          default: unauthenticated_user_actor

        - `ip_address: string`

        - `user_agent: string`

        - `unauthenticated_email_address: optional string or null`

          format: email

      - `AnthropicActor object`

        - `type: optional "anthropic_actor"`

          default: anthropic_actor

        - `email_address: optional string or null`

          format: email

      - `SystemActor object`

        Automated background processing performed by Anthropic systems, acting
        without a user or customer credential.

        - `type: optional "system_actor"`

          default: system_actor

        - `service: optional string or null`

          Name of the automated process that performed the action, when known.

      - `AgentActor object`

        An agent acting under its own identity rather than a user's.

        - `type: optional "agent_actor"`

          default: agent_actor

        - `agent_id: string`

          The agent's ID, such as "cagt_01HX...".

      - `AdminAPIKeyActor object`

        - `type: optional "admin_api_key_actor"`

          default: admin_api_key_actor

        - `admin_api_key_id: string`

        - `ip_address: string`

        - `user_agent: string`

      - `ServiceAccountActor object`

        - `type: optional "service_account_actor"`

          default: service_account_actor

        - `ip_address: string`

        - `service_account_id: string`

        - `user_agent: string`

      - `ScimDirectorySyncActor object`

        - `type: optional "scim_directory_sync_actor"`

          default: scim_directory_sync_actor

        - `directory_id: string`

        - `workos_event_id: string`

        - `idp_connection_type: optional string or null`

      - `FederatedIdentityActor object`

        A federated external workload authenticated via a verified OIDC token.

        Carries the verified issuer, subject, and audience claims from the
        presented JWT.

        - `type: optional "federated_identity_actor"`

          default: federated_identity_actor

        - `issuer: string`

        - `subject: string`

        - `audience: optional array of string`

        - `ip_address: optional string or null`

        - `user_agent: optional string or null`

      - `FederatedActor object`

        An external identity asserted by a trusted provider — a cloud-provider
        gateway or a customer-registered federation issuer — acting without an
        Anthropic-provisioned account or service account.

        - `type: optional "federated_actor"`

          default: federated_actor

        - `provider: Aws or Azure or Gcp or Oidc`

          - `Aws object`

            Asserting party: the AWS account the organization is bound to.

            - `type: optional "aws"`

              default: aws

            - `account_id: string`

            - `signed_principal: string`

              The AWS-signed ARN of the IAM principal that requested the token.

          - `Azure object`

            Asserting party: the Azure subscription the organization is bound to.

            - `type: optional "azure"`

              default: azure

            - `subscription_id: string`

          - `Gcp object`

            Asserting party: the GCP project the organization is bound to.

            - `type: optional "gcp"`

              default: gcp

            - `project_number: string`

          - `Oidc object`

            Asserting party: a customer-registered OIDC federation issuer.

            - `type: optional "oidc"`

              default: oidc

            - `issuer: optional string or null`

              The federation issuer's URL. Null when the presented credential failed verification.
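
          Each provider variant names its asserting party in a different field, so a client can switch on `type` to read it. A minimal sketch (the schema marks `type` optional with a default); `assertingParty` and the sample values are hypothetical.

          ```typescript
          // `type` is optional in the schema, so the helper also handles a missing value.
          type FederatedProvider =
            | { type?: "aws"; account_id: string; signed_principal: string }
            | { type?: "azure"; subscription_id: string }
            | { type?: "gcp"; project_number: string }
            | { type?: "oidc"; issuer?: string | null };

          // Hypothetical helper: returns the asserting party's identifier, or null.
          function assertingParty(provider: FederatedProvider): string | null {
            switch (provider.type) {
              case "aws":
                return provider.account_id;
              case "azure":
                return provider.subscription_id;
              case "gcp":
                return provider.project_number;
              case "oidc":
                // Null when the presented credential failed verification.
                return provider.issuer ?? null;
              case undefined:
                return null;
            }
          }

          // Placeholder values.
          console.log(assertingParty({ type: "gcp", project_number: "123456" })); // prints "123456"
          console.log(assertingParty({ type: "oidc", issuer: null })); // prints null
          ```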

        - `ip_address: optional string or null`

        - `subject: optional string or null`

          The provider's verified identifier for the caller; its form depends on the provider.

        - `user_agent: optional string or null`

      - `AttestedDeviceActor object`

        An attested mobile device authenticated via Apple App Attest.

        - `type: optional "attested_device_actor"`

          default: attested_device_actor

        - `external_client_id: string`

        - `kid_hash: string`

        - `ip_address: optional string or null`

        - `user_agent: optional string or null`
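
      The actor variants above share no common ID field, so attributing an activity means choosing an identifying field per `type`. One possible mapping is sketched here; `actorLabel`, the label format, the choice of field for each variant, and the sample values are hypothetical.

      ```typescript
      // Only the identifying fields are modeled. `type` is optional in the schema.
      type Actor =
        | { type?: "api_actor"; api_key_id: string }
        | { type?: "user_actor"; user_id: string }
        | { type?: "unauthenticated_user_actor"; unauthenticated_email_address?: string | null }
        | { type?: "anthropic_actor"; email_address?: string | null }
        | { type?: "system_actor"; service?: string | null }
        | { type?: "agent_actor"; agent_id: string }
        | { type?: "admin_api_key_actor"; admin_api_key_id: string }
        | { type?: "service_account_actor"; service_account_id: string }
        | { type?: "scim_directory_sync_actor"; directory_id: string }
        | { type?: "federated_identity_actor"; issuer: string; subject: string }
        | { type?: "federated_actor"; subject?: string | null }
        | { type?: "attested_device_actor"; external_client_id: string };

      // Hypothetical helper: picks one identifying value per variant.
      function actorId(actor: Actor): string | null | undefined {
        switch (actor.type) {
          case "api_actor": return actor.api_key_id;
          case "user_actor": return actor.user_id;
          case "unauthenticated_user_actor": return actor.unauthenticated_email_address;
          case "anthropic_actor": return actor.email_address;
          case "system_actor": return actor.service;
          case "agent_actor": return actor.agent_id;
          case "admin_api_key_actor": return actor.admin_api_key_id;
          case "service_account_actor": return actor.service_account_id;
          case "scim_directory_sync_actor": return actor.directory_id;
          // An OIDC subject is unique only within its issuer, so keep both.
          case "federated_identity_actor": return `${actor.issuer}#${actor.subject}`;
          case "federated_actor": return actor.subject;
          case "attested_device_actor": return actor.external_client_id;
          case undefined: return undefined;
        }
      }

      // Hypothetical label format: "<type>:<id>", with a fallback for optional values.
      function actorLabel(actor: Actor): string {
        return `${actor.type ?? "unknown"}:${actorId(actor) ?? "unknown"}`;
      }

      // Placeholder values.
      console.log(actorLabel({ type: "user_actor", user_id: "user_1" })); // prints "user_actor:user_1"
      console.log(actorLabel({ type: "system_actor" })); // prints "system_actor:unknown"
      ```

      Keeping `type` in the label stops IDs from different variants from colliding.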

    - `current_version: number`

      The profile's version number immediately after this change.

    - `previous_version: number`

      The profile's version number immediately before this change.

    - `profile_id: string`

      Tagged ID (cmsp_...) of the updated profile.

    - `id: optional string`

      Unique identifier for the activity, such as "activity_abcd1234".

    - `attestations: optional array of object`

      Legal attestations given with this change, such as "safe_for_phi"; empty when the request carried none.

      - `type: string`

        Attestation type, such as "safe_for_phi" (acceptance of the HIPAA notice shown for the change).

      - `content_hash: string`

        Digest identifying the version of the legal text that was accepted, as reported by the actor's client. It is not verified against a known document.
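
      Since `content_hash` is client-reported, an auditor may want to compare it with digests of legal text they have reviewed. A minimal sketch that treats the digest as an opaque string, assuming you maintain such a list yourself; `KNOWN_HASHES`, `unrecognizedAttestations`, and the hash values are hypothetical.

      ```typescript
      interface ChangeAttestation {
        type: string;
        content_hash: string;
      }

      // Hypothetical, caller-maintained digests of reviewed legal text, keyed by type.
      const KNOWN_HASHES: Record<string, string[]> = {
        safe_for_phi: ["reviewed-notice-hash"],
      };

      // Hypothetical helper: returns attestations whose digest is not on the list.
      // The field is optional, so a missing array is treated as empty.
      function unrecognizedAttestations(attestations: ChangeAttestation[] = []): ChangeAttestation[] {
        return attestations.filter(
          (a) => (KNOWN_HASHES[a.type] ?? []).indexOf(a.content_hash) === -1,
        );
      }

      // Placeholder values.
      const flagged = unrecognizedAttestations([
        { type: "safe_for_phi", content_hash: "reviewed-notice-hash" },
        { type: "safe_for_phi", content_hash: "other-hash" },
      ]);
      console.log(flagged.length); // prints 1
      ```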

    - `created_at: optional string`

      When this activity occurred.

      format: date-time

    - `organization_id: optional string or null`

      ID of the organization this activity is associated with.

    - `organization_uuid: optional string or null`

      Organization UUID where the activity occurred. Null when the activity is not tied to an organization (for example, login and logout events or calls to the Compliance API).

    - `updated_fields: optional array of string`

      Fields the update carried: "name", "settings", or both. A field written with its existing value is still listed, because this records what the request wrote rather than a value diff.
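
    The version pair and `updated_fields` together let a client reconstruct a profile's change history. A minimal sketch that takes updates ordered oldest first, so that a `previous_version` that does not match the prior update's `current_version` points to a change missing from the fetched set; both helpers and the sample values are hypothetical.

    ```typescript
    interface ProfileUpdated {
      profile_id: string;
      previous_version: number;
      current_version: number;
      updated_fields?: string[];
    }

    // Hypothetical helper: returns [last seen version, next previous_version] pairs
    // where the chain breaks. Pass `items` ordered oldest first.
    function findVersionGaps(items: ProfileUpdated[], profileId: string): Array<[number, number]> {
      const chain = items.filter((u) => u.profile_id === profileId);
      const gaps: Array<[number, number]> = [];
      for (let i = 1; i < chain.length; i++) {
        if (chain[i].previous_version !== chain[i - 1].current_version) {
          gaps.push([chain[i - 1].current_version, chain[i].previous_version]);
        }
      }
      return gaps;
    }

    // Hypothetical helper: versions whose request wrote "settings".
    // A write does not imply that the settings value changed.
    function settingsWrites(items: ProfileUpdated[]): number[] {
      return items
        .filter((u) => (u.updated_fields ?? []).indexOf("settings") !== -1)
        .map((u) => u.current_version);
    }

    // Placeholder values.
    const updates: ProfileUpdated[] = [
      { profile_id: "cmsp_example", previous_version: 1, current_version: 2, updated_fields: ["settings"] },
      { profile_id: "cmsp_example", previous_version: 2, current_version: 3, updated_fields: ["name"] },
      { profile_id: "cmsp_example", previous_version: 5, current_version: 6, updated_fields: ["name", "settings"] },
    ];
    console.log(JSON.stringify(findVersionGaps(updates, "cmsp_example"))); // prints [[3,5]]
    console.log(JSON.stringify(settingsWrites(updates))); // prints [2,6]
    ```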

  - `OrgClaudeCodeZeroDataRetentionDisabled object`

    A primary owner disabled zero data retention for Claude Code, so Claude Code content is retained according to the organization's data retention settings.

    - `type: optional "org_claude_code_zero_data_retention_disabled"`

      default: org_claude_code_zero_data_retention_disabled

    - `actor: APIActor or UserActor or UnauthenticatedUserActor or 9 more`

      - `APIActor object`

        - `type: optional "api_actor"`

          default: api_actor

        - `api_key_id: string`

        - `ip_address: string`

        - `user_agent: string`

      - `UserActor object`

        - `type: optional "user_actor"`

          default: user_actor

        - `email_address: string`

          format: email

        - `ip_address: string`

        - `user_agent: string`

        - `user_id: string`

      - `UnauthenticatedUserActor object`

        - `type: optional "unauthenticated_user_actor"`

          default: unauthenticated_user_actor

        - `ip_address: string`

        - `user_agent: string`

        - `unauthenticated_email_address: optional string or null`

          format: email

      - `AnthropicActor object`

        - `type: optional "anthropic_actor"`

          default: anthropic_actor

        - `email_address: optional string or null`

          format: email

      - `SystemActor object`

        Automated background processing performed by Anthropic systems, acting
        without a user or customer credential.

        - `type: optional "system_actor"`

          default: system_actor

        - `service: optional string or null`

          Name of the automated process that performed the action, when known.

      - `AgentActor object`

        An agent acting under its own identity rather than a user's.

        - `type: optional "agent_actor"`

          default: agent_actor

        - `agent_id: string`

          The agent's ID, such as "cagt_01HX...".

      - `AdminAPIKeyActor object`

        - `type: optional "admin_api_key_actor"`

          default: admin_api_key_actor

        - `admin_api_key_id: string`

        - `ip_address: string`

        - `user_agent: string`

      - `ServiceAccountActor object`

        - `type: optional "service_account_actor"`

          default: service_account_actor

        - `ip_address: string`

        - `service_account_id: string`

        - `user_agent: string`

      - `ScimDirectorySyncActor object`

        - `type: optional "scim_directory_sync_actor"`

          default: scim_directory_sync_actor

        - `directory_id: string`

        - `workos_event_id: string`

        - `idp_connection_type: optional string or null`

      - `FederatedIdentityActor object`

        A federated external workload authenticated via a verified OIDC token.

        Carries the verified issuer, subject, and audience claims from the
        presented JWT.

        - `type: optional "federated_identity_actor"`

          default: federated_identity_actor

        - `issuer: string`

        - `subject: string`

        - `audience: optional array of string`

        - `ip_address: optional string or null`

        - `user_agent: optional string or null`

      - `FederatedActor object`

        An external identity asserted by a trusted provider — a cloud-provider
        gateway or a customer-registered federation issuer — acting without an
        Anthropic-provisioned account or service account.

        - `type: optional "federated_actor"`

          default: federated_actor

        - `provider: Aws or Azure or Gcp or Oidc`

          - `Aws object`

            Asserting party: the AWS account the organization is bound to.

            - `type: optional "aws"`

              default: aws

            - `account_id: string`

            - `signed_principal: string`

              The AWS-signed ARN of the IAM principal that requested the token.

          - `Azure object`

            Asserting party: the Azure subscription the organization is bound to.

            - `type: optional "azure"`

              default: azure

            - `subscription_id: string`

          - `Gcp object`

            Asserting party: the GCP project the organization is bound to.

            - `type: optional "gcp"`

              default: gcp

            - `project_number: string`

          - `Oidc object`

            Asserting party: a customer-registered OIDC federation issuer.

            - `type: optional "oidc"`

              default: oidc

            - `issuer: optional string or null`

              The federation issuer's URL. Null when the presented credential failed verification.

        - `ip_address: optional string or null`

        - `subject: optional string or null`

          The provider's verified identifier for the caller; its form depends on the provider.

        - `user_agent: optional string or null`

      - `AttestedDeviceActor object`

        An attested mobile device authenticated via Apple App Attest.

        - `type: optional "attested_device_actor"`

          default: attested_device_actor

        - `external_client_id: string`

        - `kid_hash: string`

        - `ip_address: optional string or null`

        - `user_agent: optional string or null`

    - `id: optional string`

      Unique identifier for the activity, such as "activity_abcd1234".

    - `created_at: optional string`

      When this activity occurred.

      format: date-time

    - `organization_id: optional string or null`

      ID of the organization this activity is associated with.

    - `organization_uuid: optional string or null`

      Organization UUID where the activity occurred. Null when the activity is not tied to an organization (for example, login and logout events or calls to the Compliance API).
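
    To watch for this retention change, a client can pass the `type` value to the `activity_types[]` filter. A minimal sketch that only builds the request path, assuming multiple values are sent by repeating the parameter; `activitiesPath` is hypothetical, and the host and authentication are left out.

    ```typescript
    // Hypothetical helper: builds the path and query string for the list endpoint.
    // Assumption: each type is sent as its own `activity_types[]` parameter.
    function activitiesPath(types: string[]): string {
      const params = new URLSearchParams();
      for (const activityType of types) {
        params.append("activity_types[]", activityType);
      }
      // URLSearchParams percent-encodes the brackets as %5B and %5D.
      return `/v1/compliance/activities?${params.toString()}`;
    }

    const retentionPath = activitiesPath(["org_claude_code_zero_data_retention_disabled"]);
    console.log(retentionPath);
    // prints /v1/compliance/activities?activity_types%5B%5D=org_claude_code_zero_data_retention_disabled
    ```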

  - `OrgComplianceAPISettingsUpdated object`

    The organization's Compliance API settings were updated.

    - `type: optional "org_compliance_api_settings_updated"`

      default: org_compliance_api_settings_updated

    - `actor: APIActor or UserActor or UnauthenticatedUserActor or 9 more`

      - `APIActor object`

        - `type: optional "api_actor"`

          default: api_actor

        - `api_key_id: string`

        - `ip_address: string`

        - `user_agent: string`

      - `UserActor object`

        - `type: optional "user_actor"`

          default: user_actor

        - `email_address: string`

          format: email

        - `ip_address: string`

        - `user_agent: string`

        - `user_id: string`

      - `UnauthenticatedUserActor object`

        - `type: optional "unauthenticated_user_actor"`

          default: unauthenticated_user_actor

        - `ip_address: string`

        - `user_agent: string`

        - `unauthenticated_email_address: optional string or null`

          format: email

      - `AnthropicActor object`

        - `type: optional "anthropic_actor"`

          default: anthropic_actor

        - `email_address: optional string or null`

          format: email

      - `SystemActor object`

        Automated background processing performed by Anthropic systems, acting
        without a user or customer credential.

        - `type: optional "system_actor"`

          default: system_actor

        - `service: optional string or null`

          Name of the automated process that performed the action, when known.

      - `AgentActor object`

        An agent acting under its own identity rather than a user's.

        - `type: optional "agent_actor"`

          default: agent_actor

        - `agent_id: string`

          The agent's ID, such as "cagt_01HX...".

      - `AdminAPIKeyActor object`

        - `type: optional "admin_api_key_actor"`

          default: admin_api_key_actor

        - `admin_api_key_id: string`

        - `ip_address: string`

        - `user_agent: string`

      - `ServiceAccountActor object`

        - `type: optional "service_account_actor"`

          default: service_account_actor

        - `ip_address: string`

        - `service_account_id: string`

        - `user_agent: string`

      - `ScimDirectorySyncActor object`

        - `type: optional "scim_directory_sync_actor"`

          default: scim_directory_sync_actor

        - `directory_id: string`

        - `workos_event_id: string`

        - `idp_connection_type: optional string or null`

      - `FederatedIdentityActor object`

        A federated external workload authenticated via a verified OIDC token.

        Carries the verified issuer, subject, and audience claims from the
        presented JWT.

        - `type: optional "federated_identity_actor"`

          default: federated_identity_actor

        - `issuer: string`

        - `subject: string`

        - `audience: optional array of string`

        - `ip_address: optional string or null`

        - `user_agent: optional string or null`

      - `FederatedActor object`

        An external identity asserted by a trusted provider — a cloud-provider
        gateway or a customer-registered federation issuer — acting without an
        Anthropic-provisioned account or service account.

        - `type: optional "federated_actor"`

          default: federated_actor

        - `provider: Aws or Azure or Gcp or Oidc`

          - `Aws object`

            Asserting party: the AWS account the organization is bound to.

            - `type: optional "aws"`

              default: aws

            - `account_id: string`

            - `signed_principal: string`

              The AWS-signed ARN of the IAM principal that requested the token.

          - `Azure object`

            Asserting party: the Azure subscription the organization is bound to.

            - `type: optional "azure"`

              default: azure

            - `subscription_id: string`

          - `Gcp object`

            Asserting party: the GCP project the organization is bound to.

            - `type: optional "gcp"`

              default: gcp

            - `project_number: string`

          - `Oidc object`

            Asserting party: a customer-registered OIDC federation issuer.

            - `type: optional "oidc"`

              default: oidc

            - `issuer: optional string or null`

              The federation issuer's URL. Null when the presented credential failed verification.

        - `ip_address: optional string or null`

        - `subject: optional string or null`

          The provider's verified identifier for the caller; its form depends on the provider.

        - `user_agent: optional string or null`

      - `AttestedDeviceActor object`

        An attested mobile device authenticated via Apple App Attest.

        - `type: optional "attested_device_actor"`

          default: attested_device_actor

        - `external_client_id: string`

        - `kid_hash: string`

        - `ip_address: optional string or null`

        - `user_agent: optional string or null`

    - `id: optional string`

      Unique identifier for the activity, such as "activity_abcd1234".

    - `compliance_api_enabled: optional boolean or null`

      Whether the Compliance API is enabled for the organization after this change.

    - `compliance_api_logging_enabled: optional boolean or null`

      Whether compliance activity logging is enabled for the organization after this change.

    - `created_at: optional string`

      When this activity occurred.

      format: date-time

    - `organization_id: optional string or null`

      ID of the organization this activity is associated with.

    - `organization_uuid: optional string or null`

      Organization UUID where the activity occurred. Null when the activity is not tied to an organization (for example, login and logout events or calls to the Compliance API).
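
    Both settings flags are optional and nullable, so a plain truthiness check would confuse a missing value with a disabled setting. A minimal sketch; `disabledSettings` and the sample values are hypothetical.

    ```typescript
    interface ComplianceSettingsUpdated {
      compliance_api_enabled?: boolean | null;
      compliance_api_logging_enabled?: boolean | null;
    }

    // Hypothetical helper: lists the flags that are explicitly false after the change.
    function disabledSettings(activity: ComplianceSettingsUpdated): string[] {
      const disabled: string[] = [];
      if (activity.compliance_api_enabled === false) {
        disabled.push("compliance_api_enabled");
      }
      if (activity.compliance_api_logging_enabled === false) {
        disabled.push("compliance_api_logging_enabled");
      }
      return disabled;
    }

    // Placeholder values.
    const turnedOff = disabledSettings({
      compliance_api_enabled: null,
      compliance_api_logging_enabled: false,
    });
    console.log(turnedOff.join(", ")); // prints "compliance_api_logging_enabled"
    ```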

  - `OrgConnectorDomainGuardUpdated object`

    An enterprise admin changed whether connectors are restricted to verified domains.

    - `type: optional "org_connector_domain_guard_updated"`

      default: org_connector_domain_guard_updated

    - `actor: APIActor or UserActor or UnauthenticatedUserActor or 9 more`

      - `APIActor object`

        - `type: optional "api_actor"`

          default: api_actor

        - `api_key_id: string`

        - `ip_address: string`

        - `user_agent: string`

      - `UserActor object`

        - `type: optional "user_actor"`

          default: user_actor

        - `email_address: string`

          format: email

        - `ip_address: string`

        - `user_agent: string`

        - `user_id: string`

      - `UnauthenticatedUserActor object`

        - `type: optional "unauthenticated_user_actor"`

          default: unauthenticated_user_actor

        - `ip_address: string`

        - `user_agent: string`

        - `unauthenticated_email_address: optional string or null`

          format: email

      - `AnthropicActor object`

        - `type: optional "anthropic_actor"`

          default: anthropic_actor

        - `email_address: optional string or null`

          format: email

      - `SystemActor object`

        Automated background processing performed by Anthropic systems, acting
        without a user or customer credential.

        - `type: optional "system_actor"`

          default: system_actor

        - `service: optional string or null`

          Name of the automated process that performed the action, when known.

      - `AgentActor object`

        An agent acting under its own identity rather than a user's.

        - `type: optional "agent_actor"`

          default: agent_actor

        - `agent_id: string`

          The agent's ID, such as "cagt_01HX...".

      - `AdminAPIKeyActor object`

        - `type: optional "admin_api_key_actor"`

          default: admin_api_key_actor

        - `admin_api_key_id: string`

        - `ip_address: string`

        - `user_agent: string`

      - `ServiceAccountActor object`

        - `type: optional "service_account_actor"`

          default: service_account_actor

        - `ip_address: string`

        - `service_account_id: string`

        - `user_agent: string`

      - `ScimDirectorySyncActor object`

        - `type: optional "scim_directory_sync_actor"`

          default: scim_directory_sync_actor

        - `directory_id: string`

        - `workos_event_id: string`

        - `idp_connection_type: optional string or null`

      - `FederatedIdentityActor object`

        A federated external workload authenticated via a verified OIDC token.

        Carries the verified issuer, subject, and audience claims from the
        presented JWT.

        - `type: optional "federated_identity_actor"`

          default: federated_identity_actor

        - `issuer: string`

        - `subject: string`

        - `audience: optional array of string`

        - `ip_address: optional string or null`

        - `user_agent: optional string or null`

      - `FederatedActor object`

        An external identity asserted by a trusted provider — a cloud-provider
        gateway or a customer-registered federation issuer — acting without an
        Anthropic-provisioned account or service account.

        - `type: optional "federated_actor"`

          default: federated_actor

        - `provider: Aws or Azure or Gcp or Oidc`

          - `Aws object`

            Asserting party: the AWS account the organization is bound to.

            - `type: optional "aws"`

              default: aws

            - `account_id: string`

            - `signed_principal: string`

              The AWS-signed ARN of the IAM principal that requested the token.

          - `Azure object`

            Asserting party: the Azure subscription the organization is bound to.

            - `type: optional "azure"`

              default: azure

            - `subscription_id: string`

          - `Gcp object`

            Asserting party: the GCP project the organization is bound to.

            - `type: optional "gcp"`

              default: gcp

            - `project_number: string`

          - `Oidc object`

            Asserting party: a customer-registered OIDC federation issuer.

            - `type: optional "oidc"`

              default: oidc

            - `issuer: optional string or null`

              The federation issuer's URL. Null when the presented credential failed verification.

        - `ip_address: optional string or null`

        - `subject: optional string or null`

          The provider's verified identifier for the caller; its form depends on the provider.

        - `user_agent: optional string or null`

      - `AttestedDeviceActor object`

        An attested mobile device authenticated via Apple App Attest.

        - `type: optional "attested_device_actor"`

          default: attested_device_actor

        - `external_client_id: string`

        - `kid_hash: string`

        - `ip_address: optional string or null`

        - `user_agent: optional string or null`

    - `enforced: boolean`

    - `id: optional string`

      Unique identifier for the activity, such as "activity_abcd1234".

    - `created_at: optional string`

      When this activity occurred.

      format: date-time

    - `organization_id: optional string or null`

      ID of the organization this activity is associated with.

    - `organization_uuid: optional string or null`

      Organization UUID where the activity occurred. Null when the activity is not tied to an organization (for example, login and logout events or calls to the Compliance API).
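
    A type guard can pick this activity out of a mixed feed before reading `enforced`. A minimal sketch; the helper and the sample payload are hypothetical.

    ```typescript
    interface DomainGuardUpdated {
      type: "org_connector_domain_guard_updated";
      enforced: boolean;
    }

    // Hypothetical type guard: checks the discriminator and the required boolean.
    function isDomainGuardUpdated(value: unknown): value is DomainGuardUpdated {
      if (typeof value !== "object" || value === null) return false;
      const record = value as Record<string, unknown>;
      return (
        record.type === "org_connector_domain_guard_updated" &&
        typeof record.enforced === "boolean"
      );
    }

    // Trimmed placeholder payload; real activities also include `actor`.
    const parsed: unknown = JSON.parse(
      '{"type": "org_connector_domain_guard_updated", "enforced": true}',
    );
    if (isDomainGuardUpdated(parsed)) {
      console.log(parsed.enforced); // prints true
    }
    ```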

  - `OrgCoworkActWithoutAskingModeDisabled object`

    The "Act without asking" mode in Cowork was disabled for the organization, so members can no longer let Claude act without asking for approval.

    - `type: optional "org_cowork_act_without_asking_mode_disabled"`

      default: org_cowork_act_without_asking_mode_disabled

    - `actor: APIActor or UserActor or UnauthenticatedUserActor or 9 more`

      - `APIActor object`

        - `type: optional "api_actor"`

          default: api_actor

        - `api_key_id: string`

        - `ip_address: string`

        - `user_agent: string`

      - `UserActor object`

        - `type: optional "user_actor"`

          default: user_actor

        - `email_address: string`

          format: email

        - `ip_address: string`

        - `user_agent: string`

        - `user_id: string`

      - `UnauthenticatedUserActor object`

        - `type: optional "unauthenticated_user_actor"`

          default: unauthenticated_user_actor

        - `ip_address: string`

        - `user_agent: string`

        - `unauthenticated_email_address: optional string or null`

          format: email

      - `AnthropicActor object`

        - `type: optional "anthropic_actor"`

          default: anthropic_actor

        - `email_address: optional string or null`

          format: email

      - `SystemActor object`

        Automated background processing performed by Anthropic systems, acting
        without a user or customer credential.

        - `type: optional "system_actor"`

          default: system_actor

        - `service: optional string or null`

          Name of the automated process that performed the action, when known.

      - `AgentActor object`

        An agent acting under its own identity rather than a user's.

        - `type: optional "agent_actor"`

          default: agent_actor

        - `agent_id: string`

          The agent's ID, such as "cagt_01HX...".

      - `AdminAPIKeyActor object`

        - `type: optional "admin_api_key_actor"`

          default: admin_api_key_actor

        - `admin_api_key_id: string`

        - `ip_address: string`

        - `user_agent: string`

      - `ServiceAccountActor object`

        - `type: optional "service_account_actor"`

          default: service_account_actor

        - `ip_address: string`

        - `service_account_id: string`

        - `user_agent: string`

      - `ScimDirectorySyncActor object`

        - `type: optional "scim_directory_sync_actor"`

          default: scim_directory_sync_actor

        - `directory_id: string`

        - `workos_event_id: string`

        - `idp_connection_type: optional string or null`

      - `FederatedIdentityActor object`

        A federated external workload authenticated via a verified OIDC token.

        Carries the verified issuer, subject, and audience claims from the
        presented JWT.

        - `type: optional "federated_identity_actor"`

          default: federated_identity_actor

        - `issuer: string`

        - `subject: string`

        - `audience: optional array of string`

        - `ip_address: optional string or null`

        - `user_agent: optional string or null`

      - `FederatedActor object`

        An external identity asserted by a trusted provider — a cloud-provider
        gateway or a customer-registered federation issuer — acting without an
        Anthropic-provisioned account or service account.

        - `type: optional "federated_actor"`

          default: federated_actor

        - `provider: Aws or Azure or Gcp or Oidc`

          - `Aws object`

            Asserting party: the AWS account the organization is bound to.

            - `type: optional "aws"`

              default: aws

            - `account_id: string`

            - `signed_principal: string`

              The AWS-signed ARN of the IAM principal that requested the token.

          - `Azure object`

            Asserting party: the Azure subscription the organization is bound to.

            - `type: optional "azure"`

              default: azure

            - `subscription_id: string`

          - `Gcp object`

            Asserting party: the GCP project the organization is bound to.

            - `type: optional "gcp"`

              default: gcp

            - `project_number: string`

          - `Oidc object`

            Asserting party: a customer-registered OIDC federation issuer.

            - `type: optional "oidc"`

              default: oidc

            - `issuer: optional string or null`

              The federation issuer's URL. Null when the presented credential failed verification.

        - `ip_address: optional string or null`

        - `subject: optional string or null`

          The provider's verified identifier for the caller; its form depends on the provider.

        - `user_agent: optional string or null`

      - `AttestedDeviceActor object`

        An attested mobile device authenticated via Apple App Attest.

        - `type: optional "attested_device_actor"`

          default: attested_device_actor

        - `external_client_id: string`

        - `kid_hash: string`

        - `ip_address: optional string or null`

        - `user_agent: optional string or null`

    - `id: optional string`

      Unique identifier for the activity, such as "activity_abcd1234".

    - `created_at: optional string`

      When this activity occurred.

      format: date-time

    - `organization_id: optional string or null`

      ID of the organization this activity is associated with.

    - `organization_uuid: optional string or null`

      Organization UUID where the activity occurred. Null when the activity is not tied to an organization (for example, login and logout events or calls to the Compliance API).
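
    Pairing this activity with `org_cowork_act_without_asking_mode_enabled` gives the periods during which the mode was available. A minimal sketch, assuming the input covers a single organization and the mode was off before the earliest activity; `enabledWindows` and the timestamps are hypothetical.

    ```typescript
    const MODE_ENABLED = "org_cowork_act_without_asking_mode_enabled";
    const MODE_DISABLED = "org_cowork_act_without_asking_mode_disabled";

    interface ModeChange {
      type: typeof MODE_ENABLED | typeof MODE_DISABLED;
      created_at?: string;
    }

    interface EnabledPeriod {
      start: string;
      end: string | null; // null when no later disable activity was seen
    }

    // Hypothetical helper. Assumptions: one organization, mode initially off.
    function enabledWindows(changes: ModeChange[]): EnabledPeriod[] {
      // `created_at` is optional; activities without it cannot be ordered and are skipped.
      const timed = changes
        .filter((c): c is Required<ModeChange> => c.created_at !== undefined)
        .sort((a, b) => Date.parse(a.created_at) - Date.parse(b.created_at));

      const periods: EnabledPeriod[] = [];
      let openedAt: string | null = null;
      for (const change of timed) {
        if (change.type === MODE_ENABLED) {
          // Repeated enables keep the earliest start time.
          if (openedAt === null) openedAt = change.created_at;
        } else if (openedAt !== null) {
          periods.push({ start: openedAt, end: change.created_at });
          openedAt = null;
        }
      }
      if (openedAt !== null) periods.push({ start: openedAt, end: null });
      return periods;
    }

    // Placeholder timestamps, deliberately out of order.
    const modePeriods = enabledWindows([
      { type: MODE_DISABLED, created_at: "2025-01-10T00:00:00Z" },
      { type: MODE_ENABLED, created_at: "2025-01-01T00:00:00Z" },
      { type: MODE_ENABLED, created_at: "2025-02-01T00:00:00Z" },
    ]);
    console.log(modePeriods.length); // prints 2
    ```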

  - `OrgCoworkActWithoutAskingModeEnabled object`

    The "Act without asking" mode in Cowork was enabled for the organization, allowing members to let Claude act without asking for approval.

    - `type: optional "org_cowork_act_without_asking_mode_enabled"`

      default: org_cowork_act_without_asking_mode_enabled

    - `actor: APIActor or UserActor or UnauthenticatedUserActor or 9 more`

      - `APIActor object`

        - `type: optional "api_actor"`

          default: api_actor

        - `api_key_id: string`

        - `ip_address: string`

        - `user_agent: string`

      - `UserActor object`

        - `type: optional "user_actor"`

          default: user_actor

        - `email_address: string`

          format: email

        - `ip_address: string`

        - `user_agent: string`

        - `user_id: string`

      - `UnauthenticatedUserActor object`

        - `type: optional "unauthenticated_user_actor"`

          default: unauthenticated_user_actor

        - `ip_address: string`

        - `user_agent: string`

        - `unauthenticated_email_address: optional string or null`

          format: email

      - `AnthropicActor object`

        - `type: optional "anthropic_actor"`

          default: anthropic_actor

        - `email_address: optional string or null`

          format: email

      - `SystemActor object`

        Automated background processing performed by Anthropic systems, acting
        without a user or customer credential.

        - `type: optional "system_actor"`

          default: system_actor

        - `service: optional string or null`

          Name of the automated process that performed the action, when known.

      - `AgentActor object`

        An agent acting under its own identity rather than a user's.

        - `type: optional "agent_actor"`

          default: agent_actor

        - `agent_id: string`

          The agent's ID, such as "cagt_01HX...".

      - `AdminAPIKeyActor object`

        - `type: optional "admin_api_key_actor"`

          default: admin_api_key_actor

        - `admin_api_key_id: string`

        - `ip_address: string`

        - `user_agent: string`

      - `ServiceAccountActor object`

        - `type: optional "service_account_actor"`

          default: service_account_actor

        - `ip_address: string`

        - `service_account_id: string`

        - `user_agent: string`

      - `ScimDirectorySyncActor object`

        - `type: optional "scim_directory_sync_actor"`

          default: scim_directory_sync_actor

        - `directory_id: string`

        - `workos_event_id: string`

        - `idp_connection_type: optional string or null`

      - `FederatedIdentityActor object`

        A federated external workload authenticated via a verified OIDC token.

        Carries the verified issuer, subject, and audience claims from the
        presented JWT.

        - `type: optional "federated_identity_actor"`

          default: federated_identity_actor

        - `issuer: string`

        - `subject: string`

        - `audience: optional array of string`

        - `ip_address: optional string or null`

        - `user_agent: optional string or null`

      - `FederatedActor object`

        An external identity asserted by a trusted provider (a cloud-provider
        gateway or a customer-registered federation issuer), acting without an
        Anthropic-provisioned account or service account.

        - `type: optional "federated_actor"`

          default: federated_actor

        - `provider: Aws or Azure or Gcp or Oidc`

          - `Aws object`

            Asserting party: the AWS account the organization is bound to.

            - `type: optional "aws"`

              default: aws

            - `account_id: string`

            - `signed_principal: string`

              The AWS-signed ARN of the IAM principal that requested the token.

          - `Azure object`

            Asserting party: the Azure subscription the organization is bound to.

            - `type: optional "azure"`

              default: azure

            - `subscription_id: string`

          - `Gcp object`

            Asserting party: the GCP project the organization is bound to.

            - `type: optional "gcp"`

              default: gcp

            - `project_number: string`

          - `Oidc object`

            Asserting party: a customer-registered OIDC federation issuer.

            - `type: optional "oidc"`

              default: oidc

            - `issuer: optional string or null`

              The federation issuer's URL. Null when the presented credential failed verification.

        - `ip_address: optional string or null`

        - `subject: optional string or null`

          The provider's verified identifier for the caller; its form depends on the provider.

        - `user_agent: optional string or null`

      - `AttestedDeviceActor object`

        An attested mobile device authenticated via Apple App Attest.

        - `type: optional "attested_device_actor"`

          default: attested_device_actor

        - `external_client_id: string`

        - `kid_hash: string`

        - `ip_address: optional string or null`

        - `user_agent: optional string or null`

    - `id: optional string`

      Unique identifier for the activity, e.g. `activity_abcd1234`.

    - `created_at: optional string`

      When this activity occurred.

      format: date-time

    - `organization_id: optional string or null`

      ID of the organization this activity is associated with.

    - `organization_uuid: optional string or null`

      Organization UUID where the activity occurred. Null when the activity is not tied to an organization (for example, login and logout events or calls to the Compliance API).
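
    The `actor` variants can be told apart by their `type` value. The minimal sketch below picks one identifying field per variant, for example for an audit log column. The schema marks `type` optional; the `actorIdentifier` helper and the choice of field per variant are hypothetical.

    ```typescript
    // Each variant is trimmed to `type` plus one identifying field.
    // `type` is optional in the schema, so the helper also handles a missing value.
    type Actor =
      | { type?: "api_actor"; api_key_id: string }
      | { type?: "user_actor"; user_id: string }
      | { type?: "unauthenticated_user_actor"; unauthenticated_email_address?: string | null }
      | { type?: "anthropic_actor"; email_address?: string | null }
      | { type?: "system_actor"; service?: string | null }
      | { type?: "agent_actor"; agent_id: string }
      | { type?: "admin_api_key_actor"; admin_api_key_id: string }
      | { type?: "service_account_actor"; service_account_id: string }
      | { type?: "scim_directory_sync_actor"; directory_id: string }
      | { type?: "federated_identity_actor"; subject: string }
      | { type?: "federated_actor"; subject?: string | null }
      | { type?: "attested_device_actor"; external_client_id: string };

    // Hypothetical helper: returns null when the variant's identifier is absent or null.
    function actorIdentifier(actor: Actor): string | null {
      switch (actor.type) {
        case "api_actor":
          return actor.api_key_id;
        case "user_actor":
          return actor.user_id;
        case "unauthenticated_user_actor":
          return actor.unauthenticated_email_address ?? null;
        case "anthropic_actor":
          return actor.email_address ?? null;
        case "system_actor":
          return actor.service ?? null;
        case "agent_actor":
          return actor.agent_id;
        case "admin_api_key_actor":
          return actor.admin_api_key_id;
        case "service_account_actor":
          return actor.service_account_id;
        case "scim_directory_sync_actor":
          return actor.directory_id;
        case "federated_identity_actor":
        case "federated_actor":
          return actor.subject ?? null;
        case "attested_device_actor":
          return actor.external_client_id;
        case undefined:
          return null;
      }
    }
    ```

    Because the `switch` has no `default`, strict TypeScript flags a missing return if a new variant is added to the union without a matching `case`.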

  - `OrgCoworkAgentDisabled object`

    The Cowork Agent was disabled for the organization.

    - `type: optional "org_cowork_agent_disabled"`

      default: org_cowork_agent_disabled

    - `actor: APIActor or UserActor or UnauthenticatedUserActor or 9 more`

      - `APIActor object`

        - `type: optional "api_actor"`

          default: api_actor

        - `api_key_id: string`

        - `ip_address: string`

        - `user_agent: string`

      - `UserActor object`

        - `type: optional "user_actor"`

          default: user_actor

        - `email_address: string`

          format: email

        - `ip_address: string`

        - `user_agent: string`

        - `user_id: string`

      - `UnauthenticatedUserActor object`

        - `type: optional "unauthenticated_user_actor"`

          default: unauthenticated_user_actor

        - `ip_address: string`

        - `user_agent: string`

        - `unauthenticated_email_address: optional string or null`

          format: email

      - `AnthropicActor object`

        - `type: optional "anthropic_actor"`

          default: anthropic_actor

        - `email_address: optional string or null`

          format: email

      - `SystemActor object`

        Automated background processing performed by Anthropic systems, acting
        without a user or customer credential.

        - `type: optional "system_actor"`

          default: system_actor

        - `service: optional string or null`

          Name of the automated process that performed the action, when known.

      - `AgentActor object`

        An agent acting under its own identity rather than a user's.

        - `type: optional "agent_actor"`

          default: agent_actor

        - `agent_id: string`

          The agent's ID, such as "cagt_01HX...".

      - `AdminAPIKeyActor object`

        - `type: optional "admin_api_key_actor"`

          default: admin_api_key_actor

        - `admin_api_key_id: string`

        - `ip_address: string`

        - `user_agent: string`

      - `ServiceAccountActor object`

        - `type: optional "service_account_actor"`

          default: service_account_actor

        - `ip_address: string`

        - `service_account_id: string`

        - `user_agent: string`

      - `ScimDirectorySyncActor object`

        - `type: optional "scim_directory_sync_actor"`

          default: scim_directory_sync_actor

        - `directory_id: string`

        - `workos_event_id: string`

        - `idp_connection_type: optional string or null`

      - `FederatedIdentityActor object`

        A federated external workload authenticated via a verified OIDC token.

        Carries the verified issuer, subject, and audience claims from the
        presented JWT.

        - `type: optional "federated_identity_actor"`

          default: federated_identity_actor

        - `issuer: string`

        - `subject: string`

        - `audience: optional array of string`

        - `ip_address: optional string or null`

        - `user_agent: optional string or null`

      - `FederatedActor object`

        An external identity asserted by a trusted provider (a cloud-provider
        gateway or a customer-registered federation issuer), acting without an
        Anthropic-provisioned account or service account.

        - `type: optional "federated_actor"`

          default: federated_actor

        - `provider: Aws or Azure or Gcp or Oidc`

          - `Aws object`

            Asserting party: the AWS account the organization is bound to.

            - `type: optional "aws"`

              default: aws

            - `account_id: string`

            - `signed_principal: string`

              The AWS-signed ARN of the IAM principal that requested the token.

          - `Azure object`

            Asserting party: the Azure subscription the organization is bound to.

            - `type: optional "azure"`

              default: azure

            - `subscription_id: string`

          - `Gcp object`

            Asserting party: the GCP project the organization is bound to.

            - `type: optional "gcp"`

              default: gcp

            - `project_number: string`

          - `Oidc object`

            Asserting party: a customer-registered OIDC federation issuer.

            - `type: optional "oidc"`

              default: oidc

            - `issuer: optional string or null`

              The federation issuer's URL. Null when the presented credential failed verification.

        - `ip_address: optional string or null`

        - `subject: optional string or null`

          The provider's verified identifier for the caller; its form depends on the provider.

        - `user_agent: optional string or null`

      - `AttestedDeviceActor object`

        An attested mobile device authenticated via Apple App Attest.

        - `type: optional "attested_device_actor"`

          default: attested_device_actor

        - `external_client_id: string`

        - `kid_hash: string`

        - `ip_address: optional string or null`

        - `user_agent: optional string or null`

    - `id: optional string`

      Unique identifier for the activity, e.g. `activity_abcd1234`.

    - `created_at: optional string`

      When this activity occurred.

      format: date-time

    - `current_value: optional boolean or null`

      The setting's value immediately after this change.

    - `organization_id: optional string or null`

      ID of the organization this activity is associated with.

    - `organization_uuid: optional string or null`

      Organization UUID where the activity occurred. Null when the activity is not tied to an organization (for example, login and logout events or calls to the Compliance API).

    - `previous_value: optional boolean or null`

      The setting's value immediately before this change.
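
    Both `previous_value` and `current_value` can be absent or null. A minimal sketch of rendering the transition; the `describeChange` helper and its labels are hypothetical.

    ```typescript
    interface SettingChange {
      previous_value?: boolean | null;
      current_value?: boolean | null;
    }

    // Renders the value as returned, with a label for an absent field.
    function settingLabel(value: boolean | null | undefined): string {
      if (value === undefined) return "absent";
      return String(value);
    }

    // Hypothetical helper: formats the change as "before -> after".
    function describeChange(change: SettingChange): string {
      return `${settingLabel(change.previous_value)} -> ${settingLabel(change.current_value)}`;
    }

    console.log(describeChange({ previous_value: true, current_value: false })); // true -> false
    console.log(describeChange({ current_value: false })); // absent -> false
    ```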

  - `OrgCoworkAgentEnabled object`

    The Cowork Agent was enabled for the organization.

    - `type: optional "org_cowork_agent_enabled"`

      default: org_cowork_agent_enabled

    - `actor: APIActor or UserActor or UnauthenticatedUserActor or 9 more`

      - `APIActor object`

        - `type: optional "api_actor"`

          default: api_actor

        - `api_key_id: string`

        - `ip_address: string`

        - `user_agent: string`

      - `UserActor object`

        - `type: optional "user_actor"`

          default: user_actor

        - `email_address: string`

          format: email

        - `ip_address: string`

        - `user_agent: string`

        - `user_id: string`

      - `UnauthenticatedUserActor object`

        - `type: optional "unauthenticated_user_actor"`

          default: unauthenticated_user_actor

        - `ip_address: string`

        - `user_agent: string`

        - `unauthenticated_email_address: optional string or null`

          format: email

      - `AnthropicActor object`

        - `type: optional "anthropic_actor"`

          default: anthropic_actor

        - `email_address: optional string or null`

          format: email

      - `SystemActor object`

        Automated background processing performed by Anthropic systems, acting
        without a user or customer credential.

        - `type: optional "system_actor"`

          default: system_actor

        - `service: optional string or null`

          Name of the automated process that performed the action, when known.

      - `AgentActor object`

        An agent acting under its own identity rather than a user's.

        - `type: optional "agent_actor"`

          default: agent_actor

        - `agent_id: string`

          The agent's ID, such as "cagt_01HX...".

      - `AdminAPIKeyActor object`

        - `type: optional "admin_api_key_actor"`

          default: admin_api_key_actor

        - `admin_api_key_id: string`

        - `ip_address: string`

        - `user_agent: string`

      - `ServiceAccountActor object`

        - `type: optional "service_account_actor"`

          default: service_account_actor

        - `ip_address: string`

        - `service_account_id: string`

        - `user_agent: string`

      - `ScimDirectorySyncActor object`

        - `type: optional "scim_directory_sync_actor"`

          default: scim_directory_sync_actor

        - `directory_id: string`

        - `workos_event_id: string`

        - `idp_connection_type: optional string or null`

      - `FederatedIdentityActor object`

        A federated external workload authenticated via a verified OIDC token.

        Carries the verified issuer, subject, and audience claims from the
        presented JWT.

        - `type: optional "federated_identity_actor"`

          default: federated_identity_actor

        - `issuer: string`

        - `subject: string`

        - `audience: optional array of string`

        - `ip_address: optional string or null`

        - `user_agent: optional string or null`

      - `FederatedActor object`

        An external identity asserted by a trusted provider (a cloud-provider
        gateway or a customer-registered federation issuer), acting without an
        Anthropic-provisioned account or service account.

        - `type: optional "federated_actor"`

          default: federated_actor

        - `provider: Aws or Azure or Gcp or Oidc`

          - `Aws object`

            Asserting party: the AWS account the organization is bound to.

            - `type: optional "aws"`

              default: aws

            - `account_id: string`

            - `signed_principal: string`

              The AWS-signed ARN of the IAM principal that requested the token.

          - `Azure object`

            Asserting party: the Azure subscription the organization is bound to.

            - `type: optional "azure"`

              default: azure

            - `subscription_id: string`

          - `Gcp object`

            Asserting party: the GCP project the organization is bound to.

            - `type: optional "gcp"`

              default: gcp

            - `project_number: string`

          - `Oidc object`

            Asserting party: a customer-registered OIDC federation issuer.

            - `type: optional "oidc"`

              default: oidc

            - `issuer: optional string or null`

              The federation issuer's URL. Null when the presented credential failed verification.

        - `ip_address: optional string or null`

        - `subject: optional string or null`

          The provider's verified identifier for the caller; its form depends on the provider.

        - `user_agent: optional string or null`

      - `AttestedDeviceActor object`

        An attested mobile device authenticated via Apple App Attest.

        - `type: optional "attested_device_actor"`

          default: attested_device_actor

        - `external_client_id: string`

        - `kid_hash: string`

        - `ip_address: optional string or null`

        - `user_agent: optional string or null`

    - `id: optional string`

      Unique identifier for the activity, e.g. `activity_abcd1234`.

    - `created_at: optional string`

      When this activity occurred.

      format: date-time

    - `current_value: optional boolean or null`

      The setting's value immediately after this change.

    - `organization_id: optional string or null`

      ID of the organization this activity is associated with.

    - `organization_uuid: optional string or null`

      Organization UUID where the activity occurred. Null when the activity is not tied to an organization (for example, login and logout events or calls to the Compliance API).

    - `previous_value: optional boolean or null`

      The setting's value immediately before this change.
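
    To retrieve only the Cowork Agent toggles, you can pass both `type` values to the `activity_types[]` query parameter. A minimal sketch of building the request path, assuming arrays are sent as repeated keys and that these `type` values are accepted as filters; the `activitiesPath` helper is hypothetical, and the host and authentication headers are left out.

    ```typescript
    // Hypothetical helper: builds the request path with an activity type filter.
    function activitiesPath(activityTypes: string[]): string {
      const params = new URLSearchParams();
      // Assumption: an array parameter is sent by repeating its key once per value.
      for (const activityType of activityTypes) {
        params.append("activity_types[]", activityType);
      }
      return `/v1/compliance/activities?${params.toString()}`;
    }

    const coworkAgentPath = activitiesPath([
      "org_cowork_agent_enabled",
      "org_cowork_agent_disabled",
    ]);
    console.log(coworkAgentPath);
    ```

    `URLSearchParams` percent-encodes the brackets, so the key appears as `activity_types%5B%5D` in the path.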

  - `OrgCoworkAutoModeDisabled object`

    The "Auto" permission mode in Cowork was disabled for the organization, so members can no longer let Claude approve its own actions after a safety check.

    - `type: optional "org_cowork_auto_mode_disabled"`

      default: org_cowork_auto_mode_disabled

    - `actor: APIActor or UserActor or UnauthenticatedUserActor or 9 more`

      - `APIActor object`

        - `type: optional "api_actor"`

          default: api_actor

        - `api_key_id: string`

        - `ip_address: string`

        - `user_agent: string`

      - `UserActor object`

        - `type: optional "user_actor"`

          default: user_actor

        - `email_address: string`

          format: email

        - `ip_address: string`

        - `user_agent: string`

        - `user_id: string`

      - `UnauthenticatedUserActor object`

        - `type: optional "unauthenticated_user_actor"`

          default: unauthenticated_user_actor

        - `ip_address: string`

        - `user_agent: string`

        - `unauthenticated_email_address: optional string or null`

          format: email

      - `AnthropicActor object`

        - `type: optional "anthropic_actor"`

          default: anthropic_actor

        - `email_address: optional string or null`

          format: email

      - `SystemActor object`

        Automated background processing performed by Anthropic systems, acting
        without a user or customer credential.

        - `type: optional "system_actor"`

          default: system_actor

        - `service: optional string or null`

          Name of the automated process that performed the action, when known.

      - `AgentActor object`

        An agent acting under its own identity rather than a user's.

        - `type: optional "agent_actor"`

          default: agent_actor

        - `agent_id: string`

          The agent's ID, such as "cagt_01HX...".

      - `AdminAPIKeyActor object`

        - `type: optional "admin_api_key_actor"`

          default: admin_api_key_actor

        - `admin_api_key_id: string`

        - `ip_address: string`

        - `user_agent: string`

      - `ServiceAccountActor object`

        - `type: optional "service_account_actor"`

          default: service_account_actor

        - `ip_address: string`

        - `service_account_id: string`

        - `user_agent: string`

      - `ScimDirectorySyncActor object`

        - `type: optional "scim_directory_sync_actor"`

          default: scim_directory_sync_actor

        - `directory_id: string`

        - `workos_event_id: string`

        - `idp_connection_type: optional string or null`

      - `FederatedIdentityActor object`

        A federated external workload authenticated via a verified OIDC token.

        Carries the verified issuer, subject, and audience claims from the
        presented JWT.

        - `type: optional "federated_identity_actor"`

          default: federated_identity_actor

        - `issuer: string`

        - `subject: string`

        - `audience: optional array of string`

        - `ip_address: optional string or null`

        - `user_agent: optional string or null`

      - `FederatedActor object`

        An external identity asserted by a trusted provider (a cloud-provider
        gateway or a customer-registered federation issuer), acting without an
        Anthropic-provisioned account or service account.

        - `type: optional "federated_actor"`

          default: federated_actor

        - `provider: Aws or Azure or Gcp or Oidc`

          - `Aws object`

            Asserting party: the AWS account the organization is bound to.

            - `type: optional "aws"`

              default: aws

            - `account_id: string`

            - `signed_principal: string`

              The AWS-signed ARN of the IAM principal that requested the token.

          - `Azure object`

            Asserting party: the Azure subscription the organization is bound to.

            - `type: optional "azure"`

              default: azure

            - `subscription_id: string`

          - `Gcp object`

            Asserting party: the GCP project the organization is bound to.

            - `type: optional "gcp"`

              default: gcp

            - `project_number: string`

          - `Oidc object`

            Asserting party: a customer-registered OIDC federation issuer.

            - `type: optional "oidc"`

              default: oidc

            - `issuer: optional string or null`

              The federation issuer's URL. Null when the presented credential failed verification.

        - `ip_address: optional string or null`

        - `subject: optional string or null`

          The provider's verified identifier for the caller; its form depends on the provider.

        - `user_agent: optional string or null`

      - `AttestedDeviceActor object`

        An attested mobile device authenticated via Apple App Attest.

        - `type: optional "attested_device_actor"`

          default: attested_device_actor

        - `external_client_id: string`

        - `kid_hash: string`

        - `ip_address: optional string or null`

        - `user_agent: optional string or null`

    - `id: optional string`

      Unique identifier for the activity, e.g. `activity_abcd1234`.

    - `created_at: optional string`

      When this activity occurred.

      format: date-time

    - `organization_id: optional string or null`

      ID of the organization this activity is associated with.

    - `organization_uuid: optional string or null`

      Organization UUID where the activity occurred. Null when the activity is not tied to an organization (for example, login and logout events or calls to the Compliance API).
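
    When the actor is a `FederatedActor`, its `provider` names the asserting party with a different field per provider. A minimal sketch of reading that field (the schema marks `provider.type` optional); the `assertingParty` helper and its label format are hypothetical.

    ```typescript
    // `type` is optional in the schema, so the helper also handles a missing value.
    type FederatedProvider =
      | { type?: "aws"; account_id: string; signed_principal: string }
      | { type?: "azure"; subscription_id: string }
      | { type?: "gcp"; project_number: string }
      | { type?: "oidc"; issuer?: string | null };

    // Hypothetical helper: labels the asserting party as "<provider>:<identifier>".
    function assertingParty(provider: FederatedProvider): string {
      switch (provider.type) {
        case "aws":
          return `aws:${provider.account_id}`;
        case "azure":
          return `azure:${provider.subscription_id}`;
        case "gcp":
          return `gcp:${provider.project_number}`;
        case "oidc":
          // `issuer` is null when the presented credential failed verification.
          return `oidc:${provider.issuer ?? "unknown-issuer"}`;
        case undefined:
          return "unknown";
      }
    }
    ```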

  - `OrgCoworkAutoModeEnabled object`

    The "Auto" permission mode in Cowork was enabled for the organization, so members can let Claude approve its own actions after a safety check.

    - `type: optional "org_cowork_auto_mode_enabled"`

      default: org_cowork_auto_mode_enabled

    - `actor: APIActor or UserActor or UnauthenticatedUserActor or 9 more`

      - `APIActor object`

        - `type: optional "api_actor"`

          default: api_actor

        - `api_key_id: string`

        - `ip_address: string`

        - `user_agent: string`

      - `UserActor object`

        - `type: optional "user_actor"`

          default: user_actor

        - `email_address: string`

          format: email

        - `ip_address: string`

        - `user_agent: string`

        - `user_id: string`

      - `UnauthenticatedUserActor object`

        - `type: optional "unauthenticated_user_actor"`

          default: unauthenticated_user_actor

        - `ip_address: string`

        - `user_agent: string`

        - `unauthenticated_email_address: optional string or null`

          format: email

      - `AnthropicActor object`

        - `type: optional "anthropic_actor"`

          default: anthropic_actor

        - `email_address: optional string or null`

          format: email

      - `SystemActor object`

        Automated background processing performed by Anthropic systems, acting
        without a user or customer credential.

        - `type: optional "system_actor"`

          default: system_actor

        - `service: optional string or null`

          Name of the automated process that performed the action, when known.

      - `AgentActor object`

        An agent acting under its own identity rather than a user's.

        - `type: optional "agent_actor"`

          default: agent_actor

        - `agent_id: string`

          The agent's ID, such as "cagt_01HX...".

      - `AdminAPIKeyActor object`

        - `type: optional "admin_api_key_actor"`

          default: admin_api_key_actor

        - `admin_api_key_id: string`

        - `ip_address: string`

        - `user_agent: string`

      - `ServiceAccountActor object`

        - `type: optional "service_account_actor"`

          default: service_account_actor

        - `ip_address: string`

        - `service_account_id: string`

        - `user_agent: string`

      - `ScimDirectorySyncActor object`

        - `type: optional "scim_directory_sync_actor"`

          default: scim_directory_sync_actor

        - `directory_id: string`

        - `workos_event_id: string`

        - `idp_connection_type: optional string or null`

      - `FederatedIdentityActor object`

        A federated external workload authenticated via a verified OIDC token.

        Carries the verified issuer, subject, and audience claims from the
        presented JWT.

        - `type: optional "federated_identity_actor"`

          default: federated_identity_actor

        - `issuer: string`

        - `subject: string`

        - `audience: optional array of string`

        - `ip_address: optional string or null`

        - `user_agent: optional string or null`

      - `FederatedActor object`

        An external identity asserted by a trusted provider (a cloud-provider
        gateway or a customer-registered federation issuer), acting without an
        Anthropic-provisioned account or service account.

        - `type: optional "federated_actor"`

          default: federated_actor

        - `provider: Aws or Azure or Gcp or Oidc`

          - `Aws object`

            Asserting party: the AWS account the organization is bound to.

            - `type: optional "aws"`

              default: aws

            - `account_id: string`

            - `signed_principal: string`

              The AWS-signed ARN of the IAM principal that requested the token.

          - `Azure object`

            Asserting party: the Azure subscription the organization is bound to.

            - `type: optional "azure"`

              default: azure

            - `subscription_id: string`

          - `Gcp object`

            Asserting party: the GCP project the organization is bound to.

            - `type: optional "gcp"`

              default: gcp

            - `project_number: string`

          - `Oidc object`

            Asserting party: a customer-registered OIDC federation issuer.

            - `type: optional "oidc"`

              default: oidc

            - `issuer: optional string or null`

              The federation issuer's URL. Null when the presented credential failed verification.

        - `ip_address: optional string or null`

        - `subject: optional string or null`

          The provider's verified identifier for the caller; its form depends on the provider.

        - `user_agent: optional string or null`

      - `AttestedDeviceActor object`

        An attested mobile device authenticated via Apple App Attest.

        - `type: optional "attested_device_actor"`

          default: attested_device_actor

        - `external_client_id: string`

        - `kid_hash: string`

        - `ip_address: optional string or null`

        - `user_agent: optional string or null`

    - `id: optional string`

      Unique identifier for the activity, e.g. `activity_abcd1234`.

    - `created_at: optional string`

      When this activity occurred.

      format: date-time

    - `organization_id: optional string or null`

      ID of the organization this activity is associated with.

    - `organization_uuid: optional string or null`

      Organization UUID where the activity occurred. Null when the activity is not tied to an organization (for example, login and logout events or calls to the Compliance API).
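
    The auto mode activities have no `previous_value` or `current_value`, so the resulting state has to be inferred from `type`. A minimal sketch that finds the most recent state by `created_at`, assuming the input covers a single organization and includes every page of results; the `latestAutoModeState` helper is hypothetical.

    ```typescript
    interface ActivitySummary {
      type?: string;
      created_at?: string; // date-time
    }

    // Hypothetical helper: true if last enabled, false if last disabled, null if unknown.
    // Assumption: all activities belong to one organization.
    function latestAutoModeState(activities: ActivitySummary[]): boolean | null {
      let latestTime = -Infinity;
      let state: boolean | null = null;
      for (const activity of activities) {
        const enabled = activity.type === "org_cowork_auto_mode_enabled";
        const disabled = activity.type === "org_cowork_auto_mode_disabled";
        if (!enabled && !disabled) continue;
        // Skip activities whose timestamp is missing or unparseable.
        const time = Date.parse(activity.created_at ?? "");
        if (isNaN(time)) continue;
        if (time > latestTime) {
          latestTime = time;
          state = enabled;
        }
      }
      return state;
    }
    ```

    Comparing parsed timestamps keeps the result independent of the order in which activities are returned.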

  - `OrgCoworkBrowserPaneDisabled object`

    The in-app browser in Cowork was disabled for the organization, so Claude can no longer open or use websites in a browser pane during members' Cowork sessions.

    - `type: optional "org_cowork_browser_pane_disabled"`

      default: org_cowork_browser_pane_disabled

    - `actor: APIActor or UserActor or UnauthenticatedUserActor or 9 more`

      - `APIActor object`

        - `type: optional "api_actor"`

          default: api_actor

        - `api_key_id: string`

        - `ip_address: string`

        - `user_agent: string`

      - `UserActor object`

        - `type: optional "user_actor"`

          default: user_actor

        - `email_address: string`

          format: email

        - `ip_address: string`

        - `user_agent: string`

        - `user_id: string`

      - `UnauthenticatedUserActor object`

        - `type: optional "unauthenticated_user_actor"`

          default: unauthenticated_user_actor

        - `ip_address: string`

        - `user_agent: string`

        - `unauthenticated_email_address: optional string or null`

          format: email

      - `AnthropicActor object`

        - `type: optional "anthropic_actor"`

          default: anthropic_actor

        - `email_address: optional string or null`

          format: email

      - `SystemActor object`

        Automated background processing performed by Anthropic systems, acting
        without a user or customer credential.

        - `type: optional "system_actor"`

          default: system_actor

        - `service: optional string or null`

          Name of the automated process that performed the action, when known.

      - `AgentActor object`

        An agent acting under its own identity rather than a user's.

        - `type: optional "agent_actor"`

          default: agent_actor

        - `agent_id: string`

          The agent's ID, such as "cagt_01HX...".

      - `AdminAPIKeyActor object`

        - `type: optional "admin_api_key_actor"`

          default: admin_api_key_actor

        - `admin_api_key_id: string`

        - `ip_address: string`

        - `user_agent: string`

      - `ServiceAccountActor object`

        - `type: optional "service_account_actor"`

          default: service_account_actor

        - `ip_address: string`

        - `service_account_id: string`

        - `user_agent: string`

      - `ScimDirectorySyncActor object`

        - `type: optional "scim_directory_sync_actor"`

          default: scim_directory_sync_actor

        - `directory_id: string`

        - `workos_event_id: string`

        - `idp_connection_type: optional string or null`

      - `FederatedIdentityActor object`

        A federated external workload authenticated via a verified OIDC token.

        Carries the verified issuer, subject, and audience claims from the
        presented JWT.

        - `type: optional "federated_identity_actor"`

          default: federated_identity_actor

        - `issuer: string`

        - `subject: string`

        - `audience: optional array of string`

        - `ip_address: optional string or null`

        - `user_agent: optional string or null`

      - `FederatedActor object`

        An external identity asserted by a trusted provider (a cloud-provider
        gateway or a customer-registered federation issuer), acting without an
        Anthropic-provisioned account or service account.

        - `type: optional "federated_actor"`

          default: federated_actor

        - `provider: Aws or Azure or Gcp or Oidc`

          - `Aws object`

            Asserting party: the AWS account the organization is bound to.

            - `type: optional "aws"`

              default: aws

            - `account_id: string`

            - `signed_principal: string`

              The AWS-signed ARN of the IAM principal that requested the token.

          - `Azure object`

            Asserting party: the Azure subscription the organization is bound to.

            - `type: optional "azure"`

              default: azure

            - `subscription_id: string`

          - `Gcp object`

            Asserting party: the GCP project the organization is bound to.

            - `type: optional "gcp"`

              default: gcp

            - `project_number: string`

          - `Oidc object`

            Asserting party: a customer-registered OIDC federation issuer.

            - `type: optional "oidc"`

              default: oidc

            - `issuer: optional string or null`

              The federation issuer's URL. Null when the presented credential failed verification.

        - `ip_address: optional string or null`

        - `subject: optional string or null`

          The provider's verified identifier for the caller; its form depends on the provider.

        - `user_agent: optional string or null`

      - `AttestedDeviceActor object`

        An attested mobile device authenticated via Apple App Attest.

        - `type: optional "attested_device_actor"`

          default: attested_device_actor

        - `external_client_id: string`

        - `kid_hash: string`

        - `ip_address: optional string or null`

        - `user_agent: optional string or null`

    - `id: optional string`

      Unique identifier for the activity, e.g. `activity_abcd1234`.

    - `created_at: optional string`

      When this activity occurred.

      format: date-time

    - `organization_id: optional string or null`

      ID of the organization this activity is associated with.

    - `organization_uuid: optional string or null`

      Organization UUID where the activity occurred. Null when the activity is not tied to an organization (for example, login and logout events or calls to the Compliance API).
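
    Because `organization_uuid` can be null, code that groups activities by organization needs a separate bucket for activities not tied to one. A minimal sketch that puts activities with a null or absent value in that bucket; the `groupByOrganization` helper and its `byOrg` and `unscoped` names are hypothetical.

    ```typescript
    interface OrgScoped {
      organization_uuid?: string | null;
    }

    // Hypothetical helper: splits activities into per-organization lists and an unscoped list.
    function groupByOrganization<T extends OrgScoped>(
      activities: T[],
    ): { byOrg: Record<string, T[]>; unscoped: T[] } {
      const byOrg: Record<string, T[]> = {};
      const unscoped: T[] = [];
      for (const activity of activities) {
        const uuid = activity.organization_uuid;
        // Null or absent: there is no UUID to group by.
        if (uuid === null || uuid === undefined) {
          unscoped.push(activity);
          continue;
        }
        if (byOrg[uuid] === undefined) byOrg[uuid] = [];
        byOrg[uuid].push(activity);
      }
      return { byOrg, unscoped };
    }
    ```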

  - `OrgCoworkBrowserPaneEnabled object`

    The in-app browser in Cowork was enabled for the organization, letting Claude open and use websites in a browser pane during members' Cowork sessions.

    - `type: optional "org_cowork_browser_pane_enabled"`

      default: org_cowork_browser_pane_enabled

    - `actor: APIActor or UserActor or UnauthenticatedUserActor or 9 more`

      - `APIActor object`

        - `type: optional "api_actor"`

          default: api_actor

        - `api_key_id: string`

        - `ip_address: string`

        - `user_agent: string`

      - `UserActor object`

        - `type: optional "user_actor"`

          default: user_actor

        - `email_address: string`

          format: email

        - `ip_address: string`

        - `user_agent: string`

        - `user_id: string`

      - `UnauthenticatedUserActor object`

        - `type: optional "unauthenticated_user_actor"`

          default: unauthenticated_user_actor

        - `ip_address: string`

        - `user_agent: string`

        - `unauthenticated_email_address: optional string or null`

          format: email

      - `AnthropicActor object`

        - `type: optional "anthropic_actor"`

          default: anthropic_actor

        - `email_address: optional string or null`

          format: email

      - `SystemActor object`

        Automated background processing performed by Anthropic systems, acting
        without a user or customer credential.

        - `type: optional "system_actor"`

          default: system_actor

        - `service: optional string or null`

          Name of the automated process that performed the action, when known.

      - `AgentActor object`

        An agent acting under its own identity rather than a user's.

        - `type: optional "agent_actor"`

          default: agent_actor

        - `agent_id: string`

          The agent's ID, such as "cagt_01HX...".

      - `AdminAPIKeyActor object`

        - `type: optional "admin_api_key_actor"`

          default: admin_api_key_actor

        - `admin_api_key_id: string`

        - `ip_address: string`

        - `user_agent: string`

      - `ServiceAccountActor object`

        - `type: optional "service_account_actor"`

          default: service_account_actor

        - `ip_address: string`

        - `service_account_id: string`

        - `user_agent: string`

      - `ScimDirectorySyncActor object`

        - `type: optional "scim_directory_sync_actor"`

          default: scim_directory_sync_actor

        - `directory_id: string`

        - `workos_event_id: string`

        - `idp_connection_type: optional string or null`

      - `FederatedIdentityActor object`

        A federated external workload authenticated via a verified OIDC token.

        Carries the verified issuer, subject, and audience claims from the
        presented JWT.

        - `type: optional "federated_identity_actor"`

          default: federated_identity_actor

        - `issuer: string`

        - `subject: string`

        - `audience: optional array of string`

        - `ip_address: optional string or null`

        - `user_agent: optional string or null`

      - `FederatedActor object`

        An external identity asserted by a trusted provider — a cloud-provider
        gateway or a customer-registered federation issuer — acting without an
        Anthropic-provisioned account or service account.

        - `type: optional "federated_actor"`

          default: federated_actor

        - `provider: Aws or Azure or Gcp or Oidc`

          - `Aws object`

            Asserting party: the AWS account the organization is bound to.

            - `type: optional "aws"`

              default: aws

            - `account_id: string`

            - `signed_principal: string`

              The AWS-signed ARN of the IAM principal that requested the token.

          - `Azure object`

            Asserting party: the Azure subscription the organization is bound to.

            - `type: optional "azure"`

              default: azure

            - `subscription_id: string`

          - `Gcp object`

            Asserting party: the GCP project the organization is bound to.

            - `type: optional "gcp"`

              default: gcp

            - `project_number: string`

          - `Oidc object`

            Asserting party: a customer-registered OIDC federation issuer.

            - `type: optional "oidc"`

              default: oidc

            - `issuer: optional string or null`

              The federation issuer's URL. Null when the presented credential failed verification.

        - `ip_address: optional string or null`

        - `subject: optional string or null`

          The provider's verified identifier for the caller; its form depends on the provider.

        - `user_agent: optional string or null`

      - `AttestedDeviceActor object`

        An attested mobile device authenticated via Apple App Attest.

        - `type: optional "attested_device_actor"`

          default: attested_device_actor

        - `external_client_id: string`

        - `kid_hash: string`

        - `ip_address: optional string or null`

        - `user_agent: optional string or null`

    - `id: optional string`

      Unique identifier for the activity, e.g., `activity_abcd1234`.

    - `created_at: optional string`

      When this activity occurred.

      format: date-time

    - `organization_id: optional string or null`

      ID of the organization this activity is associated with.

    - `organization_uuid: optional string or null`

      Organization UUID where the activity occurred. Null when the activity is not tied to an organization (for example, login and logout events or calls to the Compliance API).
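
    One way to handle the twelve `actor` variants is to model them as a discriminated union on `type`. This sketch keeps `type` optional, as the schema marks it, and keeps only the fields needed for a label. The `Actor` type, the `actorLabel` helper, and the choice of identifying field per variant are illustrative.

    ```typescript
    // `type` is optional in the schema. Unused schema fields are omitted.
    type Actor =
      | { type?: "api_actor"; api_key_id: string }
      | { type?: "user_actor"; email_address: string }
      | { type?: "unauthenticated_user_actor"; unauthenticated_email_address?: string | null }
      | { type?: "anthropic_actor"; email_address?: string | null }
      | { type?: "system_actor"; service?: string | null }
      | { type?: "agent_actor"; agent_id: string }
      | { type?: "admin_api_key_actor"; admin_api_key_id: string }
      | { type?: "service_account_actor"; service_account_id: string }
      | { type?: "scim_directory_sync_actor"; directory_id: string }
      | { type?: "federated_identity_actor"; issuer: string; subject: string }
      | { type?: "federated_actor"; subject?: string | null }
      | { type?: "attested_device_actor"; external_client_id: string };

    // Hypothetical helper: picks one identifying value for each actor variant,
    // falling back to a fixed string where that value may be null or omitted.
    function actorLabel(actor: Actor): string {
      switch (actor.type) {
        case "api_actor":
          return actor.api_key_id;
        case "user_actor":
          return actor.email_address;
        case "unauthenticated_user_actor":
          return actor.unauthenticated_email_address ?? "unauthenticated user";
        case "anthropic_actor":
          return actor.email_address ?? "Anthropic";
        case "system_actor":
          return actor.service ?? "system";
        case "agent_actor":
          return actor.agent_id;
        case "admin_api_key_actor":
          return actor.admin_api_key_id;
        case "service_account_actor":
          return actor.service_account_id;
        case "scim_directory_sync_actor":
          return actor.directory_id;
        case "federated_identity_actor":
          // Pair issuer with subject, since a subject is scoped to its issuer.
          return `${actor.issuer}#${actor.subject}`;
        case "federated_actor":
          return actor.subject ?? "federated caller";
        case "attested_device_actor":
          return actor.external_client_id;
        case undefined:
          return "unknown actor";
      }
    }
    ```

    With strict compiler settings, the exhaustive `switch` fails to compile if a variant is added to the union without a matching `case`.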

  - `OrgCoworkDisabled object`

    Cowork was disabled for the organization.

    - `type: optional "org_cowork_disabled"`

      default: org_cowork_disabled

    - `actor: APIActor or UserActor or UnauthenticatedUserActor or 9 more`

      - `APIActor object`

        - `type: optional "api_actor"`

          default: api_actor

        - `api_key_id: string`

        - `ip_address: string`

        - `user_agent: string`

      - `UserActor object`

        - `type: optional "user_actor"`

          default: user_actor

        - `email_address: string`

          format: email

        - `ip_address: string`

        - `user_agent: string`

        - `user_id: string`

      - `UnauthenticatedUserActor object`

        - `type: optional "unauthenticated_user_actor"`

          default: unauthenticated_user_actor

        - `ip_address: string`

        - `user_agent: string`

        - `unauthenticated_email_address: optional string or null`

          format: email

      - `AnthropicActor object`

        - `type: optional "anthropic_actor"`

          default: anthropic_actor

        - `email_address: optional string or null`

          format: email

      - `SystemActor object`

        Automated background processing performed by Anthropic systems, acting
        without a user or customer credential.

        - `type: optional "system_actor"`

          default: system_actor

        - `service: optional string or null`

          Name of the automated process that performed the action, when known.

      - `AgentActor object`

        An agent acting under its own identity rather than a user's.

        - `type: optional "agent_actor"`

          default: agent_actor

        - `agent_id: string`

          The agent's ID, such as "cagt_01HX...".

      - `AdminAPIKeyActor object`

        - `type: optional "admin_api_key_actor"`

          default: admin_api_key_actor

        - `admin_api_key_id: string`

        - `ip_address: string`

        - `user_agent: string`

      - `ServiceAccountActor object`

        - `type: optional "service_account_actor"`

          default: service_account_actor

        - `ip_address: string`

        - `service_account_id: string`

        - `user_agent: string`

      - `ScimDirectorySyncActor object`

        - `type: optional "scim_directory_sync_actor"`

          default: scim_directory_sync_actor

        - `directory_id: string`

        - `workos_event_id: string`

        - `idp_connection_type: optional string or null`

      - `FederatedIdentityActor object`

        A federated external workload authenticated via a verified OIDC token.

        Carries the verified issuer, subject, and audience claims from the
        presented JWT.

        - `type: optional "federated_identity_actor"`

          default: federated_identity_actor

        - `issuer: string`

        - `subject: string`

        - `audience: optional array of string`

        - `ip_address: optional string or null`

        - `user_agent: optional string or null`

      - `FederatedActor object`

        An external identity asserted by a trusted provider — a cloud-provider
        gateway or a customer-registered federation issuer — acting without an
        Anthropic-provisioned account or service account.

        - `type: optional "federated_actor"`

          default: federated_actor

        - `provider: Aws or Azure or Gcp or Oidc`

          - `Aws object`

            Asserting party: the AWS account the organization is bound to.

            - `type: optional "aws"`

              default: aws

            - `account_id: string`

            - `signed_principal: string`

              The AWS-signed ARN of the IAM principal that requested the token.

          - `Azure object`

            Asserting party: the Azure subscription the organization is bound to.

            - `type: optional "azure"`

              default: azure

            - `subscription_id: string`

          - `Gcp object`

            Asserting party: the GCP project the organization is bound to.

            - `type: optional "gcp"`

              default: gcp

            - `project_number: string`

          - `Oidc object`

            Asserting party: a customer-registered OIDC federation issuer.

            - `type: optional "oidc"`

              default: oidc

            - `issuer: optional string or null`

              The federation issuer's URL. Null when the presented credential failed verification.

        - `ip_address: optional string or null`

        - `subject: optional string or null`

          The provider's verified identifier for the caller; its form depends on the provider.

        - `user_agent: optional string or null`

      - `AttestedDeviceActor object`

        An attested mobile device authenticated via Apple App Attest.

        - `type: optional "attested_device_actor"`

          default: attested_device_actor

        - `external_client_id: string`

        - `kid_hash: string`

        - `ip_address: optional string or null`

        - `user_agent: optional string or null`

    - `id: optional string`

      Unique identifier for the activity, e.g., `activity_abcd1234`.

    - `created_at: optional string`

      When this activity occurred.

      format: date-time

    - `current_value: optional boolean or null`

      Value of the setting immediately after this change.

    - `organization_id: optional string or null`

      ID of the organization this activity is associated with.

    - `organization_uuid: optional string or null`

      Organization UUID where the activity occurred. Null when the activity is not tied to an organization (for example, login and logout events or calls to the Compliance API).

    - `previous_value: optional boolean or null`

      Value of the setting immediately before this change.
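
    Both `previous_value` and `current_value` can be omitted or null. A minimal sketch of rendering the transition; the type and helper names are hypothetical.

    ```typescript
    // Hypothetical type covering only the two setting-value fields.
    interface SettingChange {
      previous_value?: boolean | null;
      current_value?: boolean | null;
    }

    // Prints the recorded boolean. Null or omitted is shown as "unknown".
    function formatValue(value: boolean | null | undefined): string {
      if (value === true) return "true";
      if (value === false) return "false";
      return "unknown";
    }

    // Hypothetical helper: renders the change as "before -> after".
    function describeChange(change: SettingChange): string {
      return `${formatValue(change.previous_value)} -> ${formatValue(change.current_value)}`;
    }

    // "true -> false"
    const summary = describeChange({ previous_value: true, current_value: false });
    ```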

  - `OrgCoworkEnabled object`

    Cowork was enabled for the organization.

    - `type: optional "org_cowork_enabled"`

      default: org_cowork_enabled

    - `actor: APIActor or UserActor or UnauthenticatedUserActor or 9 more`

      - `APIActor object`

        - `type: optional "api_actor"`

          default: api_actor

        - `api_key_id: string`

        - `ip_address: string`

        - `user_agent: string`

      - `UserActor object`

        - `type: optional "user_actor"`

          default: user_actor

        - `email_address: string`

          format: email

        - `ip_address: string`

        - `user_agent: string`

        - `user_id: string`

      - `UnauthenticatedUserActor object`

        - `type: optional "unauthenticated_user_actor"`

          default: unauthenticated_user_actor

        - `ip_address: string`

        - `user_agent: string`

        - `unauthenticated_email_address: optional string or null`

          format: email

      - `AnthropicActor object`

        - `type: optional "anthropic_actor"`

          default: anthropic_actor

        - `email_address: optional string or null`

          format: email

      - `SystemActor object`

        Automated background processing performed by Anthropic systems, acting
        without a user or customer credential.

        - `type: optional "system_actor"`

          default: system_actor

        - `service: optional string or null`

          Name of the automated process that performed the action, when known.

      - `AgentActor object`

        An agent acting under its own identity rather than a user's.

        - `type: optional "agent_actor"`

          default: agent_actor

        - `agent_id: string`

          The agent's ID, such as "cagt_01HX...".

      - `AdminAPIKeyActor object`

        - `type: optional "admin_api_key_actor"`

          default: admin_api_key_actor

        - `admin_api_key_id: string`

        - `ip_address: string`

        - `user_agent: string`

      - `ServiceAccountActor object`

        - `type: optional "service_account_actor"`

          default: service_account_actor

        - `ip_address: string`

        - `service_account_id: string`

        - `user_agent: string`

      - `ScimDirectorySyncActor object`

        - `type: optional "scim_directory_sync_actor"`

          default: scim_directory_sync_actor

        - `directory_id: string`

        - `workos_event_id: string`

        - `idp_connection_type: optional string or null`

      - `FederatedIdentityActor object`

        A federated external workload authenticated via a verified OIDC token.

        Carries the verified issuer, subject, and audience claims from the
        presented JWT.

        - `type: optional "federated_identity_actor"`

          default: federated_identity_actor

        - `issuer: string`

        - `subject: string`

        - `audience: optional array of string`

        - `ip_address: optional string or null`

        - `user_agent: optional string or null`

      - `FederatedActor object`

        An external identity asserted by a trusted provider — a cloud-provider
        gateway or a customer-registered federation issuer — acting without an
        Anthropic-provisioned account or service account.

        - `type: optional "federated_actor"`

          default: federated_actor

        - `provider: Aws or Azure or Gcp or Oidc`

          - `Aws object`

            Asserting party: the AWS account the organization is bound to.

            - `type: optional "aws"`

              default: aws

            - `account_id: string`

            - `signed_principal: string`

              The AWS-signed ARN of the IAM principal that requested the token.

          - `Azure object`

            Asserting party: the Azure subscription the organization is bound to.

            - `type: optional "azure"`

              default: azure

            - `subscription_id: string`

          - `Gcp object`

            Asserting party: the GCP project the organization is bound to.

            - `type: optional "gcp"`

              default: gcp

            - `project_number: string`

          - `Oidc object`

            Asserting party: a customer-registered OIDC federation issuer.

            - `type: optional "oidc"`

              default: oidc

            - `issuer: optional string or null`

              The federation issuer's URL. Null when the presented credential failed verification.

        - `ip_address: optional string or null`

        - `subject: optional string or null`

          The provider's verified identifier for the caller; its form depends on the provider.

        - `user_agent: optional string or null`

      - `AttestedDeviceActor object`

        An attested mobile device authenticated via Apple App Attest.

        - `type: optional "attested_device_actor"`

          default: attested_device_actor

        - `external_client_id: string`

        - `kid_hash: string`

        - `ip_address: optional string or null`

        - `user_agent: optional string or null`

    - `id: optional string`

      Unique identifier for the activity, e.g., `activity_abcd1234`.

    - `created_at: optional string`

      When this activity occurred.

      format: date-time

    - `current_value: optional boolean or null`

      Value of the setting immediately after this change.

    - `organization_id: optional string or null`

      ID of the organization this activity is associated with.

    - `organization_uuid: optional string or null`

      Organization UUID where the activity occurred. Null when the activity is not tied to an organization (for example, login and logout events or calls to the Compliance API).

    - `previous_value: optional boolean or null`

      Value of the setting immediately before this change.
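
    Taken together, `org_cowork_enabled` and `org_cowork_disabled` activities can suggest an organization's most recently recorded Cowork state. This sketch assumes that the caller has already collected every relevant page. The `CoworkToggle` type and `latestCoworkState` helper are hypothetical.

    ```typescript
    // Hypothetical type; `type` is optional in the schema.
    interface CoworkToggle {
      type?: "org_cowork_enabled" | "org_cowork_disabled";
      created_at?: string;
      organization_id?: string | null;
    }

    // Returns the state from the newest matching activity, or undefined if none match.
    function latestCoworkState(
      activities: CoworkToggle[],
      organizationId: string,
    ): boolean | undefined {
      let latest: CoworkToggle | undefined;
      let latestTime = -Infinity;

      for (const activity of activities) {
        // Skip other organizations and activities that have no type or cannot be ordered.
        if (activity.organization_id !== organizationId) continue;
        if (activity.type === undefined) continue;
        if (activity.created_at === undefined) continue;

        // An unparseable timestamp yields NaN, which never compares greater.
        const time = Date.parse(activity.created_at);
        if (time > latestTime) {
          latest = activity;
          latestTime = time;
        }
      }

      if (latest === undefined) return undefined;
      // Infer the state from the activity type.
      return latest.type === "org_cowork_enabled";
    }
    ```

    Comparing `created_at` directly avoids depending on the order in which activities are returned.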

  - `OrgCoworkMcpAlwaysAllowDisabled object`

    The "Always allow" option for connector tools in Cowork was disabled for the organization, so each use of a connector tool that can make changes requires approval. Read-only connector tools are not affected by this setting.

    - `type: optional "org_cowork_mcp_always_allow_disabled"`

      default: org_cowork_mcp_always_allow_disabled

    - `actor: APIActor or UserActor or UnauthenticatedUserActor or 9 more`

      - `APIActor object`

        - `type: optional "api_actor"`

          default: api_actor

        - `api_key_id: string`

        - `ip_address: string`

        - `user_agent: string`

      - `UserActor object`

        - `type: optional "user_actor"`

          default: user_actor

        - `email_address: string`

          format: email

        - `ip_address: string`

        - `user_agent: string`

        - `user_id: string`

      - `UnauthenticatedUserActor object`

        - `type: optional "unauthenticated_user_actor"`

          default: unauthenticated_user_actor

        - `ip_address: string`

        - `user_agent: string`

        - `unauthenticated_email_address: optional string or null`

          format: email

      - `AnthropicActor object`

        - `type: optional "anthropic_actor"`

          default: anthropic_actor

        - `email_address: optional string or null`

          format: email

      - `SystemActor object`

        Automated background processing performed by Anthropic systems, acting
        without a user or customer credential.

        - `type: optional "system_actor"`

          default: system_actor

        - `service: optional string or null`

          Name of the automated process that performed the action, when known.

      - `AgentActor object`

        An agent acting under its own identity rather than a user's.

        - `type: optional "agent_actor"`

          default: agent_actor

        - `agent_id: string`

          The agent's ID, such as "cagt_01HX...".

      - `AdminAPIKeyActor object`

        - `type: optional "admin_api_key_actor"`

          default: admin_api_key_actor

        - `admin_api_key_id: string`

        - `ip_address: string`

        - `user_agent: string`

      - `ServiceAccountActor object`

        - `type: optional "service_account_actor"`

          default: service_account_actor

        - `ip_address: string`

        - `service_account_id: string`

        - `user_agent: string`

      - `ScimDirectorySyncActor object`

        - `type: optional "scim_directory_sync_actor"`

          default: scim_directory_sync_actor

        - `directory_id: string`

        - `workos_event_id: string`

        - `idp_connection_type: optional string or null`

      - `FederatedIdentityActor object`

        A federated external workload authenticated via a verified OIDC token.

        Carries the verified issuer, subject, and audience claims from the
        presented JWT.

        - `type: optional "federated_identity_actor"`

          default: federated_identity_actor

        - `issuer: string`

        - `subject: string`

        - `audience: optional array of string`

        - `ip_address: optional string or null`

        - `user_agent: optional string or null`

      - `FederatedActor object`

        An external identity asserted by a trusted provider — a cloud-provider
        gateway or a customer-registered federation issuer — acting without an
        Anthropic-provisioned account or service account.

        - `type: optional "federated_actor"`

          default: federated_actor

        - `provider: Aws or Azure or Gcp or Oidc`

          - `Aws object`

            Asserting party: the AWS account the organization is bound to.

            - `type: optional "aws"`

              default: aws

            - `account_id: string`

            - `signed_principal: string`

              The AWS-signed ARN of the IAM principal that requested the token.

          - `Azure object`

            Asserting party: the Azure subscription the organization is bound to.

            - `type: optional "azure"`

              default: azure

            - `subscription_id: string`

          - `Gcp object`

            Asserting party: the GCP project the organization is bound to.

            - `type: optional "gcp"`

              default: gcp

            - `project_number: string`

          - `Oidc object`

            Asserting party: a customer-registered OIDC federation issuer.

            - `type: optional "oidc"`

              default: oidc

            - `issuer: optional string or null`

              The federation issuer's URL. Null when the presented credential failed verification.

        - `ip_address: optional string or null`

        - `subject: optional string or null`

          The provider's verified identifier for the caller; its form depends on the provider.

        - `user_agent: optional string or null`

      - `AttestedDeviceActor object`

        An attested mobile device authenticated via Apple App Attest.

        - `type: optional "attested_device_actor"`

          default: attested_device_actor

        - `external_client_id: string`

        - `kid_hash: string`

        - `ip_address: optional string or null`

        - `user_agent: optional string or null`

    - `id: optional string`

      Unique identifier for the activity, e.g., `activity_abcd1234`.

    - `created_at: optional string`

      When this activity occurred.

      format: date-time

    - `organization_id: optional string or null`

      ID of the organization this activity is associated with.

    - `organization_uuid: optional string or null`

      Organization UUID where the activity occurred. Null when the activity is not tied to an organization (for example, login and logout events or calls to the Compliance API).
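
    To audit changes to the "Always allow" option, a request can filter on both related activity types. A minimal sketch of building the request path, assuming these `type` values are accepted by `activity_types[]` and that array parameters are sent by repeating the key; the `buildActivitiesPath` helper is hypothetical, and authentication is left out.

    ```typescript
    // Hypothetical helper: builds the request path with an activity type filter.
    function buildActivitiesPath(activityTypes: string[]): string {
      const params = new URLSearchParams();
      // Assumption: arrays are encoded by repeating `activity_types[]`.
      for (const activityType of activityTypes) {
        params.append("activity_types[]", activityType);
      }
      // URLSearchParams percent-encodes the brackets as %5B and %5D.
      return `/v1/compliance/activities?${params.toString()}`;
    }

    const path = buildActivitiesPath([
      "org_cowork_mcp_always_allow_disabled",
      "org_cowork_mcp_always_allow_enabled",
    ]);
    ```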

  - `OrgCoworkMcpAlwaysAllowEnabled object`

    The "Always allow" option for connector tools in Cowork was enabled for the organization, so members can give a one-time approval to a connector tool that can make changes and have its later uses allowed automatically. Read-only connector tools are not affected by this setting.

    - `type: optional "org_cowork_mcp_always_allow_enabled"`

      default: org_cowork_mcp_always_allow_enabled

    - `actor: APIActor or UserActor or UnauthenticatedUserActor or 9 more`

      - `APIActor object`

        - `type: optional "api_actor"`

          default: api_actor

        - `api_key_id: string`

        - `ip_address: string`

        - `user_agent: string`

      - `UserActor object`

        - `type: optional "user_actor"`

          default: user_actor

        - `email_address: string`

          format: email

        - `ip_address: string`

        - `user_agent: string`

        - `user_id: string`

      - `UnauthenticatedUserActor object`

        - `type: optional "unauthenticated_user_actor"`

          default: unauthenticated_user_actor

        - `ip_address: string`

        - `user_agent: string`

        - `unauthenticated_email_address: optional string or null`

          format: email

      - `AnthropicActor object`

        - `type: optional "anthropic_actor"`

          default: anthropic_actor

        - `email_address: optional string or null`

          format: email

      - `SystemActor object`

        Automated background processing performed by Anthropic systems, acting
        without a user or customer credential.

        - `type: optional "system_actor"`

          default: system_actor

        - `service: optional string or null`

          Name of the automated process that performed the action, when known.

      - `AgentActor object`

        An agent acting under its own identity rather than a user's.

        - `type: optional "agent_actor"`

          default: agent_actor

        - `agent_id: string`

          The agent's ID, such as "cagt_01HX...".

      - `AdminAPIKeyActor object`

        - `type: optional "admin_api_key_actor"`

          default: admin_api_key_actor

        - `admin_api_key_id: string`

        - `ip_address: string`

        - `user_agent: string`

      - `ServiceAccountActor object`

        - `type: optional "service_account_actor"`

          default: service_account_actor

        - `ip_address: string`

        - `service_account_id: string`

        - `user_agent: string`

      - `ScimDirectorySyncActor object`

        - `type: optional "scim_directory_sync_actor"`

          default: scim_directory_sync_actor

        - `directory_id: string`

        - `workos_event_id: string`

        - `idp_connection_type: optional string or null`

      - `FederatedIdentityActor object`

        A federated external workload authenticated via a verified OIDC token.

        Carries the verified issuer, subject, and audience claims from the
        presented JWT.

        - `type: optional "federated_identity_actor"`

          default: federated_identity_actor

        - `issuer: string`

        - `subject: string`

        - `audience: optional array of string`

        - `ip_address: optional string or null`

        - `user_agent: optional string or null`

      - `FederatedActor object`

        An external identity asserted by a trusted provider — a cloud-provider
        gateway or a customer-registered federation issuer — acting without an
        Anthropic-provisioned account or service account.

        - `type: optional "federated_actor"`

          default: federated_actor

        - `provider: Aws or Azure or Gcp or Oidc`

          - `Aws object`

            Asserting party: the AWS account the organization is bound to.

            - `type: optional "aws"`

              default: aws

            - `account_id: string`

            - `signed_principal: string`

              The AWS-signed ARN of the IAM principal that requested the token.

          - `Azure object`

            Asserting party: the Azure subscription the organization is bound to.

            - `type: optional "azure"`

              default: azure

            - `subscription_id: string`

          - `Gcp object`

            Asserting party: the GCP project the organization is bound to.

            - `type: optional "gcp"`

              default: gcp

            - `project_number: string`

          - `Oidc object`

            Asserting party: a customer-registered OIDC federation issuer.

            - `type: optional "oidc"`

              default: oidc

            - `issuer: optional string or null`

              The federation issuer's URL. Null when the presented credential failed verification.

        - `ip_address: optional string or null`

        - `subject: optional string or null`

          The provider's verified identifier for the caller; its form depends on the provider.

        - `user_agent: optional string or null`

      - `AttestedDeviceActor object`

        An attested mobile device authenticated via Apple App Attest.

        - `type: optional "attested_device_actor"`

          default: attested_device_actor

        - `external_client_id: string`

        - `kid_hash: string`

        - `ip_address: optional string or null`

        - `user_agent: optional string or null`

    - `id: optional string`

      Unique identifier for the activity, e.g., `activity_abcd1234`.

    - `created_at: optional string`

      When this activity occurred.

      format: date-time

    - `organization_id: optional string or null`

      ID of the organization this activity is associated with.

    - `organization_uuid: optional string or null`

      Organization UUID where the activity occurred. Null when the activity is not tied to an organization (for example, login and logout events or calls to the Compliance API).
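
    The effect of the "Always allow" setting can be read as a small decision rule. This sketch models only the behavior described for the enabled and disabled activities, not Cowork's actual implementation; every type, field, and function name in it is hypothetical.

    ```typescript
    // Hypothetical model of a connector tool from one member's point of view.
    interface ConnectorTool {
      readOnly: boolean;
      alwaysAllowChosen: boolean; // The member already approved it with "Always allow".
    }

    type Decision = "requires_approval" | "allowed_automatically" | "not_affected";

    // Hypothetical helper: how the organization setting applies to one tool use.
    function decide(tool: ConnectorTool, alwaysAllowEnabled: boolean): Decision {
      // Read-only tools are outside the scope of this setting.
      if (tool.readOnly) return "not_affected";
      // Setting disabled: each use of a tool that can make changes needs approval.
      if (!alwaysAllowEnabled) return "requires_approval";
      // Setting enabled: one earlier approval covers later uses.
      return tool.alwaysAllowChosen ? "allowed_automatically" : "requires_approval";
    }
    ```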

  - `OrgCoworkOtlpSettingsUpdated object`

    The organization's Cowork OpenTelemetry monitoring export settings were updated.

    - `type: optional "org_cowork_otlp_settings_updated"`

      default: org_cowork_otlp_settings_updated

    - `actor: APIActor or UserActor or UnauthenticatedUserActor or 9 more`

      - `APIActor object`

        - `type: optional "api_actor"`

          default: api_actor

        - `api_key_id: string`

        - `ip_address: string`

        - `user_agent: string`

      - `UserActor object`

        - `type: optional "user_actor"`

          default: user_actor

        - `email_address: string`

          format: email

        - `ip_address: string`

        - `user_agent: string`

        - `user_id: string`

      - `UnauthenticatedUserActor object`

        - `type: optional "unauthenticated_user_actor"`

          default: unauthenticated_user_actor

        - `ip_address: string`

        - `user_agent: string`

        - `unauthenticated_email_address: optional string or null`

          format: email

      - `AnthropicActor object`

        - `type: optional "anthropic_actor"`

          default: anthropic_actor

        - `email_address: optional string or null`

          format: email

      - `SystemActor object`

        Automated background processing performed by Anthropic systems, acting
        without a user or customer credential.

        - `type: optional "system_actor"`

          default: system_actor

        - `service: optional string or null`

          Name of the automated process that performed the action, when known.

      - `AgentActor object`

        An agent acting under its own identity rather than a user's.

        - `type: optional "agent_actor"`

          default: agent_actor

        - `agent_id: string`

          The agent's ID, such as "cagt_01HX...".

      - `AdminAPIKeyActor object`

        - `type: optional "admin_api_key_actor"`

          default: admin_api_key_actor

        - `admin_api_key_id: string`

        - `ip_address: string`

        - `user_agent: string`

      - `ServiceAccountActor object`

        - `type: optional "service_account_actor"`

          default: service_account_actor

        - `ip_address: string`

        - `service_account_id: string`

        - `user_agent: string`

      - `ScimDirectorySyncActor object`

        - `type: optional "scim_directory_sync_actor"`

          default: scim_directory_sync_actor

        - `directory_id: string`

        - `workos_event_id: string`

        - `idp_connection_type: optional string or null`

      - `FederatedIdentityActor object`

        A federated external workload authenticated via a verified OIDC token.

        Carries the verified issuer, subject, and audience claims from the
        presented JWT.

        - `type: optional "federated_identity_actor"`

          default: federated_identity_actor

        - `issuer: string`

        - `subject: string`

        - `audience: optional array of string`

        - `ip_address: optional string or null`

        - `user_agent: optional string or null`

      - `FederatedActor object`

        An external identity asserted by a trusted provider — a cloud-provider
        gateway or a customer-registered federation issuer — acting without an
        Anthropic-provisioned account or service account.

        - `type: optional "federated_actor"`

          default: federated_actor

        - `provider: Aws or Azure or Gcp or Oidc`

          - `Aws object`

            Asserting party: the AWS account the organization is bound to.

            - `type: optional "aws"`

              default: aws

            - `account_id: string`

            - `signed_principal: string`

              The AWS-signed ARN of the IAM principal that requested the token.

          - `Azure object`

            Asserting party: the Azure subscription the organization is bound to.

            - `type: optional "azure"`

              default: azure

            - `subscription_id: string`

          - `Gcp object`

            Asserting party: the GCP project the organization is bound to.

            - `type: optional "gcp"`

              default: gcp

            - `project_number: string`

          - `Oidc object`

            Asserting party: a customer-registered OIDC federation issuer.

            - `type: optional "oidc"`

              default: oidc

            - `issuer: optional string or null`

              The federation issuer's URL. Null when the presented credential failed verification.

        - `ip_address: optional string or null`

        - `subject: optional string or null`

          The provider's verified identifier for the caller; its form depends on the provider.

        - `user_agent: optional string or null`

      - `AttestedDeviceActor object`

        An attested mobile device authenticated via Apple App Attest.

        - `type: optional "attested_device_actor"`

          default: attested_device_actor

        - `external_client_id: string`

        - `kid_hash: string`

        - `ip_address: optional string or null`

        - `user_agent: optional string or null`

    - `id: optional string`

      Unique identifier for the activity, for example `activity_abcd1234`.

    - `created_at: optional string`

      When this activity occurred.

      format: date-time

    - `new_otlp_content_capture: optional array of string or null`

      The organization's content-capture settings after the change, as a sorted list of category names. An empty list means content capture is explicitly turned off. Null if the settings are unset or were not modified by this update.

    - `new_otlp_endpoint: optional string or null`

      The OpenTelemetry export endpoint after the change, recorded as its scheme, host, and port only (for example, `https://collector.example.com:4318`); the path, query string, user name, and password are not recorded. An endpoint entered as only a host and port, without a scheme, is recorded as entered.

      An empty string means the endpoint was cleared. `<unparseable-url>` means the endpoint was entered in some other form, such as text that is not a URL or a URL whose port is not a number. Null if the endpoint is unset or was not itself modified by this update.

      The previous and new values can be the same even though the endpoint changed, for example when only its path changed.

    - `new_otlp_protocol: optional string or null`

      The OpenTelemetry export protocol after the change. Null if the protocol is unset or was not itself modified by this update.

    - `new_otlp_resource_attributes: optional string or null`

      The OpenTelemetry resource attributes after the change. `<redacted>` means the attributes were set and their value is not recorded. An empty string means the attributes were cleared. The previous and new values can both be `<redacted>` even though the attributes changed. Null if the attributes are unset or were not themselves modified by this update.

    - `organization_id: optional string or null`

      ID of the organization this activity is associated with.

    - `organization_uuid: optional string or null`

      Organization UUID where the activity occurred. Null when the activity is not tied to an organization (for example, login and logout events or calls to the Compliance API).

    - `otlp_headers_change: optional "cleared" or "set" or "unspecified" or null`

      Whether the OpenTelemetry export headers were set or cleared. `set` is recorded for any non-empty submission, including resubmission of an unchanged value. Header values are never included.

      - `"cleared"`

      - `"set"`

      - `"unspecified"`

    - `previous_otlp_content_capture: optional array of string or null`

      The organization's content-capture settings before the change, as a sorted list of category names. An empty list means content capture was explicitly turned off. Null if the settings were previously unset or were not modified by this update.

    - `previous_otlp_endpoint: optional string or null`

      The OpenTelemetry export endpoint before the change, recorded as its scheme, host, and port only (for example, `https://collector.example.com:4318`); the path, query string, user name, and password are not recorded. An endpoint entered as only a host and port, without a scheme, is recorded as entered.

      An empty string means the endpoint had been cleared. `<unparseable-url>` means the endpoint was entered in some other form, such as text that is not a URL or a URL whose port is not a number. `<redacted>` means the endpoint was set and its value is not recorded. `<unavailable>` means there is no record of whether the endpoint was set. Null if the endpoint was previously unset or was not itself modified by this update.

      The previous and new values can be the same even though the endpoint changed, for example when only its path changed.

    - `previous_otlp_protocol: optional string or null`

      The OpenTelemetry export protocol before the change. Null if the protocol was previously unset or was not itself modified by this update.

    - `previous_otlp_resource_attributes: optional string or null`

      The OpenTelemetry resource attributes before the change. `<redacted>` means the attributes were set and their value is not recorded. An empty string means the attributes had been cleared. `<unavailable>` means there is no record of whether the attributes were set. The previous and new values can both be `<redacted>` even though the attributes changed. Null if the attributes were previously unset or were not themselves modified by this update.
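
    Because `previous_otlp_endpoint` and `new_otlp_endpoint` mix real endpoints with special values, a client might classify them before displaying or comparing them. This is a minimal sketch: `EndpointState` and `classifyOtlpEndpoint` are hypothetical names rather than part of any SDK, and treating an absent field the same as null is an assumption.

    ```typescript
    // Hypothetical type: one case per documented meaning of the endpoint fields.
    type EndpointState =
      | { kind: "unset_or_unmodified" }
      | { kind: "cleared" }
      | { kind: "unparseable" }
      | { kind: "redacted" }
      | { kind: "unavailable" }
      | { kind: "recorded"; value: string };

    // Hypothetical helper: maps a raw field value to its documented meaning.
    function classifyOtlpEndpoint(value: string | null | undefined): EndpointState {
      // Assumption: an absent field is handled the same way as null.
      if (value === null || value === undefined) {
        return { kind: "unset_or_unmodified" };
      }
      switch (value) {
        case "":
          return { kind: "cleared" };
        case "<unparseable-url>":
          return { kind: "unparseable" };
        case "<redacted>": // documented for previous_otlp_endpoint only
          return { kind: "redacted" };
        case "<unavailable>": // documented for previous_otlp_endpoint only
          return { kind: "unavailable" };
        default:
          // Scheme, host, and port, or a bare host and port as entered.
          return { kind: "recorded", value };
      }
    }
    ```

    The null check comes first and uses strict equality because a truthiness test would conflate null with the empty string, which means the endpoint was cleared.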

  - `OrgCoworkRemoteDisabled object`

    Running Cowork in the cloud was disabled for the organization, so members can no longer run Cowork sessions in Anthropic-hosted remote environments.

    - `type: optional "org_cowork_remote_disabled"`

      default: org_cowork_remote_disabled

    - `actor: APIActor or UserActor or UnauthenticatedUserActor or 9 more`

      - `APIActor object`

        - `type: optional "api_actor"`

          default: api_actor

        - `api_key_id: string`

        - `ip_address: string`

        - `user_agent: string`

      - `UserActor object`

        - `type: optional "user_actor"`

          default: user_actor

        - `email_address: string`

          format: email

        - `ip_address: string`

        - `user_agent: string`

        - `user_id: string`

      - `UnauthenticatedUserActor object`

        - `type: optional "unauthenticated_user_actor"`

          default: unauthenticated_user_actor

        - `ip_address: string`

        - `user_agent: string`

        - `unauthenticated_email_address: optional string or null`

          format: email

      - `AnthropicActor object`

        - `type: optional "anthropic_actor"`

          default: anthropic_actor

        - `email_address: optional string or null`

          format: email

      - `SystemActor object`

        Automated background processing performed by Anthropic systems, acting
        without a user or customer credential.

        - `type: optional "system_actor"`

          default: system_actor

        - `service: optional string or null`

          Name of the automated process that performed the action, when known.

      - `AgentActor object`

        An agent acting under its own identity rather than a user's.

        - `type: optional "agent_actor"`

          default: agent_actor

        - `agent_id: string`

          The agent's ID, such as "cagt_01HX...".

      - `AdminAPIKeyActor object`

        - `type: optional "admin_api_key_actor"`

          default: admin_api_key_actor

        - `admin_api_key_id: string`

        - `ip_address: string`

        - `user_agent: string`

      - `ServiceAccountActor object`

        - `type: optional "service_account_actor"`

          default: service_account_actor

        - `ip_address: string`

        - `service_account_id: string`

        - `user_agent: string`

      - `ScimDirectorySyncActor object`

        - `type: optional "scim_directory_sync_actor"`

          default: scim_directory_sync_actor

        - `directory_id: string`

        - `workos_event_id: string`

        - `idp_connection_type: optional string or null`

      - `FederatedIdentityActor object`

        A federated external workload authenticated via a verified OIDC token.

        Carries the verified issuer, subject, and audience claims from the
        presented JWT.

        - `type: optional "federated_identity_actor"`

          default: federated_identity_actor

        - `issuer: string`

        - `subject: string`

        - `audience: optional array of string`

        - `ip_address: optional string or null`

        - `user_agent: optional string or null`

      - `FederatedActor object`

        An external identity asserted by a trusted provider — a cloud-provider
        gateway or a customer-registered federation issuer — acting without an
        Anthropic-provisioned account or service account.

        - `type: optional "federated_actor"`

          default: federated_actor

        - `provider: Aws or Azure or Gcp or Oidc`

          - `Aws object`

            Asserting party: the AWS account the organization is bound to.

            - `type: optional "aws"`

              default: aws

            - `account_id: string`

            - `signed_principal: string`

              The AWS-signed ARN of the IAM principal that requested the token.

          - `Azure object`

            Asserting party: the Azure subscription the organization is bound to.

            - `type: optional "azure"`

              default: azure

            - `subscription_id: string`

          - `Gcp object`

            Asserting party: the GCP project the organization is bound to.

            - `type: optional "gcp"`

              default: gcp

            - `project_number: string`

          - `Oidc object`

            Asserting party: a customer-registered OIDC federation issuer.

            - `type: optional "oidc"`

              default: oidc

            - `issuer: optional string or null`

              The federation issuer's URL. Null when the presented credential failed verification.

        - `ip_address: optional string or null`

        - `subject: optional string or null`

          The provider's verified identifier for the caller; its form depends on the provider.

        - `user_agent: optional string or null`

      - `AttestedDeviceActor object`

        An attested mobile device authenticated via Apple App Attest.

        - `type: optional "attested_device_actor"`

          default: attested_device_actor

        - `external_client_id: string`

        - `kid_hash: string`

        - `ip_address: optional string or null`

        - `user_agent: optional string or null`

    - `id: optional string`

      Unique identifier for the activity, for example `activity_abcd1234`.

    - `created_at: optional string`

      When this activity occurred.

      format: date-time

    - `organization_id: optional string or null`

      ID of the organization this activity is associated with.

    - `organization_uuid: optional string or null`

      Organization UUID where the activity occurred. Null when the activity is not tied to an organization (for example, login and logout events or calls to the Compliance API).
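
    Each `actor` variant carries different identifying fields, so a client typically branches on `actor.type`. The sketch below builds a short label for logs or reports. `Actor`, `ID_FIELD`, `actorLabel`, and the `unknown_actor` fallback are hypothetical, and the choice of one identifying field per variant is an assumption, not something the API defines.

    ```typescript
    // Hypothetical loose type: `type` is optional in the schema.
    type Actor = { type?: string; [field: string]: unknown };

    // Assumption: the field that best identifies each actor variant.
    const ID_FIELD: Record<string, string | undefined> = {
      api_actor: "api_key_id",
      user_actor: "user_id",
      unauthenticated_user_actor: "unauthenticated_email_address",
      anthropic_actor: undefined, // `email_address` is always null for this actor
      system_actor: "service",
      agent_actor: "agent_id",
      admin_api_key_actor: "admin_api_key_id",
      service_account_actor: "service_account_id",
      scim_directory_sync_actor: "directory_id",
      federated_identity_actor: "subject",
      federated_actor: "subject",
      attested_device_actor: "external_client_id",
    };

    // Returns "type:id" when the identifying field is a string, else just the type.
    function actorLabel(actor: Actor): string {
      const kind = actor.type ?? "unknown_actor"; // hypothetical fallback label
      const field = ID_FIELD[kind];
      const id = field === undefined ? undefined : actor[field];
      return typeof id === "string" ? `${kind}:${id}` : kind;
    }
    ```

    Falling back to the bare type covers fields that can be null, such as `service` on a `system_actor`, as well as any actor type missing from the table.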

  - `OrgCoworkRemoteEnabled object`

    Running Cowork in the cloud was enabled for the organization, allowing members to run Cowork sessions in Anthropic-hosted remote environments.

    - `type: optional "org_cowork_remote_enabled"`

      default: org_cowork_remote_enabled

    - `actor: APIActor or UserActor or UnauthenticatedUserActor or 9 more`

      - `APIActor object`

        - `type: optional "api_actor"`

          default: api_actor

        - `api_key_id: string`

        - `ip_address: string`

        - `user_agent: string`

      - `UserActor object`

        - `type: optional "user_actor"`

          default: user_actor

        - `email_address: string`

          format: email

        - `ip_address: string`

        - `user_agent: string`

        - `user_id: string`

      - `UnauthenticatedUserActor object`

        - `type: optional "unauthenticated_user_actor"`

          default: unauthenticated_user_actor

        - `ip_address: string`

        - `user_agent: string`

        - `unauthenticated_email_address: optional string or null`

          format: email

      - `AnthropicActor object`

        - `type: optional "anthropic_actor"`

          default: anthropic_actor

        - `email_address: optional string or null`

          format: email

      - `SystemActor object`

        Automated background processing performed by Anthropic systems, acting
        without a user or customer credential.

        - `type: optional "system_actor"`

          default: system_actor

        - `service: optional string or null`

          Name of the automated process that performed the action, when known.

      - `AgentActor object`

        An agent acting under its own identity rather than a user's.

        - `type: optional "agent_actor"`

          default: agent_actor

        - `agent_id: string`

          The agent's ID, such as "cagt_01HX...".

      - `AdminAPIKeyActor object`

        - `type: optional "admin_api_key_actor"`

          default: admin_api_key_actor

        - `admin_api_key_id: string`

        - `ip_address: string`

        - `user_agent: string`

      - `ServiceAccountActor object`

        - `type: optional "service_account_actor"`

          default: service_account_actor

        - `ip_address: string`

        - `service_account_id: string`

        - `user_agent: string`

      - `ScimDirectorySyncActor object`

        - `type: optional "scim_directory_sync_actor"`

          default: scim_directory_sync_actor

        - `directory_id: string`

        - `workos_event_id: string`

        - `idp_connection_type: optional string or null`

      - `FederatedIdentityActor object`

        A federated external workload authenticated via a verified OIDC token.

        Carries the verified issuer, subject, and audience claims from the
        presented JWT.

        - `type: optional "federated_identity_actor"`

          default: federated_identity_actor

        - `issuer: string`

        - `subject: string`

        - `audience: optional array of string`

        - `ip_address: optional string or null`

        - `user_agent: optional string or null`

      - `FederatedActor object`

        An external identity asserted by a trusted provider — a cloud-provider
        gateway or a customer-registered federation issuer — acting without an
        Anthropic-provisioned account or service account.

        - `type: optional "federated_actor"`

          default: federated_actor

        - `provider: Aws or Azure or Gcp or Oidc`

          - `Aws object`

            Asserting party: the AWS account the organization is bound to.

            - `type: optional "aws"`

              default: aws

            - `account_id: string`

            - `signed_principal: string`

              The AWS-signed ARN of the IAM principal that requested the token.

          - `Azure object`

            Asserting party: the Azure subscription the organization is bound to.

            - `type: optional "azure"`

              default: azure

            - `subscription_id: string`

          - `Gcp object`

            Asserting party: the GCP project the organization is bound to.

            - `type: optional "gcp"`

              default: gcp

            - `project_number: string`

          - `Oidc object`

            Asserting party: a customer-registered OIDC federation issuer.

            - `type: optional "oidc"`

              default: oidc

            - `issuer: optional string or null`

              The federation issuer's URL. Null when the presented credential failed verification.

        - `ip_address: optional string or null`

        - `subject: optional string or null`

          The provider's verified identifier for the caller; its form depends on the provider.

        - `user_agent: optional string or null`

      - `AttestedDeviceActor object`

        An attested mobile device authenticated via Apple App Attest.

        - `type: optional "attested_device_actor"`

          default: attested_device_actor

        - `external_client_id: string`

        - `kid_hash: string`

        - `ip_address: optional string or null`

        - `user_agent: optional string or null`

    - `id: optional string`

      Unique identifier for the activity, for example `activity_abcd1234`.

    - `created_at: optional string`

      When this activity occurred.

      format: date-time

    - `organization_id: optional string or null`

      ID of the organization this activity is associated with.

    - `organization_uuid: optional string or null`

      Organization UUID where the activity occurred. Null when the activity is not tied to an organization (for example, login and logout events or calls to the Compliance API).
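
    The `org_cowork_remote_enabled` and `org_cowork_remote_disabled` activities form a pair, so the most recent one suggests the last recorded state of the setting. This minimal sketch assumes the input holds activities for a single organization in any order; `Activity` and `lastCoworkRemoteState` are hypothetical names.

    ```typescript
    // Hypothetical subset of the activity fields used here.
    type Activity = { type?: string; created_at?: string };

    // Returns true (enabled), false (disabled), or undefined (no usable record).
    // Assumption: every activity passed in belongs to the same organization.
    function lastCoworkRemoteState(activities: Activity[]): boolean | undefined {
      let latestTime = -Infinity;
      let state: boolean | undefined = undefined;
      for (const activity of activities) {
        const enabled = activity.type === "org_cowork_remote_enabled";
        const disabled = activity.type === "org_cowork_remote_disabled";
        // Skip unrelated activities and those without a timestamp.
        if ((!enabled && !disabled) || activity.created_at === undefined) continue;
        const time = Date.parse(activity.created_at);
        // An unparseable timestamp yields NaN, so this comparison skips it.
        if (time > latestTime) {
          latestTime = time;
          state = enabled;
        }
      }
      return state;
    }
    ```

    The result reflects only the activities supplied, so fetch every page before relying on it.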

  - `OrgCreationBlocked object`

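    Organization creation was blocked or unblocked for users with an email address at one of the organization's verified domains. The `reason` field indicates which.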

    - `type: optional "org_creation_blocked"`

      default: org_creation_blocked

    - `actor: APIActor or UserActor or UnauthenticatedUserActor or 9 more`

      - `APIActor object`

        - `type: optional "api_actor"`

          default: api_actor

        - `api_key_id: string`

        - `ip_address: string`

        - `user_agent: string`

      - `UserActor object`

        - `type: optional "user_actor"`

          default: user_actor

        - `email_address: string`

          format: email

        - `ip_address: string`

        - `user_agent: string`

        - `user_id: string`

      - `UnauthenticatedUserActor object`

        - `type: optional "unauthenticated_user_actor"`

          default: unauthenticated_user_actor

        - `ip_address: string`

        - `user_agent: string`

        - `unauthenticated_email_address: optional string or null`

          format: email

      - `AnthropicActor object`

        - `type: optional "anthropic_actor"`

          default: anthropic_actor

        - `email_address: optional string or null`

          format: email

      - `SystemActor object`

        Automated background processing performed by Anthropic systems, acting
        without a user or customer credential.

        - `type: optional "system_actor"`

          default: system_actor

        - `service: optional string or null`

          Name of the automated process that performed the action, when known.

      - `AgentActor object`

        An agent acting under its own identity rather than a user's.

        - `type: optional "agent_actor"`

          default: agent_actor

        - `agent_id: string`

          The agent's ID, such as "cagt_01HX...".

      - `AdminAPIKeyActor object`

        - `type: optional "admin_api_key_actor"`

          default: admin_api_key_actor

        - `admin_api_key_id: string`

        - `ip_address: string`

        - `user_agent: string`

      - `ServiceAccountActor object`

        - `type: optional "service_account_actor"`

          default: service_account_actor

        - `ip_address: string`

        - `service_account_id: string`

        - `user_agent: string`

      - `ScimDirectorySyncActor object`

        - `type: optional "scim_directory_sync_actor"`

          default: scim_directory_sync_actor

        - `directory_id: string`

        - `workos_event_id: string`

        - `idp_connection_type: optional string or null`

      - `FederatedIdentityActor object`

        A federated external workload authenticated via a verified OIDC token.

        Carries the verified issuer, subject, and audience claims from the
        presented JWT.

        - `type: optional "federated_identity_actor"`

          default: federated_identity_actor

        - `issuer: string`

        - `subject: string`

        - `audience: optional array of string`

        - `ip_address: optional string or null`

        - `user_agent: optional string or null`

      - `FederatedActor object`

        An external identity asserted by a trusted provider — a cloud-provider
        gateway or a customer-registered federation issuer — acting without an
        Anthropic-provisioned account or service account.

        - `type: optional "federated_actor"`

          default: federated_actor

        - `provider: Aws or Azure or Gcp or Oidc`

          - `Aws object`

            Asserting party: the AWS account the organization is bound to.

            - `type: optional "aws"`

              default: aws

            - `account_id: string`

            - `signed_principal: string`

              The AWS-signed ARN of the IAM principal that requested the token.

          - `Azure object`

            Asserting party: the Azure subscription the organization is bound to.

            - `type: optional "azure"`

              default: azure

            - `subscription_id: string`

          - `Gcp object`

            Asserting party: the GCP project the organization is bound to.

            - `type: optional "gcp"`

              default: gcp

            - `project_number: string`

          - `Oidc object`

            Asserting party: a customer-registered OIDC federation issuer.

            - `type: optional "oidc"`

              default: oidc

            - `issuer: optional string or null`

              The federation issuer's URL. Null when the presented credential failed verification.

        - `ip_address: optional string or null`

        - `subject: optional string or null`

          The provider's verified identifier for the caller; its form depends on the provider.

        - `user_agent: optional string or null`

      - `AttestedDeviceActor object`

        An attested mobile device authenticated via Apple App Attest.

        - `type: optional "attested_device_actor"`

          default: attested_device_actor

        - `external_client_id: string`

        - `kid_hash: string`

        - `ip_address: optional string or null`

        - `user_agent: optional string or null`

    - `id: optional string`

      Unique identifier for the activity, for example `activity_abcd1234`.

    - `created_at: optional string`

      When this activity occurred.

      format: date-time

    - `organization_id: optional string or null`

      ID of the organization this activity is associated with.

    - `organization_uuid: optional string or null`

      Organization UUID where the activity occurred. Null when the activity is not tied to an organization (for example, login and logout events or calls to the Compliance API).

    - `reason: optional string or null`

      `blocked` when the organization started preventing users with an email address at one of its verified domains from creating new organizations; `unblocked` when it stopped.

  - `OrgDataExportAccessed object`

    An organization data export file was accessed or downloaded through a signed URL.

    - `type: optional "org_data_export_accessed"`

      default: org_data_export_accessed

    - `actor: APIActor or UserActor or UnauthenticatedUserActor or 9 more`

      - `APIActor object`

        - `type: optional "api_actor"`

          default: api_actor

        - `api_key_id: string`

        - `ip_address: string`

        - `user_agent: string`

      - `UserActor object`

        - `type: optional "user_actor"`

          default: user_actor

        - `email_address: string`

          format: email

        - `ip_address: string`

        - `user_agent: string`

        - `user_id: string`

      - `UnauthenticatedUserActor object`

        - `type: optional "unauthenticated_user_actor"`

          default: unauthenticated_user_actor

        - `ip_address: string`

        - `user_agent: string`

        - `unauthenticated_email_address: optional string or null`

          format: email

      - `AnthropicActor object`

        - `type: optional "anthropic_actor"`

          default: anthropic_actor

        - `email_address: optional string or null`

          format: email

      - `SystemActor object`

        Automated background processing performed by Anthropic systems, acting
        without a user or customer credential.

        - `type: optional "system_actor"`

          default: system_actor

        - `service: optional string or null`

          Name of the automated process that performed the action, when known.

      - `AgentActor object`

        An agent acting under its own identity rather than a user's.

        - `type: optional "agent_actor"`

          default: agent_actor

        - `agent_id: string`

          The agent's ID, such as "cagt_01HX...".

      - `AdminAPIKeyActor object`

        - `type: optional "admin_api_key_actor"`

          default: admin_api_key_actor

        - `admin_api_key_id: string`

        - `ip_address: string`

        - `user_agent: string`

      - `ServiceAccountActor object`

        - `type: optional "service_account_actor"`

          default: service_account_actor

        - `ip_address: string`

        - `service_account_id: string`

        - `user_agent: string`

      - `ScimDirectorySyncActor object`

        - `type: optional "scim_directory_sync_actor"`

          default: scim_directory_sync_actor

        - `directory_id: string`

        - `workos_event_id: string`

        - `idp_connection_type: optional string or null`

      - `FederatedIdentityActor object`

        A federated external workload authenticated via a verified OIDC token.

        Carries the verified issuer, subject, and audience claims from the
        presented JWT.

        - `type: optional "federated_identity_actor"`

          default: federated_identity_actor

        - `issuer: string`

        - `subject: string`

        - `audience: optional array of string`

        - `ip_address: optional string or null`

        - `user_agent: optional string or null`

      - `FederatedActor object`

        An external identity asserted by a trusted provider — a cloud-provider
        gateway or a customer-registered federation issuer — acting without an
        Anthropic-provisioned account or service account.

        - `type: optional "federated_actor"`

          default: federated_actor

        - `provider: Aws or Azure or Gcp or Oidc`

          - `Aws object`

            Asserting party: the AWS account the organization is bound to.

            - `type: optional "aws"`

              default: aws

            - `account_id: string`

            - `signed_principal: string`

              The AWS-signed ARN of the IAM principal that requested the token.

          - `Azure object`

            Asserting party: the Azure subscription the organization is bound to.

            - `type: optional "azure"`

              default: azure

            - `subscription_id: string`

          - `Gcp object`

            Asserting party: the GCP project the organization is bound to.

            - `type: optional "gcp"`

              default: gcp

            - `project_number: string`

          - `Oidc object`

            Asserting party: a customer-registered OIDC federation issuer.

            - `type: optional "oidc"`

              default: oidc

            - `issuer: optional string or null`

              The federation issuer's URL. Null when the presented credential failed verification.

        - `ip_address: optional string or null`

        - `subject: optional string or null`

          The provider's verified identifier for the caller; its form depends on the provider.

        - `user_agent: optional string or null`

      - `AttestedDeviceActor object`

        An attested mobile device authenticated via Apple App Attest.

        - `type: optional "attested_device_actor"`

          default: attested_device_actor

        - `external_client_id: string`

        - `kid_hash: string`

        - `ip_address: optional string or null`

        - `user_agent: optional string or null`

    - `id: optional string`

      Unique identifier for the activity, for example `activity_abcd1234`.

    - `created_at: optional string`

      When this activity occurred.

      format: date-time

    - `export_type: optional "conversations" or "unspecified" or "workbench" or null`

      Which data set was downloaded. Absent on records written before this field was introduced.

      - `"conversations"`

      - `"unspecified"`

      - `"workbench"`

    - `organization_id: optional string or null`

      ID of the organization this activity is associated with.

    - `organization_uuid: optional string or null`

      Organization UUID where the activity occurred. Null when the activity is not tied to an organization (for example, login and logout events or calls to the Compliance API).

    - `scope: optional "member_own_data" or "unspecified" or null`

      Breadth of the export: `member_own_data` when it holds only the requesting member's own data. Absent on every other export, and on records written before this field was introduced.

      - `"member_own_data"`

      - `"unspecified"`
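
    An absent `scope` can mean either a broader export or an older record, so only `member_own_data` positively confirms a member-only export. This minimal sketch keeps that ambiguity visible. `ExportAccess`, `summarizeExportAccess`, and the output labels are hypothetical.

    ```typescript
    // Hypothetical subset of the org_data_export_accessed fields.
    type ExportAccess = {
      export_type?: "conversations" | "unspecified" | "workbench" | null;
      scope?: "member_own_data" | "unspecified" | null;
    };

    // Hypothetical helper: builds a one-line summary for an audit report.
    function summarizeExportAccess(activity: ExportAccess): string {
      // This helper labels anything other than a named data set as "unknown".
      const dataset =
        activity.export_type === "conversations" || activity.export_type === "workbench"
          ? activity.export_type
          : "unknown";
      // Any other value leaves the breadth of the export unconfirmed.
      const breadth =
        activity.scope === "member_own_data" ? "member only" : "not confirmed member only";
      return `${dataset} (${breadth})`;
    }
    ```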

  - `OrgDataExportCompleted object`

    An organization data export was completed.

    - `type: optional "org_data_export_completed"`

      default: org_data_export_completed

    - `actor: APIActor or UserActor or UnauthenticatedUserActor or 9 more`

      - `APIActor object`

        - `type: optional "api_actor"`

          default: api_actor

        - `api_key_id: string`

        - `ip_address: string`

        - `user_agent: string`

      - `UserActor object`

        - `type: optional "user_actor"`

          default: user_actor

        - `email_address: string`

          format: email

        - `ip_address: string`

        - `user_agent: string`

        - `user_id: string`

      - `UnauthenticatedUserActor object`

        - `type: optional "unauthenticated_user_actor"`

          default: unauthenticated_user_actor

        - `ip_address: string`

        - `user_agent: string`

        - `unauthenticated_email_address: optional string or null`

          format: email

      - `AnthropicActor object`

        - `type: optional "anthropic_actor"`

          default: anthropic_actor

        - `email_address: optional string or null`

          format: email

      - `SystemActor object`

        Automated background processing performed by Anthropic systems, acting
        without a user or customer credential.

        - `type: optional "system_actor"`

          default: system_actor

        - `service: optional string or null`

          Name of the automated process that performed the action, when known.

      - `AgentActor object`

        An agent acting under its own identity rather than a user's.

        - `type: optional "agent_actor"`

          default: agent_actor

        - `agent_id: string`

          The agent's ID, such as "cagt_01HX...".

      - `AdminAPIKeyActor object`

        - `type: optional "admin_api_key_actor"`

          default: admin_api_key_actor

        - `admin_api_key_id: string`

        - `ip_address: string`

        - `user_agent: string`

      - `ServiceAccountActor object`

        - `type: optional "service_account_actor"`

          default: service_account_actor

        - `ip_address: string`

        - `service_account_id: string`

        - `user_agent: string`

      - `ScimDirectorySyncActor object`

        - `type: optional "scim_directory_sync_actor"`

          default: scim_directory_sync_actor

        - `directory_id: string`

        - `workos_event_id: string`

        - `idp_connection_type: optional string or null`

      - `FederatedIdentityActor object`

        A federated external workload authenticated via a verified OIDC token.

        Carries the verified issuer, subject, and audience claims from the
        presented JWT.

        - `type: optional "federated_identity_actor"`

          default: federated_identity_actor

        - `issuer: string`

        - `subject: string`

        - `audience: optional array of string`

        - `ip_address: optional string or null`

        - `user_agent: optional string or null`

      - `FederatedActor object`

        An external identity asserted by a trusted provider (a cloud-provider
        gateway or a customer-registered federation issuer), acting without an
        Anthropic-provisioned account or service account.

        - `type: optional "federated_actor"`

          default: federated_actor

        - `provider: Aws or Azure or Gcp or Oidc`

          - `Aws object`

            Asserting party: the AWS account the organization is bound to.

            - `type: optional "aws"`

              default: aws

            - `account_id: string`

            - `signed_principal: string`

              The AWS-signed ARN of the IAM principal that requested the token.

          - `Azure object`

            Asserting party: the Azure subscription the organization is bound to.

            - `type: optional "azure"`

              default: azure

            - `subscription_id: string`

          - `Gcp object`

            Asserting party: the GCP project the organization is bound to.

            - `type: optional "gcp"`

              default: gcp

            - `project_number: string`

          - `Oidc object`

            Asserting party: a customer-registered OIDC federation issuer.

            - `type: optional "oidc"`

              default: oidc

            - `issuer: optional string or null`

              The federation issuer's URL. Null when the presented credential failed verification.

        - `ip_address: optional string or null`

        - `subject: optional string or null`

          The provider's verified identifier for the caller; its form depends on the provider.

        - `user_agent: optional string or null`

      - `AttestedDeviceActor object`

        An attested mobile device authenticated via Apple App Attest.

        - `type: optional "attested_device_actor"`

          default: attested_device_actor

        - `external_client_id: string`

        - `kid_hash: string`

        - `ip_address: optional string or null`

        - `user_agent: optional string or null`

    - `id: optional string`

      Unique identifier for the activity, e.g. `activity_abcd1234`.

    - `created_at: optional string`

      When this activity occurred.

      format: date-time

    - `export_type: optional "conversations" or "unspecified" or "workbench" or null`

      Which data set was exported. Absent on records written before this field was introduced.

      - `"conversations"`

      - `"unspecified"`

      - `"workbench"`

    - `organization_id: optional string or null`

      ID of the organization this activity is associated with.

    - `organization_uuid: optional string or null`

      UUID of the organization where the activity occurred. Null when the activity is not tied to an organization (for example, login and logout events or calls to the Compliance API).

    - `scope: optional "member_own_data" or "unspecified" or null`

      Breadth of the export: `member_own_data` when it holds only the requesting member's own data. Absent on every other export, and on records written before this field was introduced.

      - `"member_own_data"`

      - `"unspecified"`
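
The `actor` field is a union whose variants carry different identifying fields, so a consumer typically branches on `actor.type`. A minimal sketch of a one-line actor label: the type and field names come from the schema, while the choice of which field best identifies each variant, the names `ACTOR_ID_FIELDS` and `describe_actor`, and the sample values are assumptions.

```python
# Assumption: one identifying field picked per actor variant.
ACTOR_ID_FIELDS = {
    "api_actor": "api_key_id",
    "user_actor": "user_id",
    "unauthenticated_user_actor": "unauthenticated_email_address",
    "anthropic_actor": "email_address",
    "system_actor": "service",
    "agent_actor": "agent_id",
    "admin_api_key_actor": "admin_api_key_id",
    "service_account_actor": "service_account_id",
    "scim_directory_sync_actor": "directory_id",
    "federated_identity_actor": "subject",
    "federated_actor": "subject",
    "attested_device_actor": "external_client_id",
}


# Hypothetical helper, not part of any SDK.
def describe_actor(actor):
    """Return "type:identifier", or just the type when no identifier is present."""
    # `type` is optional in the schema, so fall back to a placeholder.
    actor_type = actor.get("type") or "unknown"
    field = ACTOR_ID_FIELDS.get(actor_type)
    value = actor.get(field) if field else None
    return f"{actor_type}:{value}" if value else actor_type


# Hypothetical sample actor.
label = describe_actor({"type": "user_actor", "user_id": "user_123"})
```

Several of the chosen fields are nullable (`service`, for example), so the label degrades to the bare type instead of printing `None`.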

  - `OrgDataExportStarted object`

    An organization data export was started.

    - `type: optional "org_data_export_started"`

      default: org_data_export_started

    - `actor: APIActor or UserActor or UnauthenticatedUserActor or 9 more`

      - `APIActor object`

        - `type: optional "api_actor"`

          default: api_actor

        - `api_key_id: string`

        - `ip_address: string`

        - `user_agent: string`

      - `UserActor object`

        - `type: optional "user_actor"`

          default: user_actor

        - `email_address: string`

          format: email

        - `ip_address: string`

        - `user_agent: string`

        - `user_id: string`

      - `UnauthenticatedUserActor object`

        - `type: optional "unauthenticated_user_actor"`

          default: unauthenticated_user_actor

        - `ip_address: string`

        - `user_agent: string`

        - `unauthenticated_email_address: optional string or null`

          format: email

      - `AnthropicActor object`

        - `type: optional "anthropic_actor"`

          default: anthropic_actor

        - `email_address: optional string or null`

          format: email

      - `SystemActor object`

        Automated background processing performed by Anthropic systems, acting
        without a user or customer credential.

        - `type: optional "system_actor"`

          default: system_actor

        - `service: optional string or null`

          Name of the automated process that performed the action, when known.

      - `AgentActor object`

        An agent acting under its own identity rather than a user's.

        - `type: optional "agent_actor"`

          default: agent_actor

        - `agent_id: string`

          The agent's ID, such as "cagt_01HX...".

      - `AdminAPIKeyActor object`

        - `type: optional "admin_api_key_actor"`

          default: admin_api_key_actor

        - `admin_api_key_id: string`

        - `ip_address: string`

        - `user_agent: string`

      - `ServiceAccountActor object`

        - `type: optional "service_account_actor"`

          default: service_account_actor

        - `ip_address: string`

        - `service_account_id: string`

        - `user_agent: string`

      - `ScimDirectorySyncActor object`

        - `type: optional "scim_directory_sync_actor"`

          default: scim_directory_sync_actor

        - `directory_id: string`

        - `workos_event_id: string`

        - `idp_connection_type: optional string or null`

      - `FederatedIdentityActor object`

        A federated external workload authenticated via a verified OIDC token.

        Carries the verified issuer, subject, and audience claims from the
        presented JWT.

        - `type: optional "federated_identity_actor"`

          default: federated_identity_actor

        - `issuer: string`

        - `subject: string`

        - `audience: optional array of string`

        - `ip_address: optional string or null`

        - `user_agent: optional string or null`

      - `FederatedActor object`

        An external identity asserted by a trusted provider (a cloud-provider
        gateway or a customer-registered federation issuer), acting without an
        Anthropic-provisioned account or service account.

        - `type: optional "federated_actor"`

          default: federated_actor

        - `provider: Aws or Azure or Gcp or Oidc`

          - `Aws object`

            Asserting party: the AWS account the organization is bound to.

            - `type: optional "aws"`

              default: aws

            - `account_id: string`

            - `signed_principal: string`

              The AWS-signed ARN of the IAM principal that requested the token.

          - `Azure object`

            Asserting party: the Azure subscription the organization is bound to.

            - `type: optional "azure"`

              default: azure

            - `subscription_id: string`

          - `Gcp object`

            Asserting party: the GCP project the organization is bound to.

            - `type: optional "gcp"`

              default: gcp

            - `project_number: string`

          - `Oidc object`

            Asserting party: a customer-registered OIDC federation issuer.

            - `type: optional "oidc"`

              default: oidc

            - `issuer: optional string or null`

              The federation issuer's URL. Null when the presented credential failed verification.

        - `ip_address: optional string or null`

        - `subject: optional string or null`

          The provider's verified identifier for the caller; its form depends on the provider.

        - `user_agent: optional string or null`

      - `AttestedDeviceActor object`

        An attested mobile device authenticated via Apple App Attest.

        - `type: optional "attested_device_actor"`

          default: attested_device_actor

        - `external_client_id: string`

        - `kid_hash: string`

        - `ip_address: optional string or null`

        - `user_agent: optional string or null`

    - `id: optional string`

      Unique identifier for the activity, e.g. `activity_abcd1234`.

    - `created_at: optional string`

      When this activity occurred.

      format: date-time

    - `export_type: optional "conversations" or "unspecified" or "workbench" or null`

      Which data set was exported. Absent on records written before this field was introduced.

      - `"conversations"`

      - `"unspecified"`

      - `"workbench"`

    - `organization_id: optional string or null`

      ID of the organization this activity is associated with.

    - `organization_uuid: optional string or null`

      UUID of the organization where the activity occurred. Null when the activity is not tied to an organization (for example, login and logout events or calls to the Compliance API).

    - `scope: optional "member_own_data" or "organization" or "unspecified" or null`

      Breadth of the export: `member_own_data` when it holds only the requesting member's own data. Absent on every other export, and on records written before this field was introduced.

      - `"member_own_data"`

      - `"organization"`

      - `"unspecified"`
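
Both `export_type` and `scope` can be absent or null, so only an explicit `member_own_data` value shows that an export was limited to the requesting member. A minimal sketch of reading these fields from an `org_data_export_started` or `org_data_export_completed` activity; the function name `summarize_export`, its output keys, and the sample record are hypothetical.

```python
# Hypothetical helper, not part of any SDK.
def summarize_export(activity):
    """Extract the export-specific fields, tolerating absent or null values."""
    scope = activity.get("scope")
    return {
        # None on records written before the field was introduced.
        "export_type": activity.get("export_type"),
        "scope": scope,
        # True only when the record explicitly says so.
        "member_only": scope == "member_own_data",
    }


# Hypothetical sample record.
summary = summarize_export(
    {
        "type": "org_data_export_started",
        "export_type": "conversations",
        "scope": "member_own_data",
    }
)
```

A missing `scope` is left as `None` because it can mean either a broader export or an older record, and the field alone does not distinguish the two.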

  - `OrgDataResidencyUpdated object`

    The organization's inference data residency settings were updated.

    - `type: optional "org_data_residency_updated"`

      default: org_data_residency_updated

    - `actor: APIActor or UserActor or UnauthenticatedUserActor or 9 more`

      - `APIActor object`

        - `type: optional "api_actor"`

          default: api_actor

        - `api_key_id: string`

        - `ip_address: string`

        - `user_agent: string`

      - `UserActor object`

        - `type: optional "user_actor"`

          default: user_actor

        - `email_address: string`

          format: email

        - `ip_address: string`

        - `user_agent: string`

        - `user_id: string`

      - `UnauthenticatedUserActor object`

        - `type: optional "unauthenticated_user_actor"`

          default: unauthenticated_user_actor

        - `ip_address: string`

        - `user_agent: string`

        - `unauthenticated_email_address: optional string or null`

          format: email

      - `AnthropicActor object`

        - `type: optional "anthropic_actor"`

          default: anthropic_actor

        - `email_address: optional string or null`

          format: email

      - `SystemActor object`

        Automated background processing performed by Anthropic systems, acting
        without a user or customer credential.

        - `type: optional "system_actor"`

          default: system_actor

        - `service: optional string or null`

          Name of the automated process that performed the action, when known.

      - `AgentActor object`

        An agent acting under its own identity rather than a user's.

        - `type: optional "agent_actor"`

          default: agent_actor

        - `agent_id: string`

          The agent's ID, such as "cagt_01HX...".

      - `AdminAPIKeyActor object`

        - `type: optional "admin_api_key_actor"`

          default: admin_api_key_actor

        - `admin_api_key_id: string`

        - `ip_address: string`

        - `user_agent: string`

      - `ServiceAccountActor object`

        - `type: optional "service_account_actor"`

          default: service_account_actor

        - `ip_address: string`

        - `service_account_id: string`

        - `user_agent: string`

      - `ScimDirectorySyncActor object`

        - `type: optional "scim_directory_sync_actor"`

          default: scim_directory_sync_actor

        - `directory_id: string`

        - `workos_event_id: string`

        - `idp_connection_type: optional string or null`

      - `FederatedIdentityActor object`

        A federated external workload authenticated via a verified OIDC token.

        Carries the verified issuer, subject, and audience claims from the
        presented JWT.

        - `type: optional "federated_identity_actor"`

          default: federated_identity_actor

        - `issuer: string`

        - `subject: string`

        - `audience: optional array of string`

        - `ip_address: optional string or null`

        - `user_agent: optional string or null`

      - `FederatedActor object`

        An external identity asserted by a trusted provider (a cloud-provider
        gateway or a customer-registered federation issuer), acting without an
        Anthropic-provisioned account or service account.

        - `type: optional "federated_actor"`

          default: federated_actor

        - `provider: Aws or Azure or Gcp or Oidc`

          - `Aws object`

            Asserting party: the AWS account the organization is bound to.

            - `type: optional "aws"`

              default: aws

            - `account_id: string`

            - `signed_principal: string`

              The AWS-signed ARN of the IAM principal that requested the token.

          - `Azure object`

            Asserting party: the Azure subscription the organization is bound to.

            - `type: optional "azure"`

              default: azure

            - `subscription_id: string`

          - `Gcp object`

            Asserting party: the GCP project the organization is bound to.

            - `type: optional "gcp"`

              default: gcp

            - `project_number: string`

          - `Oidc object`

            Asserting party: a customer-registered OIDC federation issuer.

            - `type: optional "oidc"`

              default: oidc

            - `issuer: optional string or null`

              The federation issuer's URL. Null when the presented credential failed verification.

        - `ip_address: optional string or null`

        - `subject: optional string or null`

          The provider's verified identifier for the caller; its form depends on the provider.

        - `user_agent: optional string or null`

      - `AttestedDeviceActor object`

        An attested mobile device authenticated via Apple App Attest.

        - `type: optional "attested_device_actor"`

          default: attested_device_actor

        - `external_client_id: string`

        - `kid_hash: string`

        - `ip_address: optional string or null`

        - `user_agent: optional string or null`

    - `id: optional string`

      Unique identifier for the activity, e.g. `activity_abcd1234`.

    - `created_at: optional string`

      When this activity occurred.

      format: date-time

    - `organization_id: optional string or null`

      ID of the organization this activity is associated with.

    - `organization_uuid: optional string or null`

      UUID of the organization where the activity occurred. Null when the activity is not tied to an organization (for example, login and logout events or calls to the Compliance API).

    - `updates: optional array of object`

      The field-level changes applied in this update.

      - `type: "allowed_inference_geos" or "default_inference_geo" or "unspecified"`

        The data residency setting that changed.

        - `"allowed_inference_geos"`

        - `"default_inference_geo"`

        - `"unspecified"`

      - `current_value: optional string or null`

        Setting value immediately after this change. For `allowed_inference_geos`: a comma-separated list of geo codes (e.g. `global,us`), or the literal `unrestricted`. For `default_inference_geo`: a single geo code.

      - `previous_value: optional string or null`

        Setting value immediately before this change. For `allowed_inference_geos`: a comma-separated list of geo codes (e.g. `global,us`), or the literal `unrestricted`. For `default_inference_geo`: a single geo code.
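
The format of `previous_value` and `current_value` depends on the update's `type`, so they need to be parsed per setting. A minimal sketch following the formats described for `updates`; the function names and the sample activity are hypothetical, and returning other values unchanged is a design assumption.

```python
# Hypothetical helper, not part of any SDK.
def parse_setting(update_type, value):
    """Decode one residency value according to the update type."""
    if (
        update_type == "allowed_inference_geos"
        and value is not None
        and value != "unrestricted"
    ):
        # A comma-separated list of geo codes, e.g. "global,us".
        return value.split(",")
    # Assumption: None, "unrestricted", and single geo codes pass through as-is.
    return value


# Hypothetical helper, not part of any SDK.
def residency_changes(activity):
    """Return (setting, before, after) for each entry in `updates`."""
    return [
        (
            update["type"],
            parse_setting(update["type"], update.get("previous_value")),
            parse_setting(update["type"], update.get("current_value")),
        )
        # `updates` is optional, so treat a missing array as empty.
        for update in activity.get("updates") or []
    ]


# Hypothetical sample activity.
changes = residency_changes(
    {
        "type": "org_data_residency_updated",
        "updates": [
            {
                "type": "allowed_inference_geos",
                "previous_value": "unrestricted",
                "current_value": "global,us",
            }
        ],
    }
)
```

Checking for `unrestricted` before splitting keeps the literal from being mistaken for a one-item list of geo codes.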

  - `OrgDeletedViaBulk object`

    The organization was deleted via a bulk operation.

    - `type: optional "org_deleted_via_bulk"`

      default: org_deleted_via_bulk

    - `actor: APIActor or UserActor or UnauthenticatedUserActor or 9 more`

      - `APIActor object`

        - `type: optional "api_actor"`

          default: api_actor

        - `api_key_id: string`

        - `ip_address: string`

        - `user_agent: string`

      - `UserActor object`

        - `type: optional "user_actor"`

          default: user_actor

        - `email_address: string`

          format: email

        - `ip_address: string`

        - `user_agent: string`

        - `user_id: string`

      - `UnauthenticatedUserActor object`

        - `type: optional "unauthenticated_user_actor"`

          default: unauthenticated_user_actor

        - `ip_address: string`

        - `user_agent: string`

        - `unauthenticated_email_address: optional string or null`

          format: email

      - `AnthropicActor object`

        - `type: optional "anthropic_actor"`

          default: anthropic_actor

        - `email_address: optional string or null`

          format: email

      - `SystemActor object`

        Automated background processing performed by Anthropic systems, acting
        without a user or customer credential.

        - `type: optional "system_actor"`

          default: system_actor

        - `service: optional string or null`

          Name of the automated process that performed the action, when known.

      - `AgentActor object`

        An agent acting under its own identity rather than a user's.

        - `type: optional "agent_actor"`

          default: agent_actor

        - `agent_id: string`

          The agent's ID, such as "cagt_01HX...".

      - `AdminAPIKeyActor object`

        - `type: optional "admin_api_key_actor"`

          default: admin_api_key_actor

        - `admin_api_key_id: string`

        - `ip_address: string`

        - `user_agent: string`

      - `ServiceAccountActor object`

        - `type: optional "service_account_actor"`

          default: service_account_actor

        - `ip_address: string`

        - `service_account_id: string`

        - `user_agent: string`

      - `ScimDirectorySyncActor object`

        - `type: optional "scim_directory_sync_actor"`

          default: scim_directory_sync_actor

        - `directory_id: string`

        - `workos_event_id: string`

        - `idp_connection_type: optional string or null`

      - `FederatedIdentityActor object`

        A federated external workload authenticated via a verified OIDC token.

        Carries the verified issuer, subject, and audience claims from the
        presented JWT.

        - `type: optional "federated_identity_actor"`

          default: federated_identity_actor

        - `issuer: string`

        - `subject: string`

        - `audience: optional array of string`

        - `ip_address: optional string or null`

        - `user_agent: optional string or null`

      - `FederatedActor object`

        An external identity asserted by a trusted provider (a cloud-provider
        gateway or a customer-registered federation issuer), acting without an
        Anthropic-provisioned account or service account.

        - `type: optional "federated_actor"`

          default: federated_actor

        - `provider: Aws or Azure or Gcp or Oidc`

          - `Aws object`

            Asserting party: the AWS account the organization is bound to.

            - `type: optional "aws"`

              default: aws

            - `account_id: string`

            - `signed_principal: string`

              The AWS-signed ARN of the IAM principal that requested the token.

          - `Azure object`

            Asserting party: the Azure subscription the organization is bound to.

            - `type: optional "azure"`

              default: azure

            - `subscription_id: string`

          - `Gcp object`

            Asserting party: the GCP project the organization is bound to.

            - `type: optional "gcp"`

              default: gcp

            - `project_number: string`

          - `Oidc object`

            Asserting party: a customer-registered OIDC federation issuer.

            - `type: optional "oidc"`

              default: oidc

            - `issuer: optional string or null`

              The federation issuer's URL. Null when the presented credential failed verification.

        - `ip_address: optional string or null`

        - `subject: optional string or null`

          The provider's verified identifier for the caller; its form depends on the provider.

        - `user_agent: optional string or null`

      - `AttestedDeviceActor object`

        An attested mobile device authenticated via Apple App Attest.

        - `type: optional "attested_device_actor"`

          default: attested_device_actor

        - `external_client_id: string`

        - `kid_hash: string`

        - `ip_address: optional string or null`

        - `user_agent: optional string or null`

    - `id: optional string`

      Unique identifier for the activity, e.g. `activity_abcd1234`.

    - `created_at: optional string`

      When this activity occurred.

      format: date-time

    - `organization_id: optional string or null`

      ID of the organization this activity is associated with.

    - `organization_uuid: optional string or null`

      UUID of the organization where the activity occurred. Null when the activity is not tied to an organization (for example, login and logout events or calls to the Compliance API).
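
A `FederatedActor` nests a second union in `provider`, which names the asserting party. A minimal sketch of extracting it: the provider types and field names come from the schema, while `PROVIDER_ID_FIELDS`, `asserting_party`, and the sample values are hypothetical.

```python
# Field that identifies the asserting party for each provider variant.
PROVIDER_ID_FIELDS = {
    "aws": "account_id",
    "azure": "subscription_id",
    "gcp": "project_number",
    "oidc": "issuer",  # Null when the credential failed verification.
}


# Hypothetical helper, not part of any SDK.
def asserting_party(actor):
    """Return (provider type, identifier), or None for other actor variants."""
    if actor.get("type") != "federated_actor":
        return None
    provider = actor["provider"]
    provider_type = provider.get("type")
    field = PROVIDER_ID_FIELDS.get(provider_type)
    return provider_type, provider.get(field) if field else None


# Hypothetical sample actor.
party = asserting_party(
    {"type": "federated_actor", "provider": {"type": "gcp", "project_number": "1234"}}
)
```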

  - `OrgDeletionRequested object`

    Organization deletion was requested.

    - `type: optional "org_deletion_requested"`

      default: org_deletion_requested

    - `actor: APIActor or UserActor or UnauthenticatedUserActor or 9 more`

      - `APIActor object`

        - `type: optional "api_actor"`

          default: api_actor

        - `api_key_id: string`

        - `ip_address: string`

        - `user_agent: string`

      - `UserActor object`

        - `type: optional "user_actor"`

          default: user_actor

        - `email_address: string`

          format: email

        - `ip_address: string`

        - `user_agent: string`

        - `user_id: string`

      - `UnauthenticatedUserActor object`

        - `type: optional "unauthenticated_user_actor"`

          default: unauthenticated_user_actor

        - `ip_address: string`

        - `user_agent: string`

        - `unauthenticated_email_address: optional string or null`

          format: email

      - `AnthropicActor object`

        - `type: optional "anthropic_actor"`

          default: anthropic_actor

        - `email_address: optional string or null`

          format: email

      - `SystemActor object`

        Automated background processing performed by Anthropic systems, acting
        without a user or customer credential.

        - `type: optional "system_actor"`

          default: system_actor

        - `service: optional string or null`

          Name of the automated process that performed the action, when known.

      - `AgentActor object`

        An agent acting under its own identity rather than a user's.

        - `type: optional "agent_actor"`

          default: agent_actor

        - `agent_id: string`

          The agent's ID, such as "cagt_01HX...".

      - `AdminAPIKeyActor object`

        - `type: optional "admin_api_key_actor"`

          default: admin_api_key_actor

        - `admin_api_key_id: string`

        - `ip_address: string`

        - `user_agent: string`

      - `ServiceAccountActor object`

        - `type: optional "service_account_actor"`

          default: service_account_actor

        - `ip_address: string`

        - `service_account_id: string`

        - `user_agent: string`

      - `ScimDirectorySyncActor object`

        - `type: optional "scim_directory_sync_actor"`

          default: scim_directory_sync_actor

        - `directory_id: string`

        - `workos_event_id: string`

        - `idp_connection_type: optional string or null`

      - `FederatedIdentityActor object`

        A federated external workload authenticated via a verified OIDC token.

        Carries the verified issuer, subject, and audience claims from the
        presented JWT.

        - `type: optional "federated_identity_actor"`

          default: federated_identity_actor

        - `issuer: string`

        - `subject: string`

        - `audience: optional array of string`

        - `ip_address: optional string or null`

        - `user_agent: optional string or null`

      - `FederatedActor object`

        An external identity asserted by a trusted provider (a cloud-provider
        gateway or a customer-registered federation issuer), acting without an
        Anthropic-provisioned account or service account.

        - `type: optional "federated_actor"`

          default: federated_actor

        - `provider: Aws or Azure or Gcp or Oidc`

          - `Aws object`

            Asserting party: the AWS account the organization is bound to.

            - `type: optional "aws"`

              default: aws

            - `account_id: string`

            - `signed_principal: string`

              The AWS-signed ARN of the IAM principal that requested the token.

          - `Azure object`

            Asserting party: the Azure subscription the organization is bound to.

            - `type: optional "azure"`

              default: azure

            - `subscription_id: string`

          - `Gcp object`

            Asserting party: the GCP project the organization is bound to.

            - `type: optional "gcp"`

              default: gcp

            - `project_number: string`

          - `Oidc object`

            Asserting party: a customer-registered OIDC federation issuer.

            - `type: optional "oidc"`

              default: oidc

            - `issuer: optional string or null`

              The federation issuer's URL. Null when the presented credential failed verification.

        - `ip_address: optional string or null`

        - `subject: optional string or null`

          The provider's verified identifier for the caller; its form depends on the provider.

        - `user_agent: optional string or null`

      - `AttestedDeviceActor object`

        An attested mobile device authenticated via Apple App Attest.

        - `type: optional "attested_device_actor"`

          default: attested_device_actor

        - `external_client_id: string`

        - `kid_hash: string`

        - `ip_address: optional string or null`

        - `user_agent: optional string or null`

    - `id: optional string`

      Unique identifier for the activity, e.g. `activity_abcd1234`.

    - `created_at: optional string`

      When this activity occurred.

      format: date-time

    - `organization_id: optional string or null`

      ID of the organization this activity is associated with.

    - `organization_uuid: optional string or null`

      UUID of the organization where the activity occurred. Null when the activity is not tied to an organization (for example, login and logout events or calls to the Compliance API).
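
The `type` values of these activities can be passed to the `activity_types[]` query parameter to narrow the feed, for example to organization deletion events. A minimal sketch that builds only the request path, assuming array values are sent by repeating the parameter; the function name `activities_path` is hypothetical, and the host and authentication are left out.

```python
from urllib.parse import urlencode


# Hypothetical helper, not part of any SDK.
def activities_path(activity_types):
    """Build the list path filtered to the given activity types."""
    # Assumption: one `activity_types[]` pair per value.
    query = urlencode([("activity_types[]", t) for t in activity_types])
    return f"/v1/compliance/activities?{query}"


# urlencode percent-encodes the brackets as %5B and %5D.
path = activities_path(["org_deletion_requested", "org_deleted_via_bulk"])
```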

  - `OrgDirectoryResyncCompleted object`

    An organization directory resync completed successfully.

    - `type: optional "org_directory_resync_completed"`

      default: org_directory_resync_completed

    - `actor: APIActor or UserActor or UnauthenticatedUserActor or 9 more`

      - `APIActor object`

        - `type: optional "api_actor"`

          default: api_actor

        - `api_key_id: string`

        - `ip_address: string`

        - `user_agent: string`

      - `UserActor object`

        - `type: optional "user_actor"`

          default: user_actor

        - `email_address: string`

          format: email

        - `ip_address: string`

        - `user_agent: string`

        - `user_id: string`

      - `UnauthenticatedUserActor object`

        - `type: optional "unauthenticated_user_actor"`

          default: unauthenticated_user_actor

        - `ip_address: string`

        - `user_agent: string`

        - `unauthenticated_email_address: optional string or null`

          format: email

      - `AnthropicActor object`

        - `type: optional "anthropic_actor"`

          default: anthropic_actor

        - `email_address: optional string or null`

          format: email

      - `SystemActor object`

        Automated background processing performed by Anthropic systems, acting
        without a user or customer credential.

        - `type: optional "system_actor"`

          default: system_actor

        - `service: optional string or null`

          Name of the automated process that performed the action, when known.

      - `AgentActor object`

        An agent acting under its own identity rather than a user's.

        - `type: optional "agent_actor"`

          default: agent_actor

        - `agent_id: string`

          The agent's ID, such as "cagt_01HX...".

      - `AdminAPIKeyActor object`

        - `type: optional "admin_api_key_actor"`

          default: admin_api_key_actor

        - `admin_api_key_id: string`

        - `ip_address: string`

        - `user_agent: string`

      - `ServiceAccountActor object`

        - `type: optional "service_account_actor"`

          default: service_account_actor

        - `ip_address: string`

        - `service_account_id: string`

        - `user_agent: string`

      - `ScimDirectorySyncActor object`

        - `type: optional "scim_directory_sync_actor"`

          default: scim_directory_sync_actor

        - `directory_id: string`

        - `workos_event_id: string`

        - `idp_connection_type: optional string or null`

      - `FederatedIdentityActor object`

        A federated external workload authenticated via a verified OIDC token.

        Carries the verified issuer, subject, and audience claims from the
        presented JWT.

        - `type: optional "federated_identity_actor"`

          default: federated_identity_actor

        - `issuer: string`

        - `subject: string`

        - `audience: optional array of string`

        - `ip_address: optional string or null`

        - `user_agent: optional string or null`

      - `FederatedActor object`

        An external identity asserted by a trusted provider — a cloud-provider
        gateway or a customer-registered federation issuer — acting without an
        Anthropic-provisioned account or service account.

        - `type: optional "federated_actor"`

          default: federated_actor

        - `provider: Aws or Azure or Gcp or Oidc`

          - `Aws object`

            Asserting party: the AWS account the organization is bound to.

            - `type: optional "aws"`

              default: aws

            - `account_id: string`

            - `signed_principal: string`

              The AWS-signed ARN of the IAM principal that requested the token.

          - `Azure object`

            Asserting party: the Azure subscription the organization is bound to.

            - `type: optional "azure"`

              default: azure

            - `subscription_id: string`

          - `Gcp object`

            Asserting party: the GCP project the organization is bound to.

            - `type: optional "gcp"`

              default: gcp

            - `project_number: string`

          - `Oidc object`

            Asserting party: a customer-registered OIDC federation issuer.

            - `type: optional "oidc"`

              default: oidc

            - `issuer: optional string or null`

              The federation issuer's URL. Null when the presented credential failed verification.

        - `ip_address: optional string or null`

        - `subject: optional string or null`

          The provider's verified identifier for the caller; its form depends on the provider.

        - `user_agent: optional string or null`

      - `AttestedDeviceActor object`

        An attested mobile device authenticated via Apple App Attest.

        - `type: optional "attested_device_actor"`

          default: attested_device_actor

        - `external_client_id: string`

        - `kid_hash: string`

        - `ip_address: optional string or null`

        - `user_agent: optional string or null`

    - `resync_uuid: string`

      UUID identifying the directory resync run that completed.

    - `id: optional string`

      Unique identifier for the activity, for example `activity_abcd1234`.

    - `created_at: optional string`

      When this activity occurred.

      format: date-time

    - `organization_id: optional string or null`

      ID of the organization this activity is associated with.

    - `organization_uuid: optional string or null`

      UUID of the organization where the activity occurred. Null when the activity is not tied to an organization (for example, login and logout events or calls to the Compliance API).
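
    When the actor is a `FederatedActor`, the field that names the asserting party depends on the `provider` variant. A minimal sketch of branching on it; the `assertingParty` helper and its label format are hypothetical.

    ```typescript
    // Provider variants of FederatedActor, with fields taken from the schema.
    type FederatedProvider =
      | { type?: "aws"; account_id: string; signed_principal: string }
      | { type?: "azure"; subscription_id: string }
      | { type?: "gcp"; project_number: string }
      | { type?: "oidc"; issuer?: string | null };

    // Hypothetical helper: returns a "<provider>:<identifier>" label.
    function assertingParty(provider: FederatedProvider): string {
      switch (provider.type) {
        case "aws":
          return `aws:${provider.account_id}`;
        case "azure":
          return `azure:${provider.subscription_id}`;
        case "gcp":
          return `gcp:${provider.project_number}`;
        case "oidc":
          // A null issuer means the presented credential failed verification.
          if (provider.issuer === null) return "oidc:unverified";
          // An omitted issuer gets its own label.
          return `oidc:${provider.issuer ?? "unknown"}`;
        default:
          // The schema marks `type` optional.
          return "unknown:unknown";
      }
    }
    ```

    Treating a null `issuer` separately from a missing one keeps failed verifications visible instead of merging them with records that simply omit the field.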

  - `OrgDirectoryResyncFailed object`

    Organization directory resync failed.

    - `type: optional "org_directory_resync_failed"`

      default: org_directory_resync_failed

    - `actor: APIActor or UserActor or UnauthenticatedUserActor or 9 more`

      - `APIActor object`

        - `type: optional "api_actor"`

          default: api_actor

        - `api_key_id: string`

        - `ip_address: string`

        - `user_agent: string`

      - `UserActor object`

        - `type: optional "user_actor"`

          default: user_actor

        - `email_address: string`

          format: email

        - `ip_address: string`

        - `user_agent: string`

        - `user_id: string`

      - `UnauthenticatedUserActor object`

        - `type: optional "unauthenticated_user_actor"`

          default: unauthenticated_user_actor

        - `ip_address: string`

        - `user_agent: string`

        - `unauthenticated_email_address: optional string or null`

          format: email

      - `AnthropicActor object`

        - `type: optional "anthropic_actor"`

          default: anthropic_actor

        - `email_address: optional string or null`

          format: email

      - `SystemActor object`

        Automated background processing performed by Anthropic systems, acting
        without a user or customer credential.

        - `type: optional "system_actor"`

          default: system_actor

        - `service: optional string or null`

          Name of the automated process that performed the action, when known.

      - `AgentActor object`

        An agent acting under its own identity rather than a user's.

        - `type: optional "agent_actor"`

          default: agent_actor

        - `agent_id: string`

          The agent's ID, such as "cagt_01HX...".

      - `AdminAPIKeyActor object`

        - `type: optional "admin_api_key_actor"`

          default: admin_api_key_actor

        - `admin_api_key_id: string`

        - `ip_address: string`

        - `user_agent: string`

      - `ServiceAccountActor object`

        - `type: optional "service_account_actor"`

          default: service_account_actor

        - `ip_address: string`

        - `service_account_id: string`

        - `user_agent: string`

      - `ScimDirectorySyncActor object`

        - `type: optional "scim_directory_sync_actor"`

          default: scim_directory_sync_actor

        - `directory_id: string`

        - `workos_event_id: string`

        - `idp_connection_type: optional string or null`

      - `FederatedIdentityActor object`

        A federated external workload authenticated via a verified OIDC token.

        Carries the verified issuer, subject, and audience claims from the
        presented JWT.

        - `type: optional "federated_identity_actor"`

          default: federated_identity_actor

        - `issuer: string`

        - `subject: string`

        - `audience: optional array of string`

        - `ip_address: optional string or null`

        - `user_agent: optional string or null`

      - `FederatedActor object`

        An external identity asserted by a trusted provider — a cloud-provider
        gateway or a customer-registered federation issuer — acting without an
        Anthropic-provisioned account or service account.

        - `type: optional "federated_actor"`

          default: federated_actor

        - `provider: Aws or Azure or Gcp or Oidc`

          - `Aws object`

            Asserting party: the AWS account the organization is bound to.

            - `type: optional "aws"`

              default: aws

            - `account_id: string`

            - `signed_principal: string`

              The AWS-signed ARN of the IAM principal that requested the token.

          - `Azure object`

            Asserting party: the Azure subscription the organization is bound to.

            - `type: optional "azure"`

              default: azure

            - `subscription_id: string`

          - `Gcp object`

            Asserting party: the GCP project the organization is bound to.

            - `type: optional "gcp"`

              default: gcp

            - `project_number: string`

          - `Oidc object`

            Asserting party: a customer-registered OIDC federation issuer.

            - `type: optional "oidc"`

              default: oidc

            - `issuer: optional string or null`

              The federation issuer's URL. Null when the presented credential failed verification.

        - `ip_address: optional string or null`

        - `subject: optional string or null`

          The provider's verified identifier for the caller; its form depends on the provider.

        - `user_agent: optional string or null`

      - `AttestedDeviceActor object`

        An attested mobile device authenticated via Apple App Attest.

        - `type: optional "attested_device_actor"`

          default: attested_device_actor

        - `external_client_id: string`

        - `kid_hash: string`

        - `ip_address: optional string or null`

        - `user_agent: optional string or null`

    - `resync_uuid: string`

      UUID identifying the directory resync run that failed.

    - `id: optional string`

      Unique identifier for the activity, for example `activity_abcd1234`.

    - `created_at: optional string`

      When this activity occurred.

      format: date-time

    - `organization_id: optional string or null`

      ID of the organization this activity is associated with.

    - `organization_uuid: optional string or null`

      UUID of the organization where the activity occurred. Null when the activity is not tied to an organization (for example, login and logout events or calls to the Compliance API).
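
    In `OrgDirectoryResyncFailed`, only `actor` and `resync_uuid` are required, so a consumer should expect the other fields to be missing or null. A minimal sketch of a one-line summary with fallbacks; the `describeFailure` helper, the message format, and the fallback strings are assumptions for illustration.

    ```typescript
    // Subset of OrgDirectoryResyncFailed; the actor is reduced to its `type`.
    interface ResyncFailed {
      actor: { type?: string };
      resync_uuid: string;
      created_at?: string;
      organization_uuid?: string | null;
    }

    // Hypothetical helper: builds a log line, substituting placeholder text
    // (an assumption, not API output) for each optional or null field.
    function describeFailure(activity: ResyncFailed): string {
      const when = activity.created_at ?? "unknown time";
      const org = activity.organization_uuid ?? "no organization";
      const actorType = activity.actor.type ?? "unknown actor";
      return `resync ${activity.resync_uuid} failed at ${when} (${org}, ${actorType})`;
    }
    ```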

  - `OrgDirectoryResyncStarted object`

    Organization directory resync was started asynchronously.

    - `type: optional "org_directory_resync_started"`

      default: org_directory_resync_started

    - `actor: APIActor or UserActor or UnauthenticatedUserActor or 9 more`

      - `APIActor object`

        - `type: optional "api_actor"`

          default: api_actor

        - `api_key_id: string`

        - `ip_address: string`

        - `user_agent: string`

      - `UserActor object`

        - `type: optional "user_actor"`

          default: user_actor

        - `email_address: string`

          format: email

        - `ip_address: string`

        - `user_agent: string`

        - `user_id: string`

      - `UnauthenticatedUserActor object`

        - `type: optional "unauthenticated_user_actor"`

          default: unauthenticated_user_actor

        - `ip_address: string`

        - `user_agent: string`

        - `unauthenticated_email_address: optional string or null`

          format: email

      - `AnthropicActor object`

        - `type: optional "anthropic_actor"`

          default: anthropic_actor

        - `email_address: optional string or null`

          format: email

      - `SystemActor object`

        Automated background processing performed by Anthropic systems, acting
        without a user or customer credential.

        - `type: optional "system_actor"`

          default: system_actor

        - `service: optional string or null`

          Name of the automated process that performed the action, when known.

      - `AgentActor object`

        An agent acting under its own identity rather than a user's.

        - `type: optional "agent_actor"`

          default: agent_actor

        - `agent_id: string`

          The agent's ID, such as "cagt_01HX...".

      - `AdminAPIKeyActor object`

        - `type: optional "admin_api_key_actor"`

          default: admin_api_key_actor

        - `admin_api_key_id: string`

        - `ip_address: string`

        - `user_agent: string`

      - `ServiceAccountActor object`

        - `type: optional "service_account_actor"`

          default: service_account_actor

        - `ip_address: string`

        - `service_account_id: string`

        - `user_agent: string`

      - `ScimDirectorySyncActor object`

        - `type: optional "scim_directory_sync_actor"`

          default: scim_directory_sync_actor

        - `directory_id: string`

        - `workos_event_id: string`

        - `idp_connection_type: optional string or null`

      - `FederatedIdentityActor object`

        A federated external workload authenticated via a verified OIDC token.

        Carries the verified issuer, subject, and audience claims from the
        presented JWT.

        - `type: optional "federated_identity_actor"`

          default: federated_identity_actor

        - `issuer: string`

        - `subject: string`

        - `audience: optional array of string`

        - `ip_address: optional string or null`

        - `user_agent: optional string or null`

      - `FederatedActor object`

        An external identity asserted by a trusted provider — a cloud-provider
        gateway or a customer-registered federation issuer — acting without an
        Anthropic-provisioned account or service account.

        - `type: optional "federated_actor"`

          default: federated_actor

        - `provider: Aws or Azure or Gcp or Oidc`

          - `Aws object`

            Asserting party: the AWS account the organization is bound to.

            - `type: optional "aws"`

              default: aws

            - `account_id: string`

            - `signed_principal: string`

              The AWS-signed ARN of the IAM principal that requested the token.

          - `Azure object`

            Asserting party: the Azure subscription the organization is bound to.

            - `type: optional "azure"`

              default: azure

            - `subscription_id: string`

          - `Gcp object`

            Asserting party: the GCP project the organization is bound to.

            - `type: optional "gcp"`

              default: gcp

            - `project_number: string`

          - `Oidc object`

            Asserting party: a customer-registered OIDC federation issuer.

            - `type: optional "oidc"`

              default: oidc

            - `issuer: optional string or null`

              The federation issuer's URL. Null when the presented credential failed verification.

        - `ip_address: optional string or null`

        - `subject: optional string or null`

          The provider's verified identifier for the caller; its form depends on the provider.

        - `user_agent: optional string or null`

      - `AttestedDeviceActor object`

        An attested mobile device authenticated via Apple App Attest.

        - `type: optional "attested_device_actor"`

          default: attested_device_actor

        - `external_client_id: string`

        - `kid_hash: string`

        - `ip_address: optional string or null`

        - `user_agent: optional string or null`

    - `resync_uuid: string`

      UUID identifying this directory resync run.

    - `id: optional string`

      Unique identifier for the activity, for example `activity_abcd1234`.

    - `created_at: optional string`

      When this activity occurred.

      format: date-time

    - `organization_id: optional string or null`

      ID of the organization this activity is associated with.

    - `organization_uuid: optional string or null`

      UUID of the organization where the activity occurred. Null when the activity is not tied to an organization (for example, login and logout events or calls to the Compliance API).

    - `sync_destinations: optional array of string`

      Sync destinations that the resync targets (for example, `accounts` and `rbac`).
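
    Because a resync starts asynchronously, its outcome arrives as a separate activity. A minimal sketch of matching each run to its outcome, assuming the started, completed, and failed activities of one run share a `resync_uuid` and that the completion type is named `org_directory_resync_completed`; the `resyncOutcomes` helper is hypothetical.

    ```typescript
    interface ResyncActivity {
      type: string;
      resync_uuid: string;
    }

    type RunOutcome = "started" | "completed" | "failed";

    // Hypothetical helper: maps each resync_uuid to the furthest known state.
    // Assumption: all activities for one run carry the same resync_uuid.
    function resyncOutcomes(activities: ResyncActivity[]): Record<string, RunOutcome> {
      const outcomes: Record<string, RunOutcome> = {};
      for (const activity of activities) {
        const run = activity.resync_uuid;
        // Assumption: this is the type string of the completion activity.
        if (activity.type === "org_directory_resync_completed") {
          outcomes[run] = "completed";
        } else if (activity.type === "org_directory_resync_failed") {
          outcomes[run] = "failed";
        } else if (activity.type === "org_directory_resync_started" && !(run in outcomes)) {
          // Never let a start overwrite an outcome that was seen earlier.
          outcomes[run] = "started";
        }
      }
      return outcomes;
    }
    ```

    The guard on the start case gives the same result whether the start or the outcome appears first in the input. A run left at `"started"` may still be in progress, or its outcome may be on a page that has not been fetched yet.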

  - `OrgDirectorySyncActivated object`

    Organization directory sync was activated.

    - `type: optional "org_directory_sync_activated"`

      default: org_directory_sync_activated

    - `actor: APIActor or UserActor or UnauthenticatedUserActor or 9 more`

      - `APIActor object`

        - `type: optional "api_actor"`

          default: api_actor

        - `api_key_id: string`

        - `ip_address: string`

        - `user_agent: string`

      - `UserActor object`

        - `type: optional "user_actor"`

          default: user_actor

        - `email_address: string`

          format: email

        - `ip_address: string`

        - `user_agent: string`

        - `user_id: string`

      - `UnauthenticatedUserActor object`

        - `type: optional "unauthenticated_user_actor"`

          default: unauthenticated_user_actor

        - `ip_address: string`

        - `user_agent: string`

        - `unauthenticated_email_address: optional string or null`

          format: email

      - `AnthropicActor object`

        - `type: optional "anthropic_actor"`

          default: anthropic_actor

        - `email_address: optional string or null`

          format: email

      - `SystemActor object`

        Automated background processing performed by Anthropic systems, acting
        without a user or customer credential.

        - `type: optional "system_actor"`

          default: system_actor

        - `service: optional string or null`

          Name of the automated process that performed the action, when known.

      - `AgentActor object`

        An agent acting under its own identity rather than a user's.

        - `type: optional "agent_actor"`

          default: agent_actor

        - `agent_id: string`

          The agent's ID, such as "cagt_01HX...".

      - `AdminAPIKeyActor object`

        - `type: optional "admin_api_key_actor"`

          default: admin_api_key_actor

        - `admin_api_key_id: string`

        - `ip_address: string`

        - `user_agent: string`

      - `ServiceAccountActor object`

        - `type: optional "service_account_actor"`

          default: service_account_actor

        - `ip_address: string`

        - `service_account_id: string`

        - `user_agent: string`

      - `ScimDirectorySyncActor object`

        - `type: optional "scim_directory_sync_actor"`

          default: scim_directory_sync_actor

        - `directory_id: string`

        - `workos_event_id: string`

        - `idp_connection_type: optional string or null`

      - `FederatedIdentityActor object`

        A federated external workload authenticated via a verified OIDC token.

        Carries the verified issuer, subject, and audience claims from the
        presented JWT.

        - `type: optional "federated_identity_actor"`

          default: federated_identity_actor

        - `issuer: string`

        - `subject: string`

        - `audience: optional array of string`

        - `ip_address: optional string or null`

        - `user_agent: optional string or null`

      - `FederatedActor object`

        An external identity asserted by a trusted provider — a cloud-provider
        gateway or a customer-registered federation issuer — acting without an
        Anthropic-provisioned account or service account.

        - `type: optional "federated_actor"`

          default: federated_actor

        - `provider: Aws or Azure or Gcp or Oidc`

          - `Aws object`

            Asserting party: the AWS account the organization is bound to.

            - `type: optional "aws"`

              default: aws

            - `account_id: string`

            - `signed_principal: string`

              The AWS-signed ARN of the IAM principal that requested the token.

          - `Azure object`

            Asserting party: the Azure subscription the organization is bound to.

            - `type: optional "azure"`

              default: azure

            - `subscription_id: string`

          - `Gcp object`

            Asserting party: the GCP project the organization is bound to.

            - `type: optional "gcp"`

              default: gcp

            - `project_number: string`

          - `Oidc object`

            Asserting party: a customer-registered OIDC federation issuer.

            - `type: optional "oidc"`

              default: oidc

            - `issuer: optional string or null`

              The federation issuer's URL. Null when the presented credential failed verification.

        - `ip_address: optional string or null`

        - `subject: optional string or null`

          The provider's verified identifier for the caller; its form depends on the provider.

        - `user_agent: optional string or null`

      - `AttestedDeviceActor object`

        An attested mobile device authenticated via Apple App Attest.

        - `type: optional "attested_device_actor"`

          default: attested_device_actor

        - `external_client_id: string`

        - `kid_hash: string`

        - `ip_address: optional string or null`

        - `user_agent: optional string or null`

    - `id: optional string`

      Unique identifier for the activity, for example `activity_abcd1234`.

    - `created_at: optional string`

      When this activity occurred.

      format: date-time

    - `organization_id: optional string or null`

      ID of the organization this activity is associated with.

    - `organization_uuid: optional string or null`

      UUID of the organization where the activity occurred. Null when the activity is not tied to an organization (for example, login and logout events or calls to the Compliance API).
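
    The twelve `actor` variants have no common identifier field. A minimal sketch of picking one identifying value per variant; the field names come from the schema, but the choice of field for each variant and the `actorIdentifier` helper are assumptions.

    ```typescript
    // Assumption: the field chosen as "the" identifier for each actor type.
    const ACTOR_ID_FIELD: Record<string, string> = {
      api_actor: "api_key_id",
      user_actor: "user_id",
      unauthenticated_user_actor: "unauthenticated_email_address",
      anthropic_actor: "email_address",
      system_actor: "service",
      agent_actor: "agent_id",
      admin_api_key_actor: "admin_api_key_id",
      service_account_actor: "service_account_id",
      scim_directory_sync_actor: "directory_id",
      federated_identity_actor: "subject",
      federated_actor: "subject",
      attested_device_actor: "external_client_id",
    };

    // Hypothetical helper: returns null when the type is missing or unknown,
    // or when the chosen field is absent or null.
    function actorIdentifier(actor: Record<string, unknown>): string | null {
      if (typeof actor.type !== "string") return null;
      const field: string | undefined = ACTOR_ID_FIELD[actor.type];
      if (field === undefined) return null;
      const value = actor[field];
      return typeof value === "string" ? value : null;
    }
    ```

    A `subject` is only meaningful together with the party that asserted it, so a stricter consumer might combine it with `issuer` or `provider`.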

  - `OrgDirectorySyncAddInitiated object`

    Organization directory sync setup was initiated.

    - `type: optional "org_directory_sync_add_initiated"`

      default: org_directory_sync_add_initiated

    - `actor: APIActor or UserActor or UnauthenticatedUserActor or 9 more`

      - `APIActor object`

        - `type: optional "api_actor"`

          default: api_actor

        - `api_key_id: string`

        - `ip_address: string`

        - `user_agent: string`

      - `UserActor object`

        - `type: optional "user_actor"`

          default: user_actor

        - `email_address: string`

          format: email

        - `ip_address: string`

        - `user_agent: string`

        - `user_id: string`

      - `UnauthenticatedUserActor object`

        - `type: optional "unauthenticated_user_actor"`

          default: unauthenticated_user_actor

        - `ip_address: string`

        - `user_agent: string`

        - `unauthenticated_email_address: optional string or null`

          format: email

      - `AnthropicActor object`

        - `type: optional "anthropic_actor"`

          default: anthropic_actor

        - `email_address: optional string or null`

          format: email

      - `SystemActor object`

        Automated background processing performed by Anthropic systems, acting
        without a user or customer credential.

        - `type: optional "system_actor"`

          default: system_actor

        - `service: optional string or null`

          Name of the automated process that performed the action, when known.

      - `AgentActor object`

        An agent acting under its own identity rather than a user's.

        - `type: optional "agent_actor"`

          default: agent_actor

        - `agent_id: string`

          The agent's ID, such as "cagt_01HX...".

      - `AdminAPIKeyActor object`

        - `type: optional "admin_api_key_actor"`

          default: admin_api_key_actor

        - `admin_api_key_id: string`

        - `ip_address: string`

        - `user_agent: string`

      - `ServiceAccountActor object`

        - `type: optional "service_account_actor"`

          default: service_account_actor

        - `ip_address: string`

        - `service_account_id: string`

        - `user_agent: string`

      - `ScimDirectorySyncActor object`

        - `type: optional "scim_directory_sync_actor"`

          default: scim_directory_sync_actor

        - `directory_id: string`

        - `workos_event_id: string`

        - `idp_connection_type: optional string or null`

      - `FederatedIdentityActor object`

        A federated external workload authenticated via a verified OIDC token.

        Carries the verified issuer, subject, and audience claims from the
        presented JWT.

        - `type: optional "federated_identity_actor"`

          default: federated_identity_actor

        - `issuer: string`

        - `subject: string`

        - `audience: optional array of string`

        - `ip_address: optional string or null`

        - `user_agent: optional string or null`

      - `FederatedActor object`

        An external identity asserted by a trusted provider — a cloud-provider
        gateway or a customer-registered federation issuer — acting without an
        Anthropic-provisioned account or service account.

        - `type: optional "federated_actor"`

          default: federated_actor

        - `provider: Aws or Azure or Gcp or Oidc`

          - `Aws object`

            Asserting party: the AWS account the organization is bound to.

            - `type: optional "aws"`

              default: aws

            - `account_id: string`

            - `signed_principal: string`

              The AWS-signed ARN of the IAM principal that requested the token.

          - `Azure object`

            Asserting party: the Azure subscription the organization is bound to.

            - `type: optional "azure"`

              default: azure

            - `subscription_id: string`

          - `Gcp object`

            Asserting party: the GCP project the organization is bound to.

            - `type: optional "gcp"`

              default: gcp

            - `project_number: string`

          - `Oidc object`

            Asserting party: a customer-registered OIDC federation issuer.

            - `type: optional "oidc"`

              default: oidc

            - `issuer: optional string or null`

              The federation issuer's URL. Null when the presented credential failed verification.

        - `ip_address: optional string or null`

        - `subject: optional string or null`

          The provider's verified identifier for the caller; its form depends on the provider.

        - `user_agent: optional string or null`

      - `AttestedDeviceActor object`

        An attested mobile device authenticated via Apple App Attest.

        - `type: optional "attested_device_actor"`

          default: attested_device_actor

        - `external_client_id: string`

        - `kid_hash: string`

        - `ip_address: optional string or null`

        - `user_agent: optional string or null`

    - `id: optional string`

      Unique identifier for the activity, for example `activity_abcd1234`.

    - `created_at: optional string`

      When this activity occurred.

      format: date-time

    - `organization_id: optional string or null`

      ID of the organization this activity is associated with.

    - `organization_uuid: optional string or null`

      UUID of the organization where the activity occurred. Null when the activity is not tied to an organization (for example, login and logout events or calls to the Compliance API).
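
    Since `organization_uuid` can be null or omitted, grouping activities by organization needs a place for the ones that belong to none. A minimal sketch, where the `partitionByOrg` helper and the names `byOrg` and `unscoped` are hypothetical.

    ```typescript
    interface OrgScoped {
      id?: string;
      organization_uuid?: string | null;
    }

    // Hypothetical helper: groups activities by organization UUID and collects
    // those with a null or missing UUID in a separate list.
    function partitionByOrg(activities: OrgScoped[]): {
      byOrg: Record<string, OrgScoped[]>;
      unscoped: OrgScoped[];
    } {
      const byOrg: Record<string, OrgScoped[]> = {};
      const unscoped: OrgScoped[] = [];
      for (const activity of activities) {
        const org = activity.organization_uuid;
        if (org === null || org === undefined) {
          unscoped.push(activity);
        } else {
          if (!(org in byOrg)) byOrg[org] = [];
          byOrg[org].push(activity);
        }
      }
      return { byOrg, unscoped };
    }
    ```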

  - `OrgDirectorySyncDeleted object`

    Organization directory sync was deleted.

    - `type: optional "org_directory_sync_deleted"`

      default: org_directory_sync_deleted

    - `actor: APIActor or UserActor or UnauthenticatedUserActor or 9 more`

      - `APIActor object`

        - `type: optional "api_actor"`

          default: api_actor

        - `api_key_id: string`

        - `ip_address: string`

        - `user_agent: string`

      - `UserActor object`

        - `type: optional "user_actor"`

          default: user_actor

        - `email_address: string`

          format: email

        - `ip_address: string`

        - `user_agent: string`

        - `user_id: string`

      - `UnauthenticatedUserActor object`

        - `type: optional "unauthenticated_user_actor"`

          default: unauthenticated_user_actor

        - `ip_address: string`

        - `user_agent: string`

        - `unauthenticated_email_address: optional string or null`

          format: email

      - `AnthropicActor object`

        - `type: optional "anthropic_actor"`

          default: anthropic_actor

        - `email_address: optional string or null`

          format: email

      - `SystemActor object`

        Automated background processing performed by Anthropic systems, acting
        without a user or customer credential.

        - `type: optional "system_actor"`

          default: system_actor

        - `service: optional string or null`

          Name of the automated process that performed the action, when known.

      - `AgentActor object`

        An agent acting under its own identity rather than a user's.

        - `type: optional "agent_actor"`

          default: agent_actor

        - `agent_id: string`

          The agent's ID, such as "cagt_01HX...".

      - `AdminAPIKeyActor object`

        - `type: optional "admin_api_key_actor"`

          default: admin_api_key_actor

        - `admin_api_key_id: string`

        - `ip_address: string`

        - `user_agent: string`

      - `ServiceAccountActor object`

        - `type: optional "service_account_actor"`

          default: service_account_actor

        - `ip_address: string`

        - `service_account_id: string`

        - `user_agent: string`

      - `ScimDirectorySyncActor object`

        - `type: optional "scim_directory_sync_actor"`

          default: scim_directory_sync_actor

        - `directory_id: string`

        - `workos_event_id: string`

        - `idp_connection_type: optional string or null`

      - `FederatedIdentityActor object`

        A federated external workload authenticated via a verified OIDC token.

        Carries the verified issuer, subject, and audience claims from the
        presented JWT.

        - `type: optional "federated_identity_actor"`

          default: federated_identity_actor

        - `issuer: string`

        - `subject: string`

        - `audience: optional array of string`

        - `ip_address: optional string or null`

        - `user_agent: optional string or null`

      - `FederatedActor object`

        An external identity asserted by a trusted provider — a cloud-provider
        gateway or a customer-registered federation issuer — acting without an
        Anthropic-provisioned account or service account.

        - `type: optional "federated_actor"`

          default: federated_actor

        - `provider: Aws or Azure or Gcp or Oidc`

          - `Aws object`

            Asserting party: the AWS account the organization is bound to.

            - `type: optional "aws"`

              default: aws

            - `account_id: string`

            - `signed_principal: string`

              The AWS-signed ARN of the IAM principal that requested the token.

          - `Azure object`

            Asserting party: the Azure subscription the organization is bound to.

            - `type: optional "azure"`

              default: azure

            - `subscription_id: string`

          - `Gcp object`

            Asserting party: the GCP project the organization is bound to.

            - `type: optional "gcp"`

              default: gcp

            - `project_number: string`

          - `Oidc object`

            Asserting party: a customer-registered OIDC federation issuer.

            - `type: optional "oidc"`

              default: oidc

            - `issuer: optional string or null`

              The federation issuer's URL. Null when the presented credential failed verification.

        - `ip_address: optional string or null`

        - `subject: optional string or null`

          The provider's verified identifier for the caller; its form depends on the provider.

        - `user_agent: optional string or null`

      - `AttestedDeviceActor object`

        An attested mobile device authenticated via Apple App Attest.

        - `type: optional "attested_device_actor"`

          default: attested_device_actor

        - `external_client_id: string`

        - `kid_hash: string`

        - `ip_address: optional string or null`

        - `user_agent: optional string or null`

    - `id: optional string`

      Unique identifier for the activity, for example `activity_abcd1234`.

    - `created_at: optional string`

      When this activity occurred.

      format: date-time

    - `organization_id: optional string or null`

      ID of the organization this activity is associated with.

    - `organization_uuid: optional string or null`

      UUID of the organization where the activity occurred. Null when the activity is not tied to an organization (for example, login and logout events or calls to the Compliance API).
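
    The setup-initiated, activated, and deleted activities can be read together to estimate where an organization's directory sync stands. A minimal sketch, assuming the input covers a single organization and that the most recent of these activities reflects the current state; the `latestSyncState` helper and the state labels are hypothetical.

    ```typescript
    interface SyncActivity {
      type: string;
      created_at?: string; // date-time string
    }

    // Hypothetical labels for the three directory sync activity types.
    const SYNC_STATE: Record<string, string> = {
      org_directory_sync_add_initiated: "setup_initiated",
      org_directory_sync_activated: "active",
      org_directory_sync_deleted: "deleted",
    };

    // Hypothetical helper. Assumption: the newest matching activity wins.
    // Returns null when no matching activity has a usable timestamp.
    function latestSyncState(activities: SyncActivity[]): string | null {
      let state: string | null = null;
      let newest = -Infinity;
      for (const activity of activities) {
        const label: string | undefined = SYNC_STATE[activity.type];
        if (label === undefined || activity.created_at === undefined) continue;
        // Date.parse yields NaN for bad input, and NaN > newest is false.
        const time = Date.parse(activity.created_at);
        if (time > newest) {
          newest = time;
          state = label;
        }
      }
      return state;
    }
    ```

    Comparing parsed timestamps rather than list position avoids depending on the order in which the activities were returned.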

  - `OrgDiscoverabilityDisabled object`

    An admin disabled organization discoverability.

    - `type: optional "org_discoverability_disabled"`

      default: org_discoverability_disabled

    - `actor: APIActor or UserActor or UnauthenticatedUserActor or 9 more`

      - `APIActor object`

        - `type: optional "api_actor"`

          default: api_actor

        - `api_key_id: string`

        - `ip_address: string`

        - `user_agent: string`

      - `UserActor object`

        - `type: optional "user_actor"`

          default: user_actor

        - `email_address: string`

          format: email

        - `ip_address: string`

        - `user_agent: string`

        - `user_id: string`

      - `UnauthenticatedUserActor object`

        - `type: optional "unauthenticated_user_actor"`

          default: unauthenticated_user_actor

        - `ip_address: string`

        - `user_agent: string`

        - `unauthenticated_email_address: optional string or null`

          format: email

      - `AnthropicActor object`

        - `type: optional "anthropic_actor"`

          default: anthropic_actor

        - `email_address: optional string or null`

          format: email

      - `SystemActor object`

        Automated background processing performed by Anthropic systems, acting
        without a user or customer credential.

        - `type: optional "system_actor"`

          default: system_actor

        - `service: optional string or null`

          Name of the automated process that performed the action, when known.

      - `AgentActor object`

        An agent acting under its own identity rather than a user's.

        - `type: optional "agent_actor"`

          default: agent_actor

        - `agent_id: string`

          The agent's ID, such as "cagt_01HX...".

      - `AdminAPIKeyActor object`

        - `type: optional "admin_api_key_actor"`

          default: admin_api_key_actor

        - `admin_api_key_id: string`

        - `ip_address: string`

        - `user_agent: string`

      - `ServiceAccountActor object`

        - `type: optional "service_account_actor"`

          default: service_account_actor

        - `ip_address: string`

        - `service_account_id: string`

        - `user_agent: string`

      - `ScimDirectorySyncActor object`

        - `type: optional "scim_directory_sync_actor"`

          default: scim_directory_sync_actor

        - `directory_id: string`

        - `workos_event_id: string`

        - `idp_connection_type: optional string or null`

      - `FederatedIdentityActor object`

        A federated external workload authenticated via a verified OIDC token.

        Carries the verified issuer, subject, and audience claims from the
        presented JWT.

        - `type: optional "federated_identity_actor"`

          default: federated_identity_actor

        - `issuer: string`

        - `subject: string`

        - `audience: optional array of string`

        - `ip_address: optional string or null`

        - `user_agent: optional string or null`

      - `FederatedActor object`

        An external identity asserted by a trusted provider — a cloud-provider
        gateway or a customer-registered federation issuer — acting without an
        Anthropic-provisioned account or service account.

        - `type: optional "federated_actor"`

          default: federated_actor

        - `provider: Aws or Azure or Gcp or Oidc`

          - `Aws object`

            Asserting party: the AWS account the organization is bound to.

            - `type: optional "aws"`

              default: aws

            - `account_id: string`

            - `signed_principal: string`

              The AWS-signed ARN of the IAM principal that requested the token.

          - `Azure object`

            Asserting party: the Azure subscription the organization is bound to.

            - `type: optional "azure"`

              default: azure

            - `subscription_id: string`

          - `Gcp object`

            Asserting party: the GCP project the organization is bound to.

            - `type: optional "gcp"`

              default: gcp

            - `project_number: string`

          - `Oidc object`

            Asserting party: a customer-registered OIDC federation issuer.

            - `type: optional "oidc"`

              default: oidc

            - `issuer: optional string or null`

              The federation issuer's URL. Null when the presented credential failed verification.

        - `ip_address: optional string or null`

        - `subject: optional string or null`

          The provider's verified identifier for the caller; its form depends on the provider.

        - `user_agent: optional string or null`

      - `AttestedDeviceActor object`

        An attested mobile device authenticated via Apple App Attest.

        - `type: optional "attested_device_actor"`

          default: attested_device_actor

        - `external_client_id: string`

        - `kid_hash: string`

        - `ip_address: optional string or null`

        - `user_agent: optional string or null`

    - `id: optional string`

      Unique identifier for the activity, e.g. "activity_abcd1234".

    - `created_at: optional string`

      When this activity occurred.

      format: date-time

    - `organization_id: optional string or null`

      ID of the organization this activity is associated with.

    - `organization_uuid: optional string or null`

      Organization UUID where the activity occurred. Null when the activity is not tied to an organization (for example, login and logout events or calls to the Compliance API).
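
    The twelve `actor` variants can be told apart by their `type` value. This sketch turns an actor into a short label for an audit report. It assumes `type` is present on every actor (the schema marks it optional with a default) and models only the fields it reads; the `Actor` type, the `describeActor` helper, and the label wording are hypothetical.

    ```typescript
    // Hypothetical, trimmed union: only the fields used below are modeled.
    // Assumption: `type` is always present on a returned actor.
    type Actor =
      | { type: "api_actor"; api_key_id: string }
      | { type: "user_actor"; email_address: string }
      | { type: "unauthenticated_user_actor"; unauthenticated_email_address?: string | null }
      | { type: "anthropic_actor"; email_address?: string | null }
      | { type: "system_actor"; service?: string | null }
      | { type: "agent_actor"; agent_id: string }
      | { type: "admin_api_key_actor"; admin_api_key_id: string }
      | { type: "service_account_actor"; service_account_id: string }
      | { type: "scim_directory_sync_actor"; directory_id: string }
      | { type: "federated_identity_actor"; issuer: string; subject: string }
      | { type: "federated_actor"; subject?: string | null }
      | { type: "attested_device_actor"; external_client_id: string };

    // Returns a one-line label; nullable fields fall back to "unknown".
    function describeActor(actor: Actor): string {
      switch (actor.type) {
        case "api_actor":
          return `API key ${actor.api_key_id}`;
        case "user_actor":
          return `user ${actor.email_address}`;
        case "unauthenticated_user_actor":
          return `unauthenticated user ${actor.unauthenticated_email_address ?? "unknown"}`;
        case "anthropic_actor":
          return `Anthropic ${actor.email_address ?? "unknown"}`;
        case "system_actor":
          return `system process ${actor.service ?? "unknown"}`;
        case "agent_actor":
          return `agent ${actor.agent_id}`;
        case "admin_api_key_actor":
          return `admin API key ${actor.admin_api_key_id}`;
        case "service_account_actor":
          return `service account ${actor.service_account_id}`;
        case "scim_directory_sync_actor":
          return `SCIM directory ${actor.directory_id}`;
        case "federated_identity_actor":
          return `workload ${actor.subject} from ${actor.issuer}`;
        case "federated_actor":
          return `federated identity ${actor.subject ?? "unknown"}`;
        case "attested_device_actor":
          return `attested device ${actor.external_client_id}`;
      }
    }
    ```

    With no `default` branch, a `strict` build reports an error if a variant is added to the union but not handled.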

  - `OrgDiscoverabilityEnabled object`

    An admin enabled organization discoverability.

    - `type: optional "org_discoverability_enabled"`

      default: org_discoverability_enabled

    - `actor: APIActor or UserActor or UnauthenticatedUserActor or 9 more`

      - `APIActor object`

        - `type: optional "api_actor"`

          default: api_actor

        - `api_key_id: string`

        - `ip_address: string`

        - `user_agent: string`

      - `UserActor object`

        - `type: optional "user_actor"`

          default: user_actor

        - `email_address: string`

          format: email

        - `ip_address: string`

        - `user_agent: string`

        - `user_id: string`

      - `UnauthenticatedUserActor object`

        - `type: optional "unauthenticated_user_actor"`

          default: unauthenticated_user_actor

        - `ip_address: string`

        - `user_agent: string`

        - `unauthenticated_email_address: optional string or null`

          format: email

      - `AnthropicActor object`

        - `type: optional "anthropic_actor"`

          default: anthropic_actor

        - `email_address: optional string or null`

          format: email

      - `SystemActor object`

        Automated background processing performed by Anthropic systems, acting
        without a user or customer credential.

        - `type: optional "system_actor"`

          default: system_actor

        - `service: optional string or null`

          Name of the automated process that performed the action, when known.

      - `AgentActor object`

        An agent acting under its own identity rather than a user's.

        - `type: optional "agent_actor"`

          default: agent_actor

        - `agent_id: string`

          The agent's ID, such as "cagt_01HX...".

      - `AdminAPIKeyActor object`

        - `type: optional "admin_api_key_actor"`

          default: admin_api_key_actor

        - `admin_api_key_id: string`

        - `ip_address: string`

        - `user_agent: string`

      - `ServiceAccountActor object`

        - `type: optional "service_account_actor"`

          default: service_account_actor

        - `ip_address: string`

        - `service_account_id: string`

        - `user_agent: string`

      - `ScimDirectorySyncActor object`

        - `type: optional "scim_directory_sync_actor"`

          default: scim_directory_sync_actor

        - `directory_id: string`

        - `workos_event_id: string`

        - `idp_connection_type: optional string or null`

      - `FederatedIdentityActor object`

        A federated external workload authenticated via a verified OIDC token.

        Carries the verified issuer, subject, and audience claims from the
        presented JWT.

        - `type: optional "federated_identity_actor"`

          default: federated_identity_actor

        - `issuer: string`

        - `subject: string`

        - `audience: optional array of string`

        - `ip_address: optional string or null`

        - `user_agent: optional string or null`

      - `FederatedActor object`

        An external identity asserted by a trusted provider — a cloud-provider
        gateway or a customer-registered federation issuer — acting without an
        Anthropic-provisioned account or service account.

        - `type: optional "federated_actor"`

          default: federated_actor

        - `provider: Aws or Azure or Gcp or Oidc`

          - `Aws object`

            Asserting party: the AWS account the organization is bound to.

            - `type: optional "aws"`

              default: aws

            - `account_id: string`

            - `signed_principal: string`

              The AWS-signed ARN of the IAM principal that requested the token.

          - `Azure object`

            Asserting party: the Azure subscription the organization is bound to.

            - `type: optional "azure"`

              default: azure

            - `subscription_id: string`

          - `Gcp object`

            Asserting party: the GCP project the organization is bound to.

            - `type: optional "gcp"`

              default: gcp

            - `project_number: string`

          - `Oidc object`

            Asserting party: a customer-registered OIDC federation issuer.

            - `type: optional "oidc"`

              default: oidc

            - `issuer: optional string or null`

              The federation issuer's URL. Null when the presented credential failed verification.

        - `ip_address: optional string or null`

        - `subject: optional string or null`

          The provider's verified identifier for the caller; its form depends on the provider.

        - `user_agent: optional string or null`

      - `AttestedDeviceActor object`

        An attested mobile device authenticated via Apple App Attest.

        - `type: optional "attested_device_actor"`

          default: attested_device_actor

        - `external_client_id: string`

        - `kid_hash: string`

        - `ip_address: optional string or null`

        - `user_agent: optional string or null`

    - `id: optional string`

      Unique identifier for the activity, e.g. "activity_abcd1234".

    - `created_at: optional string`

      When this activity occurred.

      format: date-time

    - `organization_id: optional string or null`

      ID of the organization this activity is associated with.

    - `organization_uuid: optional string or null`

      Organization UUID where the activity occurred. Null when the activity is not tied to an organization (for example, login and logout events or calls to the Compliance API).
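
    Neither `org_discoverability_enabled` nor `org_discoverability_disabled` carries a state field, so the most recent toggle has to be read from `type` and `created_at`. A minimal sketch, assuming the input holds activities for a single organization and that `type` is present; `DiscoverabilityToggle` and `latestDiscoverability` are hypothetical names.

    ```typescript
    // Hypothetical type. Assumption: all items belong to one organization.
    interface DiscoverabilityToggle {
      type: "org_discoverability_enabled" | "org_discoverability_disabled";
      created_at?: string; // date-time string
    }

    // Returns true or false for the latest toggle, or null if none has a usable timestamp.
    function latestDiscoverability(toggles: DiscoverabilityToggle[]): boolean | null {
      let latestTime = -Infinity;
      let enabled: boolean | null = null;
      for (const toggle of toggles) {
        if (toggle.created_at === undefined) continue;
        const time = Date.parse(toggle.created_at);
        // An unparseable timestamp yields NaN, which fails this comparison.
        if (time > latestTime) {
          latestTime = time;
          enabled = toggle.type === "org_discoverability_enabled";
        }
      }
      return enabled;
    }
    ```

    Comparing timestamps avoids relying on the order in which activities were collected.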

  - `OrgDiscoverabilitySettingsUpdated object`

    An admin updated the organization's discoverability settings.

    - `type: optional "org_discoverability_settings_updated"`

      default: org_discoverability_settings_updated

    - `actor: APIActor or UserActor or UnauthenticatedUserActor or 9 more`

      - `APIActor object`

        - `type: optional "api_actor"`

          default: api_actor

        - `api_key_id: string`

        - `ip_address: string`

        - `user_agent: string`

      - `UserActor object`

        - `type: optional "user_actor"`

          default: user_actor

        - `email_address: string`

          format: email

        - `ip_address: string`

        - `user_agent: string`

        - `user_id: string`

      - `UnauthenticatedUserActor object`

        - `type: optional "unauthenticated_user_actor"`

          default: unauthenticated_user_actor

        - `ip_address: string`

        - `user_agent: string`

        - `unauthenticated_email_address: optional string or null`

          format: email

      - `AnthropicActor object`

        - `type: optional "anthropic_actor"`

          default: anthropic_actor

        - `email_address: optional string or null`

          format: email

      - `SystemActor object`

        Automated background processing performed by Anthropic systems, acting
        without a user or customer credential.

        - `type: optional "system_actor"`

          default: system_actor

        - `service: optional string or null`

          Name of the automated process that performed the action, when known.

      - `AgentActor object`

        An agent acting under its own identity rather than a user's.

        - `type: optional "agent_actor"`

          default: agent_actor

        - `agent_id: string`

          The agent's ID, such as "cagt_01HX...".

      - `AdminAPIKeyActor object`

        - `type: optional "admin_api_key_actor"`

          default: admin_api_key_actor

        - `admin_api_key_id: string`

        - `ip_address: string`

        - `user_agent: string`

      - `ServiceAccountActor object`

        - `type: optional "service_account_actor"`

          default: service_account_actor

        - `ip_address: string`

        - `service_account_id: string`

        - `user_agent: string`

      - `ScimDirectorySyncActor object`

        - `type: optional "scim_directory_sync_actor"`

          default: scim_directory_sync_actor

        - `directory_id: string`

        - `workos_event_id: string`

        - `idp_connection_type: optional string or null`

      - `FederatedIdentityActor object`

        A federated external workload authenticated via a verified OIDC token.

        Carries the verified issuer, subject, and audience claims from the
        presented JWT.

        - `type: optional "federated_identity_actor"`

          default: federated_identity_actor

        - `issuer: string`

        - `subject: string`

        - `audience: optional array of string`

        - `ip_address: optional string or null`

        - `user_agent: optional string or null`

      - `FederatedActor object`

        An external identity asserted by a trusted provider — a cloud-provider
        gateway or a customer-registered federation issuer — acting without an
        Anthropic-provisioned account or service account.

        - `type: optional "federated_actor"`

          default: federated_actor

        - `provider: Aws or Azure or Gcp or Oidc`

          - `Aws object`

            Asserting party: the AWS account the organization is bound to.

            - `type: optional "aws"`

              default: aws

            - `account_id: string`

            - `signed_principal: string`

              The AWS-signed ARN of the IAM principal that requested the token.

          - `Azure object`

            Asserting party: the Azure subscription the organization is bound to.

            - `type: optional "azure"`

              default: azure

            - `subscription_id: string`

          - `Gcp object`

            Asserting party: the GCP project the organization is bound to.

            - `type: optional "gcp"`

              default: gcp

            - `project_number: string`

          - `Oidc object`

            Asserting party: a customer-registered OIDC federation issuer.

            - `type: optional "oidc"`

              default: oidc

            - `issuer: optional string or null`

              The federation issuer's URL. Null when the presented credential failed verification.

        - `ip_address: optional string or null`

        - `subject: optional string or null`

          The provider's verified identifier for the caller; its form depends on the provider.

        - `user_agent: optional string or null`

      - `AttestedDeviceActor object`

        An attested mobile device authenticated via Apple App Attest.

        - `type: optional "attested_device_actor"`

          default: attested_device_actor

        - `external_client_id: string`

        - `kid_hash: string`

        - `ip_address: optional string or null`

        - `user_agent: optional string or null`

    - `id: optional string`

      Unique identifier for the activity, e.g. "activity_abcd1234".

    - `created_at: optional string`

      When this activity occurred.

      format: date-time

    - `organization_id: optional string or null`

      ID of the organization this activity is associated with.

    - `organization_uuid: optional string or null`

      Organization UUID where the activity occurred. Null when the activity is not tied to an organization (for example, login and logout events or calls to the Compliance API).
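
    A `FederatedActor` nests a second union in `provider`, and each provider names its asserting party with a different field. This sketch extracts that value, returning null when the provider's optional `type` is missing; the `Provider` type and `assertingParty` helper are hypothetical.

    ```typescript
    // Hypothetical type. `type` is optional on each provider.
    type Provider =
      | { type?: "aws"; account_id: string; signed_principal: string }
      | { type?: "azure"; subscription_id: string }
      | { type?: "gcp"; project_number: string }
      | { type?: "oidc"; issuer?: string | null };

    // Returns the identifier of the asserting party, or null when none is available.
    function assertingParty(provider: Provider): string | null {
      switch (provider.type) {
        case "aws":
          return provider.account_id;
        case "azure":
          return provider.subscription_id;
        case "gcp":
          return provider.project_number;
        case "oidc":
          // `issuer` is null when the presented credential failed verification.
          return provider.issuer ?? null;
        default:
          return null;
      }
    }
    ```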

  - `OrgDomainAddInitiated object`

    Organization domain verification was initiated.

    - `type: optional "org_domain_add_initiated"`

      default: org_domain_add_initiated

    - `actor: APIActor or UserActor or UnauthenticatedUserActor or 9 more`

      - `APIActor object`

        - `type: optional "api_actor"`

          default: api_actor

        - `api_key_id: string`

        - `ip_address: string`

        - `user_agent: string`

      - `UserActor object`

        - `type: optional "user_actor"`

          default: user_actor

        - `email_address: string`

          format: email

        - `ip_address: string`

        - `user_agent: string`

        - `user_id: string`

      - `UnauthenticatedUserActor object`

        - `type: optional "unauthenticated_user_actor"`

          default: unauthenticated_user_actor

        - `ip_address: string`

        - `user_agent: string`

        - `unauthenticated_email_address: optional string or null`

          format: email

      - `AnthropicActor object`

        - `type: optional "anthropic_actor"`

          default: anthropic_actor

        - `email_address: optional string or null`

          format: email

      - `SystemActor object`

        Automated background processing performed by Anthropic systems, acting
        without a user or customer credential.

        - `type: optional "system_actor"`

          default: system_actor

        - `service: optional string or null`

          Name of the automated process that performed the action, when known.

      - `AgentActor object`

        An agent acting under its own identity rather than a user's.

        - `type: optional "agent_actor"`

          default: agent_actor

        - `agent_id: string`

          The agent's ID, such as "cagt_01HX...".

      - `AdminAPIKeyActor object`

        - `type: optional "admin_api_key_actor"`

          default: admin_api_key_actor

        - `admin_api_key_id: string`

        - `ip_address: string`

        - `user_agent: string`

      - `ServiceAccountActor object`

        - `type: optional "service_account_actor"`

          default: service_account_actor

        - `ip_address: string`

        - `service_account_id: string`

        - `user_agent: string`

      - `ScimDirectorySyncActor object`

        - `type: optional "scim_directory_sync_actor"`

          default: scim_directory_sync_actor

        - `directory_id: string`

        - `workos_event_id: string`

        - `idp_connection_type: optional string or null`

      - `FederatedIdentityActor object`

        A federated external workload authenticated via a verified OIDC token.

        Carries the verified issuer, subject, and audience claims from the
        presented JWT.

        - `type: optional "federated_identity_actor"`

          default: federated_identity_actor

        - `issuer: string`

        - `subject: string`

        - `audience: optional array of string`

        - `ip_address: optional string or null`

        - `user_agent: optional string or null`

      - `FederatedActor object`

        An external identity asserted by a trusted provider — a cloud-provider
        gateway or a customer-registered federation issuer — acting without an
        Anthropic-provisioned account or service account.

        - `type: optional "federated_actor"`

          default: federated_actor

        - `provider: Aws or Azure or Gcp or Oidc`

          - `Aws object`

            Asserting party: the AWS account the organization is bound to.

            - `type: optional "aws"`

              default: aws

            - `account_id: string`

            - `signed_principal: string`

              The AWS-signed ARN of the IAM principal that requested the token.

          - `Azure object`

            Asserting party: the Azure subscription the organization is bound to.

            - `type: optional "azure"`

              default: azure

            - `subscription_id: string`

          - `Gcp object`

            Asserting party: the GCP project the organization is bound to.

            - `type: optional "gcp"`

              default: gcp

            - `project_number: string`

          - `Oidc object`

            Asserting party: a customer-registered OIDC federation issuer.

            - `type: optional "oidc"`

              default: oidc

            - `issuer: optional string or null`

              The federation issuer's URL. Null when the presented credential failed verification.

        - `ip_address: optional string or null`

        - `subject: optional string or null`

          The provider's verified identifier for the caller; its form depends on the provider.

        - `user_agent: optional string or null`

      - `AttestedDeviceActor object`

        An attested mobile device authenticated via Apple App Attest.

        - `type: optional "attested_device_actor"`

          default: attested_device_actor

        - `external_client_id: string`

        - `kid_hash: string`

        - `ip_address: optional string or null`

        - `user_agent: optional string or null`

    - `id: optional string`

      Unique identifier for the activity, e.g. "activity_abcd1234".

    - `created_at: optional string`

      When this activity occurred.

      format: date-time

    - `organization_id: optional string or null`

      ID of the organization this activity is associated with.

    - `organization_uuid: optional string or null`

      Organization UUID where the activity occurred. Null when the activity is not tied to an organization (for example, login and logout events or calls to the Compliance API).
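
    To retrieve domain-related activities such as this one, the `type` values can be passed to the `activity_types[]` query parameter. The sketch below only builds the request path. It assumes array values are sent by repeating the parameter and that these `type` values are accepted as filters; `activitiesPath` is a hypothetical helper.

    ```typescript
    // Hypothetical helper. Assumption: one `activity_types[]` pair per value.
    function activitiesPath(activityTypes: string[]): string {
      const base = "/v1/compliance/activities";
      if (activityTypes.length === 0) return base;
      // encodeURIComponent percent-encodes the square brackets in the key.
      const key = encodeURIComponent("activity_types[]");
      const query = activityTypes
        .map((activityType) => `${key}=${encodeURIComponent(activityType)}`)
        .join("&");
      return `${base}?${query}`;
    }

    const domainActivitiesPath = activitiesPath([
      "org_domain_add_initiated",
      "org_domain_removed",
    ]);
    ```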

  - `OrgDomainRemoved object`

    A domain was removed from the organization.

    - `type: optional "org_domain_removed"`

      default: org_domain_removed

    - `actor: APIActor or UserActor or UnauthenticatedUserActor or 9 more`

      - `APIActor object`

        - `type: optional "api_actor"`

          default: api_actor

        - `api_key_id: string`

        - `ip_address: string`

        - `user_agent: string`

      - `UserActor object`

        - `type: optional "user_actor"`

          default: user_actor

        - `email_address: string`

          format: email

        - `ip_address: string`

        - `user_agent: string`

        - `user_id: string`

      - `UnauthenticatedUserActor object`

        - `type: optional "unauthenticated_user_actor"`

          default: unauthenticated_user_actor

        - `ip_address: string`

        - `user_agent: string`

        - `unauthenticated_email_address: optional string or null`

          format: email

      - `AnthropicActor object`

        - `type: optional "anthropic_actor"`

          default: anthropic_actor

        - `email_address: optional string or null`

          format: email

      - `SystemActor object`

        Automated background processing performed by Anthropic systems, acting
        without a user or customer credential.

        - `type: optional "system_actor"`

          default: system_actor

        - `service: optional string or null`

          Name of the automated process that performed the action, when known.

      - `AgentActor object`

        An agent acting under its own identity rather than a user's.

        - `type: optional "agent_actor"`

          default: agent_actor

        - `agent_id: string`

          The agent's ID, such as "cagt_01HX...".

      - `AdminAPIKeyActor object`

        - `type: optional "admin_api_key_actor"`

          default: admin_api_key_actor

        - `admin_api_key_id: string`

        - `ip_address: string`

        - `user_agent: string`

      - `ServiceAccountActor object`

        - `type: optional "service_account_actor"`

          default: service_account_actor

        - `ip_address: string`

        - `service_account_id: string`

        - `user_agent: string`

      - `ScimDirectorySyncActor object`

        - `type: optional "scim_directory_sync_actor"`

          default: scim_directory_sync_actor

        - `directory_id: string`

        - `workos_event_id: string`

        - `idp_connection_type: optional string or null`

      - `FederatedIdentityActor object`

        A federated external workload authenticated via a verified OIDC token.

        Carries the verified issuer, subject, and audience claims from the
        presented JWT.

        - `type: optional "federated_identity_actor"`

          default: federated_identity_actor

        - `issuer: string`

        - `subject: string`

        - `audience: optional array of string`

        - `ip_address: optional string or null`

        - `user_agent: optional string or null`

      - `FederatedActor object`

        An external identity asserted by a trusted provider — a cloud-provider
        gateway or a customer-registered federation issuer — acting without an
        Anthropic-provisioned account or service account.

        - `type: optional "federated_actor"`

          default: federated_actor

        - `provider: Aws or Azure or Gcp or Oidc`

          - `Aws object`

            Asserting party: the AWS account the organization is bound to.

            - `type: optional "aws"`

              default: aws

            - `account_id: string`

            - `signed_principal: string`

              The AWS-signed ARN of the IAM principal that requested the token.

          - `Azure object`

            Asserting party: the Azure subscription the organization is bound to.

            - `type: optional "azure"`

              default: azure

            - `subscription_id: string`

          - `Gcp object`

            Asserting party: the GCP project the organization is bound to.

            - `type: optional "gcp"`

              default: gcp

            - `project_number: string`

          - `Oidc object`

            Asserting party: a customer-registered OIDC federation issuer.

            - `type: optional "oidc"`

              default: oidc

            - `issuer: optional string or null`

              The federation issuer's URL. Null when the presented credential failed verification.

        - `ip_address: optional string or null`

        - `subject: optional string or null`

          The provider's verified identifier for the caller; its form depends on the provider.

        - `user_agent: optional string or null`

      - `AttestedDeviceActor object`

        An attested mobile device authenticated via Apple App Attest.

        - `type: optional "attested_device_actor"`

          default: attested_device_actor

        - `external_client_id: string`

        - `kid_hash: string`

        - `ip_address: optional string or null`

        - `user_agent: optional string or null`

    - `id: optional string`

      Unique identifier for the activity, e.g. "activity_abcd1234".

    - `created_at: optional string`

      When this activity occurred.

      format: date-time

    - `domain: optional string or null`

      The email domain that was removed from the organization, e.g. "example.com".

    - `organization_id: optional string or null`

      ID of the organization this activity is associated with.

    - `organization_uuid: optional string or null`

      Organization UUID where the activity occurred. Null when the activity is not tied to an organization (for example, login and logout events or calls to the Compliance API).
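
    Since `domain` is optional and nullable, a report of removed domains should count removals that do not name one instead of dropping them. A minimal sketch; `DomainRemoval` and `summarizeRemovals` are hypothetical names.

    ```typescript
    // Hypothetical type modeling only the `domain` field of this activity.
    interface DomainRemoval {
      domain?: string | null;
    }

    // Splits removals into named domains and a count of removals with no domain.
    function summarizeRemovals(removals: DomainRemoval[]): {
      domains: string[];
      unnamed: number;
    } {
      const domains: string[] = [];
      let unnamed = 0;
      for (const removal of removals) {
        // `!= null` excludes both null and undefined.
        if (removal.domain != null) {
          domains.push(removal.domain);
        } else {
          unnamed += 1;
        }
      }
      return { domains, unnamed };
    }
    ```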

  - `OrgDomainSSOEnforcementUpdated object`

    A verified domain's single sign-on requirement changed. The requirement is reported separately for each surface (claude.ai and the Console).
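
    Each surface has a before value (`previous_claudeai_sso_enforced`, `previous_console_sso_enforced`) and an after value (`claudeai_sso_enforced`, `console_sso_enforced`), so comparing the pairs shows what changed. A minimal sketch; the `SsoEnforcementUpdate` type, the `ssoChanges` helper, and the message wording are hypothetical.

    ```typescript
    // Hypothetical type modeling only the fields compared below.
    interface SsoEnforcementUpdate {
      domain: string;
      claudeai_sso_enforced: boolean;
      console_sso_enforced: boolean;
      previous_claudeai_sso_enforced: boolean;
      previous_console_sso_enforced: boolean;
    }

    // Returns one message per surface whose requirement differs after the change.
    function ssoChanges(update: SsoEnforcementUpdate): string[] {
      const surfaces = [
        {
          label: "claude.ai",
          before: update.previous_claudeai_sso_enforced,
          after: update.claudeai_sso_enforced,
        },
        {
          label: "Console",
          before: update.previous_console_sso_enforced,
          after: update.console_sso_enforced,
        },
      ];
      return surfaces
        .filter((surface) => surface.before !== surface.after)
        .map((surface) => {
          const state = surface.after ? "now required" : "no longer required";
          return `${update.domain}: SSO ${state} on ${surface.label}`;
        });
    }
    ```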

    - `type: optional "org_domain_sso_enforcement_updated"`

      default: org_domain_sso_enforcement_updated

    - `actor: APIActor or UserActor or UnauthenticatedUserActor or 9 more`

      - `APIActor object`

        - `type: optional "api_actor"`

          default: api_actor

        - `api_key_id: string`

        - `ip_address: string`

        - `user_agent: string`

      - `UserActor object`

        - `type: optional "user_actor"`

          default: user_actor

        - `email_address: string`

          format: email

        - `ip_address: string`

        - `user_agent: string`

        - `user_id: string`

      - `UnauthenticatedUserActor object`

        - `type: optional "unauthenticated_user_actor"`

          default: unauthenticated_user_actor

        - `ip_address: string`

        - `user_agent: string`

        - `unauthenticated_email_address: optional string or null`

          format: email

      - `AnthropicActor object`

        - `type: optional "anthropic_actor"`

          default: anthropic_actor

        - `email_address: optional string or null`

          format: email

      - `SystemActor object`

        Automated background processing performed by Anthropic systems, acting
        without a user or customer credential.

        - `type: optional "system_actor"`

          default: system_actor

        - `service: optional string or null`

          Name of the automated process that performed the action, when known.

      - `AgentActor object`

        An agent acting under its own identity rather than a user's.

        - `type: optional "agent_actor"`

          default: agent_actor

        - `agent_id: string`

          The agent's ID, such as "cagt_01HX...".

      - `AdminAPIKeyActor object`

        - `type: optional "admin_api_key_actor"`

          default: admin_api_key_actor

        - `admin_api_key_id: string`

        - `ip_address: string`

        - `user_agent: string`

      - `ServiceAccountActor object`

        - `type: optional "service_account_actor"`

          default: service_account_actor

        - `ip_address: string`

        - `service_account_id: string`

        - `user_agent: string`

      - `ScimDirectorySyncActor object`

        - `type: optional "scim_directory_sync_actor"`

          default: scim_directory_sync_actor

        - `directory_id: string`

        - `workos_event_id: string`

        - `idp_connection_type: optional string or null`

      - `FederatedIdentityActor object`

        A federated external workload authenticated via a verified OIDC token.

        Carries the verified issuer, subject, and audience claims from the
        presented JWT.

        - `type: optional "federated_identity_actor"`

          default: federated_identity_actor

        - `issuer: string`

        - `subject: string`

        - `audience: optional array of string`

        - `ip_address: optional string or null`

        - `user_agent: optional string or null`

      - `FederatedActor object`

        An external identity asserted by a trusted provider — a cloud-provider
        gateway or a customer-registered federation issuer — acting without an
        Anthropic-provisioned account or service account.

        - `type: optional "federated_actor"`

          default: federated_actor

        - `provider: Aws or Azure or Gcp or Oidc`

          - `Aws object`

            Asserting party: the AWS account the organization is bound to.

            - `type: optional "aws"`

              default: aws

            - `account_id: string`

            - `signed_principal: string`

              The AWS-signed ARN of the IAM principal that requested the token.

          - `Azure object`

            Asserting party: the Azure subscription the organization is bound to.

            - `type: optional "azure"`

              default: azure

            - `subscription_id: string`

          - `Gcp object`

            Asserting party: the GCP project the organization is bound to.

            - `type: optional "gcp"`

              default: gcp

            - `project_number: string`

          - `Oidc object`

            Asserting party: a customer-registered OIDC federation issuer.

            - `type: optional "oidc"`

              default: oidc

            - `issuer: optional string or null`

              The federation issuer's URL. Null when the presented credential failed verification.

        - `ip_address: optional string or null`

        - `subject: optional string or null`

          The provider's verified identifier for the caller; its form depends on the provider.

        - `user_agent: optional string or null`

      - `AttestedDeviceActor object`

        An attested mobile device authenticated via Apple App Attest.

        - `type: optional "attested_device_actor"`

          default: attested_device_actor

        - `external_client_id: string`

        - `kid_hash: string`

        - `ip_address: optional string or null`

        - `user_agent: optional string or null`

    - `claudeai_sso_enforced: boolean`

      Whether single sign-on is required on claude.ai after the change.

    - `console_sso_enforced: boolean`

      Whether single sign-on is required on the Console after the change.

    - `domain: string`

      The verified domain whose requirement changed.

    - `previous_claudeai_sso_enforced: boolean`

      Whether single sign-on was required on claude.ai before the change.

    - `previous_console_sso_enforced: boolean`

      Whether single sign-on was required on the Console before the change.

    - `id: optional string`

      Unique identifier for the activity, e.g. "activity_abcd1234".

    - `created_at: optional string`

      When this activity occurred.

      format: date-time

    - `idp_connection_ids: optional array of string`

      IDs of the identity provider connections (e.g. "idpc_01Ab...") the domain routes to at the time of the change, in the order they were added to the domain. Empty if it routes to none.

    - `organization_id: optional string or null`

      ID of the organization this activity is associated with.

    - `organization_uuid: optional string or null`

      Organization UUID where the activity occurred. Null when the activity is not tied to an organization (for example, login and logout events or calls to the Compliance API).
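
The `previous_*` and current `*_sso_enforced` booleans above come in pairs, so comparing each pair shows which surface actually changed. A minimal sketch, assuming the activity has already been parsed from JSON into a dictionary; the `sso_changes` helper, the surface labels, and the sample values are hypothetical.

```python
from typing import Any

# Illustrative surface label -> (field before the change, field after it).
SURFACES = {
    "claude.ai": ("previous_claudeai_sso_enforced", "claudeai_sso_enforced"),
    "Console": ("previous_console_sso_enforced", "console_sso_enforced"),
}


def sso_changes(activity: dict[str, Any]) -> dict[str, str]:
    """Hypothetical helper: report surfaces whose SSO requirement flipped."""
    changes: dict[str, str] = {}
    for surface, (before_key, after_key) in SURFACES.items():
        before, after = activity[before_key], activity[after_key]
        if before != after:
            changes[surface] = "enforced" if after else "relaxed"
    return changes


# Made-up sample values, not a real API response.
sample = {
    "domain": "example.com",
    "previous_claudeai_sso_enforced": False,
    "claudeai_sso_enforced": True,
    "previous_console_sso_enforced": True,
    "console_sso_enforced": True,
}
print(sso_changes(sample))  # {'claude.ai': 'enforced'}
```

The four booleans are not marked optional, so the sketch indexes them directly and raises `KeyError` if one is missing.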

  - `OrgDomainSSORoutingUpdated object`

    A verified domain's single sign-on routing was saved or changed. Lists the identity provider connections that the domain's users sign in through, both before and after the save; the two lists are identical when the save changed nothing.

    - `type: optional "org_domain_sso_routing_updated"`

      default: org_domain_sso_routing_updated

    - `actor: APIActor or UserActor or UnauthenticatedUserActor or 9 more`

      - `APIActor object`

        - `type: optional "api_actor"`

          default: api_actor

        - `api_key_id: string`

        - `ip_address: string`

        - `user_agent: string`

      - `UserActor object`

        - `type: optional "user_actor"`

          default: user_actor

        - `email_address: string`

          format: email

        - `ip_address: string`

        - `user_agent: string`

        - `user_id: string`

      - `UnauthenticatedUserActor object`

        - `type: optional "unauthenticated_user_actor"`

          default: unauthenticated_user_actor

        - `ip_address: string`

        - `user_agent: string`

        - `unauthenticated_email_address: optional string or null`

          format: email

      - `AnthropicActor object`

        - `type: optional "anthropic_actor"`

          default: anthropic_actor

        - `email_address: optional string or null`

          format: email

      - `SystemActor object`

        Automated background processing performed by Anthropic systems, acting
        without a user or customer credential.

        - `type: optional "system_actor"`

          default: system_actor

        - `service: optional string or null`

          Name of the automated process that performed the action, when known.

      - `AgentActor object`

        An agent acting under its own identity rather than a user's.

        - `type: optional "agent_actor"`

          default: agent_actor

        - `agent_id: string`

          The agent's ID, such as "cagt_01HX...".

      - `AdminAPIKeyActor object`

        - `type: optional "admin_api_key_actor"`

          default: admin_api_key_actor

        - `admin_api_key_id: string`

        - `ip_address: string`

        - `user_agent: string`

      - `ServiceAccountActor object`

        - `type: optional "service_account_actor"`

          default: service_account_actor

        - `ip_address: string`

        - `service_account_id: string`

        - `user_agent: string`

      - `ScimDirectorySyncActor object`

        - `type: optional "scim_directory_sync_actor"`

          default: scim_directory_sync_actor

        - `directory_id: string`

        - `workos_event_id: string`

        - `idp_connection_type: optional string or null`

      - `FederatedIdentityActor object`

        A federated external workload authenticated via a verified OIDC token.

        Carries the verified issuer, subject, and audience claims from the
        presented JWT.

        - `type: optional "federated_identity_actor"`

          default: federated_identity_actor

        - `issuer: string`

        - `subject: string`

        - `audience: optional array of string`

        - `ip_address: optional string or null`

        - `user_agent: optional string or null`

      - `FederatedActor object`

        An external identity asserted by a trusted provider (a cloud-provider
        gateway or a customer-registered federation issuer) and acting without an
        Anthropic-provisioned account or service account.

        - `type: optional "federated_actor"`

          default: federated_actor

        - `provider: Aws or Azure or Gcp or Oidc`

          - `Aws object`

            Asserting party: the AWS account the organization is bound to.

            - `type: optional "aws"`

              default: aws

            - `account_id: string`

            - `signed_principal: string`

              The AWS-signed ARN of the IAM principal that requested the token.

          - `Azure object`

            Asserting party: the Azure subscription the organization is bound to.

            - `type: optional "azure"`

              default: azure

            - `subscription_id: string`

          - `Gcp object`

            Asserting party: the GCP project the organization is bound to.

            - `type: optional "gcp"`

              default: gcp

            - `project_number: string`

          - `Oidc object`

            Asserting party: a customer-registered OIDC federation issuer.

            - `type: optional "oidc"`

              default: oidc

            - `issuer: optional string or null`

              The federation issuer's URL. Null when the presented credential failed verification.

        - `ip_address: optional string or null`

        - `subject: optional string or null`

          The provider's verified identifier for the caller; its form depends on the provider.

        - `user_agent: optional string or null`

      - `AttestedDeviceActor object`

        An attested mobile device authenticated via Apple App Attest.

        - `type: optional "attested_device_actor"`

          default: attested_device_actor

        - `external_client_id: string`

        - `kid_hash: string`

        - `ip_address: optional string or null`

        - `user_agent: optional string or null`

    - `domain: string`

      The verified domain whose routing changed.

    - `id: optional string`

      Unique identifier for the activity, e.g. "activity_abcd1234".

    - `created_at: optional string`

      When this activity occurred.

      format: date-time

    - `idp_connection_ids: optional array of string`

      IDs of the identity provider connections (e.g. "idpc_01Ab...") the domain routes to after the change, in the order they were added to the domain. Empty if it routes to none.

    - `organization_id: optional string or null`

      ID of the organization this activity is associated with.

    - `organization_uuid: optional string or null`

      Organization UUID where the activity occurred. Null when the activity is not tied to an organization (for example, login and logout events or calls to the Compliance API).

    - `previous_idp_connection_ids: optional array of string`

      IDs of the identity provider connections (e.g. "idpc_01Ab...") the domain routed to before the change, in the order they were added to the domain. Empty if it routed to none.
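
Because `org_domain_sso_routing_updated` is also recorded for saves that change nothing, a consumer may want to diff the two lists before alerting. A minimal sketch, assuming an omitted list can be treated as empty; the `routing_diff` helper and the placeholder connection IDs are hypothetical.

```python
from typing import Any


def routing_diff(activity: dict[str, Any]) -> dict[str, Any]:
    """Hypothetical helper: compare a domain's routing before and after a save."""
    # Assumption: an omitted list is treated the same as an empty one.
    before = activity.get("previous_idp_connection_ids") or []
    after = activity.get("idp_connection_ids") or []
    return {
        # List comprehensions keep the order in which connections were added.
        "added": [conn for conn in after if conn not in before],
        "removed": [conn for conn in before if conn not in after],
        "unchanged": before == after,
    }


# Placeholder IDs for illustration only.
sample = {
    "type": "org_domain_sso_routing_updated",
    "domain": "example.com",
    "previous_idp_connection_ids": ["idpc_example_a"],
    "idp_connection_ids": ["idpc_example_a", "idpc_example_b"],
}
print(routing_diff(sample))
# {'added': ['idpc_example_b'], 'removed': [], 'unchanged': False}
```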

  - `OrgDomainVerified object`

    An organization domain was verified.

    - `type: optional "org_domain_verified"`

      default: org_domain_verified

    - `actor: APIActor or UserActor or UnauthenticatedUserActor or 9 more`

      - `APIActor object`

        - `type: optional "api_actor"`

          default: api_actor

        - `api_key_id: string`

        - `ip_address: string`

        - `user_agent: string`

      - `UserActor object`

        - `type: optional "user_actor"`

          default: user_actor

        - `email_address: string`

          format: email

        - `ip_address: string`

        - `user_agent: string`

        - `user_id: string`

      - `UnauthenticatedUserActor object`

        - `type: optional "unauthenticated_user_actor"`

          default: unauthenticated_user_actor

        - `ip_address: string`

        - `user_agent: string`

        - `unauthenticated_email_address: optional string or null`

          format: email

      - `AnthropicActor object`

        - `type: optional "anthropic_actor"`

          default: anthropic_actor

        - `email_address: optional string or null`

          format: email

      - `SystemActor object`

        Automated background processing performed by Anthropic systems, acting
        without a user or customer credential.

        - `type: optional "system_actor"`

          default: system_actor

        - `service: optional string or null`

          Name of the automated process that performed the action, when known.

      - `AgentActor object`

        An agent acting under its own identity rather than a user's.

        - `type: optional "agent_actor"`

          default: agent_actor

        - `agent_id: string`

          The agent's ID, such as "cagt_01HX...".

      - `AdminAPIKeyActor object`

        - `type: optional "admin_api_key_actor"`

          default: admin_api_key_actor

        - `admin_api_key_id: string`

        - `ip_address: string`

        - `user_agent: string`

      - `ServiceAccountActor object`

        - `type: optional "service_account_actor"`

          default: service_account_actor

        - `ip_address: string`

        - `service_account_id: string`

        - `user_agent: string`

      - `ScimDirectorySyncActor object`

        - `type: optional "scim_directory_sync_actor"`

          default: scim_directory_sync_actor

        - `directory_id: string`

        - `workos_event_id: string`

        - `idp_connection_type: optional string or null`

      - `FederatedIdentityActor object`

        A federated external workload authenticated via a verified OIDC token.

        Carries the verified issuer, subject, and audience claims from the
        presented JWT.

        - `type: optional "federated_identity_actor"`

          default: federated_identity_actor

        - `issuer: string`

        - `subject: string`

        - `audience: optional array of string`

        - `ip_address: optional string or null`

        - `user_agent: optional string or null`

      - `FederatedActor object`

        An external identity asserted by a trusted provider (a cloud-provider
        gateway or a customer-registered federation issuer) and acting without an
        Anthropic-provisioned account or service account.

        - `type: optional "federated_actor"`

          default: federated_actor

        - `provider: Aws or Azure or Gcp or Oidc`

          - `Aws object`

            Asserting party: the AWS account the organization is bound to.

            - `type: optional "aws"`

              default: aws

            - `account_id: string`

            - `signed_principal: string`

              The AWS-signed ARN of the IAM principal that requested the token.

          - `Azure object`

            Asserting party: the Azure subscription the organization is bound to.

            - `type: optional "azure"`

              default: azure

            - `subscription_id: string`

          - `Gcp object`

            Asserting party: the GCP project the organization is bound to.

            - `type: optional "gcp"`

              default: gcp

            - `project_number: string`

          - `Oidc object`

            Asserting party: a customer-registered OIDC federation issuer.

            - `type: optional "oidc"`

              default: oidc

            - `issuer: optional string or null`

              The federation issuer's URL. Null when the presented credential failed verification.

        - `ip_address: optional string or null`

        - `subject: optional string or null`

          The provider's verified identifier for the caller; its form depends on the provider.

        - `user_agent: optional string or null`

      - `AttestedDeviceActor object`

        An attested mobile device authenticated via Apple App Attest.

        - `type: optional "attested_device_actor"`

          default: attested_device_actor

        - `external_client_id: string`

        - `kid_hash: string`

        - `ip_address: optional string or null`

        - `user_agent: optional string or null`

    - `id: optional string`

      Unique identifier for the activity, e.g. "activity_abcd1234".

    - `created_at: optional string`

      When this activity occurred.

      format: date-time

    - `domain: optional string or null`

      The email domain that was verified for the organization, e.g. "example.com".

    - `organization_id: optional string or null`

      ID of the organization this activity is associated with.

    - `organization_uuid: optional string or null`

      Organization UUID where the activity occurred. Null when the activity is not tied to an organization (for example, login and logout events or calls to the Compliance API).
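
The `actor` field above is a union of twelve shapes, each tagged by its `type` value. A minimal sketch of dispatching on that tag to produce a display label: the field names come from the schema, while the choice of which field best identifies each actor, the `actor_label` helper, and the sample values are assumptions.

```python
from typing import Any

# Assumption: one representative field per actor type, chosen for display.
ACTOR_ID_FIELD = {
    "api_actor": "api_key_id",
    "user_actor": "user_id",
    "unauthenticated_user_actor": "unauthenticated_email_address",
    "anthropic_actor": "email_address",
    "system_actor": "service",
    "agent_actor": "agent_id",
    "admin_api_key_actor": "admin_api_key_id",
    "service_account_actor": "service_account_id",
    "scim_directory_sync_actor": "directory_id",
    "federated_identity_actor": "subject",
    "federated_actor": "subject",
    "attested_device_actor": "external_client_id",
}


def actor_label(actor: dict[str, Any]) -> str:
    """Hypothetical helper: return 'type:identifier' for an actor object."""
    # `type` is optional in the schema, so fall back when it is absent.
    kind = actor.get("type") or "unknown_actor"
    field = ACTOR_ID_FIELD.get(kind)
    # Some identifying fields are optional or nullable.
    value = actor.get(field) if field else None
    return f"{kind}:{value or 'unknown'}"


# Made-up sample values, not a real API response.
print(actor_label({"type": "user_actor", "user_id": "user_example"}))
# user_actor:user_example
print(actor_label({"type": "system_actor", "service": None}))
# system_actor:unknown
```

An unrecognized `type` falls through to the `unknown` identifier instead of raising an error.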

  - `OrgEntraTenantLinked object`

    A Microsoft Entra tenant was linked to the organization.

    - `type: optional "org_entra_tenant_linked"`

      default: org_entra_tenant_linked

    - `actor: APIActor or UserActor or UnauthenticatedUserActor or 9 more`

      - `APIActor object`

        - `type: optional "api_actor"`

          default: api_actor

        - `api_key_id: string`

        - `ip_address: string`

        - `user_agent: string`

      - `UserActor object`

        - `type: optional "user_actor"`

          default: user_actor

        - `email_address: string`

          format: email

        - `ip_address: string`

        - `user_agent: string`

        - `user_id: string`

      - `UnauthenticatedUserActor object`

        - `type: optional "unauthenticated_user_actor"`

          default: unauthenticated_user_actor

        - `ip_address: string`

        - `user_agent: string`

        - `unauthenticated_email_address: optional string or null`

          format: email

      - `AnthropicActor object`

        - `type: optional "anthropic_actor"`

          default: anthropic_actor

        - `email_address: optional string or null`

          format: email

      - `SystemActor object`

        Automated background processing performed by Anthropic systems, acting
        without a user or customer credential.

        - `type: optional "system_actor"`

          default: system_actor

        - `service: optional string or null`

          Name of the automated process that performed the action, when known.

      - `AgentActor object`

        An agent acting under its own identity rather than a user's.

        - `type: optional "agent_actor"`

          default: agent_actor

        - `agent_id: string`

          The agent's ID, such as "cagt_01HX...".

      - `AdminAPIKeyActor object`

        - `type: optional "admin_api_key_actor"`

          default: admin_api_key_actor

        - `admin_api_key_id: string`

        - `ip_address: string`

        - `user_agent: string`

      - `ServiceAccountActor object`

        - `type: optional "service_account_actor"`

          default: service_account_actor

        - `ip_address: string`

        - `service_account_id: string`

        - `user_agent: string`

      - `ScimDirectorySyncActor object`

        - `type: optional "scim_directory_sync_actor"`

          default: scim_directory_sync_actor

        - `directory_id: string`

        - `workos_event_id: string`

        - `idp_connection_type: optional string or null`

      - `FederatedIdentityActor object`

        A federated external workload authenticated via a verified OIDC token.

        Carries the verified issuer, subject, and audience claims from the
        presented JWT.

        - `type: optional "federated_identity_actor"`

          default: federated_identity_actor

        - `issuer: string`

        - `subject: string`

        - `audience: optional array of string`

        - `ip_address: optional string or null`

        - `user_agent: optional string or null`

      - `FederatedActor object`

        An external identity asserted by a trusted provider (a cloud-provider
        gateway or a customer-registered federation issuer) and acting without an
        Anthropic-provisioned account or service account.

        - `type: optional "federated_actor"`

          default: federated_actor

        - `provider: Aws or Azure or Gcp or Oidc`

          - `Aws object`

            Asserting party: the AWS account the organization is bound to.

            - `type: optional "aws"`

              default: aws

            - `account_id: string`

            - `signed_principal: string`

              The AWS-signed ARN of the IAM principal that requested the token.

          - `Azure object`

            Asserting party: the Azure subscription the organization is bound to.

            - `type: optional "azure"`

              default: azure

            - `subscription_id: string`

          - `Gcp object`

            Asserting party: the GCP project the organization is bound to.

            - `type: optional "gcp"`

              default: gcp

            - `project_number: string`

          - `Oidc object`

            Asserting party: a customer-registered OIDC federation issuer.

            - `type: optional "oidc"`

              default: oidc

            - `issuer: optional string or null`

              The federation issuer's URL. Null when the presented credential failed verification.

        - `ip_address: optional string or null`

        - `subject: optional string or null`

          The provider's verified identifier for the caller; its form depends on the provider.

        - `user_agent: optional string or null`

      - `AttestedDeviceActor object`

        An attested mobile device authenticated via Apple App Attest.

        - `type: optional "attested_device_actor"`

          default: attested_device_actor

        - `external_client_id: string`

        - `kid_hash: string`

        - `ip_address: optional string or null`

        - `user_agent: optional string or null`

    - `entra_tenant_id: string`

      Directory (tenant) ID of the Microsoft Entra tenant that was linked.

    - `id: optional string`

      Unique identifier for the activity, e.g. "activity_abcd1234".

    - `created_at: optional string`

      When this activity occurred.

      format: date-time

    - `organization_id: optional string or null`

      ID of the organization this activity is associated with.

    - `organization_uuid: optional string or null`

      Organization UUID where the activity occurred. Null when the activity is not tied to an organization (for example, login and logout events or calls to the Compliance API).
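
The `federated_actor` variant above nests a second union in `provider`, and each provider identifies the asserting party with a different field. A minimal sketch of reading that field, assuming `provider.type` is present; the `asserting_party` helper and the sample values are hypothetical.

```python
from typing import Any, Optional

# Provider type -> field that identifies the asserting party (from the schema).
PROVIDER_FIELD = {
    "aws": "account_id",
    "azure": "subscription_id",
    "gcp": "project_number",
    "oidc": "issuer",
}


def asserting_party(actor: dict[str, Any]) -> tuple[str, Optional[str]]:
    """Hypothetical helper: return (provider type, asserting-party identifier)."""
    provider = actor["provider"]
    kind = provider["type"]  # Assumption: the optional tag is present.
    # For "oidc", a null issuer means the credential failed verification.
    return kind, provider.get(PROVIDER_FIELD[kind])


# Made-up sample values, not real API responses.
gcp_actor = {
    "type": "federated_actor",
    "provider": {"type": "gcp", "project_number": "000000000000"},
}
failed_oidc_actor = {
    "type": "federated_actor",
    "provider": {"type": "oidc", "issuer": None},
}
print(asserting_party(gcp_actor))  # ('gcp', '000000000000')
print(asserting_party(failed_oidc_actor))  # ('oidc', None)
```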

  - `OrgEntraTenantUnlinked object`

    A Microsoft Entra tenant was unlinked from the organization.

    - `type: optional "org_entra_tenant_unlinked"`

      default: org_entra_tenant_unlinked

    - `actor: APIActor or UserActor or UnauthenticatedUserActor or 9 more`

      - `APIActor object`

        - `type: optional "api_actor"`

          default: api_actor

        - `api_key_id: string`

        - `ip_address: string`

        - `user_agent: string`

      - `UserActor object`

        - `type: optional "user_actor"`

          default: user_actor

        - `email_address: string`

          format: email

        - `ip_address: string`

        - `user_agent: string`

        - `user_id: string`

      - `UnauthenticatedUserActor object`

        - `type: optional "unauthenticated_user_actor"`

          default: unauthenticated_user_actor

        - `ip_address: string`

        - `user_agent: string`

        - `unauthenticated_email_address: optional string or null`

          format: email

      - `AnthropicActor object`

        - `type: optional "anthropic_actor"`

          default: anthropic_actor

        - `email_address: optional string or null`

          format: email

      - `SystemActor object`

        Automated background processing performed by Anthropic systems, acting
        without a user or customer credential.

        - `type: optional "system_actor"`

          default: system_actor

        - `service: optional string or null`

          Name of the automated process that performed the action, when known.

      - `AgentActor object`

        An agent acting under its own identity rather than a user's.

        - `type: optional "agent_actor"`

          default: agent_actor

        - `agent_id: string`

          The agent's ID, such as "cagt_01HX...".

      - `AdminAPIKeyActor object`

        - `type: optional "admin_api_key_actor"`

          default: admin_api_key_actor

        - `admin_api_key_id: string`

        - `ip_address: string`

        - `user_agent: string`

      - `ServiceAccountActor object`

        - `type: optional "service_account_actor"`

          default: service_account_actor

        - `ip_address: string`

        - `service_account_id: string`

        - `user_agent: string`

      - `ScimDirectorySyncActor object`

        - `type: optional "scim_directory_sync_actor"`

          default: scim_directory_sync_actor

        - `directory_id: string`

        - `workos_event_id: string`

        - `idp_connection_type: optional string or null`

      - `FederatedIdentityActor object`

        A federated external workload authenticated via a verified OIDC token.

        Carries the verified issuer, subject, and audience claims from the
        presented JWT.

        - `type: optional "federated_identity_actor"`

          default: federated_identity_actor

        - `issuer: string`

        - `subject: string`

        - `audience: optional array of string`

        - `ip_address: optional string or null`

        - `user_agent: optional string or null`

      - `FederatedActor object`

        An external identity asserted by a trusted provider (a cloud-provider
        gateway or a customer-registered federation issuer) and acting without an
        Anthropic-provisioned account or service account.

        - `type: optional "federated_actor"`

          default: federated_actor

        - `provider: Aws or Azure or Gcp or Oidc`

          - `Aws object`

            Asserting party: the AWS account the organization is bound to.

            - `type: optional "aws"`

              default: aws

            - `account_id: string`

            - `signed_principal: string`

              The AWS-signed ARN of the IAM principal that requested the token.

          - `Azure object`

            Asserting party: the Azure subscription the organization is bound to.

            - `type: optional "azure"`

              default: azure

            - `subscription_id: string`

          - `Gcp object`

            Asserting party: the GCP project the organization is bound to.

            - `type: optional "gcp"`

              default: gcp

            - `project_number: string`

          - `Oidc object`

            Asserting party: a customer-registered OIDC federation issuer.

            - `type: optional "oidc"`

              default: oidc

            - `issuer: optional string or null`

              The federation issuer's URL. Null when the presented credential failed verification.

        - `ip_address: optional string or null`

        - `subject: optional string or null`

          The provider's verified identifier for the caller; its form depends on the provider.

        - `user_agent: optional string or null`

      - `AttestedDeviceActor object`

        An attested mobile device authenticated via Apple App Attest.

        - `type: optional "attested_device_actor"`

          default: attested_device_actor

        - `external_client_id: string`

        - `kid_hash: string`

        - `ip_address: optional string or null`

        - `user_agent: optional string or null`

    - `entra_tenant_id: string`

      Directory (tenant) ID of the Microsoft Entra tenant that was unlinked.

    - `id: optional string`

      Unique identifier for the activity, e.g. "activity_abcd1234".

    - `created_at: optional string`

      When this activity occurred.

      format: date-time

    - `organization_id: optional string or null`

      ID of the organization this activity is associated with.

    - `organization_uuid: optional string or null`

      Organization UUID where the activity occurred. Null when the activity is not tied to an organization (for example, login and logout events or calls to the Compliance API).
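
`org_entra_tenant_linked` and `org_entra_tenant_unlinked` share the `entra_tenant_id` field, so replaying them in time order suggests which tenants remain linked. A minimal sketch, assuming the input holds the complete link history for a single organization and that activities without `created_at` can be skipped; the `linked_tenants` helper and the sample values are hypothetical.

```python
from datetime import datetime
from typing import Any


def parse_time(value: str) -> datetime:
    # Replace "Z" so fromisoformat also accepts it before Python 3.11.
    return datetime.fromisoformat(value.replace("Z", "+00:00"))


def linked_tenants(activities: list[dict[str, Any]]) -> set[str]:
    """Hypothetical helper: replay link and unlink events, oldest first."""
    # Assumption: events without the optional `created_at` are skipped.
    dated = [a for a in activities if a.get("created_at")]
    linked: set[str] = set()
    for activity in sorted(dated, key=lambda a: parse_time(a["created_at"])):
        if activity.get("type") == "org_entra_tenant_linked":
            linked.add(activity["entra_tenant_id"])
        elif activity.get("type") == "org_entra_tenant_unlinked":
            linked.discard(activity["entra_tenant_id"])
    return linked


# Made-up sample values, deliberately out of order.
events = [
    {"type": "org_entra_tenant_unlinked", "entra_tenant_id": "tenant-a",
     "created_at": "2025-01-03T00:00:00Z"},
    {"type": "org_entra_tenant_linked", "entra_tenant_id": "tenant-a",
     "created_at": "2025-01-01T00:00:00Z"},
    {"type": "org_entra_tenant_linked", "entra_tenant_id": "tenant-b",
     "created_at": "2025-01-02T00:00:00Z"},
]
print(linked_tenants(events))  # {'tenant-b'}
```

Sorting locally means the result does not depend on the order in which the activities were collected.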

  - `OrgExternalKeyCreated object`

    An external key configuration for customer-managed encryption keys (CMEK) was created.

    - `type: optional "org_external_key_created"`

      default: org_external_key_created

    - `actor: APIActor or UserActor or UnauthenticatedUserActor or 9 more`

      - `APIActor object`

        - `type: optional "api_actor"`

          default: api_actor

        - `api_key_id: string`

        - `ip_address: string`

        - `user_agent: string`

      - `UserActor object`

        - `type: optional "user_actor"`

          default: user_actor

        - `email_address: string`

          format: email

        - `ip_address: string`

        - `user_agent: string`

        - `user_id: string`

      - `UnauthenticatedUserActor object`

        - `type: optional "unauthenticated_user_actor"`

          default: unauthenticated_user_actor

        - `ip_address: string`

        - `user_agent: string`

        - `unauthenticated_email_address: optional string or null`

          format: email

      - `AnthropicActor object`

        - `type: optional "anthropic_actor"`

          default: anthropic_actor

        - `email_address: optional string or null`

          format: email

      - `SystemActor object`

        Automated background processing performed by Anthropic systems, acting
        without a user or customer credential.

        - `type: optional "system_actor"`

          default: system_actor

        - `service: optional string or null`

          Name of the automated process that performed the action, when known.

      - `AgentActor object`

        An agent acting under its own identity rather than a user's.

        - `type: optional "agent_actor"`

          default: agent_actor

        - `agent_id: string`

          The agent's ID, such as "cagt_01HX...".

      - `AdminAPIKeyActor object`

        - `type: optional "admin_api_key_actor"`

          default: admin_api_key_actor

        - `admin_api_key_id: string`

        - `ip_address: string`

        - `user_agent: string`

      - `ServiceAccountActor object`

        - `type: optional "service_account_actor"`

          default: service_account_actor

        - `ip_address: string`

        - `service_account_id: string`

        - `user_agent: string`

      - `ScimDirectorySyncActor object`

        - `type: optional "scim_directory_sync_actor"`

          default: scim_directory_sync_actor

        - `directory_id: string`

        - `workos_event_id: string`

        - `idp_connection_type: optional string or null`

      - `FederatedIdentityActor object`

        A federated external workload authenticated via a verified OIDC token.

        Carries the verified issuer, subject, and audience claims from the
        presented JWT.

        - `type: optional "federated_identity_actor"`

          default: federated_identity_actor

        - `issuer: string`

        - `subject: string`

        - `audience: optional array of string`

        - `ip_address: optional string or null`

        - `user_agent: optional string or null`

      - `FederatedActor object`

        An external identity asserted by a trusted provider (a cloud-provider
        gateway or a customer-registered federation issuer) and acting without an
        Anthropic-provisioned account or service account.

        - `type: optional "federated_actor"`

          default: federated_actor

        - `provider: Aws or Azure or Gcp or Oidc`

          - `Aws object`

            Asserting party: the AWS account the organization is bound to.

            - `type: optional "aws"`

              default: aws

            - `account_id: string`

            - `signed_principal: string`

              The AWS-signed ARN of the IAM principal that requested the token.

          - `Azure object`

            Asserting party: the Azure subscription the organization is bound to.

            - `type: optional "azure"`

              default: azure

            - `subscription_id: string`

          - `Gcp object`

            Asserting party: the GCP project the organization is bound to.

            - `type: optional "gcp"`

              default: gcp

            - `project_number: string`

          - `Oidc object`

            Asserting party: a customer-registered OIDC federation issuer.

            - `type: optional "oidc"`

              default: oidc

            - `issuer: optional string or null`

              The federation issuer's URL. Null when the presented credential failed verification.

        - `ip_address: optional string or null`

        - `subject: optional string or null`

          The provider's verified identifier for the caller; its form depends on the provider.

        - `user_agent: optional string or null`

      - `AttestedDeviceActor object`

        An attested mobile device authenticated via Apple App Attest.

        - `type: optional "attested_device_actor"`

          default: attested_device_actor

        - `external_client_id: string`

        - `kid_hash: string`

        - `ip_address: optional string or null`

        - `user_agent: optional string or null`

    - `external_key_id: string`

      Tagged ID of the created external key configuration.

    - `provider: "aws" or "azure" or "gcp" or "unspecified"`

      Key management service (KMS) provider backing the key.

      - `"aws"`

      - `"azure"`

      - `"gcp"`

      - `"unspecified"`

    - `id: optional string`

      Unique identifier for the activity, e.g. "activity_abcd1234".

    - `created_at: optional string`

      When this activity occurred.

      format: date-time

    - `organization_id: optional string or null`

      ID of the organization this activity is associated with.

    - `organization_uuid: optional string or null`

      Organization UUID where the activity occurred. Null when the activity is not tied to an organization (for example, login and logout events or calls to the Compliance API).

    - `user_profile_id: optional string or null`

      Tagged ID of the user profile the key is bound to. Null when the key is not bound to a user profile.
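
One way to use the key creation fields is to group new keys by KMS provider and by whether they are bound to a user profile. This is a minimal sketch, assuming the activities are already parsed into dictionaries and filtered to key creation events. The function `keys_by_provider` and all sample IDs are hypothetical, and keys whose activity has no `user_profile_id` field go in a separate group.

```python
from collections import defaultdict


def keys_by_provider(created_activities):
    """Hypothetical helper: group external key IDs by provider and binding."""
    grouped = defaultdict(lambda: {"bound": [], "unbound": [], "unknown": []})
    for activity in created_activities:
        # user_profile_id is optional; null means the key is not bound.
        if "user_profile_id" not in activity:
            binding = "unknown"
        elif activity["user_profile_id"] is None:
            binding = "unbound"
        else:
            binding = "bound"
        grouped[activity["provider"]][binding].append(activity["external_key_id"])
    return dict(grouped)


# Hypothetical sample activities, reduced to the fields used above.
created = [
    {"external_key_id": "key_a", "provider": "aws", "user_profile_id": None},
    {"external_key_id": "key_b", "provider": "aws", "user_profile_id": "profile_1"},
    {"external_key_id": "key_c", "provider": "gcp"},
]
print(keys_by_provider(created))
```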

  - `OrgExternalKeyDeleted object`

    A CMEK external key config was deleted.

    - `type: optional "org_external_key_deleted"`

      default: org_external_key_deleted

    - `actor: APIActor or UserActor or UnauthenticatedUserActor or 9 more`

      - `APIActor object`

        - `type: optional "api_actor"`

          default: api_actor

        - `api_key_id: string`

        - `ip_address: string`

        - `user_agent: string`

      - `UserActor object`

        - `type: optional "user_actor"`

          default: user_actor

        - `email_address: string`

          format: email

        - `ip_address: string`

        - `user_agent: string`

        - `user_id: string`

      - `UnauthenticatedUserActor object`

        - `type: optional "unauthenticated_user_actor"`

          default: unauthenticated_user_actor

        - `ip_address: string`

        - `user_agent: string`

        - `unauthenticated_email_address: optional string or null`

          format: email

      - `AnthropicActor object`

        - `type: optional "anthropic_actor"`

          default: anthropic_actor

        - `email_address: optional string or null`

          format: email

      - `SystemActor object`

        Automated background processing performed by Anthropic systems, acting
        without a user or customer credential.

        - `type: optional "system_actor"`

          default: system_actor

        - `service: optional string or null`

          Name of the automated process that performed the action, when known.

      - `AgentActor object`

        An agent acting under its own identity rather than a user's.

        - `type: optional "agent_actor"`

          default: agent_actor

        - `agent_id: string`

          The agent's ID, such as "cagt_01HX...".

      - `AdminAPIKeyActor object`

        - `type: optional "admin_api_key_actor"`

          default: admin_api_key_actor

        - `admin_api_key_id: string`

        - `ip_address: string`

        - `user_agent: string`

      - `ServiceAccountActor object`

        - `type: optional "service_account_actor"`

          default: service_account_actor

        - `ip_address: string`

        - `service_account_id: string`

        - `user_agent: string`

      - `ScimDirectorySyncActor object`

        - `type: optional "scim_directory_sync_actor"`

          default: scim_directory_sync_actor

        - `directory_id: string`

        - `workos_event_id: string`

        - `idp_connection_type: optional string or null`

      - `FederatedIdentityActor object`

        A federated external workload authenticated via a verified OIDC token.

        Carries the verified issuer, subject, and audience claims from the
        presented JWT.

        - `type: optional "federated_identity_actor"`

          default: federated_identity_actor

        - `issuer: string`

        - `subject: string`

        - `audience: optional array of string`

        - `ip_address: optional string or null`

        - `user_agent: optional string or null`

      - `FederatedActor object`

        An external identity asserted by a trusted provider — a cloud-provider
        gateway or a customer-registered federation issuer — acting without an
        Anthropic-provisioned account or service account.

        - `type: optional "federated_actor"`

          default: federated_actor

        - `provider: Aws or Azure or Gcp or Oidc`

          - `Aws object`

            Asserting party: the AWS account the organization is bound to.

            - `type: optional "aws"`

              default: aws

            - `account_id: string`

            - `signed_principal: string`

              The AWS-signed ARN of the IAM principal that requested the token.

          - `Azure object`

            Asserting party: the Azure subscription the organization is bound to.

            - `type: optional "azure"`

              default: azure

            - `subscription_id: string`

          - `Gcp object`

            Asserting party: the GCP project the organization is bound to.

            - `type: optional "gcp"`

              default: gcp

            - `project_number: string`

          - `Oidc object`

            Asserting party: a customer-registered OIDC federation issuer.

            - `type: optional "oidc"`

              default: oidc

            - `issuer: optional string or null`

              The federation issuer's URL. Null when the presented credential failed verification.

        - `ip_address: optional string or null`

        - `subject: optional string or null`

          The provider's verified identifier for the caller; its form depends on the provider.

        - `user_agent: optional string or null`

      - `AttestedDeviceActor object`

        An attested mobile device authenticated via Apple App Attest.

        - `type: optional "attested_device_actor"`

          default: attested_device_actor

        - `external_client_id: string`

        - `kid_hash: string`

        - `ip_address: optional string or null`

        - `user_agent: optional string or null`

    - `external_key_id: string`

      Tagged ID of the deleted external key config.

    - `id: optional string`

      Unique identifier for the activity, e.g., `activity_abcd1234`.

    - `created_at: optional string`

      When this activity occurred.

      format: date-time

    - `organization_id: optional string or null`

      ID of the organization this activity is associated with.

    - `organization_uuid: optional string or null`

      Organization UUID where the activity occurred. Null when the activity is not tied to an organization (for example, login and logout events or calls to the Compliance API).
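
The `actor` field is a union of twelve variants distinguished by `type`, and `FederatedActor` nests a second union under `provider`. The sketch below shows one way to turn an actor into a short label, for example to report who deleted a key config. The function `actor_label`, the label format, the choice of identifying field per variant, and the sample values are assumptions for illustration.

```python
# Assumption: the field chosen to identify each actor variant.
ACTOR_ID_FIELD = {
    "api_actor": "api_key_id",
    "user_actor": "email_address",
    "unauthenticated_user_actor": "unauthenticated_email_address",
    "anthropic_actor": "email_address",
    "system_actor": "service",
    "agent_actor": "agent_id",
    "admin_api_key_actor": "admin_api_key_id",
    "service_account_actor": "service_account_id",
    "scim_directory_sync_actor": "directory_id",
    "federated_identity_actor": "subject",
    "federated_actor": "subject",
    "attested_device_actor": "external_client_id",
}

# Assumption: the field chosen to identify each federated asserting party.
PROVIDER_ID_FIELD = {
    "aws": "account_id",
    "azure": "subscription_id",
    "gcp": "project_number",
    "oidc": "issuer",
}


def actor_label(actor):
    """Hypothetical helper: build a short label for any actor variant."""
    kind = actor.get("type") or "unknown"
    # Several identifying fields are nullable, so fall back to "unknown".
    value = actor.get(ACTOR_ID_FIELD.get(kind)) or "unknown"
    if kind == "federated_actor":
        provider = actor["provider"]
        provider_kind = provider.get("type") or "unknown"
        asserter = provider.get(PROVIDER_ID_FIELD.get(provider_kind)) or "unknown"
        return f"{kind}:{value} via {provider_kind}:{asserter}"
    return f"{kind}:{value}"


# Hypothetical actor; a null service yields the fallback value.
print(actor_label({"type": "system_actor", "service": None}))  # system_actor:unknown
```

A lookup table keeps unrecognized actor types from raising an error, which is useful because `type` is optional in the schema.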

  - `OrgExternalKeyUpdated object`

    A CMEK external key config was updated.

    - `type: optional "org_external_key_updated"`

      default: org_external_key_updated

    - `actor: APIActor or UserActor or UnauthenticatedUserActor or 9 more`

      - `APIActor object`

        - `type: optional "api_actor"`

          default: api_actor

        - `api_key_id: string`

        - `ip_address: string`

        - `user_agent: string`

      - `UserActor object`

        - `type: optional "user_actor"`

          default: user_actor

        - `email_address: string`

          format: email

        - `ip_address: string`

        - `user_agent: string`

        - `user_id: string`

      - `UnauthenticatedUserActor object`

        - `type: optional "unauthenticated_user_actor"`

          default: unauthenticated_user_actor

        - `ip_address: string`

        - `user_agent: string`

        - `unauthenticated_email_address: optional string or null`

          format: email

      - `AnthropicActor object`

        - `type: optional "anthropic_actor"`

          default: anthropic_actor

        - `email_address: optional string or null`

          format: email

      - `SystemActor object`

        Automated background processing performed by Anthropic systems, acting
        without a user or customer credential.

        - `type: optional "system_actor"`

          default: system_actor

        - `service: optional string or null`

          Name of the automated process that performed the action, when known.

      - `AgentActor object`

        An agent acting under its own identity rather than a user's.

        - `type: optional "agent_actor"`

          default: agent_actor

        - `agent_id: string`

          The agent's ID, such as "cagt_01HX...".

      - `AdminAPIKeyActor object`

        - `type: optional "admin_api_key_actor"`

          default: admin_api_key_actor

        - `admin_api_key_id: string`

        - `ip_address: string`

        - `user_agent: string`

      - `ServiceAccountActor object`

        - `type: optional "service_account_actor"`

          default: service_account_actor

        - `ip_address: string`

        - `service_account_id: string`

        - `user_agent: string`

      - `ScimDirectorySyncActor object`

        - `type: optional "scim_directory_sync_actor"`

          default: scim_directory_sync_actor

        - `directory_id: string`

        - `workos_event_id: string`

        - `idp_connection_type: optional string or null`

      - `FederatedIdentityActor object`

        A federated external workload authenticated via a verified OIDC token.

        Carries the verified issuer, subject, and audience claims from the
        presented JWT.

        - `type: optional "federated_identity_actor"`

          default: federated_identity_actor

        - `issuer: string`

        - `subject: string`

        - `audience: optional array of string`

        - `ip_address: optional string or null`

        - `user_agent: optional string or null`

      - `FederatedActor object`

        An external identity asserted by a trusted provider — a cloud-provider
        gateway or a customer-registered federation issuer — acting without an
        Anthropic-provisioned account or service account.

        - `type: optional "federated_actor"`

          default: federated_actor

        - `provider: Aws or Azure or Gcp or Oidc`

          - `Aws object`

            Asserting party: the AWS account the organization is bound to.

            - `type: optional "aws"`

              default: aws

            - `account_id: string`

            - `signed_principal: string`

              The AWS-signed ARN of the IAM principal that requested the token.

          - `Azure object`

            Asserting party: the Azure subscription the organization is bound to.

            - `type: optional "azure"`

              default: azure

            - `subscription_id: string`

          - `Gcp object`

            Asserting party: the GCP project the organization is bound to.

            - `type: optional "gcp"`

              default: gcp

            - `project_number: string`

          - `Oidc object`

            Asserting party: a customer-registered OIDC federation issuer.

            - `type: optional "oidc"`

              default: oidc

            - `issuer: optional string or null`

              The federation issuer's URL. Null when the presented credential failed verification.

        - `ip_address: optional string or null`

        - `subject: optional string or null`

          The provider's verified identifier for the caller; its form depends on the provider.

        - `user_agent: optional string or null`

      - `AttestedDeviceActor object`

        An attested mobile device authenticated via Apple App Attest.

        - `type: optional "attested_device_actor"`

          default: attested_device_actor

        - `external_client_id: string`

        - `kid_hash: string`

        - `ip_address: optional string or null`

        - `user_agent: optional string or null`

    - `external_key_id: string`

      Tagged ID of the updated external key config.

    - `id: optional string`

      Unique identifier for the activity, e.g., `activity_abcd1234`.

    - `created_at: optional string`

      When this activity occurred.

      format: date-time

    - `organization_id: optional string or null`

      ID of the organization this activity is associated with.

    - `organization_uuid: optional string or null`

      Organization UUID where the activity occurred. Null when the activity is not tied to an organization (for example, login and logout events or calls to the Compliance API).

    - `updates: optional array of object`

      The field-level changes applied in this update.

      - `type: "display_name" or "geo" or "provider_config" or "unspecified"`

        The external key config field that changed.

        - `"display_name"`

        - `"geo"`

        - `"provider_config"`

        - `"unspecified"`

      - `current_value: string`

        Field value immediately after this change.

      - `previous_value: string`

        Field value immediately before this change.
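
Each entry in `updates` pairs a changed field with its previous and current values, so it can be rendered as a before/after line. This is a minimal sketch, assuming the activity is already parsed into a dictionary; `describe_updates`, the output format, and the sample values are hypothetical.

```python
def describe_updates(activity):
    """Hypothetical helper: one line per field-level change."""
    # `updates` is optional, so treat a missing array as no recorded changes.
    updates = activity.get("updates") or []
    return [
        f"{activity['external_key_id']} {u['type']}: "
        f"{u['previous_value']!r} -> {u['current_value']!r}"
        for u in updates
    ]


# Hypothetical activity with a single display name change.
updated = {
    "type": "org_external_key_updated",
    "external_key_id": "key_a",
    "updates": [
        {"type": "display_name", "previous_value": "old", "current_value": "new"},
    ],
}
for line in describe_updates(updated):
    print(line)  # key_a display_name: 'old' -> 'new'
```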

  - `OrgExternalKeyValidated object`

    A CMEK external key config was validated against the customer's KMS.

    - `type: optional "org_external_key_validated"`

      default: org_external_key_validated

    - `actor: APIActor or UserActor or UnauthenticatedUserActor or 9 more`

      - `APIActor object`

        - `type: optional "api_actor"`

          default: api_actor

        - `api_key_id: string`

        - `ip_address: string`

        - `user_agent: string`

      - `UserActor object`

        - `type: optional "user_actor"`

          default: user_actor

        - `email_address: string`

          format: email

        - `ip_address: string`

        - `user_agent: string`

        - `user_id: string`

      - `UnauthenticatedUserActor object`

        - `type: optional "unauthenticated_user_actor"`

          default: unauthenticated_user_actor

        - `ip_address: string`

        - `user_agent: string`

        - `unauthenticated_email_address: optional string or null`

          format: email

      - `AnthropicActor object`

        - `type: optional "anthropic_actor"`

          default: anthropic_actor

        - `email_address: optional string or null`

          format: email

      - `SystemActor object`

        Automated background processing performed by Anthropic systems, acting
        without a user or customer credential.

        - `type: optional "system_actor"`

          default: system_actor

        - `service: optional string or null`

          Name of the automated process that performed the action, when known.

      - `AgentActor object`

        An agent acting under its own identity rather than a user's.

        - `type: optional "agent_actor"`

          default: agent_actor

        - `agent_id: string`

          The agent's ID, such as "cagt_01HX...".

      - `AdminAPIKeyActor object`

        - `type: optional "admin_api_key_actor"`

          default: admin_api_key_actor

        - `admin_api_key_id: string`

        - `ip_address: string`

        - `user_agent: string`

      - `ServiceAccountActor object`

        - `type: optional "service_account_actor"`

          default: service_account_actor

        - `ip_address: string`

        - `service_account_id: string`

        - `user_agent: string`

      - `ScimDirectorySyncActor object`

        - `type: optional "scim_directory_sync_actor"`

          default: scim_directory_sync_actor

        - `directory_id: string`

        - `workos_event_id: string`

        - `idp_connection_type: optional string or null`

      - `FederatedIdentityActor object`

        A federated external workload authenticated via a verified OIDC token.

        Carries the verified issuer, subject, and audience claims from the
        presented JWT.

        - `type: optional "federated_identity_actor"`

          default: federated_identity_actor

        - `issuer: string`

        - `subject: string`

        - `audience: optional array of string`

        - `ip_address: optional string or null`

        - `user_agent: optional string or null`

      - `FederatedActor object`

        An external identity asserted by a trusted provider — a cloud-provider
        gateway or a customer-registered federation issuer — acting without an
        Anthropic-provisioned account or service account.

        - `type: optional "federated_actor"`

          default: federated_actor

        - `provider: Aws or Azure or Gcp or Oidc`

          - `Aws object`

            Asserting party: the AWS account the organization is bound to.

            - `type: optional "aws"`

              default: aws

            - `account_id: string`

            - `signed_principal: string`

              The AWS-signed ARN of the IAM principal that requested the token.

          - `Azure object`

            Asserting party: the Azure subscription the organization is bound to.

            - `type: optional "azure"`

              default: azure

            - `subscription_id: string`

          - `Gcp object`

            Asserting party: the GCP project the organization is bound to.

            - `type: optional "gcp"`

              default: gcp

            - `project_number: string`

          - `Oidc object`

            Asserting party: a customer-registered OIDC federation issuer.

            - `type: optional "oidc"`

              default: oidc

            - `issuer: optional string or null`

              The federation issuer's URL. Null when the presented credential failed verification.

        - `ip_address: optional string or null`

        - `subject: optional string or null`

          The provider's verified identifier for the caller; its form depends on the provider.

        - `user_agent: optional string or null`

      - `AttestedDeviceActor object`

        An attested mobile device authenticated via Apple App Attest.

        - `type: optional "attested_device_actor"`

          default: attested_device_actor

        - `external_client_id: string`

        - `kid_hash: string`

        - `ip_address: optional string or null`

        - `user_agent: optional string or null`

    - `external_key_id: string`

      Tagged ID of the validated external key config.

    - `validation_result: "failure" or "success" or "unspecified"`

      Outcome of the encrypt/decrypt round trip.

      - `"failure"`

      - `"success"`

      - `"unspecified"`

    - `id: optional string`

      Unique identifier for the activity, e.g., `activity_abcd1234`.

    - `created_at: optional string`

      When this activity occurred.

      format: date-time

    - `organization_id: optional string or null`

      ID of the organization this activity is associated with.

    - `organization_uuid: optional string or null`

      Organization UUID where the activity occurred. Null when the activity is not tied to an organization (for example, login and logout events or calls to the Compliance API).
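
Combining `validation_result` with `created_at` gives a way to find keys whose most recent validation failed. This is a sketch under two assumptions: `created_at` is an RFC 3339 timestamp with a UTC offset or a trailing `Z`, and activities without a timestamp can be skipped. The names `parse_time` and `currently_failing_keys` and the sample data are hypothetical.

```python
from datetime import datetime


def parse_time(value):
    # Assumption: RFC 3339 input. Older Python versions reject a trailing "Z".
    return datetime.fromisoformat(value.replace("Z", "+00:00"))


def currently_failing_keys(activities):
    """Hypothetical helper: keys whose latest validation result is a failure."""
    latest = {}  # external_key_id -> (timestamp, validation_result)
    for activity in activities:
        if activity.get("type") != "org_external_key_validated":
            continue
        if not activity.get("created_at"):
            continue  # Assumption: undated activities are ignored.
        when = parse_time(activity["created_at"])
        key_id = activity["external_key_id"]
        if key_id not in latest or when > latest[key_id][0]:
            latest[key_id] = (when, activity["validation_result"])
    return sorted(k for k, (_, result) in latest.items() if result == "failure")


# Hypothetical data: key_a recovered after a failure, key_b did not.
validations = [
    {"type": "org_external_key_validated", "external_key_id": key,
     "validation_result": result, "created_at": when}
    for key, result, when in [
        ("key_a", "success", "2025-01-02T00:00:00Z"),
        ("key_a", "failure", "2025-01-01T00:00:00Z"),
        ("key_b", "failure", "2025-01-03T00:00:00Z"),
    ]
]
print(currently_failing_keys(validations))  # ['key_b']
```

Comparing timestamps rather than relying on list position avoids depending on the order in which the feed returns activities.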

  - `OrgExternalStorageActivated object`

    An organization activated its External Storage after the storage passed verification.

    - `type: optional "org_external_storage_activated"`

      default: org_external_storage_activated

    - `actor: APIActor or UserActor or UnauthenticatedUserActor or 9 more`

      - `APIActor object`

        - `type: optional "api_actor"`

          default: api_actor

        - `api_key_id: string`

        - `ip_address: string`

        - `user_agent: string`

      - `UserActor object`

        - `type: optional "user_actor"`

          default: user_actor

        - `email_address: string`

          format: email

        - `ip_address: string`

        - `user_agent: string`

        - `user_id: string`

      - `UnauthenticatedUserActor object`

        - `type: optional "unauthenticated_user_actor"`

          default: unauthenticated_user_actor

        - `ip_address: string`

        - `user_agent: string`

        - `unauthenticated_email_address: optional string or null`

          format: email

      - `AnthropicActor object`

        - `type: optional "anthropic_actor"`

          default: anthropic_actor

        - `email_address: optional string or null`

          format: email

      - `SystemActor object`

        Automated background processing performed by Anthropic systems, acting
        without a user or customer credential.

        - `type: optional "system_actor"`

          default: system_actor

        - `service: optional string or null`

          Name of the automated process that performed the action, when known.

      - `AgentActor object`

        An agent acting under its own identity rather than a user's.

        - `type: optional "agent_actor"`

          default: agent_actor

        - `agent_id: string`

          The agent's ID, such as "cagt_01HX...".

      - `AdminAPIKeyActor object`

        - `type: optional "admin_api_key_actor"`

          default: admin_api_key_actor

        - `admin_api_key_id: string`

        - `ip_address: string`

        - `user_agent: string`

      - `ServiceAccountActor object`

        - `type: optional "service_account_actor"`

          default: service_account_actor

        - `ip_address: string`

        - `service_account_id: string`

        - `user_agent: string`

      - `ScimDirectorySyncActor object`

        - `type: optional "scim_directory_sync_actor"`

          default: scim_directory_sync_actor

        - `directory_id: string`

        - `workos_event_id: string`

        - `idp_connection_type: optional string or null`

      - `FederatedIdentityActor object`

        A federated external workload authenticated via a verified OIDC token.

        Carries the verified issuer, subject, and audience claims from the
        presented JWT.

        - `type: optional "federated_identity_actor"`

          default: federated_identity_actor

        - `issuer: string`

        - `subject: string`

        - `audience: optional array of string`

        - `ip_address: optional string or null`

        - `user_agent: optional string or null`

      - `FederatedActor object`

        An external identity asserted by a trusted provider — a cloud-provider
        gateway or a customer-registered federation issuer — acting without an
        Anthropic-provisioned account or service account.

        - `type: optional "federated_actor"`

          default: federated_actor

        - `provider: Aws or Azure or Gcp or Oidc`

          - `Aws object`

            Asserting party: the AWS account the organization is bound to.

            - `type: optional "aws"`

              default: aws

            - `account_id: string`

            - `signed_principal: string`

              The AWS-signed ARN of the IAM principal that requested the token.

          - `Azure object`

            Asserting party: the Azure subscription the organization is bound to.

            - `type: optional "azure"`

              default: azure

            - `subscription_id: string`

          - `Gcp object`

            Asserting party: the GCP project the organization is bound to.

            - `type: optional "gcp"`

              default: gcp

            - `project_number: string`

          - `Oidc object`

            Asserting party: a customer-registered OIDC federation issuer.

            - `type: optional "oidc"`

              default: oidc

            - `issuer: optional string or null`

              The federation issuer's URL. Null when the presented credential failed verification.

        - `ip_address: optional string or null`

        - `subject: optional string or null`

          The provider's verified identifier for the caller; its form depends on the provider.

        - `user_agent: optional string or null`

      - `AttestedDeviceActor object`

        An attested mobile device authenticated via Apple App Attest.

        - `type: optional "attested_device_actor"`

          default: attested_device_actor

        - `external_client_id: string`

        - `kid_hash: string`

        - `ip_address: optional string or null`

        - `user_agent: optional string or null`

    - `external_storage_id: string`

      Tagged ID of the activated External Storage.

    - `id: optional string`

      Unique identifier for the activity, e.g., `activity_abcd1234`.

    - `created_at: optional string`

      When this activity occurred.

      format: date-time

    - `organization_id: optional string or null`

      ID of the organization this activity is associated with.

    - `organization_uuid: optional string or null`

      Organization UUID where the activity occurred. Null when the activity is not tied to an organization (for example, login and logout events or calls to the Compliance API).
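
Because `org_external_storage_created` and `org_external_storage_activated` both carry `external_storage_id`, they can be matched to find storage that was registered but has no activation recorded. This is a minimal sketch, assuming the input covers the full history of both activity types and ignoring deletions; `awaiting_activation` and the sample IDs are hypothetical.

```python
def awaiting_activation(activities):
    """Hypothetical helper: storage IDs created but with no activation seen."""
    created, activated = set(), set()
    for activity in activities:
        kind = activity.get("type")
        if kind == "org_external_storage_created":
            created.add(activity["external_storage_id"])
        elif kind == "org_external_storage_activated":
            activated.add(activity["external_storage_id"])
    # Assumption: the input is complete; deleted storage is not filtered out.
    return sorted(created - activated)


# Hypothetical data: only storage_1 was activated.
storage_events = [
    {"type": "org_external_storage_created", "external_storage_id": "storage_1"},
    {"type": "org_external_storage_created", "external_storage_id": "storage_2"},
    {"type": "org_external_storage_activated", "external_storage_id": "storage_1"},
]
print(awaiting_activation(storage_events))  # ['storage_2']
```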

  - `OrgExternalStorageCreated object`

    An organization registered a storage bucket it owns as External Storage.

    - `type: optional "org_external_storage_created"`

      default: org_external_storage_created

    - `actor: APIActor or UserActor or UnauthenticatedUserActor or 9 more`

      - `APIActor object`

        - `type: optional "api_actor"`

          default: api_actor

        - `api_key_id: string`

        - `ip_address: string`

        - `user_agent: string`

      - `UserActor object`

        - `type: optional "user_actor"`

          default: user_actor

        - `email_address: string`

          format: email

        - `ip_address: string`

        - `user_agent: string`

        - `user_id: string`

      - `UnauthenticatedUserActor object`

        - `type: optional "unauthenticated_user_actor"`

          default: unauthenticated_user_actor

        - `ip_address: string`

        - `user_agent: string`

        - `unauthenticated_email_address: optional string or null`

          format: email

      - `AnthropicActor object`

        - `type: optional "anthropic_actor"`

          default: anthropic_actor

        - `email_address: optional string or null`

          format: email

      - `SystemActor object`

        Automated background processing performed by Anthropic systems, acting
        without a user or customer credential.

        - `type: optional "system_actor"`

          default: system_actor

        - `service: optional string or null`

          Name of the automated process that performed the action, when known.

      - `AgentActor object`

        An agent acting under its own identity rather than a user's.

        - `type: optional "agent_actor"`

          default: agent_actor

        - `agent_id: string`

          The agent's ID, such as "cagt_01HX...".

      - `AdminAPIKeyActor object`

        - `type: optional "admin_api_key_actor"`

          default: admin_api_key_actor

        - `admin_api_key_id: string`

        - `ip_address: string`

        - `user_agent: string`

      - `ServiceAccountActor object`

        - `type: optional "service_account_actor"`

          default: service_account_actor

        - `ip_address: string`

        - `service_account_id: string`

        - `user_agent: string`

      - `ScimDirectorySyncActor object`

        - `type: optional "scim_directory_sync_actor"`

          default: scim_directory_sync_actor

        - `directory_id: string`

        - `workos_event_id: string`

        - `idp_connection_type: optional string or null`

      - `FederatedIdentityActor object`

        A federated external workload authenticated via a verified OIDC token.

        Carries the verified issuer, subject, and audience claims from the
        presented JWT.

        - `type: optional "federated_identity_actor"`

          default: federated_identity_actor

        - `issuer: string`

        - `subject: string`

        - `audience: optional array of string`

        - `ip_address: optional string or null`

        - `user_agent: optional string or null`

      - `FederatedActor object`

        An external identity asserted by a trusted provider — a cloud-provider
        gateway or a customer-registered federation issuer — acting without an
        Anthropic-provisioned account or service account.

        - `type: optional "federated_actor"`

          default: federated_actor

        - `provider: Aws or Azure or Gcp or Oidc`

          - `Aws object`

            Asserting party: the AWS account the organization is bound to.

            - `type: optional "aws"`

              default: aws

            - `account_id: string`

            - `signed_principal: string`

              The AWS-signed ARN of the IAM principal that requested the token.

          - `Azure object`

            Asserting party: the Azure subscription the organization is bound to.

            - `type: optional "azure"`

              default: azure

            - `subscription_id: string`

          - `Gcp object`

            Asserting party: the GCP project the organization is bound to.

            - `type: optional "gcp"`

              default: gcp

            - `project_number: string`

          - `Oidc object`

            Asserting party: a customer-registered OIDC federation issuer.

            - `type: optional "oidc"`

              default: oidc

            - `issuer: optional string or null`

              The federation issuer's URL. Null when the presented credential failed verification.

        - `ip_address: optional string or null`

        - `subject: optional string or null`

          The provider's verified identifier for the caller; its form depends on the provider.

        - `user_agent: optional string or null`

      - `AttestedDeviceActor object`

        An attested mobile device authenticated via Apple App Attest.

        - `type: optional "attested_device_actor"`

          default: attested_device_actor

        - `external_client_id: string`

        - `kid_hash: string`

        - `ip_address: optional string or null`

        - `user_agent: optional string or null`

    - `external_storage_id: string`

      Tagged ID of the created External Storage.

    - `provider_config: Aws or Gcp`

      The bucket's cloud provider and provider-specific settings.

      - `Aws object`

        An Amazon S3 bucket registered as External Storage.

        - `type: optional "aws"`

          default: aws

        - `account_id: string`

          ID of the AWS account that owns the bucket.

        - `bucket_name: string`

          Name of the storage bucket.

        - `region: string`

          AWS region of the bucket.

      - `Gcp object`

        A Google Cloud Storage bucket registered as External Storage.

        - `type: optional "gcp"`

          default: gcp

        - `bucket_name: string`

          Name of the storage bucket.

        - `project_number: string`

          Number of the Google Cloud project that holds the bucket.

        - `region: string`

          Google Cloud region of the bucket.

    - `id: optional string`

      Unique identifier for the activity, e.g., `activity_abcd1234`.

    - `created_at: optional string`

      When this activity occurred.

      format: date-time

    - `display_name: optional string or null`

      Display name of the External Storage. Absent when no display name was set.

    - `organization_id: optional string or null`

      ID of the organization this activity is associated with.

    - `organization_uuid: optional string or null`

      Organization UUID where the activity occurred. Null when the activity is not tied to an organization (for example, login and logout events or calls to the Compliance API).

    - `user_profile_id: optional string or null`

      Tagged ID of the user profile the External Storage is bound to. Absent when it is not bound to a user profile.
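
The two `provider_config` variants share `bucket_name` and `region` but identify the owner differently: `account_id` for AWS and `project_number` for Google Cloud. The sketch below normalizes both into one record. The function `bucket_summary`, the output keys, and the sample values are hypothetical, and inferring the variant from its fields when `type` is missing is an assumption.

```python
def bucket_summary(provider_config):
    """Hypothetical helper: normalize an Aws or Gcp provider_config."""
    kind = provider_config.get("type")
    if kind is None:
        # Assumption: `type` is optional, so infer it from the owner field.
        kind = "aws" if "account_id" in provider_config else "gcp"
    if kind == "aws":
        scheme, owner = "s3", provider_config["account_id"]
    elif kind == "gcp":
        scheme, owner = "gs", provider_config["project_number"]
    else:
        raise ValueError(f"unrecognized provider type: {kind}")
    return {
        "uri": f"{scheme}://{provider_config['bucket_name']}",
        "region": provider_config["region"],
        "owner": owner,
    }


# Hypothetical Google Cloud Storage bucket.
config = {
    "type": "gcp",
    "bucket_name": "example-bucket",
    "project_number": "123456789012",
    "region": "us-central1",
}
print(bucket_summary(config)["uri"])  # gs://example-bucket
```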

  - `OrgExternalStorageDeleted object`

    An organization deleted its External Storage.

    - `type: optional "org_external_storage_deleted"`

      default: org_external_storage_deleted

    - `actor: APIActor or UserActor or UnauthenticatedUserActor or 9 more`

      - `APIActor object`

        - `type: optional "api_actor"`

          default: api_actor

        - `api_key_id: string`

        - `ip_address: string`

        - `user_agent: string`

      - `UserActor object`

        - `type: optional "user_actor"`

          default: user_actor

        - `email_address: string`

          format: email

        - `ip_address: string`

        - `user_agent: string`

        - `user_id: string`

      - `UnauthenticatedUserActor object`

        - `type: optional "unauthenticated_user_actor"`

          default: unauthenticated_user_actor

        - `ip_address: string`

        - `user_agent: string`

        - `unauthenticated_email_address: optional string or null`

          format: email

      - `AnthropicActor object`

        - `type: optional "anthropic_actor"`

          default: anthropic_actor

        - `email_address: optional string or null`

          format: email

      - `SystemActor object`

        Automated background processing performed by Anthropic systems, acting
        without a user or customer credential.

        - `type: optional "system_actor"`

          default: system_actor

        - `service: optional string or null`

          Name of the automated process that performed the action, when known.

      - `AgentActor object`

        An agent acting under its own identity rather than a user's.

        - `type: optional "agent_actor"`

          default: agent_actor

        - `agent_id: string`

          The agent's ID, such as "cagt_01HX...".

      - `AdminAPIKeyActor object`

        - `type: optional "admin_api_key_actor"`

          default: admin_api_key_actor

        - `admin_api_key_id: string`

        - `ip_address: string`

        - `user_agent: string`

      - `ServiceAccountActor object`

        - `type: optional "service_account_actor"`

          default: service_account_actor

        - `ip_address: string`

        - `service_account_id: string`

        - `user_agent: string`

      - `ScimDirectorySyncActor object`

        - `type: optional "scim_directory_sync_actor"`

          default: scim_directory_sync_actor

        - `directory_id: string`

        - `workos_event_id: string`

        - `idp_connection_type: optional string or null`

      - `FederatedIdentityActor object`

        A federated external workload authenticated via a verified OIDC token.

        Carries the verified issuer, subject, and audience claims from the
        presented JWT.

        - `type: optional "federated_identity_actor"`

          default: federated_identity_actor

        - `issuer: string`

        - `subject: string`

        - `audience: optional array of string`

        - `ip_address: optional string or null`

        - `user_agent: optional string or null`

      - `FederatedActor object`

        An external identity asserted by a trusted provider — a cloud-provider
        gateway or a customer-registered federation issuer — acting without an
        Anthropic-provisioned account or service account.

        - `type: optional "federated_actor"`

          default: federated_actor

        - `provider: Aws or Azure or Gcp or Oidc`

          - `Aws object`

            Asserting party: the AWS account the organization is bound to.

            - `type: optional "aws"`

              default: aws

            - `account_id: string`

            - `signed_principal: string`

              The AWS-signed ARN of the IAM principal that requested the token.

          - `Azure object`

            Asserting party: the Azure subscription the organization is bound to.

            - `type: optional "azure"`

              default: azure

            - `subscription_id: string`

          - `Gcp object`

            Asserting party: the GCP project the organization is bound to.

            - `type: optional "gcp"`

              default: gcp

            - `project_number: string`

          - `Oidc object`

            Asserting party: a customer-registered OIDC federation issuer.

            - `type: optional "oidc"`

              default: oidc

            - `issuer: optional string or null`

              The federation issuer's URL. Null when the presented credential failed verification.

        - `ip_address: optional string or null`

        - `subject: optional string or null`

          The provider's verified identifier for the caller; its form depends on the provider.

        - `user_agent: optional string or null`

      - `AttestedDeviceActor object`

        An attested mobile device authenticated via Apple App Attest.

        - `type: optional "attested_device_actor"`

          default: attested_device_actor

        - `external_client_id: string`

        - `kid_hash: string`

        - `ip_address: optional string or null`

        - `user_agent: optional string or null`

    - `external_storage_id: string`

      Tagged ID of the deleted External Storage.

    - `id: optional string`

      Unique identifier for the activity, e.g. "activity_abcd1234".

    - `created_at: optional string`

      When this activity occurred.

      format: date-time

    - `organization_id: optional string or null`

      ID of the organization this activity is associated with.

    - `organization_uuid: optional string or null`

      Organization UUID where the activity occurred. Null when the activity is not tied to an organization (for example, login and logout events or calls to the Compliance API).
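
The `actor` field is a union of twelve shapes distinguished by `type`, and `FederatedActor` nests a second union in `provider`. The sketch below shows one way to dispatch on both. It assumes a JSON-decoded `dict`; the helper name `describe_actor`, the output format, and the choice of which field best identifies each actor are illustrative assumptions, not part of the API.

```python
from typing import Any

# Assumption: the field picked here is the most useful identifier per actor type.
ACTOR_ID_FIELD = {
    "api_actor": "api_key_id",
    "user_actor": "user_id",
    "unauthenticated_user_actor": "unauthenticated_email_address",
    "anthropic_actor": "email_address",
    "system_actor": "service",
    "agent_actor": "agent_id",
    "admin_api_key_actor": "admin_api_key_id",
    "service_account_actor": "service_account_id",
    "scim_directory_sync_actor": "directory_id",
    "federated_identity_actor": "subject",
    "attested_device_actor": "external_client_id",
}

# Field naming the asserting party for each federated provider type.
PROVIDER_ID_FIELD = {
    "aws": "account_id",
    "azure": "subscription_id",
    "gcp": "project_number",
    "oidc": "issuer",
}


def describe_actor(actor: dict[str, Any]) -> str:
    """Hypothetical helper: summarize an actor as a short string."""
    # `type` is optional in the schema, so fall back when it is missing.
    kind = actor.get("type", "unknown")

    if kind == "federated_actor":
        provider = actor["provider"]
        provider_type = provider.get("type", "unknown")
        field = PROVIDER_ID_FIELD.get(provider_type)
        # An OIDC issuer is null when the credential failed verification.
        party = provider.get(field) if field else None
        return f"{kind}:{provider_type}:{party or '-'}"

    field = ACTOR_ID_FIELD.get(kind)
    value = actor.get(field) if field else None
    return f"{kind}:{value or '-'}"
```

Returning a placeholder for an unrecognized `type` instead of raising keeps a consumer running if it meets an actor shape it does not know.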

  - `OrgExternalStorageDraining object`

    An External Storage began draining because the workspace update or archive that detached it left no workspace using it. Once the detach takes effect, no new data is written to the storage's bucket; data already in the bucket is kept until it expires.

    - `type: optional "org_external_storage_draining"`

      default: org_external_storage_draining

    - `actor: APIActor or UserActor or UnauthenticatedUserActor or 9 more`

      - `APIActor object`

        - `type: optional "api_actor"`

          default: api_actor

        - `api_key_id: string`

        - `ip_address: string`

        - `user_agent: string`

      - `UserActor object`

        - `type: optional "user_actor"`

          default: user_actor

        - `email_address: string`

          format: email

        - `ip_address: string`

        - `user_agent: string`

        - `user_id: string`

      - `UnauthenticatedUserActor object`

        - `type: optional "unauthenticated_user_actor"`

          default: unauthenticated_user_actor

        - `ip_address: string`

        - `user_agent: string`

        - `unauthenticated_email_address: optional string or null`

          format: email

      - `AnthropicActor object`

        - `type: optional "anthropic_actor"`

          default: anthropic_actor

        - `email_address: optional string or null`

          format: email

      - `SystemActor object`

        Automated background processing performed by Anthropic systems, acting
        without a user or customer credential.

        - `type: optional "system_actor"`

          default: system_actor

        - `service: optional string or null`

          Name of the automated process that performed the action, when known.

      - `AgentActor object`

        An agent acting under its own identity rather than a user's.

        - `type: optional "agent_actor"`

          default: agent_actor

        - `agent_id: string`

          The agent's ID, such as "cagt_01HX...".

      - `AdminAPIKeyActor object`

        - `type: optional "admin_api_key_actor"`

          default: admin_api_key_actor

        - `admin_api_key_id: string`

        - `ip_address: string`

        - `user_agent: string`

      - `ServiceAccountActor object`

        - `type: optional "service_account_actor"`

          default: service_account_actor

        - `ip_address: string`

        - `service_account_id: string`

        - `user_agent: string`

      - `ScimDirectorySyncActor object`

        - `type: optional "scim_directory_sync_actor"`

          default: scim_directory_sync_actor

        - `directory_id: string`

        - `workos_event_id: string`

        - `idp_connection_type: optional string or null`

      - `FederatedIdentityActor object`

        A federated external workload authenticated via a verified OIDC token.

        Carries the verified issuer, subject, and audience claims from the
        presented JWT.

        - `type: optional "federated_identity_actor"`

          default: federated_identity_actor

        - `issuer: string`

        - `subject: string`

        - `audience: optional array of string`

        - `ip_address: optional string or null`

        - `user_agent: optional string or null`

      - `FederatedActor object`

        An external identity asserted by a trusted provider — a cloud-provider
        gateway or a customer-registered federation issuer — acting without an
        Anthropic-provisioned account or service account.

        - `type: optional "federated_actor"`

          default: federated_actor

        - `provider: Aws or Azure or Gcp or Oidc`

          - `Aws object`

            Asserting party: the AWS account the organization is bound to.

            - `type: optional "aws"`

              default: aws

            - `account_id: string`

            - `signed_principal: string`

              The AWS-signed ARN of the IAM principal that requested the token.

          - `Azure object`

            Asserting party: the Azure subscription the organization is bound to.

            - `type: optional "azure"`

              default: azure

            - `subscription_id: string`

          - `Gcp object`

            Asserting party: the GCP project the organization is bound to.

            - `type: optional "gcp"`

              default: gcp

            - `project_number: string`

          - `Oidc object`

            Asserting party: a customer-registered OIDC federation issuer.

            - `type: optional "oidc"`

              default: oidc

            - `issuer: optional string or null`

              The federation issuer's URL. Null when the presented credential failed verification.

        - `ip_address: optional string or null`

        - `subject: optional string or null`

          The provider's verified identifier for the caller; its form depends on the provider.

        - `user_agent: optional string or null`

      - `AttestedDeviceActor object`

        An attested mobile device authenticated via Apple App Attest.

        - `type: optional "attested_device_actor"`

          default: attested_device_actor

        - `external_client_id: string`

        - `kid_hash: string`

        - `ip_address: optional string or null`

        - `user_agent: optional string or null`

    - `external_storage_id: string`

      Tagged ID of the draining External Storage.

    - `id: optional string`

      Unique identifier for the activity, e.g. "activity_abcd1234".

    - `created_at: optional string`

      When this activity occurred.

      format: date-time

    - `organization_id: optional string or null`

      ID of the organization this activity is associated with.

    - `organization_uuid: optional string or null`

      Organization UUID where the activity occurred. Null when the activity is not tied to an organization (for example, login and logout events or calls to the Compliance API).
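
Draining and deleted activities both carry `external_storage_id`, so they can be folded into a last-seen state per storage. A minimal sketch, assuming `created_at` is an ISO 8601 timestamp with an offset or a trailing `Z`, and considering only these two activity types; the helper names and state labels are hypothetical:

```python
from datetime import datetime
from typing import Any

# Hypothetical labels; only these two activity types are considered.
STATE_BY_TYPE = {
    "org_external_storage_draining": "draining",
    "org_external_storage_deleted": "deleted",
}


def parse_time(value: str) -> datetime:
    # Assumption: ISO 8601 input; rewrite "Z" so older Python versions accept it.
    return datetime.fromisoformat(value.replace("Z", "+00:00"))


def last_seen_state(activities: list[dict[str, Any]]) -> dict[str, str]:
    """Map each external_storage_id to the state from its newest activity."""
    # `created_at` is optional; activities without it cannot be ordered.
    relevant = [
        a for a in activities
        if a.get("type") in STATE_BY_TYPE and a.get("created_at")
    ]
    states: dict[str, str] = {}
    # Oldest first, so newer activities overwrite older ones.
    for activity in sorted(relevant, key=lambda a: parse_time(a["created_at"])):
        states[activity["external_storage_id"]] = STATE_BY_TYPE[activity["type"]]
    return states
```

Sorting locally avoids depending on the order in which pages were fetched.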

  - `OrgExternalStorageUpdated object`

    An organization updated its External Storage.

    - `type: optional "org_external_storage_updated"`

      default: org_external_storage_updated

    - `actor: APIActor or UserActor or UnauthenticatedUserActor or 9 more`

      - `APIActor object`

        - `type: optional "api_actor"`

          default: api_actor

        - `api_key_id: string`

        - `ip_address: string`

        - `user_agent: string`

      - `UserActor object`

        - `type: optional "user_actor"`

          default: user_actor

        - `email_address: string`

          format: email

        - `ip_address: string`

        - `user_agent: string`

        - `user_id: string`

      - `UnauthenticatedUserActor object`

        - `type: optional "unauthenticated_user_actor"`

          default: unauthenticated_user_actor

        - `ip_address: string`

        - `user_agent: string`

        - `unauthenticated_email_address: optional string or null`

          format: email

      - `AnthropicActor object`

        - `type: optional "anthropic_actor"`

          default: anthropic_actor

        - `email_address: optional string or null`

          format: email

      - `SystemActor object`

        Automated background processing performed by Anthropic systems, acting
        without a user or customer credential.

        - `type: optional "system_actor"`

          default: system_actor

        - `service: optional string or null`

          Name of the automated process that performed the action, when known.

      - `AgentActor object`

        An agent acting under its own identity rather than a user's.

        - `type: optional "agent_actor"`

          default: agent_actor

        - `agent_id: string`

          The agent's ID, such as "cagt_01HX...".

      - `AdminAPIKeyActor object`

        - `type: optional "admin_api_key_actor"`

          default: admin_api_key_actor

        - `admin_api_key_id: string`

        - `ip_address: string`

        - `user_agent: string`

      - `ServiceAccountActor object`

        - `type: optional "service_account_actor"`

          default: service_account_actor

        - `ip_address: string`

        - `service_account_id: string`

        - `user_agent: string`

      - `ScimDirectorySyncActor object`

        - `type: optional "scim_directory_sync_actor"`

          default: scim_directory_sync_actor

        - `directory_id: string`

        - `workos_event_id: string`

        - `idp_connection_type: optional string or null`

      - `FederatedIdentityActor object`

        A federated external workload authenticated via a verified OIDC token.

        Carries the verified issuer, subject, and audience claims from the
        presented JWT.

        - `type: optional "federated_identity_actor"`

          default: federated_identity_actor

        - `issuer: string`

        - `subject: string`

        - `audience: optional array of string`

        - `ip_address: optional string or null`

        - `user_agent: optional string or null`

      - `FederatedActor object`

        An external identity asserted by a trusted provider — a cloud-provider
        gateway or a customer-registered federation issuer — acting without an
        Anthropic-provisioned account or service account.

        - `type: optional "federated_actor"`

          default: federated_actor

        - `provider: Aws or Azure or Gcp or Oidc`

          - `Aws object`

            Asserting party: the AWS account the organization is bound to.

            - `type: optional "aws"`

              default: aws

            - `account_id: string`

            - `signed_principal: string`

              The AWS-signed ARN of the IAM principal that requested the token.

          - `Azure object`

            Asserting party: the Azure subscription the organization is bound to.

            - `type: optional "azure"`

              default: azure

            - `subscription_id: string`

          - `Gcp object`

            Asserting party: the GCP project the organization is bound to.

            - `type: optional "gcp"`

              default: gcp

            - `project_number: string`

          - `Oidc object`

            Asserting party: a customer-registered OIDC federation issuer.

            - `type: optional "oidc"`

              default: oidc

            - `issuer: optional string or null`

              The federation issuer's URL. Null when the presented credential failed verification.

        - `ip_address: optional string or null`

        - `subject: optional string or null`

          The provider's verified identifier for the caller; its form depends on the provider.

        - `user_agent: optional string or null`

      - `AttestedDeviceActor object`

        An attested mobile device authenticated via Apple App Attest.

        - `type: optional "attested_device_actor"`

          default: attested_device_actor

        - `external_client_id: string`

        - `kid_hash: string`

        - `ip_address: optional string or null`

        - `user_agent: optional string or null`

    - `external_storage_id: string`

      Tagged ID of the updated External Storage.

    - `id: optional string`

      Unique identifier for the activity, e.g. "activity_abcd1234".

    - `created_at: optional string`

      When this activity occurred.

      format: date-time

    - `organization_id: optional string or null`

      ID of the organization this activity is associated with.

    - `organization_uuid: optional string or null`

      Organization UUID where the activity occurred. Null when the activity is not tied to an organization (for example, login and logout events or calls to the Compliance API).

    - `updates: optional array of object`

      The fields this update set, including any that were set to the value they already had.

      - `type: "display_name" or "unspecified"`

        The External Storage field that the update set.

        - `"display_name"`

        - `"unspecified"`

      - `current_value: optional string or null`

        Field value after the update; absent when the field has no value.

      - `previous_value: optional string or null`

        Field value before the update; absent when the field had no value.
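
Because `updates` also lists fields that were set to their existing value, a consumer that wants only real changes has to compare the two values itself. A minimal sketch, assuming a missing value and a null value both mean "no value"; the helper name `effective_changes` is hypothetical:

```python
from typing import Any, Optional


def effective_changes(
    activity: dict[str, Any],
) -> list[tuple[str, Optional[str], Optional[str]]]:
    """Hypothetical helper: return (field, previous, current) for real changes."""
    changes = []
    # `updates` is optional, so treat a missing array as empty.
    for update in activity.get("updates") or []:
        # Assumption: missing and null both mean the field has no value.
        previous = update.get("previous_value")
        current = update.get("current_value")
        if previous != current:
            changes.append((update["type"], previous, current))
    return changes
```

An update that clears `display_name` appears as a change to `None`, while an update that repeats the same name is dropped.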

  - `OrgHipaaArtifactsTermsAccepted object`

    An owner of the organization accepted the terms for using artifacts with the HIPAA configuration enabled.

    - `type: optional "org_hipaa_artifacts_terms_accepted"`

      default: org_hipaa_artifacts_terms_accepted

    - `actor: APIActor or UserActor or UnauthenticatedUserActor or 9 more`

      - `APIActor object`

        - `type: optional "api_actor"`

          default: api_actor

        - `api_key_id: string`

        - `ip_address: string`

        - `user_agent: string`

      - `UserActor object`

        - `type: optional "user_actor"`

          default: user_actor

        - `email_address: string`

          format: email

        - `ip_address: string`

        - `user_agent: string`

        - `user_id: string`

      - `UnauthenticatedUserActor object`

        - `type: optional "unauthenticated_user_actor"`

          default: unauthenticated_user_actor

        - `ip_address: string`

        - `user_agent: string`

        - `unauthenticated_email_address: optional string or null`

          format: email

      - `AnthropicActor object`

        - `type: optional "anthropic_actor"`

          default: anthropic_actor

        - `email_address: optional string or null`

          format: email

      - `SystemActor object`

        Automated background processing performed by Anthropic systems, acting
        without a user or customer credential.

        - `type: optional "system_actor"`

          default: system_actor

        - `service: optional string or null`

          Name of the automated process that performed the action, when known.

      - `AgentActor object`

        An agent acting under its own identity rather than a user's.

        - `type: optional "agent_actor"`

          default: agent_actor

        - `agent_id: string`

          The agent's ID, such as "cagt_01HX...".

      - `AdminAPIKeyActor object`

        - `type: optional "admin_api_key_actor"`

          default: admin_api_key_actor

        - `admin_api_key_id: string`

        - `ip_address: string`

        - `user_agent: string`

      - `ServiceAccountActor object`

        - `type: optional "service_account_actor"`

          default: service_account_actor

        - `ip_address: string`

        - `service_account_id: string`

        - `user_agent: string`

      - `ScimDirectorySyncActor object`

        - `type: optional "scim_directory_sync_actor"`

          default: scim_directory_sync_actor

        - `directory_id: string`

        - `workos_event_id: string`

        - `idp_connection_type: optional string or null`

      - `FederatedIdentityActor object`

        A federated external workload authenticated via a verified OIDC token.

        Carries the verified issuer, subject, and audience claims from the
        presented JWT.

        - `type: optional "federated_identity_actor"`

          default: federated_identity_actor

        - `issuer: string`

        - `subject: string`

        - `audience: optional array of string`

        - `ip_address: optional string or null`

        - `user_agent: optional string or null`

      - `FederatedActor object`

        An external identity asserted by a trusted provider — a cloud-provider
        gateway or a customer-registered federation issuer — acting without an
        Anthropic-provisioned account or service account.

        - `type: optional "federated_actor"`

          default: federated_actor

        - `provider: Aws or Azure or Gcp or Oidc`

          - `Aws object`

            Asserting party: the AWS account the organization is bound to.

            - `type: optional "aws"`

              default: aws

            - `account_id: string`

            - `signed_principal: string`

              The AWS-signed ARN of the IAM principal that requested the token.

          - `Azure object`

            Asserting party: the Azure subscription the organization is bound to.

            - `type: optional "azure"`

              default: azure

            - `subscription_id: string`

          - `Gcp object`

            Asserting party: the GCP project the organization is bound to.

            - `type: optional "gcp"`

              default: gcp

            - `project_number: string`

          - `Oidc object`

            Asserting party: a customer-registered OIDC federation issuer.

            - `type: optional "oidc"`

              default: oidc

            - `issuer: optional string or null`

              The federation issuer's URL. Null when the presented credential failed verification.

        - `ip_address: optional string or null`

        - `subject: optional string or null`

          The provider's verified identifier for the caller; its form depends on the provider.

        - `user_agent: optional string or null`

      - `AttestedDeviceActor object`

        An attested mobile device authenticated via Apple App Attest.

        - `type: optional "attested_device_actor"`

          default: attested_device_actor

        - `external_client_id: string`

        - `kid_hash: string`

        - `ip_address: optional string or null`

        - `user_agent: optional string or null`

    - `terms_content_hash: string`

      SHA-256 digest (hex) of the terms that were accepted.

    - `terms_version_label: string`

      Version label of the terms that were accepted, e.g. "2026-10-02".

    - `id: optional string`

      Unique identifier for the activity, e.g. "activity_abcd1234".

    - `created_at: optional string`

      When this activity occurred.

      format: date-time

    - `organization_id: optional string or null`

      ID of the organization this activity is associated with.

    - `organization_uuid: optional string or null`

      Organization UUID where the activity occurred. Null when the activity is not tied to an organization (for example, login and logout events or calls to the Compliance API).
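
`terms_content_hash` can be compared against a retained copy of the terms. This reference does not say exactly which bytes are hashed (encoding, line endings, or markup), so the sketch below assumes the caller holds the same bytes that were digested; the helper name `terms_match` is hypothetical.

```python
import hashlib
from typing import Any


def terms_match(activity: dict[str, Any], terms_bytes: bytes) -> bool:
    """Hypothetical helper: check a local copy against terms_content_hash."""
    # Assumption: terms_bytes is byte-for-byte what was originally hashed.
    digest = hashlib.sha256(terms_bytes).hexdigest()
    # hexdigest() is lowercase, so normalize the reported value's case.
    return digest == activity["terms_content_hash"].lower()
```

A mismatch may mean the local copy differs only in encoding or whitespace, so checking `terms_version_label` as well can help tell the cases apart.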

  - `OrgHipaaClaudeCodeCoworkRestrictionsDeferred object`

    The HIPAA configuration for Claude Code (local mode) and Cowork (local mode) was not turned on for the organization when the configuration launched, and it stays off until it is applied.

    - `type: optional "org_hipaa_claude_code_cowork_restrictions_deferred"`

      default: org_hipaa_claude_code_cowork_restrictions_deferred

    - `actor: APIActor or UserActor or UnauthenticatedUserActor or 9 more`

      - `APIActor object`

        - `type: optional "api_actor"`

          default: api_actor

        - `api_key_id: string`

        - `ip_address: string`

        - `user_agent: string`

      - `UserActor object`

        - `type: optional "user_actor"`

          default: user_actor

        - `email_address: string`

          format: email

        - `ip_address: string`

        - `user_agent: string`

        - `user_id: string`

      - `UnauthenticatedUserActor object`

        - `type: optional "unauthenticated_user_actor"`

          default: unauthenticated_user_actor

        - `ip_address: string`

        - `user_agent: string`

        - `unauthenticated_email_address: optional string or null`

          format: email

      - `AnthropicActor object`

        - `type: optional "anthropic_actor"`

          default: anthropic_actor

        - `email_address: optional string or null`

          format: email

      - `SystemActor object`

        Automated background processing performed by Anthropic systems, acting
        without a user or customer credential.

        - `type: optional "system_actor"`

          default: system_actor

        - `service: optional string or null`

          Name of the automated process that performed the action, when known.

      - `AgentActor object`

        An agent acting under its own identity rather than a user's.

        - `type: optional "agent_actor"`

          default: agent_actor

        - `agent_id: string`

          The agent's ID, such as "cagt_01HX...".

      - `AdminAPIKeyActor object`

        - `type: optional "admin_api_key_actor"`

          default: admin_api_key_actor

        - `admin_api_key_id: string`

        - `ip_address: string`

        - `user_agent: string`

      - `ServiceAccountActor object`

        - `type: optional "service_account_actor"`

          default: service_account_actor

        - `ip_address: string`

        - `service_account_id: string`

        - `user_agent: string`

      - `ScimDirectorySyncActor object`

        - `type: optional "scim_directory_sync_actor"`

          default: scim_directory_sync_actor

        - `directory_id: string`

        - `workos_event_id: string`

        - `idp_connection_type: optional string or null`

      - `FederatedIdentityActor object`

        A federated external workload authenticated via a verified OIDC token.

        Carries the verified issuer, subject, and audience claims from the
        presented JWT.

        - `type: optional "federated_identity_actor"`

          default: federated_identity_actor

        - `issuer: string`

        - `subject: string`

        - `audience: optional array of string`

        - `ip_address: optional string or null`

        - `user_agent: optional string or null`

      - `FederatedActor object`

        An external identity asserted by a trusted provider — a cloud-provider
        gateway or a customer-registered federation issuer — acting without an
        Anthropic-provisioned account or service account.

        - `type: optional "federated_actor"`

          default: federated_actor

        - `provider: Aws or Azure or Gcp or Oidc`

          - `Aws object`

            Asserting party: the AWS account the organization is bound to.

            - `type: optional "aws"`

              default: aws

            - `account_id: string`

            - `signed_principal: string`

              The AWS-signed ARN of the IAM principal that requested the token.

          - `Azure object`

            Asserting party: the Azure subscription the organization is bound to.

            - `type: optional "azure"`

              default: azure

            - `subscription_id: string`

          - `Gcp object`

            Asserting party: the GCP project the organization is bound to.

            - `type: optional "gcp"`

              default: gcp

            - `project_number: string`

          - `Oidc object`

            Asserting party: a customer-registered OIDC federation issuer.

            - `type: optional "oidc"`

              default: oidc

            - `issuer: optional string or null`

              The federation issuer's URL. Null when the presented credential failed verification.

        - `ip_address: optional string or null`

        - `subject: optional string or null`

          The provider's verified identifier for the caller; its form depends on the provider.

        - `user_agent: optional string or null`

      - `AttestedDeviceActor object`

        An attested mobile device authenticated via Apple App Attest.

        - `type: optional "attested_device_actor"`

          default: attested_device_actor

        - `external_client_id: string`

        - `kid_hash: string`

        - `ip_address: optional string or null`

        - `user_agent: optional string or null`

    - `id: optional string`

      Unique identifier for the activity, e.g. "activity_abcd1234".

    - `created_at: optional string`

      When this activity occurred.

      format: date-time

    - `organization_id: optional string or null`

      ID of the organization this activity is associated with.

    - `organization_uuid: optional string or null`

      Organization UUID where the activity occurred. Null when the activity is not tied to an organization (for example, login and logout events or calls to the Compliance API).
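
A deferred configuration stays off until it is applied, which is recorded as `org_hipaa_claude_code_cowork_restrictions_enabled`. A minimal sketch of reading a status from these two types, assuming the input covers a single organization's full history; the helper name and status labels are hypothetical:

```python
from typing import Any

DEFERRED = "org_hipaa_claude_code_cowork_restrictions_deferred"
ENABLED = "org_hipaa_claude_code_cowork_restrictions_enabled"


def hipaa_restriction_status(activities: list[dict[str, Any]]) -> str:
    """Hypothetical helper: return "enabled", "deferred", or "unknown"."""
    types = {activity.get("type") for activity in activities}
    # A deferred configuration stays off until it is applied,
    # so an enabled activity takes precedence over a deferred one.
    if ENABLED in types:
        return "enabled"
    if DEFERRED in types:
        return "deferred"
    # Neither type was seen, so these activities say nothing either way.
    return "unknown"
```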

  - `OrgHipaaClaudeCodeCoworkRestrictionsEnabled object`

    The HIPAA configuration was applied to Claude Code (local mode) and Cowork (local mode) for the organization.

    - `type: optional "org_hipaa_claude_code_cowork_restrictions_enabled"`

      default: org_hipaa_claude_code_cowork_restrictions_enabled

    - `actor: APIActor or UserActor or UnauthenticatedUserActor or 9 more`

      - `APIActor object`

        - `type: optional "api_actor"`

          default: api_actor

        - `api_key_id: string`

        - `ip_address: string`

        - `user_agent: string`

      - `UserActor object`

        - `type: optional "user_actor"`

          default: user_actor

        - `email_address: string`

          format: email

        - `ip_address: string`

        - `user_agent: string`

        - `user_id: string`

      - `UnauthenticatedUserActor object`

        - `type: optional "unauthenticated_user_actor"`

          default: unauthenticated_user_actor

        - `ip_address: string`

        - `user_agent: string`

        - `unauthenticated_email_address: optional string or null`

          format: email

      - `AnthropicActor object`

        - `type: optional "anthropic_actor"`

          default: anthropic_actor

        - `email_address: optional string or null`

          format: email

      - `SystemActor object`

        Automated background processing performed by Anthropic systems, acting
        without a user or customer credential.

        - `type: optional "system_actor"`

          default: system_actor

        - `service: optional string or null`

          Name of the automated process that performed the action, when known.

      - `AgentActor object`

        An agent acting under its own identity rather than a user's.

        - `type: optional "agent_actor"`

          default: agent_actor

        - `agent_id: string`

          The agent's ID, such as "cagt_01HX...".

      - `AdminAPIKeyActor object`

        - `type: optional "admin_api_key_actor"`

          default: admin_api_key_actor

        - `admin_api_key_id: string`

        - `ip_address: string`

        - `user_agent: string`

      - `ServiceAccountActor object`

        - `type: optional "service_account_actor"`

          default: service_account_actor

        - `ip_address: string`

        - `service_account_id: string`

        - `user_agent: string`

      - `ScimDirectorySyncActor object`

        - `type: optional "scim_directory_sync_actor"`

          default: scim_directory_sync_actor

        - `directory_id: string`

        - `workos_event_id: string`

        - `idp_connection_type: optional string or null`

      - `FederatedIdentityActor object`

        A federated external workload authenticated via a verified OIDC token.

        Carries the verified issuer, subject, and audience claims from the
        presented JWT.

        - `type: optional "federated_identity_actor"`

          default: federated_identity_actor

        - `issuer: string`

        - `subject: string`

        - `audience: optional array of string`

        - `ip_address: optional string or null`

        - `user_agent: optional string or null`

      - `FederatedActor object`

        An external identity asserted by a trusted provider — a cloud-provider
        gateway or a customer-registered federation issuer — acting without an
        Anthropic-provisioned account or service account.

        - `type: optional "federated_actor"`

          default: federated_actor

        - `provider: Aws or Azure or Gcp or Oidc`

          - `Aws object`

            Asserting party: the AWS account the organization is bound to.

            - `type: optional "aws"`

              default: aws

            - `account_id: string`

            - `signed_principal: string`

              The AWS-signed ARN of the IAM principal that requested the token.

          - `Azure object`

            Asserting party: the Azure subscription the organization is bound to.

            - `type: optional "azure"`

              default: azure

            - `subscription_id: string`

          - `Gcp object`

            Asserting party: the GCP project the organization is bound to.

            - `type: optional "gcp"`

              default: gcp

            - `project_number: string`

          - `Oidc object`

            Asserting party: a customer-registered OIDC federation issuer.

            - `type: optional "oidc"`

              default: oidc

            - `issuer: optional string or null`

              The federation issuer's URL. Null when the presented credential failed verification.

        - `ip_address: optional string or null`

        - `subject: optional string or null`

          The provider's verified identifier for the caller; its form depends on the provider.

        - `user_agent: optional string or null`

      - `AttestedDeviceActor object`

        An attested mobile device authenticated via Apple App Attest.

        - `type: optional "attested_device_actor"`

          default: attested_device_actor

        - `external_client_id: string`

        - `kid_hash: string`

        - `ip_address: optional string or null`

        - `user_agent: optional string or null`

    - `reason: "admin_opt_in" or "enabled_by_anthropic" or "unspecified"`

      Why the HIPAA configuration was applied: "admin_opt_in" when an administrator of the organization applied it, "enabled_by_anthropic" when Anthropic applied it for the organization.

      - `"admin_opt_in"`

      - `"enabled_by_anthropic"`

      - `"unspecified"`

    - `id: optional string`

      Unique identifier for the activity, e.g. "activity_abcd1234".

    - `created_at: optional string`

      When this activity occurred.

      format: date-time

    - `organization_id: optional string or null`

      ID of the organization this activity is associated with.

    - `organization_uuid: optional string or null`

      Organization UUID where the activity occurred. Null when the activity is not tied to an organization (for example, login and logout events or calls to the Compliance API).
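
    When `actor` is a `FederatedActor`, its `provider` is itself a union keyed on `type`. A minimal sketch of reading it follows. The field names come from the schema above; the `FederatedProvider` type, the `describeProvider` helper, the label wording, and the sample value are hypothetical.

    ```typescript
    // Hypothetical type mirroring the `provider` variants listed in the schema.
    type FederatedProvider =
      | { type?: "aws"; account_id: string; signed_principal: string }
      | { type?: "azure"; subscription_id: string }
      | { type?: "gcp"; project_number: string }
      | { type?: "oidc"; issuer?: string | null };

    // Hypothetical helper: returns a short label for the asserting party.
    function describeProvider(provider: FederatedProvider): string {
      switch (provider.type) {
        case "aws":
          return `AWS account ${provider.account_id} (${provider.signed_principal})`;
        case "azure":
          return `Azure subscription ${provider.subscription_id}`;
        case "gcp":
          return `GCP project ${provider.project_number}`;
        case "oidc":
          // Per the schema, a null issuer means the credential failed verification.
          if (provider.issuer === null) return "OIDC credential failed verification";
          if (provider.issuer === undefined) return "OIDC issuer not reported";
          return `OIDC issuer ${provider.issuer}`;
        default:
          // `type` is optional, so fall back instead of guessing the variant.
          return "unknown provider";
      }
    }

    // Placeholder project number, for illustration only.
    console.log(describeProvider({ type: "gcp", project_number: "123456789012" }));
    ```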

  - `OrgHipaaFullConfigurationEnabled object`

    The unified HIPAA configuration, which extends the HIPAA configuration to unified Claude, Claude Code cloud sessions and other cloud features, was enabled for the organization.

    - `type: optional "org_hipaa_full_configuration_enabled"`

      default: org_hipaa_full_configuration_enabled

    - `actor: APIActor or UserActor or UnauthenticatedUserActor or 9 more`

      - `APIActor object`

        - `type: optional "api_actor"`

          default: api_actor

        - `api_key_id: string`

        - `ip_address: string`

        - `user_agent: string`

      - `UserActor object`

        - `type: optional "user_actor"`

          default: user_actor

        - `email_address: string`

          format: email

        - `ip_address: string`

        - `user_agent: string`

        - `user_id: string`

      - `UnauthenticatedUserActor object`

        - `type: optional "unauthenticated_user_actor"`

          default: unauthenticated_user_actor

        - `ip_address: string`

        - `user_agent: string`

        - `unauthenticated_email_address: optional string or null`

          format: email

      - `AnthropicActor object`

        - `type: optional "anthropic_actor"`

          default: anthropic_actor

        - `email_address: optional string or null`

          format: email

      - `SystemActor object`

        Automated background processing performed by Anthropic systems, acting
        without a user or customer credential.

        - `type: optional "system_actor"`

          default: system_actor

        - `service: optional string or null`

          Name of the automated process that performed the action, when known.

      - `AgentActor object`

        An agent acting under its own identity rather than a user's.

        - `type: optional "agent_actor"`

          default: agent_actor

        - `agent_id: string`

          The agent's ID, such as "cagt_01HX...".

      - `AdminAPIKeyActor object`

        - `type: optional "admin_api_key_actor"`

          default: admin_api_key_actor

        - `admin_api_key_id: string`

        - `ip_address: string`

        - `user_agent: string`

      - `ServiceAccountActor object`

        - `type: optional "service_account_actor"`

          default: service_account_actor

        - `ip_address: string`

        - `service_account_id: string`

        - `user_agent: string`

      - `ScimDirectorySyncActor object`

        - `type: optional "scim_directory_sync_actor"`

          default: scim_directory_sync_actor

        - `directory_id: string`

        - `workos_event_id: string`

        - `idp_connection_type: optional string or null`

      - `FederatedIdentityActor object`

        A federated external workload authenticated via a verified OIDC token.

        Carries the verified issuer, subject, and audience claims from the
        presented JWT.

        - `type: optional "federated_identity_actor"`

          default: federated_identity_actor

        - `issuer: string`

        - `subject: string`

        - `audience: optional array of string`

        - `ip_address: optional string or null`

        - `user_agent: optional string or null`

      - `FederatedActor object`

        An external identity asserted by a trusted provider — a cloud-provider
        gateway or a customer-registered federation issuer — acting without an
        Anthropic-provisioned account or service account.

        - `type: optional "federated_actor"`

          default: federated_actor

        - `provider: Aws or Azure or Gcp or Oidc`

          - `Aws object`

            Asserting party: the AWS account the organization is bound to.

            - `type: optional "aws"`

              default: aws

            - `account_id: string`

            - `signed_principal: string`

              The AWS-signed ARN of the IAM principal that requested the token.

          - `Azure object`

            Asserting party: the Azure subscription the organization is bound to.

            - `type: optional "azure"`

              default: azure

            - `subscription_id: string`

          - `Gcp object`

            Asserting party: the GCP project the organization is bound to.

            - `type: optional "gcp"`

              default: gcp

            - `project_number: string`

          - `Oidc object`

            Asserting party: a customer-registered OIDC federation issuer.

            - `type: optional "oidc"`

              default: oidc

            - `issuer: optional string or null`

              The federation issuer's URL. Null when the presented credential failed verification.

        - `ip_address: optional string or null`

        - `subject: optional string or null`

          The provider's verified identifier for the caller; its form depends on the provider.

        - `user_agent: optional string or null`

      - `AttestedDeviceActor object`

        An attested mobile device authenticated via Apple App Attest.

        - `type: optional "attested_device_actor"`

          default: attested_device_actor

        - `external_client_id: string`

        - `kid_hash: string`

        - `ip_address: optional string or null`

        - `user_agent: optional string or null`

    - `reason: "admin_opt_in" or "enabled_by_anthropic" or "unspecified"`

      Why the unified HIPAA configuration was enabled: "admin_opt_in" when an administrator of the organization enabled it, "enabled_by_anthropic" when Anthropic enabled it for the organization.

      - `"admin_opt_in"`

      - `"enabled_by_anthropic"`

      - `"unspecified"`

    - `id: optional string`

      Unique identifier for the activity, e.g. "activity_abcd1234".

    - `acknowledgement_version_label: optional string or null`

      Version label of the acknowledgement text that the administrator was shown and agreed to when enabling the unified HIPAA configuration; absent when Anthropic enabled the configuration.

    - `baa_content_hash: optional string or null`

      SHA-256 digest (hex) of the Business Associate Agreement that the administrator accepted when enabling the unified HIPAA configuration; absent when no agreement was accepted at that step, for example because Anthropic enabled the configuration.

    - `baa_version_label: optional string or null`

      Version label of the Business Associate Agreement that the administrator accepted when enabling the unified HIPAA configuration, e.g. "2026-05-06"; absent when no agreement was accepted at that step, for example because Anthropic enabled the configuration.

    - `created_at: optional string`

      When this activity occurred.

      format: date-time

    - `organization_id: optional string or null`

      ID of the organization this activity is associated with.

    - `organization_uuid: optional string or null`

      Organization UUID where the activity occurred. Null when the activity is not tied to an organization (for example, login and logout events or calls to the Compliance API).
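
    The agreement fields on this activity can be absent or null, so a reader has to handle both cases. A minimal sketch of summarizing one activity, assuming absent and null can be treated alike. The field names come from the schema above; the interface, the `summarizeEnablement` helper, and the summary wording are hypothetical.

    ```typescript
    // Hypothetical subset of the activity, limited to the fields used here.
    interface HipaaFullConfigurationEnabled {
      reason: "admin_opt_in" | "enabled_by_anthropic" | "unspecified";
      baa_version_label?: string | null;
    }

    // Hypothetical helper: reports who enabled the configuration and which BAA, if any, was accepted.
    function summarizeEnablement(activity: HipaaFullConfigurationEnabled): string {
      const enabledBy = {
        admin_opt_in: "enabled by an administrator",
        enabled_by_anthropic: "enabled by Anthropic",
        unspecified: "enabled for an unspecified reason",
      }[activity.reason];

      // Assumption: `!= null` treats an absent field and a null field the same way.
      const agreement =
        activity.baa_version_label != null
          ? `BAA ${activity.baa_version_label} accepted`
          : "no BAA accepted at this step";

      return `${enabledBy}; ${agreement}`;
    }

    console.log(summarizeEnablement({ reason: "admin_opt_in", baa_version_label: "2026-05-06" }));
    ```

    The sketch reads the agreement from `baa_version_label` rather than inferring it from `reason`, because Anthropic enabling the configuration is only one example of why no agreement was accepted at that step.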

  - `OrgHipaaSelfServeEnabled object`

    A primary owner accepted the Business Associate Agreement and enabled the HIPAA configuration for the organization through the self-serve flow.

    - `type: optional "org_hipaa_self_serve_enabled"`

      default: org_hipaa_self_serve_enabled

    - `actor: APIActor or UserActor or UnauthenticatedUserActor or 9 more`

      - `APIActor object`

        - `type: optional "api_actor"`

          default: api_actor

        - `api_key_id: string`

        - `ip_address: string`

        - `user_agent: string`

      - `UserActor object`

        - `type: optional "user_actor"`

          default: user_actor

        - `email_address: string`

          format: email

        - `ip_address: string`

        - `user_agent: string`

        - `user_id: string`

      - `UnauthenticatedUserActor object`

        - `type: optional "unauthenticated_user_actor"`

          default: unauthenticated_user_actor

        - `ip_address: string`

        - `user_agent: string`

        - `unauthenticated_email_address: optional string or null`

          format: email

      - `AnthropicActor object`

        - `type: optional "anthropic_actor"`

          default: anthropic_actor

        - `email_address: optional string or null`

          format: email

      - `SystemActor object`

        Automated background processing performed by Anthropic systems, acting
        without a user or customer credential.

        - `type: optional "system_actor"`

          default: system_actor

        - `service: optional string or null`

          Name of the automated process that performed the action, when known.

      - `AgentActor object`

        An agent acting under its own identity rather than a user's.

        - `type: optional "agent_actor"`

          default: agent_actor

        - `agent_id: string`

          The agent's ID, such as "cagt_01HX...".

      - `AdminAPIKeyActor object`

        - `type: optional "admin_api_key_actor"`

          default: admin_api_key_actor

        - `admin_api_key_id: string`

        - `ip_address: string`

        - `user_agent: string`

      - `ServiceAccountActor object`

        - `type: optional "service_account_actor"`

          default: service_account_actor

        - `ip_address: string`

        - `service_account_id: string`

        - `user_agent: string`

      - `ScimDirectorySyncActor object`

        - `type: optional "scim_directory_sync_actor"`

          default: scim_directory_sync_actor

        - `directory_id: string`

        - `workos_event_id: string`

        - `idp_connection_type: optional string or null`

      - `FederatedIdentityActor object`

        A federated external workload authenticated via a verified OIDC token.

        Carries the verified issuer, subject, and audience claims from the
        presented JWT.

        - `type: optional "federated_identity_actor"`

          default: federated_identity_actor

        - `issuer: string`

        - `subject: string`

        - `audience: optional array of string`

        - `ip_address: optional string or null`

        - `user_agent: optional string or null`

      - `FederatedActor object`

        An external identity asserted by a trusted provider — a cloud-provider
        gateway or a customer-registered federation issuer — acting without an
        Anthropic-provisioned account or service account.

        - `type: optional "federated_actor"`

          default: federated_actor

        - `provider: Aws or Azure or Gcp or Oidc`

          - `Aws object`

            Asserting party: the AWS account the organization is bound to.

            - `type: optional "aws"`

              default: aws

            - `account_id: string`

            - `signed_principal: string`

              The AWS-signed ARN of the IAM principal that requested the token.

          - `Azure object`

            Asserting party: the Azure subscription the organization is bound to.

            - `type: optional "azure"`

              default: azure

            - `subscription_id: string`

          - `Gcp object`

            Asserting party: the GCP project the organization is bound to.

            - `type: optional "gcp"`

              default: gcp

            - `project_number: string`

          - `Oidc object`

            Asserting party: a customer-registered OIDC federation issuer.

            - `type: optional "oidc"`

              default: oidc

            - `issuer: optional string or null`

              The federation issuer's URL. Null when the presented credential failed verification.

        - `ip_address: optional string or null`

        - `subject: optional string or null`

          The provider's verified identifier for the caller; its form depends on the provider.

        - `user_agent: optional string or null`

      - `AttestedDeviceActor object`

        An attested mobile device authenticated via Apple App Attest.

        - `type: optional "attested_device_actor"`

          default: attested_device_actor

        - `external_client_id: string`

        - `kid_hash: string`

        - `ip_address: optional string or null`

        - `user_agent: optional string or null`

    - `baa_content_hash: string`

      SHA-256 digest (hex) of the Business Associate Agreement that was accepted.

    - `baa_version_label: string`

      Version label of the Business Associate Agreement that was accepted, e.g. "2026-05-06".

    - `setup_guide_content_hash: string`

      SHA-256 digest (hex) of the HIPAA setup guide that was current when the HIPAA configuration was enabled.

    - `id: optional string`

      Unique identifier for the activity, e.g. "activity_abcd1234".

    - `created_at: optional string`

      When this activity occurred.

      format: date-time

    - `organization_id: optional string or null`

      ID of the organization this activity is associated with.

    - `organization_uuid: optional string or null`

      Organization UUID where the activity occurred. Null when the activity is not tied to an organization (for example, login and logout events or calls to the Compliance API).
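
    One possible use of `baa_version_label` and `baa_content_hash` is checking the accepted agreement against an archived copy. A minimal sketch, assuming you keep your own SHA-256 hex digest per version label and that it covers the same bytes as the recorded digest (the schema does not say exactly which bytes are hashed). The interface, the `checkAcceptedBaa` helper, the archive, and the sample digest are hypothetical.

    ```typescript
    // Hypothetical subset of the activity, limited to the fields used here.
    interface HipaaSelfServeEnabled {
      baa_content_hash: string;
      baa_version_label: string;
    }

    type BaaCheck = "match" | "mismatch" | "unknown_version";

    // Hypothetical helper. `archive` maps a version label to a locally computed hex digest.
    // Assumption: the local digest covers the same bytes as the recorded one.
    function checkAcceptedBaa(
      activity: HipaaSelfServeEnabled,
      archive: Record<string, string>,
    ): BaaCheck {
      if (!Object.prototype.hasOwnProperty.call(archive, activity.baa_version_label)) {
        return "unknown_version";
      }
      // Compare case-insensitively, since hex digests can be written in either case.
      const expected = archive[activity.baa_version_label].toLowerCase();
      return expected === activity.baa_content_hash.toLowerCase() ? "match" : "mismatch";
    }

    // Placeholder value standing in for a real 64-character digest.
    const sampleArchive: Record<string, string> = { "2026-05-06": "ab12cd34" };
    console.log(
      checkAcceptedBaa({ baa_version_label: "2026-05-06", baa_content_hash: "AB12CD34" }, sampleArchive),
    );
    ```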

  - `OrgIPRestrictionCreated object`

    An organization IP restriction was created.

    - `type: optional "org_ip_restriction_created"`

      default: org_ip_restriction_created

    - `actor: APIActor or UserActor or UnauthenticatedUserActor or 9 more`

      - `APIActor object`

        - `type: optional "api_actor"`

          default: api_actor

        - `api_key_id: string`

        - `ip_address: string`

        - `user_agent: string`

      - `UserActor object`

        - `type: optional "user_actor"`

          default: user_actor

        - `email_address: string`

          format: email

        - `ip_address: string`

        - `user_agent: string`

        - `user_id: string`

      - `UnauthenticatedUserActor object`

        - `type: optional "unauthenticated_user_actor"`

          default: unauthenticated_user_actor

        - `ip_address: string`

        - `user_agent: string`

        - `unauthenticated_email_address: optional string or null`

          format: email

      - `AnthropicActor object`

        - `type: optional "anthropic_actor"`

          default: anthropic_actor

        - `email_address: optional string or null`

          format: email

      - `SystemActor object`

        Automated background processing performed by Anthropic systems, acting
        without a user or customer credential.

        - `type: optional "system_actor"`

          default: system_actor

        - `service: optional string or null`

          Name of the automated process that performed the action, when known.

      - `AgentActor object`

        An agent acting under its own identity rather than a user's.

        - `type: optional "agent_actor"`

          default: agent_actor

        - `agent_id: string`

          The agent's ID, such as "cagt_01HX...".

      - `AdminAPIKeyActor object`

        - `type: optional "admin_api_key_actor"`

          default: admin_api_key_actor

        - `admin_api_key_id: string`

        - `ip_address: string`

        - `user_agent: string`

      - `ServiceAccountActor object`

        - `type: optional "service_account_actor"`

          default: service_account_actor

        - `ip_address: string`

        - `service_account_id: string`

        - `user_agent: string`

      - `ScimDirectorySyncActor object`

        - `type: optional "scim_directory_sync_actor"`

          default: scim_directory_sync_actor

        - `directory_id: string`

        - `workos_event_id: string`

        - `idp_connection_type: optional string or null`

      - `FederatedIdentityActor object`

        A federated external workload authenticated via a verified OIDC token.

        Carries the verified issuer, subject, and audience claims from the
        presented JWT.

        - `type: optional "federated_identity_actor"`

          default: federated_identity_actor

        - `issuer: string`

        - `subject: string`

        - `audience: optional array of string`

        - `ip_address: optional string or null`

        - `user_agent: optional string or null`

      - `FederatedActor object`

        An external identity asserted by a trusted provider — a cloud-provider
        gateway or a customer-registered federation issuer — acting without an
        Anthropic-provisioned account or service account.

        - `type: optional "federated_actor"`

          default: federated_actor

        - `provider: Aws or Azure or Gcp or Oidc`

          - `Aws object`

            Asserting party: the AWS account the organization is bound to.

            - `type: optional "aws"`

              default: aws

            - `account_id: string`

            - `signed_principal: string`

              The AWS-signed ARN of the IAM principal that requested the token.

          - `Azure object`

            Asserting party: the Azure subscription the organization is bound to.

            - `type: optional "azure"`

              default: azure

            - `subscription_id: string`

          - `Gcp object`

            Asserting party: the GCP project the organization is bound to.

            - `type: optional "gcp"`

              default: gcp

            - `project_number: string`

          - `Oidc object`

            Asserting party: a customer-registered OIDC federation issuer.

            - `type: optional "oidc"`

              default: oidc

            - `issuer: optional string or null`

              The federation issuer's URL. Null when the presented credential failed verification.

        - `ip_address: optional string or null`

        - `subject: optional string or null`

          The provider's verified identifier for the caller; its form depends on the provider.

        - `user_agent: optional string or null`

      - `AttestedDeviceActor object`

        An attested mobile device authenticated via Apple App Attest.

        - `type: optional "attested_device_actor"`

          default: attested_device_actor

        - `external_client_id: string`

        - `kid_hash: string`

        - `ip_address: optional string or null`

        - `user_agent: optional string or null`

    - `id: optional string`

      Unique identifier for the activity, e.g. "activity_abcd1234".

    - `created_at: optional string`

      When this activity occurred.

      format: date-time

    - `ip_range: optional string or null`

      The IP range added to the allowlist, e.g. "192.0.2.0/24"; absent for activities recorded before this field was added. The range is not enforced while it is inactive or while the IP allowlist is turned off.

    - `ip_range_active: optional boolean or null`

      Whether the IP range was active on the allowlist (true) or saved but inactive (false) when it was added; absent for activities recorded before this field was added.

    - `organization_id: optional string or null`

      ID of the organization this activity is associated with.

    - `organization_uuid: optional string or null`

      Organization UUID where the activity occurred. Null when the activity is not tied to an organization (for example, login and logout events or calls to the Compliance API).
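
    Whether a newly added range is enforced depends on both `ip_range_active` and the state of the IP allowlist. A minimal sketch of that rule, assuming an active range on an enabled allowlist is enforced and that you track the allowlist state yourself. The `wasRangeEnforced` helper and its parameters are hypothetical.

    ```typescript
    // Hypothetical helper: returns true or false when the answer is known, undefined otherwise.
    function wasRangeEnforced(
      ipRangeActive: boolean | null | undefined, // the activity's `ip_range_active`
      allowlistEnabled: boolean | undefined, // hypothetical: tracked by the caller
    ): boolean | undefined {
      // An inactive range or a disabled allowlist is enough to rule out enforcement.
      if (ipRangeActive === false || allowlistEnabled === false) return false;
      // Assumption: an active range on an enabled allowlist is enforced.
      if (ipRangeActive === true && allowlistEnabled === true) return true;
      // Older activities omit `ip_range_active`, so the answer can be unknown.
      return undefined;
    }

    console.log(wasRangeEnforced(true, false));
    ```

    Returning `undefined` keeps older activities from being reported as either enforced or not enforced.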

  - `OrgIPRestrictionDeleted object`

    An organization IP restriction was deleted.

    - `type: optional "org_ip_restriction_deleted"`

      default: org_ip_restriction_deleted

    - `actor: APIActor or UserActor or UnauthenticatedUserActor or 9 more`

      - `APIActor object`

        - `type: optional "api_actor"`

          default: api_actor

        - `api_key_id: string`

        - `ip_address: string`

        - `user_agent: string`

      - `UserActor object`

        - `type: optional "user_actor"`

          default: user_actor

        - `email_address: string`

          format: email

        - `ip_address: string`

        - `user_agent: string`

        - `user_id: string`

      - `UnauthenticatedUserActor object`

        - `type: optional "unauthenticated_user_actor"`

          default: unauthenticated_user_actor

        - `ip_address: string`

        - `user_agent: string`

        - `unauthenticated_email_address: optional string or null`

          format: email

      - `AnthropicActor object`

        - `type: optional "anthropic_actor"`

          default: anthropic_actor

        - `email_address: optional string or null`

          format: email

      - `SystemActor object`

        Automated background processing performed by Anthropic systems, acting
        without a user or customer credential.

        - `type: optional "system_actor"`

          default: system_actor

        - `service: optional string or null`

          Name of the automated process that performed the action, when known.

      - `AgentActor object`

        An agent acting under its own identity rather than a user's.

        - `type: optional "agent_actor"`

          default: agent_actor

        - `agent_id: string`

          The agent's ID, such as "cagt_01HX...".

      - `AdminAPIKeyActor object`

        - `type: optional "admin_api_key_actor"`

          default: admin_api_key_actor

        - `admin_api_key_id: string`

        - `ip_address: string`

        - `user_agent: string`

      - `ServiceAccountActor object`

        - `type: optional "service_account_actor"`

          default: service_account_actor

        - `ip_address: string`

        - `service_account_id: string`

        - `user_agent: string`

      - `ScimDirectorySyncActor object`

        - `type: optional "scim_directory_sync_actor"`

          default: scim_directory_sync_actor

        - `directory_id: string`

        - `workos_event_id: string`

        - `idp_connection_type: optional string or null`

      - `FederatedIdentityActor object`

        A federated external workload authenticated via a verified OIDC token.

        Carries the verified issuer, subject, and audience claims from the
        presented JWT.

        - `type: optional "federated_identity_actor"`

          default: federated_identity_actor

        - `issuer: string`

        - `subject: string`

        - `audience: optional array of string`

        - `ip_address: optional string or null`

        - `user_agent: optional string or null`

      - `FederatedActor object`

        An external identity asserted by a trusted provider — a cloud-provider
        gateway or a customer-registered federation issuer — acting without an
        Anthropic-provisioned account or service account.

        - `type: optional "federated_actor"`

          default: federated_actor

        - `provider: Aws or Azure or Gcp or Oidc`

          - `Aws object`

            Asserting party: the AWS account the organization is bound to.

            - `type: optional "aws"`

              default: aws

            - `account_id: string`

            - `signed_principal: string`

              The AWS-signed ARN of the IAM principal that requested the token.

          - `Azure object`

            Asserting party: the Azure subscription the organization is bound to.

            - `type: optional "azure"`

              default: azure

            - `subscription_id: string`

          - `Gcp object`

            Asserting party: the GCP project the organization is bound to.

            - `type: optional "gcp"`

              default: gcp

            - `project_number: string`

          - `Oidc object`

            Asserting party: a customer-registered OIDC federation issuer.

            - `type: optional "oidc"`

              default: oidc

            - `issuer: optional string or null`

              The federation issuer's URL. Null when the presented credential failed verification.

        - `ip_address: optional string or null`

        - `subject: optional string or null`

          The provider's verified identifier for the caller; its form depends on the provider.

        - `user_agent: optional string or null`

      - `AttestedDeviceActor object`

        An attested mobile device authenticated via Apple App Attest.

        - `type: optional "attested_device_actor"`

          default: attested_device_actor

        - `external_client_id: string`

        - `kid_hash: string`

        - `ip_address: optional string or null`

        - `user_agent: optional string or null`

    - `id: optional string`

      Unique identifier for the activity, e.g. "activity_abcd1234".

    - `created_at: optional string`

      When this activity occurred.

      format: date-time

    - `ip_range: optional string or null`

      The IP range removed from the allowlist, e.g. "192.0.2.0/24"; absent for activities recorded before this field was added.

    - `ip_range_active: optional boolean or null`

      Whether the IP range was active on the allowlist (true) or saved but inactive (false) before it was removed; absent for activities recorded before this field was added.

    - `organization_id: optional string or null`

      ID of the organization this activity is associated with.

    - `organization_uuid: optional string or null`

      Organization UUID where the activity occurred. Null when the activity is not tied to an organization (for example, login and logout events or calls to the Compliance API).
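
    Created and deleted activities for one organization can be replayed in time order to approximate which ranges remain on the allowlist. A minimal sketch that tracks each range string once. It ignores `org_ip_restriction_updated` activities and skips activities that lack `ip_range` or `created_at`, so the result can be incomplete. The interface, the `replayRanges` helper, and the sample activities are hypothetical.

    ```typescript
    // Hypothetical subset of the created and deleted activities.
    interface IpRestrictionActivity {
      type: "org_ip_restriction_created" | "org_ip_restriction_deleted";
      created_at?: string;
      ip_range?: string | null;
    }

    // Hypothetical helper: returns the ranges still present and a count of skipped activities.
    function replayRanges(activities: IpRestrictionActivity[]): { ranges: string[]; skipped: number } {
      // Keep only activities that carry both a range and a timestamp, oldest first.
      const usable = activities
        .filter((a) => a.ip_range != null && a.created_at !== undefined)
        .sort((a, b) => Date.parse(a.created_at as string) - Date.parse(b.created_at as string));

      // Keyed by range string, so this helper tracks each range once.
      const present: Record<string, true> = {};
      for (const activity of usable) {
        const range = activity.ip_range as string;
        if (activity.type === "org_ip_restriction_created") {
          present[range] = true;
        } else {
          delete present[range];
        }
      }
      return { ranges: Object.keys(present).sort(), skipped: activities.length - usable.length };
    }

    // Sample activities using documentation-only address ranges and placeholder dates.
    const replayed = replayRanges([
      { type: "org_ip_restriction_deleted", created_at: "2026-01-03T00:00:00Z", ip_range: "192.0.2.0/24" },
      { type: "org_ip_restriction_created", created_at: "2026-01-01T00:00:00Z", ip_range: "192.0.2.0/24" },
      { type: "org_ip_restriction_created", created_at: "2026-01-02T00:00:00Z", ip_range: "198.51.100.0/24" },
      { type: "org_ip_restriction_created", created_at: "2025-01-01T00:00:00Z" },
    ]);
    console.log(replayed);
    ```

    A nonzero `skipped` count signals that the reconstructed list may not match the real allowlist.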

  - `OrgIPRestrictionUpdated object`

    An organization IP restriction was updated.

    - `type: optional "org_ip_restriction_updated"`

      default: org_ip_restriction_updated

    - `actor: APIActor or UserActor or UnauthenticatedUserActor or 9 more`

      - `APIActor object`

        - `type: optional "api_actor"`

          default: api_actor

        - `api_key_id: string`

        - `ip_address: string`

        - `user_agent: string`

      - `UserActor object`

        - `type: optional "user_actor"`

          default: user_actor

        - `email_address: string`

          format: email

        - `ip_address: string`

        - `user_agent: string`

        - `user_id: string`

      - `UnauthenticatedUserActor object`

        - `type: optional "unauthenticated_user_actor"`

          default: unauthenticated_user_actor

        - `ip_address: string`

        - `user_agent: string`

        - `unauthenticated_email_address: optional string or null`

          format: email

      - `AnthropicActor object`

        - `type: optional "anthropic_actor"`

          default: anthropic_actor

        - `email_address: optional string or null`

          format: email

      - `SystemActor object`

        Automated background processing performed by Anthropic systems, acting
        without a user or customer credential.

        - `type: optional "system_actor"`

          default: system_actor

        - `service: optional string or null`

          Name of the automated process that performed the action, when known.

      - `AgentActor object`

        An agent acting under its own identity rather than a user's.

        - `type: optional "agent_actor"`

          default: agent_actor

        - `agent_id: string`

          The agent's ID, such as "cagt_01HX...".

      - `AdminAPIKeyActor object`

        - `type: optional "admin_api_key_actor"`

          default: admin_api_key_actor

        - `admin_api_key_id: string`

        - `ip_address: string`

        - `user_agent: string`

      - `ServiceAccountActor object`

        - `type: optional "service_account_actor"`

          default: service_account_actor

        - `ip_address: string`

        - `service_account_id: string`

        - `user_agent: string`

      - `ScimDirectorySyncActor object`

        - `type: optional "scim_directory_sync_actor"`

          default: scim_directory_sync_actor

        - `directory_id: string`

        - `workos_event_id: string`

        - `idp_connection_type: optional string or null`

      - `FederatedIdentityActor object`

        A federated external workload authenticated via a verified OIDC token.

        Carries the verified issuer, subject, and audience claims from the
        presented JWT.

        - `type: optional "federated_identity_actor"`

          default: federated_identity_actor

        - `issuer: string`

        - `subject: string`

        - `audience: optional array of string`

        - `ip_address: optional string or null`

        - `user_agent: optional string or null`

      - `FederatedActor object`

        An external identity asserted by a trusted provider — a cloud-provider
        gateway or a customer-registered federation issuer — acting without an
        Anthropic-provisioned account or service account.

        - `type: optional "federated_actor"`

          default: federated_actor

        - `provider: Aws or Azure or Gcp or Oidc`

          - `Aws object`

            Asserting party: the AWS account the organization is bound to.

            - `type: optional "aws"`

              default: aws

            - `account_id: string`

            - `signed_principal: string`

              The AWS-signed ARN of the IAM principal that requested the token.

          - `Azure object`

            Asserting party: the Azure subscription the organization is bound to.

            - `type: optional "azure"`

              default: azure

            - `subscription_id: string`

          - `Gcp object`

            Asserting party: the GCP project the organization is bound to.

            - `type: optional "gcp"`

              default: gcp

            - `project_number: string`

          - `Oidc object`

            Asserting party: a customer-registered OIDC federation issuer.

            - `type: optional "oidc"`

              default: oidc

            - `issuer: optional string or null`

              The federation issuer's URL. Null when the presented credential failed verification.

        - `ip_address: optional string or null`

        - `subject: optional string or null`

          The provider's verified identifier for the caller; its form depends on the provider.

        - `user_agent: optional string or null`

      - `AttestedDeviceActor object`

        An attested mobile device authenticated via Apple App Attest.

        - `type: optional "attested_device_actor"`

          default: attested_device_actor

        - `external_client_id: string`

        - `kid_hash: string`

        - `ip_address: optional string or null`

        - `user_agent: optional string or null`

    - `id: optional string`

      Unique identifier for the activity, e.g. "activity_abcd1234".

    - `created_at: optional string`

      When this activity occurred.

      format: date-time

    - `ip_allowlist_console_enforced: optional boolean or null`

      Whether, after this change, the organization's IP allowlist also applies to its IP allowlist settings page (true), or people who can change the allowlist may open that page from any address (false). Absent when the change was not to this setting, and for activities recorded before this field was added.

    - `ip_allowlist_enabled: optional boolean or null`

      Whether the organization's IP allowlist is turned on (true) or off (false) after this change. Absent when the change did not turn the IP allowlist on or off, and for activities recorded before this field was added.

    - `ip_range: optional string or null`

      The IP range this change applied to, as it stands after the change, e.g. "192.0.2.0/24". Absent when the change was not to an individual IP range, and for activities recorded before this field was added.

    - `ip_range_active: optional boolean or null`

      Whether the IP range is active on the allowlist (true) or saved but inactive (false) after this change. Absent when the change did not turn the range on or off.

    - `organization_id: optional string or null`

      ID of the organization this activity is associated with.

    - `organization_uuid: optional string or null`

      Organization UUID where the activity occurred. Null when the activity is not tied to an organization (for example, login and logout events or calls to the Compliance API).

    - `previous_ip_range: optional string or null`

      The IP range before this change; absent unless the range itself was changed.
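
    Because each IP allowlist field is absent when the change did not touch it, `false` and "absent" mean different things. A minimal sketch of one way to read these fields, skipping any field that is absent or `null`; `IpAllowlistChange`, `describeIpAllowlistChange`, and the message wording are hypothetical names for illustration, not part of the API.

    ```typescript
    // Hypothetical type covering only the IP allowlist fields of this activity.
    interface IpAllowlistChange {
      ip_allowlist_console_enforced?: boolean | null;
      ip_allowlist_enabled?: boolean | null;
      ip_range?: string | null;
      ip_range_active?: boolean | null;
      previous_ip_range?: string | null;
    }

    // Hypothetical helper: returns one note per setting the activity changed.
    // "!= null" skips both null and absent fields.
    function describeIpAllowlistChange(change: IpAllowlistChange): string[] {
      const notes: string[] = [];
      if (change.ip_allowlist_enabled != null) {
        notes.push(change.ip_allowlist_enabled ? "allowlist on" : "allowlist off");
      }
      if (change.ip_allowlist_console_enforced != null) {
        notes.push(
          change.ip_allowlist_console_enforced
            ? "settings page restricted"
            : "settings page open from any address"
        );
      }
      // previous_ip_range is present only when the range itself was edited.
      if (change.previous_ip_range != null && change.ip_range != null) {
        notes.push(change.previous_ip_range + " -> " + change.ip_range);
      }
      if (change.ip_range_active != null) {
        const range = change.ip_range ?? "unknown range";
        notes.push(range + (change.ip_range_active ? " active" : " inactive"));
      }
      return notes;
    }
    ```

    A plain truthiness check would miss changes that set a field to `false`, so the sketch compares against `null` instead.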

  - `OrgIdpConnectionCreated object`

    An identity provider connection was added to the parent organization.

    - `type: optional "org_idp_connection_created"`

      default: org_idp_connection_created

    - `actor: APIActor or UserActor or UnauthenticatedUserActor or 9 more`

      - `APIActor object`

        - `type: optional "api_actor"`

          default: api_actor

        - `api_key_id: string`

        - `ip_address: string`

        - `user_agent: string`

      - `UserActor object`

        - `type: optional "user_actor"`

          default: user_actor

        - `email_address: string`

          format: email

        - `ip_address: string`

        - `user_agent: string`

        - `user_id: string`

      - `UnauthenticatedUserActor object`

        - `type: optional "unauthenticated_user_actor"`

          default: unauthenticated_user_actor

        - `ip_address: string`

        - `user_agent: string`

        - `unauthenticated_email_address: optional string or null`

          format: email

      - `AnthropicActor object`

        - `type: optional "anthropic_actor"`

          default: anthropic_actor

        - `email_address: optional string or null`

          format: email

      - `SystemActor object`

        Automated background processing performed by Anthropic systems, acting
        without a user or customer credential.

        - `type: optional "system_actor"`

          default: system_actor

        - `service: optional string or null`

          Name of the automated process that performed the action, when known.

      - `AgentActor object`

        An agent acting under its own identity rather than a user's.

        - `type: optional "agent_actor"`

          default: agent_actor

        - `agent_id: string`

          The agent's ID, such as "cagt_01HX...".

      - `AdminAPIKeyActor object`

        - `type: optional "admin_api_key_actor"`

          default: admin_api_key_actor

        - `admin_api_key_id: string`

        - `ip_address: string`

        - `user_agent: string`

      - `ServiceAccountActor object`

        - `type: optional "service_account_actor"`

          default: service_account_actor

        - `ip_address: string`

        - `service_account_id: string`

        - `user_agent: string`

      - `ScimDirectorySyncActor object`

        - `type: optional "scim_directory_sync_actor"`

          default: scim_directory_sync_actor

        - `directory_id: string`

        - `workos_event_id: string`

        - `idp_connection_type: optional string or null`

      - `FederatedIdentityActor object`

        A federated external workload authenticated via a verified OIDC token.

        Carries the verified issuer, subject, and audience claims from the
        presented JWT.

        - `type: optional "federated_identity_actor"`

          default: federated_identity_actor

        - `issuer: string`

        - `subject: string`

        - `audience: optional array of string`

        - `ip_address: optional string or null`

        - `user_agent: optional string or null`

      - `FederatedActor object`

        An external identity asserted by a trusted provider (a cloud-provider
        gateway or a customer-registered federation issuer), acting without an
        Anthropic-provisioned account or service account.

        - `type: optional "federated_actor"`

          default: federated_actor

        - `provider: Aws or Azure or Gcp or Oidc`

          - `Aws object`

            Asserting party: the AWS account the organization is bound to.

            - `type: optional "aws"`

              default: aws

            - `account_id: string`

            - `signed_principal: string`

              The AWS-signed ARN of the IAM principal that requested the token.

          - `Azure object`

            Asserting party: the Azure subscription the organization is bound to.

            - `type: optional "azure"`

              default: azure

            - `subscription_id: string`

          - `Gcp object`

            Asserting party: the GCP project the organization is bound to.

            - `type: optional "gcp"`

              default: gcp

            - `project_number: string`

          - `Oidc object`

            Asserting party: a customer-registered OIDC federation issuer.

            - `type: optional "oidc"`

              default: oidc

            - `issuer: optional string or null`

              The federation issuer's URL. Null when the presented credential failed verification.

        - `ip_address: optional string or null`

        - `subject: optional string or null`

          The provider's verified identifier for the caller; its form depends on the provider.

        - `user_agent: optional string or null`

      - `AttestedDeviceActor object`

        An attested mobile device authenticated via Apple App Attest.

        - `type: optional "attested_device_actor"`

          default: attested_device_actor

        - `external_client_id: string`

        - `kid_hash: string`

        - `ip_address: optional string or null`

        - `user_agent: optional string or null`

    - `display_name: string`

      The display name the administrator gave the connection.

    - `idp_connection_id: string`

      ID of the identity provider connection that was created, e.g. "idpc_01Ab...".

    - `id: optional string`

      Unique identifier for the activity, e.g. "activity_abcd1234".

    - `created_at: optional string`

      When this activity occurred.

      format: date-time

    - `organization_id: optional string or null`

      ID of the organization this activity is associated with.

    - `organization_uuid: optional string or null`

      Organization UUID where the activity occurred. Null when the activity is not tied to an organization (for example, login and logout events or calls to the Compliance API).
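
    The `actor` variants, and the nested `provider` variants of `FederatedActor`, can be told apart by their `type` field. A minimal sketch covering four of the actor variants, with a fallback for a missing `type` because the schema marks it optional; `FederatedProvider`, `KnownActor`, `providerLabel`, and `actorLabel` are hypothetical names.

    ```typescript
    // "type" is optional in the schema; when present, it acts as a discriminant.
    type FederatedProvider =
      | { type?: "aws"; account_id: string; signed_principal: string }
      | { type?: "azure"; subscription_id: string }
      | { type?: "gcp"; project_number: string }
      | { type?: "oidc"; issuer?: string | null };

    // Hypothetical subset: four actor variants, with only the fields used here.
    type KnownActor =
      | { type?: "user_actor"; email_address: string }
      | { type?: "admin_api_key_actor"; admin_api_key_id: string }
      | { type?: "system_actor"; service?: string | null }
      | { type?: "federated_actor"; provider: FederatedProvider };

    // Hypothetical helper: picks one identifying field per provider.
    function providerLabel(provider: FederatedProvider): string {
      switch (provider.type) {
        case "aws":
          return "aws:" + provider.signed_principal;
        case "azure":
          return "azure:" + provider.subscription_id;
        case "gcp":
          return "gcp:" + provider.project_number;
        case "oidc":
          // issuer is null when the credential failed verification.
          return "oidc:" + (provider.issuer ?? "unverified");
        default:
          return "unknown provider";
      }
    }

    // Hypothetical helper: a short label for whoever performed the activity.
    function actorLabel(actor: KnownActor): string {
      switch (actor.type) {
        case "user_actor":
          return actor.email_address;
        case "admin_api_key_actor":
          return "admin key " + actor.admin_api_key_id;
        case "system_actor":
          return "system (" + (actor.service ?? "unknown process") + ")";
        case "federated_actor":
          return providerLabel(actor.provider);
        default:
          return "unknown actor";
      }
    }
    ```

    A real client would also add cases for the remaining actor variants.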

  - `OrgIdpConnectionDeleted object`

    An identity provider connection was removed from the parent organization, along with the settings that referenced it.

    - `type: optional "org_idp_connection_deleted"`

      default: org_idp_connection_deleted

    - `actor: APIActor or UserActor or UnauthenticatedUserActor or 9 more`

      - `APIActor object`

        - `type: optional "api_actor"`

          default: api_actor

        - `api_key_id: string`

        - `ip_address: string`

        - `user_agent: string`

      - `UserActor object`

        - `type: optional "user_actor"`

          default: user_actor

        - `email_address: string`

          format: email

        - `ip_address: string`

        - `user_agent: string`

        - `user_id: string`

      - `UnauthenticatedUserActor object`

        - `type: optional "unauthenticated_user_actor"`

          default: unauthenticated_user_actor

        - `ip_address: string`

        - `user_agent: string`

        - `unauthenticated_email_address: optional string or null`

          format: email

      - `AnthropicActor object`

        - `type: optional "anthropic_actor"`

          default: anthropic_actor

        - `email_address: optional string or null`

          format: email

      - `SystemActor object`

        Automated background processing performed by Anthropic systems, acting
        without a user or customer credential.

        - `type: optional "system_actor"`

          default: system_actor

        - `service: optional string or null`

          Name of the automated process that performed the action, when known.

      - `AgentActor object`

        An agent acting under its own identity rather than a user's.

        - `type: optional "agent_actor"`

          default: agent_actor

        - `agent_id: string`

          The agent's ID, such as "cagt_01HX...".

      - `AdminAPIKeyActor object`

        - `type: optional "admin_api_key_actor"`

          default: admin_api_key_actor

        - `admin_api_key_id: string`

        - `ip_address: string`

        - `user_agent: string`

      - `ServiceAccountActor object`

        - `type: optional "service_account_actor"`

          default: service_account_actor

        - `ip_address: string`

        - `service_account_id: string`

        - `user_agent: string`

      - `ScimDirectorySyncActor object`

        - `type: optional "scim_directory_sync_actor"`

          default: scim_directory_sync_actor

        - `directory_id: string`

        - `workos_event_id: string`

        - `idp_connection_type: optional string or null`

      - `FederatedIdentityActor object`

        A federated external workload authenticated via a verified OIDC token.

        Carries the verified issuer, subject, and audience claims from the
        presented JWT.

        - `type: optional "federated_identity_actor"`

          default: federated_identity_actor

        - `issuer: string`

        - `subject: string`

        - `audience: optional array of string`

        - `ip_address: optional string or null`

        - `user_agent: optional string or null`

      - `FederatedActor object`

        An external identity asserted by a trusted provider (a cloud-provider
        gateway or a customer-registered federation issuer), acting without an
        Anthropic-provisioned account or service account.

        - `type: optional "federated_actor"`

          default: federated_actor

        - `provider: Aws or Azure or Gcp or Oidc`

          - `Aws object`

            Asserting party: the AWS account the organization is bound to.

            - `type: optional "aws"`

              default: aws

            - `account_id: string`

            - `signed_principal: string`

              The AWS-signed ARN of the IAM principal that requested the token.

          - `Azure object`

            Asserting party: the Azure subscription the organization is bound to.

            - `type: optional "azure"`

              default: azure

            - `subscription_id: string`

          - `Gcp object`

            Asserting party: the GCP project the organization is bound to.

            - `type: optional "gcp"`

              default: gcp

            - `project_number: string`

          - `Oidc object`

            Asserting party: a customer-registered OIDC federation issuer.

            - `type: optional "oidc"`

              default: oidc

            - `issuer: optional string or null`

              The federation issuer's URL. Null when the presented credential failed verification.

        - `ip_address: optional string or null`

        - `subject: optional string or null`

          The provider's verified identifier for the caller; its form depends on the provider.

        - `user_agent: optional string or null`

      - `AttestedDeviceActor object`

        An attested mobile device authenticated via Apple App Attest.

        - `type: optional "attested_device_actor"`

          default: attested_device_actor

        - `external_client_id: string`

        - `kid_hash: string`

        - `ip_address: optional string or null`

        - `user_agent: optional string or null`

    - `directory_removed: boolean`

      Whether a directory sync connection was removed with the connection.

    - `display_name: string`

      The connection's display name at the time of deletion.

    - `idp_connection_id: string`

      ID of the identity provider connection that was deleted, e.g. "idpc_01Ab...".

    - `id: optional string`

      Unique identifier for the activity, e.g. "activity_abcd1234".

    - `created_at: optional string`

      When this activity occurred.

      format: date-time

    - `organization_id: optional string or null`

      ID of the organization this activity is associated with.

    - `organization_uuid: optional string or null`

      Organization UUID where the activity occurred. Null when the activity is not tied to an organization (for example, login and logout events or calls to the Compliance API).

    - `role_mappings_removed: optional array of object`

      Group-to-role mappings that were removed with the connection.

      - `idp_group_name: string`

        Name of the identity provider group the mapping matched.

      - `role: string`

        The role members of the group were given.

      - `organization_uuid: optional string or null`

        The UUID of the organization the mapping belonged to. Not set on events recorded before this field existed.

      - `organization_id: string`

        **Deprecated**

        ID of the organization the mapping belonged to, e.g. "org_01Ab...". Use `organization_uuid` instead.

    - `seat_tier_mappings_removed: optional array of object`

      Group-to-seat-tier mappings that were removed with the connection.

      - `idp_group_name: string`

        Name of the identity provider group the mapping matched.

      - `seat_tier: string`

        The seat tier members of the group were given.

      - `organization_uuid: optional string or null`

        The UUID of the organization the mapping belonged to. Not set on events recorded before this field existed.

      - `organization_id: string`

        **Deprecated**

        ID of the organization the mapping belonged to, e.g. "org_01Ab...". Use `organization_uuid` instead.

    - `unrouted_domains: optional array of string`

      Verified domains whose single sign-on was routed through this connection; they no longer route anywhere.
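
    Removed mappings carry the preferred `organization_uuid` only on newer events, so a reader may need to fall back to the deprecated `organization_id`. A minimal sketch that groups `role_mappings_removed` by organization under that assumption; `RoleMapping` and `groupRoleMappingsByOrg` are hypothetical names.

    ```typescript
    // Hypothetical type for one entry of role_mappings_removed.
    interface RoleMapping {
      idp_group_name: string;
      role: string;
      organization_uuid?: string | null;
      organization_id: string; // deprecated
    }

    // Hypothetical helper: maps each organization to its "group=role" pairs.
    // The default argument covers events where the array is absent.
    function groupRoleMappingsByOrg(
      mappings: RoleMapping[] = []
    ): Record<string, string[]> {
      const byOrg: Record<string, string[]> = {};
      for (const mapping of mappings) {
        // Prefer the UUID; older events only have organization_id.
        const key = mapping.organization_uuid ?? mapping.organization_id;
        if (byOrg[key] === undefined) {
          byOrg[key] = [];
        }
        byOrg[key].push(mapping.idp_group_name + "=" + mapping.role);
      }
      return byOrg;
    }
    ```

    With this fallback, one organization can appear under two different keys across old and new events. The same pattern should apply to `seat_tier_mappings_removed` with `seat_tier` in place of `role`.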

  - `OrgIdpConnectionUpdated object`

    An identity provider connection's settings were changed.

    - `type: optional "org_idp_connection_updated"`

      default: org_idp_connection_updated

    - `action: "renamed" or "shown_at_sign_in_changed" or "sso_restricted_to_scim_directory_members_changed" or "unspecified"`

      Which setting was changed.

      - `"renamed"`

      - `"shown_at_sign_in_changed"`

      - `"sso_restricted_to_scim_directory_members_changed"`

      - `"unspecified"`

    - `actor: APIActor or UserActor or UnauthenticatedUserActor or 9 more`

      - `APIActor object`

        - `type: optional "api_actor"`

          default: api_actor

        - `api_key_id: string`

        - `ip_address: string`

        - `user_agent: string`

      - `UserActor object`

        - `type: optional "user_actor"`

          default: user_actor

        - `email_address: string`

          format: email

        - `ip_address: string`

        - `user_agent: string`

        - `user_id: string`

      - `UnauthenticatedUserActor object`

        - `type: optional "unauthenticated_user_actor"`

          default: unauthenticated_user_actor

        - `ip_address: string`

        - `user_agent: string`

        - `unauthenticated_email_address: optional string or null`

          format: email

      - `AnthropicActor object`

        - `type: optional "anthropic_actor"`

          default: anthropic_actor

        - `email_address: optional string or null`

          format: email

      - `SystemActor object`

        Automated background processing performed by Anthropic systems, acting
        without a user or customer credential.

        - `type: optional "system_actor"`

          default: system_actor

        - `service: optional string or null`

          Name of the automated process that performed the action, when known.

      - `AgentActor object`

        An agent acting under its own identity rather than a user's.

        - `type: optional "agent_actor"`

          default: agent_actor

        - `agent_id: string`

          The agent's ID, such as "cagt_01HX...".

      - `AdminAPIKeyActor object`

        - `type: optional "admin_api_key_actor"`

          default: admin_api_key_actor

        - `admin_api_key_id: string`

        - `ip_address: string`

        - `user_agent: string`

      - `ServiceAccountActor object`

        - `type: optional "service_account_actor"`

          default: service_account_actor

        - `ip_address: string`

        - `service_account_id: string`

        - `user_agent: string`

      - `ScimDirectorySyncActor object`

        - `type: optional "scim_directory_sync_actor"`

          default: scim_directory_sync_actor

        - `directory_id: string`

        - `workos_event_id: string`

        - `idp_connection_type: optional string or null`

      - `FederatedIdentityActor object`

        A federated external workload authenticated via a verified OIDC token.

        Carries the verified issuer, subject, and audience claims from the
        presented JWT.

        - `type: optional "federated_identity_actor"`

          default: federated_identity_actor

        - `issuer: string`

        - `subject: string`

        - `audience: optional array of string`

        - `ip_address: optional string or null`

        - `user_agent: optional string or null`

      - `FederatedActor object`

        An external identity asserted by a trusted provider (a cloud-provider
        gateway or a customer-registered federation issuer), acting without an
        Anthropic-provisioned account or service account.

        - `type: optional "federated_actor"`

          default: federated_actor

        - `provider: Aws or Azure or Gcp or Oidc`

          - `Aws object`

            Asserting party: the AWS account the organization is bound to.

            - `type: optional "aws"`

              default: aws

            - `account_id: string`

            - `signed_principal: string`

              The AWS-signed ARN of the IAM principal that requested the token.

          - `Azure object`

            Asserting party: the Azure subscription the organization is bound to.

            - `type: optional "azure"`

              default: azure

            - `subscription_id: string`

          - `Gcp object`

            Asserting party: the GCP project the organization is bound to.

            - `type: optional "gcp"`

              default: gcp

            - `project_number: string`

          - `Oidc object`

            Asserting party: a customer-registered OIDC federation issuer.

            - `type: optional "oidc"`

              default: oidc

            - `issuer: optional string or null`

              The federation issuer's URL. Null when the presented credential failed verification.

        - `ip_address: optional string or null`

        - `subject: optional string or null`

          The provider's verified identifier for the caller; its form depends on the provider.

        - `user_agent: optional string or null`

      - `AttestedDeviceActor object`

        An attested mobile device authenticated via Apple App Attest.

        - `type: optional "attested_device_actor"`

          default: attested_device_actor

        - `external_client_id: string`

        - `kid_hash: string`

        - `ip_address: optional string or null`

        - `user_agent: optional string or null`

    - `display_name: string`

      The connection's display name after the change.

    - `idp_connection_id: string`

      ID of the identity provider connection that was changed, e.g. "idpc_01Ab...".

    - `id: optional string`

      Unique identifier for the activity, e.g. "activity_abcd1234".

    - `created_at: optional string`

      When this activity occurred.

      format: date-time

    - `organization_id: optional string or null`

      ID of the organization this activity is associated with.

    - `organization_uuid: optional string or null`

      Organization UUID where the activity occurred. Null when the activity is not tied to an organization (for example, login and logout events or calls to the Compliance API).

    - `shown_at_sign_in: optional boolean or null`

      Whether the sign-in page offers the connection after the change. Set only when `action` is `"shown_at_sign_in_changed"`.

    - `sso_restricted_to_scim_directory_members: optional boolean or null`

      Whether, after the change, sign-in with the connection is limited to the people its SCIM directory lists as active, apart from primary owners and parent organization owners. Set only when `action` is `"sso_restricted_to_scim_directory_members_changed"`.
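
    Since `action` determines which optional field is set, a client can branch on it to find the new value. A minimal sketch, assuming a missing value is best reported as `null`; `IdpConnectionUpdate`, `changedSetting`, and the returned shape are hypothetical.

    ```typescript
    // Hypothetical type covering only the fields used below.
    interface IdpConnectionUpdate {
      action:
        | "renamed"
        | "shown_at_sign_in_changed"
        | "sso_restricted_to_scim_directory_members_changed"
        | "unspecified";
      display_name: string;
      shown_at_sign_in?: boolean | null;
      sso_restricted_to_scim_directory_members?: boolean | null;
    }

    // Hypothetical helper: returns the changed field and its new value,
    // or null when the action does not name a setting.
    function changedSetting(
      update: IdpConnectionUpdate
    ): { field: string; value: string | boolean | null } | null {
      switch (update.action) {
        case "renamed":
          // display_name holds the name after the change.
          return { field: "display_name", value: update.display_name };
        case "shown_at_sign_in_changed":
          return {
            field: "shown_at_sign_in",
            value: update.shown_at_sign_in ?? null, // assumption: missing -> null
          };
        case "sso_restricted_to_scim_directory_members_changed":
          return {
            field: "sso_restricted_to_scim_directory_members",
            value: update.sso_restricted_to_scim_directory_members ?? null,
          };
        default:
          return null;
      }
    }
    ```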

  - `OrgInviteLinkDisabled object`

    The organization's invite link was disabled.

    - `type: optional "org_invite_link_disabled"`

      default: org_invite_link_disabled

    - `actor: APIActor or UserActor or UnauthenticatedUserActor or 9 more`

      - `APIActor object`

        - `type: optional "api_actor"`

          default: api_actor

        - `api_key_id: string`

        - `ip_address: string`

        - `user_agent: string`

      - `UserActor object`

        - `type: optional "user_actor"`

          default: user_actor

        - `email_address: string`

          format: email

        - `ip_address: string`

        - `user_agent: string`

        - `user_id: string`

      - `UnauthenticatedUserActor object`

        - `type: optional "unauthenticated_user_actor"`

          default: unauthenticated_user_actor

        - `ip_address: string`

        - `user_agent: string`

        - `unauthenticated_email_address: optional string or null`

          format: email

      - `AnthropicActor object`

        - `type: optional "anthropic_actor"`

          default: anthropic_actor

        - `email_address: optional string or null`

          format: email

      - `SystemActor object`

        Automated background processing performed by Anthropic systems, acting
        without a user or customer credential.

        - `type: optional "system_actor"`

          default: system_actor

        - `service: optional string or null`

          Name of the automated process that performed the action, when known.

      - `AgentActor object`

        An agent acting under its own identity rather than a user's.

        - `type: optional "agent_actor"`

          default: agent_actor

        - `agent_id: string`

          The agent's ID, such as "cagt_01HX...".

      - `AdminAPIKeyActor object`

        - `type: optional "admin_api_key_actor"`

          default: admin_api_key_actor

        - `admin_api_key_id: string`

        - `ip_address: string`

        - `user_agent: string`

      - `ServiceAccountActor object`

        - `type: optional "service_account_actor"`

          default: service_account_actor

        - `ip_address: string`

        - `service_account_id: string`

        - `user_agent: string`

      - `ScimDirectorySyncActor object`

        - `type: optional "scim_directory_sync_actor"`

          default: scim_directory_sync_actor

        - `directory_id: string`

        - `workos_event_id: string`

        - `idp_connection_type: optional string or null`

      - `FederatedIdentityActor object`

        A federated external workload authenticated via a verified OIDC token.

        Carries the verified issuer, subject, and audience claims from the
        presented JWT.

        - `type: optional "federated_identity_actor"`

          default: federated_identity_actor

        - `issuer: string`

        - `subject: string`

        - `audience: optional array of string`

        - `ip_address: optional string or null`

        - `user_agent: optional string or null`

      - `FederatedActor object`

        An external identity asserted by a trusted provider (a cloud-provider
        gateway or a customer-registered federation issuer), acting without an
        Anthropic-provisioned account or service account.

        - `type: optional "federated_actor"`

          default: federated_actor

        - `provider: Aws or Azure or Gcp or Oidc`

          - `Aws object`

            Asserting party: the AWS account the organization is bound to.

            - `type: optional "aws"`

              default: aws

            - `account_id: string`

            - `signed_principal: string`

              The AWS-signed ARN of the IAM principal that requested the token.

          - `Azure object`

            Asserting party: the Azure subscription the organization is bound to.

            - `type: optional "azure"`

              default: azure

            - `subscription_id: string`

          - `Gcp object`

            Asserting party: the GCP project the organization is bound to.

            - `type: optional "gcp"`

              default: gcp

            - `project_number: string`

          - `Oidc object`

            Asserting party: a customer-registered OIDC federation issuer.

            - `type: optional "oidc"`

              default: oidc

            - `issuer: optional string or null`

              The federation issuer's URL. Null when the presented credential failed verification.

        - `ip_address: optional string or null`

        - `subject: optional string or null`

          The provider's verified identifier for the caller; its form depends on the provider.

        - `user_agent: optional string or null`

      - `AttestedDeviceActor object`

        An attested mobile device authenticated via Apple App Attest.

        - `type: optional "attested_device_actor"`

          default: attested_device_actor

        - `external_client_id: string`

        - `kid_hash: string`

        - `ip_address: optional string or null`

        - `user_agent: optional string or null`

    - `id: optional string`

      Unique identifier for the activity, e.g. "activity_abcd1234".

    - `created_at: optional string`

      When this activity occurred.

      format: date-time

    - `organization_id: optional string or null`

      ID of the organization this activity is associated with.

    - `organization_uuid: optional string or null`

      Organization UUID where the activity occurred. Null when the activity is not tied to an organization (for example, login and logout events or calls to the Compliance API).
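
    An activity's `type` value can be passed to the `activity_types[]` query parameter to list only activities of that kind. A minimal sketch that builds the request path for two invite link types, assuming array values are sent by repeating the parameter; `buildActivitiesPath` and the `limit` value of 100 are hypothetical, and authentication is left out.

    ```typescript
    // Hypothetical helper: builds the path and query string for the list call.
    function buildActivitiesPath(types: string[], limit: number): string {
      const params = new URLSearchParams();
      for (const activityType of types) {
        // Assumption: one "activity_types[]" entry per value.
        params.append("activity_types[]", activityType);
      }
      params.set("limit", String(limit));
      // URLSearchParams percent-encodes the brackets as %5B%5D.
      return "/v1/compliance/activities?" + params.toString();
    }

    const inviteLinkPath = buildActivitiesPath(
      ["org_invite_link_disabled", "org_invite_link_generated"],
      100 // hypothetical page size
    );
    console.log(inviteLinkPath);
    ```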

  - `OrgInviteLinkGenerated object`

    An invite link for the organization was generated.

    - `type: optional "org_invite_link_generated"`

      default: org_invite_link_generated

    - `actor: APIActor or UserActor or UnauthenticatedUserActor or 9 more`

      - `APIActor object`

        - `type: optional "api_actor"`

          default: api_actor

        - `api_key_id: string`

        - `ip_address: string`

        - `user_agent: string`

      - `UserActor object`

        - `type: optional "user_actor"`

          default: user_actor

        - `email_address: string`

          format: email

        - `ip_address: string`

        - `user_agent: string`

        - `user_id: string`

      - `UnauthenticatedUserActor object`

        - `type: optional "unauthenticated_user_actor"`

          default: unauthenticated_user_actor

        - `ip_address: string`

        - `user_agent: string`

        - `unauthenticated_email_address: optional string or null`

          format: email

      - `AnthropicActor object`

        - `type: optional "anthropic_actor"`

          default: anthropic_actor

        - `email_address: optional string or null`

          format: email

      - `SystemActor object`

        Automated background processing performed by Anthropic systems, acting
        without a user or customer credential.

        - `type: optional "system_actor"`

          default: system_actor

        - `service: optional string or null`

          Name of the automated process that performed the action, when known.

      - `AgentActor object`

        An agent acting under its own identity rather than a user's.

        - `type: optional "agent_actor"`

          default: agent_actor

        - `agent_id: string`

          The agent's ID, such as "cagt_01HX...".

      - `AdminAPIKeyActor object`

        - `type: optional "admin_api_key_actor"`

          default: admin_api_key_actor

        - `admin_api_key_id: string`

        - `ip_address: string`

        - `user_agent: string`

      - `ServiceAccountActor object`

        - `type: optional "service_account_actor"`

          default: service_account_actor

        - `ip_address: string`

        - `service_account_id: string`

        - `user_agent: string`

      - `ScimDirectorySyncActor object`

        - `type: optional "scim_directory_sync_actor"`

          default: scim_directory_sync_actor

        - `directory_id: string`

        - `workos_event_id: string`

        - `idp_connection_type: optional string or null`

      - `FederatedIdentityActor object`

        A federated external workload authenticated via a verified OIDC token.

        Carries the verified issuer, subject, and audience claims from the
        presented JWT.

        - `type: optional "federated_identity_actor"`

          default: federated_identity_actor

        - `issuer: string`

        - `subject: string`

        - `audience: optional array of string`

        - `ip_address: optional string or null`

        - `user_agent: optional string or null`

      - `FederatedActor object`

        An external identity asserted by a trusted provider — a cloud-provider
        gateway or a customer-registered federation issuer — acting without an
        Anthropic-provisioned account or service account.

        - `type: optional "federated_actor"`

          default: federated_actor

        - `provider: Aws or Azure or Gcp or Oidc`

          - `Aws object`

            Asserting party: the AWS account the organization is bound to.

            - `type: optional "aws"`

              default: aws

            - `account_id: string`

            - `signed_principal: string`

              The AWS-signed ARN of the IAM principal that requested the token.

          - `Azure object`

            Asserting party: the Azure subscription the organization is bound to.

            - `type: optional "azure"`

              default: azure

            - `subscription_id: string`

          - `Gcp object`

            Asserting party: the GCP project the organization is bound to.

            - `type: optional "gcp"`

              default: gcp

            - `project_number: string`

          - `Oidc object`

            Asserting party: a customer-registered OIDC federation issuer.

            - `type: optional "oidc"`

              default: oidc

            - `issuer: optional string or null`

              The federation issuer's URL. Null when the presented credential failed verification.

        - `ip_address: optional string or null`

        - `subject: optional string or null`

          The provider's verified identifier for the caller; its form depends on the provider.

        - `user_agent: optional string or null`

      - `AttestedDeviceActor object`

        An attested mobile device authenticated via Apple App Attest.

        - `type: optional "attested_device_actor"`

          default: attested_device_actor

        - `external_client_id: string`

        - `kid_hash: string`

        - `ip_address: optional string or null`

        - `user_agent: optional string or null`

    - `id: optional string`

      Unique identifier for the activity, e.g. "activity_abcd1234".

    - `created_at: optional string`

      When this activity occurred.

      format: date-time

    - `organization_id: optional string or null`

      ID of the organization this activity is associated with.

    - `organization_uuid: optional string or null`

      Organization UUID where the activity occurred. Null when the activity is not tied to an organization (for example, login and logout events or calls to the Compliance API).
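
    The `provider` field of `FederatedActor` names a different asserting party for each variant. A minimal sketch of reading it follows. The field names come from the schema above; the `assertingParty` helper, its label format, and the sample values are hypothetical.

    ```typescript
    // Shapes transcribed from the four `provider` variants.
    type FederatedProvider =
      | { type?: "aws"; account_id: string; signed_principal: string }
      | { type?: "azure"; subscription_id: string }
      | { type?: "gcp"; project_number: string }
      | { type?: "oidc"; issuer?: string | null };

    // Hypothetical helper: the "provider:value" label format is an assumption.
    function assertingParty(provider: FederatedProvider): string {
      // `type` is optional, so narrow on each variant's required field instead.
      if ("account_id" in provider) return `aws:${provider.account_id}`;
      if ("subscription_id" in provider) return `azure:${provider.subscription_id}`;
      if ("project_number" in provider) return `gcp:${provider.project_number}`;
      // OIDC has no required field; a null issuer means verification failed.
      if (provider.issuer === null) return "oidc:unverified";
      return `oidc:${provider.issuer ?? "unknown"}`;
    }

    // Hypothetical sample value.
    console.log(assertingParty({ type: "oidc", issuer: null })); // prints "oidc:unverified"
    ```

    Keeping a null `issuer` distinct from a missing one preserves the failed-verification signal.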

  - `OrgInviteLinkRegenerated object`

    The organization's invite link was regenerated, invalidating the previous link.

    - `type: optional "org_invite_link_regenerated"`

      default: org_invite_link_regenerated

    - `actor: APIActor or UserActor or UnauthenticatedUserActor or 9 more`

      - `APIActor object`

        - `type: optional "api_actor"`

          default: api_actor

        - `api_key_id: string`

        - `ip_address: string`

        - `user_agent: string`

      - `UserActor object`

        - `type: optional "user_actor"`

          default: user_actor

        - `email_address: string`

          format: email

        - `ip_address: string`

        - `user_agent: string`

        - `user_id: string`

      - `UnauthenticatedUserActor object`

        - `type: optional "unauthenticated_user_actor"`

          default: unauthenticated_user_actor

        - `ip_address: string`

        - `user_agent: string`

        - `unauthenticated_email_address: optional string or null`

          format: email

      - `AnthropicActor object`

        - `type: optional "anthropic_actor"`

          default: anthropic_actor

        - `email_address: optional string or null`

          format: email

      - `SystemActor object`

        Automated background processing performed by Anthropic systems, acting
        without a user or customer credential.

        - `type: optional "system_actor"`

          default: system_actor

        - `service: optional string or null`

          Name of the automated process that performed the action, when known.

      - `AgentActor object`

        An agent acting under its own identity rather than a user's.

        - `type: optional "agent_actor"`

          default: agent_actor

        - `agent_id: string`

          The agent's ID, such as "cagt_01HX...".

      - `AdminAPIKeyActor object`

        - `type: optional "admin_api_key_actor"`

          default: admin_api_key_actor

        - `admin_api_key_id: string`

        - `ip_address: string`

        - `user_agent: string`

      - `ServiceAccountActor object`

        - `type: optional "service_account_actor"`

          default: service_account_actor

        - `ip_address: string`

        - `service_account_id: string`

        - `user_agent: string`

      - `ScimDirectorySyncActor object`

        - `type: optional "scim_directory_sync_actor"`

          default: scim_directory_sync_actor

        - `directory_id: string`

        - `workos_event_id: string`

        - `idp_connection_type: optional string or null`

      - `FederatedIdentityActor object`

        A federated external workload authenticated via a verified OIDC token.

        Carries the verified issuer, subject, and audience claims from the
        presented JWT.

        - `type: optional "federated_identity_actor"`

          default: federated_identity_actor

        - `issuer: string`

        - `subject: string`

        - `audience: optional array of string`

        - `ip_address: optional string or null`

        - `user_agent: optional string or null`

      - `FederatedActor object`

        An external identity asserted by a trusted provider — a cloud-provider
        gateway or a customer-registered federation issuer — acting without an
        Anthropic-provisioned account or service account.

        - `type: optional "federated_actor"`

          default: federated_actor

        - `provider: Aws or Azure or Gcp or Oidc`

          - `Aws object`

            Asserting party: the AWS account the organization is bound to.

            - `type: optional "aws"`

              default: aws

            - `account_id: string`

            - `signed_principal: string`

              The AWS-signed ARN of the IAM principal that requested the token.

          - `Azure object`

            Asserting party: the Azure subscription the organization is bound to.

            - `type: optional "azure"`

              default: azure

            - `subscription_id: string`

          - `Gcp object`

            Asserting party: the GCP project the organization is bound to.

            - `type: optional "gcp"`

              default: gcp

            - `project_number: string`

          - `Oidc object`

            Asserting party: a customer-registered OIDC federation issuer.

            - `type: optional "oidc"`

              default: oidc

            - `issuer: optional string or null`

              The federation issuer's URL. Null when the presented credential failed verification.

        - `ip_address: optional string or null`

        - `subject: optional string or null`

          The provider's verified identifier for the caller; its form depends on the provider.

        - `user_agent: optional string or null`

      - `AttestedDeviceActor object`

        An attested mobile device authenticated via Apple App Attest.

        - `type: optional "attested_device_actor"`

          default: attested_device_actor

        - `external_client_id: string`

        - `kid_hash: string`

        - `ip_address: optional string or null`

        - `user_agent: optional string or null`

    - `id: optional string`

      Unique identifier for the activity, e.g. "activity_abcd1234".

    - `created_at: optional string`

      When this activity occurred.

      format: date-time

    - `organization_id: optional string or null`

      ID of the organization this activity is associated with.

    - `organization_uuid: optional string or null`

      Organization UUID where the activity occurred. Null when the activity is not tied to an organization (for example, login and logout events or calls to the Compliance API).
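
    The twelve `actor` variants identify who acted through different fields. One way to label the actor that regenerated the link is sketched here. The `type` values and field names come from the schema above; the choice of identifying field per variant, the `actorLabel` helper, and the sample ID are assumptions.

    ```typescript
    // Loose view of an actor object; only `type` is typed explicitly.
    type ActorRecord = { type?: string; [field: string]: unknown };

    // Assumption: which field best identifies each actor variant.
    const ACTOR_ID_FIELD: Record<string, string | undefined> = {
      api_actor: "api_key_id",
      user_actor: "user_id",
      unauthenticated_user_actor: "unauthenticated_email_address",
      anthropic_actor: "email_address",
      system_actor: "service",
      agent_actor: "agent_id",
      admin_api_key_actor: "admin_api_key_id",
      service_account_actor: "service_account_id",
      scim_directory_sync_actor: "directory_id",
      federated_identity_actor: "subject",
      federated_actor: "subject",
      attested_device_actor: "external_client_id",
    };

    // Hypothetical helper: returns "type:id", or just the type when no ID is set.
    function actorLabel(actor: ActorRecord): string {
      const kind = actor.type ?? "unknown_actor"; // placeholder label, not an API value
      const field = ACTOR_ID_FIELD[kind];
      const value = field === undefined ? undefined : actor[field];
      return typeof value === "string" ? `${kind}:${value}` : kind;
    }

    // Hypothetical sample value.
    console.log(actorLabel({ type: "user_actor", user_id: "u1" })); // prints "user_actor:u1"
    ```

    Several of these fields are optional or nullable, so the helper falls back to the bare type rather than failing.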

  - `OrgInviteViewed object`

    An organization invite was viewed.

    - `type: optional "org_invite_viewed"`

      default: org_invite_viewed

    - `actor: APIActor or UserActor or UnauthenticatedUserActor or 9 more`

      - `APIActor object`

        - `type: optional "api_actor"`

          default: api_actor

        - `api_key_id: string`

        - `ip_address: string`

        - `user_agent: string`

      - `UserActor object`

        - `type: optional "user_actor"`

          default: user_actor

        - `email_address: string`

          format: email

        - `ip_address: string`

        - `user_agent: string`

        - `user_id: string`

      - `UnauthenticatedUserActor object`

        - `type: optional "unauthenticated_user_actor"`

          default: unauthenticated_user_actor

        - `ip_address: string`

        - `user_agent: string`

        - `unauthenticated_email_address: optional string or null`

          format: email

      - `AnthropicActor object`

        - `type: optional "anthropic_actor"`

          default: anthropic_actor

        - `email_address: optional string or null`

          format: email

      - `SystemActor object`

        Automated background processing performed by Anthropic systems, acting
        without a user or customer credential.

        - `type: optional "system_actor"`

          default: system_actor

        - `service: optional string or null`

          Name of the automated process that performed the action, when known.

      - `AgentActor object`

        An agent acting under its own identity rather than a user's.

        - `type: optional "agent_actor"`

          default: agent_actor

        - `agent_id: string`

          The agent's ID, such as "cagt_01HX...".

      - `AdminAPIKeyActor object`

        - `type: optional "admin_api_key_actor"`

          default: admin_api_key_actor

        - `admin_api_key_id: string`

        - `ip_address: string`

        - `user_agent: string`

      - `ServiceAccountActor object`

        - `type: optional "service_account_actor"`

          default: service_account_actor

        - `ip_address: string`

        - `service_account_id: string`

        - `user_agent: string`

      - `ScimDirectorySyncActor object`

        - `type: optional "scim_directory_sync_actor"`

          default: scim_directory_sync_actor

        - `directory_id: string`

        - `workos_event_id: string`

        - `idp_connection_type: optional string or null`

      - `FederatedIdentityActor object`

        A federated external workload authenticated via a verified OIDC token.

        Carries the verified issuer, subject, and audience claims from the
        presented JWT.

        - `type: optional "federated_identity_actor"`

          default: federated_identity_actor

        - `issuer: string`

        - `subject: string`

        - `audience: optional array of string`

        - `ip_address: optional string or null`

        - `user_agent: optional string or null`

      - `FederatedActor object`

        An external identity asserted by a trusted provider — a cloud-provider
        gateway or a customer-registered federation issuer — acting without an
        Anthropic-provisioned account or service account.

        - `type: optional "federated_actor"`

          default: federated_actor

        - `provider: Aws or Azure or Gcp or Oidc`

          - `Aws object`

            Asserting party: the AWS account the organization is bound to.

            - `type: optional "aws"`

              default: aws

            - `account_id: string`

            - `signed_principal: string`

              The AWS-signed ARN of the IAM principal that requested the token.

          - `Azure object`

            Asserting party: the Azure subscription the organization is bound to.

            - `type: optional "azure"`

              default: azure

            - `subscription_id: string`

          - `Gcp object`

            Asserting party: the GCP project the organization is bound to.

            - `type: optional "gcp"`

              default: gcp

            - `project_number: string`

          - `Oidc object`

            Asserting party: a customer-registered OIDC federation issuer.

            - `type: optional "oidc"`

              default: oidc

            - `issuer: optional string or null`

              The federation issuer's URL. Null when the presented credential failed verification.

        - `ip_address: optional string or null`

        - `subject: optional string or null`

          The provider's verified identifier for the caller; its form depends on the provider.

        - `user_agent: optional string or null`

      - `AttestedDeviceActor object`

        An attested mobile device authenticated via Apple App Attest.

        - `type: optional "attested_device_actor"`

          default: attested_device_actor

        - `external_client_id: string`

        - `kid_hash: string`

        - `ip_address: optional string or null`

        - `user_agent: optional string or null`

    - `invite_id: string`

      Tagged ID of the viewed invite.

    - `id: optional string`

      Unique identifier for the activity, e.g. "activity_abcd1234".

    - `created_at: optional string`

      When this activity occurred.

      format: date-time

    - `organization_id: optional string or null`

      ID of the organization this activity is associated with.

    - `organization_uuid: optional string or null`

      Organization UUID where the activity occurred. Null when the activity is not tied to an organization (for example, login and logout events or calls to the Compliance API).
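
    Because `invite_id` is required on this activity, views can be grouped per invite. A minimal sketch, assuming the activities have already been fetched and parsed; the `countInviteViews` helper and the sample invite IDs are hypothetical.

    ```typescript
    // Only the fields this sketch reads.
    type ActivityWithInvite = { type?: string; invite_id?: string };

    // Hypothetical helper: counts `org_invite_viewed` activities per invite.
    function countInviteViews(activities: ActivityWithInvite[]): Record<string, number> {
      const counts: Record<string, number> = {};
      for (const activity of activities) {
        // Assumption: activities without an explicit `type` are skipped.
        if (activity.type !== "org_invite_viewed" || activity.invite_id === undefined) continue;
        counts[activity.invite_id] = (counts[activity.invite_id] ?? 0) + 1;
      }
      return counts;
    }

    // Hypothetical sample values.
    const inviteViews = countInviteViews([
      { type: "org_invite_viewed", invite_id: "invite-a" },
      { type: "org_invites_listed" },
      { type: "org_invite_viewed", invite_id: "invite-a" },
    ]);
    console.log(inviteViews["invite-a"]); // prints 2
    ```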

  - `OrgInvitesListed object`

    Organization invites were listed.

    - `type: optional "org_invites_listed"`

      default: org_invites_listed

    - `actor: APIActor or UserActor or UnauthenticatedUserActor or 9 more`

      - `APIActor object`

        - `type: optional "api_actor"`

          default: api_actor

        - `api_key_id: string`

        - `ip_address: string`

        - `user_agent: string`

      - `UserActor object`

        - `type: optional "user_actor"`

          default: user_actor

        - `email_address: string`

          format: email

        - `ip_address: string`

        - `user_agent: string`

        - `user_id: string`

      - `UnauthenticatedUserActor object`

        - `type: optional "unauthenticated_user_actor"`

          default: unauthenticated_user_actor

        - `ip_address: string`

        - `user_agent: string`

        - `unauthenticated_email_address: optional string or null`

          format: email

      - `AnthropicActor object`

        - `type: optional "anthropic_actor"`

          default: anthropic_actor

        - `email_address: optional string or null`

          format: email

      - `SystemActor object`

        Automated background processing performed by Anthropic systems, acting
        without a user or customer credential.

        - `type: optional "system_actor"`

          default: system_actor

        - `service: optional string or null`

          Name of the automated process that performed the action, when known.

      - `AgentActor object`

        An agent acting under its own identity rather than a user's.

        - `type: optional "agent_actor"`

          default: agent_actor

        - `agent_id: string`

          The agent's ID, such as "cagt_01HX...".

      - `AdminAPIKeyActor object`

        - `type: optional "admin_api_key_actor"`

          default: admin_api_key_actor

        - `admin_api_key_id: string`

        - `ip_address: string`

        - `user_agent: string`

      - `ServiceAccountActor object`

        - `type: optional "service_account_actor"`

          default: service_account_actor

        - `ip_address: string`

        - `service_account_id: string`

        - `user_agent: string`

      - `ScimDirectorySyncActor object`

        - `type: optional "scim_directory_sync_actor"`

          default: scim_directory_sync_actor

        - `directory_id: string`

        - `workos_event_id: string`

        - `idp_connection_type: optional string or null`

      - `FederatedIdentityActor object`

        A federated external workload authenticated via a verified OIDC token.

        Carries the verified issuer, subject, and audience claims from the
        presented JWT.

        - `type: optional "federated_identity_actor"`

          default: federated_identity_actor

        - `issuer: string`

        - `subject: string`

        - `audience: optional array of string`

        - `ip_address: optional string or null`

        - `user_agent: optional string or null`

      - `FederatedActor object`

        An external identity asserted by a trusted provider — a cloud-provider
        gateway or a customer-registered federation issuer — acting without an
        Anthropic-provisioned account or service account.

        - `type: optional "federated_actor"`

          default: federated_actor

        - `provider: Aws or Azure or Gcp or Oidc`

          - `Aws object`

            Asserting party: the AWS account the organization is bound to.

            - `type: optional "aws"`

              default: aws

            - `account_id: string`

            - `signed_principal: string`

              The AWS-signed ARN of the IAM principal that requested the token.

          - `Azure object`

            Asserting party: the Azure subscription the organization is bound to.

            - `type: optional "azure"`

              default: azure

            - `subscription_id: string`

          - `Gcp object`

            Asserting party: the GCP project the organization is bound to.

            - `type: optional "gcp"`

              default: gcp

            - `project_number: string`

          - `Oidc object`

            Asserting party: a customer-registered OIDC federation issuer.

            - `type: optional "oidc"`

              default: oidc

            - `issuer: optional string or null`

              The federation issuer's URL. Null when the presented credential failed verification.

        - `ip_address: optional string or null`

        - `subject: optional string or null`

          The provider's verified identifier for the caller; its form depends on the provider.

        - `user_agent: optional string or null`

      - `AttestedDeviceActor object`

        An attested mobile device authenticated via Apple App Attest.

        - `type: optional "attested_device_actor"`

          default: attested_device_actor

        - `external_client_id: string`

        - `kid_hash: string`

        - `ip_address: optional string or null`

        - `user_agent: optional string or null`

    - `id: optional string`

      Unique identifier for the activity, e.g. "activity_abcd1234".

    - `created_at: optional string`

      When this activity occurred.

      format: date-time

    - `organization_id: optional string or null`

      ID of the organization this activity is associated with.

    - `organization_uuid: optional string or null`

      Organization UUID where the activity occurred. Null when the activity is not tied to an organization (for example, login and logout events or calls to the Compliance API).
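
    `ip_address` is required on some actor variants (such as `UserActor`), optional or null on others (such as `FederatedActor`), and absent from the rest (such as `SystemActor`). A rough sketch that handles all three cases when collecting the addresses invites were listed from; the `distinctIpAddresses` helper and the sample addresses are hypothetical.

    ```typescript
    // Covers all actor variants: the address may be a string, null, or missing.
    type ActivityWithActor = { actor: { type?: string; ip_address?: string | null } };

    // Hypothetical helper: returns each address once, in first-seen order.
    function distinctIpAddresses(activities: ActivityWithActor[]): string[] {
      const addresses: string[] = [];
      for (const { actor } of activities) {
        const ip = actor.ip_address;
        // Skips both null and missing addresses, as well as repeats.
        if (typeof ip === "string" && addresses.indexOf(ip) === -1) addresses.push(ip);
      }
      return addresses;
    }

    // Hypothetical sample values.
    const listedFrom = distinctIpAddresses([
      { actor: { type: "user_actor", ip_address: "192.0.2.10" } },
      { actor: { type: "federated_actor", ip_address: null } },
      { actor: { type: "system_actor" } },
      { actor: { type: "api_actor", ip_address: "192.0.2.10" } },
    ]);
    console.log(listedFrom.join(",")); // prints "192.0.2.10"
    ```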

  - `OrgJoinProposalDecided object`

    A proposal for an organization to join the parent organization was approved or rejected.

    - `type: optional "org_join_proposal_decided"`

      default: org_join_proposal_decided

    - `actor: APIActor or UserActor or UnauthenticatedUserActor or 9 more`

      - `APIActor object`

        - `type: optional "api_actor"`

          default: api_actor

        - `api_key_id: string`

        - `ip_address: string`

        - `user_agent: string`

      - `UserActor object`

        - `type: optional "user_actor"`

          default: user_actor

        - `email_address: string`

          format: email

        - `ip_address: string`

        - `user_agent: string`

        - `user_id: string`

      - `UnauthenticatedUserActor object`

        - `type: optional "unauthenticated_user_actor"`

          default: unauthenticated_user_actor

        - `ip_address: string`

        - `user_agent: string`

        - `unauthenticated_email_address: optional string or null`

          format: email

      - `AnthropicActor object`

        - `type: optional "anthropic_actor"`

          default: anthropic_actor

        - `email_address: optional string or null`

          format: email

      - `SystemActor object`

        Automated background processing performed by Anthropic systems, acting
        without a user or customer credential.

        - `type: optional "system_actor"`

          default: system_actor

        - `service: optional string or null`

          Name of the automated process that performed the action, when known.

      - `AgentActor object`

        An agent acting under its own identity rather than a user's.

        - `type: optional "agent_actor"`

          default: agent_actor

        - `agent_id: string`

          The agent's ID, such as "cagt_01HX...".

      - `AdminAPIKeyActor object`

        - `type: optional "admin_api_key_actor"`

          default: admin_api_key_actor

        - `admin_api_key_id: string`

        - `ip_address: string`

        - `user_agent: string`

      - `ServiceAccountActor object`

        - `type: optional "service_account_actor"`

          default: service_account_actor

        - `ip_address: string`

        - `service_account_id: string`

        - `user_agent: string`

      - `ScimDirectorySyncActor object`

        - `type: optional "scim_directory_sync_actor"`

          default: scim_directory_sync_actor

        - `directory_id: string`

        - `workos_event_id: string`

        - `idp_connection_type: optional string or null`

      - `FederatedIdentityActor object`

        A federated external workload authenticated via a verified OIDC token.

        Carries the verified issuer, subject, and audience claims from the
        presented JWT.

        - `type: optional "federated_identity_actor"`

          default: federated_identity_actor

        - `issuer: string`

        - `subject: string`

        - `audience: optional array of string`

        - `ip_address: optional string or null`

        - `user_agent: optional string or null`

      - `FederatedActor object`

        An external identity asserted by a trusted provider — a cloud-provider
        gateway or a customer-registered federation issuer — acting without an
        Anthropic-provisioned account or service account.

        - `type: optional "federated_actor"`

          default: federated_actor

        - `provider: Aws or Azure or Gcp or Oidc`

          - `Aws object`

            Asserting party: the AWS account the organization is bound to.

            - `type: optional "aws"`

              default: aws

            - `account_id: string`

            - `signed_principal: string`

              The AWS-signed ARN of the IAM principal that requested the token.

          - `Azure object`

            Asserting party: the Azure subscription the organization is bound to.

            - `type: optional "azure"`

              default: azure

            - `subscription_id: string`

          - `Gcp object`

            Asserting party: the GCP project the organization is bound to.

            - `type: optional "gcp"`

              default: gcp

            - `project_number: string`

          - `Oidc object`

            Asserting party: a customer-registered OIDC federation issuer.

            - `type: optional "oidc"`

              default: oidc

            - `issuer: optional string or null`

              The federation issuer's URL. Null when the presented credential failed verification.

        - `ip_address: optional string or null`

        - `subject: optional string or null`

          The provider's verified identifier for the caller; its form depends on the provider.

        - `user_agent: optional string or null`

      - `AttestedDeviceActor object`

        An attested mobile device authenticated via Apple App Attest.

        - `type: optional "attested_device_actor"`

          default: attested_device_actor

        - `external_client_id: string`

        - `kid_hash: string`

        - `ip_address: optional string or null`

        - `user_agent: optional string or null`

    - `approved: boolean`

    - `id: optional string`

      Unique identifier for the activity, e.g. "activity_abcd1234".

    - `created_at: optional string`

      When this activity occurred.

      format: date-time

    - `incoming_organization_uuid: optional string or null`

      The UUID of the organization proposed to join the parent organization. Not set on events recorded before this field existed.

    - `organization_id: optional string or null`

      ID of the organization this activity is associated with.

    - `organization_uuid: optional string or null`

      Organization UUID where the activity occurred. Null when the activity is not tied to an organization (for example, login and logout events or calls to the Compliance API).

    - `incoming_organization_id: optional string or null`

      **Deprecated**

      The ID of the organization proposed to join the parent organization, e.g. "org_01HX...". Not set on events recorded before this field existed. Use `incoming_organization_uuid` instead.
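
    Since `incoming_organization_id` is deprecated and older events may carry neither incoming-organization field, a consumer might read them in order of preference. A minimal sketch; the `summarizeJoinProposal` helper, its output wording, and the sample value are hypothetical.

    ```typescript
    // Fields of `OrgJoinProposalDecided` that this sketch reads.
    type JoinProposalDecision = {
      approved: boolean;
      incoming_organization_uuid?: string | null;
      incoming_organization_id?: string | null; // deprecated
    };

    // Hypothetical helper: the summary wording is an assumption.
    function summarizeJoinProposal(decision: JoinProposalDecision): string {
      // Prefer the UUID, fall back to the deprecated ID, then to a placeholder
      // for events recorded before either field existed.
      const incoming =
        decision.incoming_organization_uuid ??
        decision.incoming_organization_id ??
        "unrecorded organization";
      return `${decision.approved ? "approved" : "rejected"}: ${incoming}`;
    }

    // Hypothetical sample: an older event with neither field set.
    console.log(summarizeJoinProposal({ approved: false })); // prints "rejected: unrecorded organization"
    ```

    The two fields use different identifier formats, so values from one should not be compared with values from the other.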

  - `OrgJoinRequestApproved object`

    An admin approved a join request.

    - `type: optional "org_join_request_approved"`

      default: org_join_request_approved

    - `actor: APIActor or UserActor or UnauthenticatedUserActor or 9 more`

      - `APIActor object`

        - `type: optional "api_actor"`

          default: api_actor

        - `api_key_id: string`

        - `ip_address: string`

        - `user_agent: string`

      - `UserActor object`

        - `type: optional "user_actor"`

          default: user_actor

        - `email_address: string`

          format: email

        - `ip_address: string`

        - `user_agent: string`

        - `user_id: string`

      - `UnauthenticatedUserActor object`

        - `type: optional "unauthenticated_user_actor"`

          default: unauthenticated_user_actor

        - `ip_address: string`

        - `user_agent: string`

        - `unauthenticated_email_address: optional string or null`

          format: email

      - `AnthropicActor object`

        - `type: optional "anthropic_actor"`

          default: anthropic_actor

        - `email_address: optional string or null`

          format: email

      - `SystemActor object`

        Automated background processing performed by Anthropic systems, acting
        without a user or customer credential.

        - `type: optional "system_actor"`

          default: system_actor

        - `service: optional string or null`

          Name of the automated process that performed the action, when known.

      - `AgentActor object`

        An agent acting under its own identity rather than a user's.

        - `type: optional "agent_actor"`

          default: agent_actor

        - `agent_id: string`

          The agent's ID, such as "cagt_01HX...".

      - `AdminAPIKeyActor object`

        - `type: optional "admin_api_key_actor"`

          default: admin_api_key_actor

        - `admin_api_key_id: string`

        - `ip_address: string`

        - `user_agent: string`

      - `ServiceAccountActor object`

        - `type: optional "service_account_actor"`

          default: service_account_actor

        - `ip_address: string`

        - `service_account_id: string`

        - `user_agent: string`

      - `ScimDirectorySyncActor object`

        - `type: optional "scim_directory_sync_actor"`

          default: scim_directory_sync_actor

        - `directory_id: string`

        - `workos_event_id: string`

        - `idp_connection_type: optional string or null`

      - `FederatedIdentityActor object`

        A federated external workload authenticated via a verified OIDC token.

        Carries the verified issuer, subject, and audience claims from the
        presented JWT.

        - `type: optional "federated_identity_actor"`

          default: federated_identity_actor

        - `issuer: string`

        - `subject: string`

        - `audience: optional array of string`

        - `ip_address: optional string or null`

        - `user_agent: optional string or null`

      - `FederatedActor object`

        An external identity asserted by a trusted provider — a cloud-provider
        gateway or a customer-registered federation issuer — acting without an
        Anthropic-provisioned account or service account.

        - `type: optional "federated_actor"`

          default: federated_actor

        - `provider: Aws or Azure or Gcp or Oidc`

          - `Aws object`

            Asserting party: the AWS account the organization is bound to.

            - `type: optional "aws"`

              default: aws

            - `account_id: string`

            - `signed_principal: string`

              The AWS-signed ARN of the IAM principal that requested the token.

          - `Azure object`

            Asserting party: the Azure subscription the organization is bound to.

            - `type: optional "azure"`

              default: azure

            - `subscription_id: string`

          - `Gcp object`

            Asserting party: the GCP project the organization is bound to.

            - `type: optional "gcp"`

              default: gcp

            - `project_number: string`

          - `Oidc object`

            Asserting party: a customer-registered OIDC federation issuer.

            - `type: optional "oidc"`

              default: oidc

            - `issuer: optional string or null`

              The federation issuer's URL. Null when the presented credential failed verification.

        - `ip_address: optional string or null`

        - `subject: optional string or null`

          The provider's verified identifier for the caller; its form depends on the provider.

        - `user_agent: optional string or null`

      - `AttestedDeviceActor object`

        An attested mobile device authenticated via Apple App Attest.

        - `type: optional "attested_device_actor"`

          default: attested_device_actor

        - `external_client_id: string`

        - `kid_hash: string`

        - `ip_address: optional string or null`

        - `user_agent: optional string or null`

    - `id: optional string`

      Unique identifier for the activity, e.g. "activity_abcd1234".

    - `created_at: optional string`

      When this activity occurred.

      format: date-time

    - `organization_id: optional string or null`

      ID of the organization this activity is associated with.

    - `organization_uuid: optional string or null`

      Organization UUID where the activity occurred. Null when the activity is not tied to an organization (for example, login and logout events or calls to the Compliance API).
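
    To retrieve only these approvals, the activity's `type` value can be passed to the `activity_types[]` query parameter. A minimal sketch of building the request path, assuming array values are sent by repeating the parameter; the `activitiesPath` helper is hypothetical, and the host and authentication are omitted.

    ```typescript
    // Hypothetical helper: builds the path and query string for a type filter.
    function activitiesPath(activityTypes: string[]): string {
      const key = encodeURIComponent("activity_types[]");
      // Assumption: each array value is sent as a repeated query parameter.
      const query = activityTypes
        .map((activityType) => `${key}=${encodeURIComponent(activityType)}`)
        .join("&");
      return query === "" ? "/v1/compliance/activities" : `/v1/compliance/activities?${query}`;
    }

    console.log(activitiesPath(["org_join_request_approved"]));
    // prints "/v1/compliance/activities?activity_types%5B%5D=org_join_request_approved"
    ```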

  - `OrgJoinRequestCreated object`

    A user requested to join an organization.

    - `type: optional "org_join_request_created"`

      default: org_join_request_created

    - `actor: APIActor or UserActor or UnauthenticatedUserActor or 9 more`

      - `APIActor object`

        - `type: optional "api_actor"`

          default: api_actor

        - `api_key_id: string`

        - `ip_address: string`

        - `user_agent: string`

      - `UserActor object`

        - `type: optional "user_actor"`

          default: user_actor

        - `email_address: string`

          format: email

        - `ip_address: string`

        - `user_agent: string`

        - `user_id: string`

      - `UnauthenticatedUserActor object`

        - `type: optional "unauthenticated_user_actor"`

          default: unauthenticated_user_actor

        - `ip_address: string`

        - `user_agent: string`

        - `unauthenticated_email_address: optional string or null`

          format: email

      - `AnthropicActor object`

        - `type: optional "anthropic_actor"`

          default: anthropic_actor

        - `email_address: optional string or null`

          format: email

      - `SystemActor object`

        Automated background processing performed by Anthropic systems, acting
        without a user or customer credential.

        - `type: optional "system_actor"`

          default: system_actor

        - `service: optional string or null`

          Name of the automated process that performed the action, when known.

      - `AgentActor object`

        An agent acting under its own identity rather than a user's.

        - `type: optional "agent_actor"`

          default: agent_actor

        - `agent_id: string`

          The agent's ID, such as "cagt_01HX...".

      - `AdminAPIKeyActor object`

        - `type: optional "admin_api_key_actor"`

          default: admin_api_key_actor

        - `admin_api_key_id: string`

        - `ip_address: string`

        - `user_agent: string`

      - `ServiceAccountActor object`

        - `type: optional "service_account_actor"`

          default: service_account_actor

        - `ip_address: string`

        - `service_account_id: string`

        - `user_agent: string`

      - `ScimDirectorySyncActor object`

        - `type: optional "scim_directory_sync_actor"`

          default: scim_directory_sync_actor

        - `directory_id: string`

        - `workos_event_id: string`

        - `idp_connection_type: optional string or null`

      - `FederatedIdentityActor object`

        A federated external workload authenticated via a verified OIDC token.

        Carries the verified issuer, subject, and audience claims from the
        presented JWT.

        - `type: optional "federated_identity_actor"`

          default: federated_identity_actor

        - `issuer: string`

        - `subject: string`

        - `audience: optional array of string`

        - `ip_address: optional string or null`

        - `user_agent: optional string or null`

      - `FederatedActor object`

        An external identity asserted by a trusted provider (a cloud-provider
        gateway or a customer-registered federation issuer), acting without an
        Anthropic-provisioned account or service account.

        - `type: optional "federated_actor"`

          default: federated_actor

        - `provider: Aws or Azure or Gcp or Oidc`

          - `Aws object`

            Asserting party: the AWS account the organization is bound to.

            - `type: optional "aws"`

              default: aws

            - `account_id: string`

            - `signed_principal: string`

              The AWS-signed ARN of the IAM principal that requested the token.

          - `Azure object`

            Asserting party: the Azure subscription the organization is bound to.

            - `type: optional "azure"`

              default: azure

            - `subscription_id: string`

          - `Gcp object`

            Asserting party: the GCP project the organization is bound to.

            - `type: optional "gcp"`

              default: gcp

            - `project_number: string`

          - `Oidc object`

            Asserting party: a customer-registered OIDC federation issuer.

            - `type: optional "oidc"`

              default: oidc

            - `issuer: optional string or null`

              The federation issuer's URL. Null when the presented credential failed verification.

        - `ip_address: optional string or null`

        - `subject: optional string or null`

          The provider's verified identifier for the caller; its form depends on the provider.

        - `user_agent: optional string or null`

      - `AttestedDeviceActor object`

        An attested mobile device authenticated via Apple App Attest.

        - `type: optional "attested_device_actor"`

          default: attested_device_actor

        - `external_client_id: string`

        - `kid_hash: string`

        - `ip_address: optional string or null`

        - `user_agent: optional string or null`

    - `id: optional string`

      Unique identifier for the activity, e.g. `activity_abcd1234`.

    - `created_at: optional string`

      When this activity occurred.

      format: date-time

    - `organization_id: optional string or null`

      ID of the organization this activity is associated with.

    - `organization_uuid: optional string or null`

      UUID of the organization where the activity occurred. Null when the activity is not tied to an organization (for example, login and logout events or calls to the Compliance API).
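
    Each `actor` variant identifies the caller through a different field, so a client typically branches on `actor.type`. A minimal sketch covering six of the variants; the `Actor` type, the `actorLabel` helper, and the label format are hypothetical.

    ```typescript
    // Hypothetical subset of the actor variants, keeping only identifying fields.
    // The schema marks `type` optional on every actor object.
    type Actor =
      | { type?: "api_actor"; api_key_id: string }
      | { type?: "user_actor"; user_id: string; email_address: string }
      | { type?: "unauthenticated_user_actor"; unauthenticated_email_address?: string | null }
      | { type?: "system_actor"; service?: string | null }
      | { type?: "agent_actor"; agent_id: string }
      | { type?: "service_account_actor"; service_account_id: string };

    // Hypothetical helper: build a short "kind:identifier" label for logs.
    function actorLabel(actor: Actor): string {
      switch (actor.type) {
        case "api_actor":
          return `api_key:${actor.api_key_id}`;
        case "user_actor":
          return `user:${actor.email_address}`;
        case "unauthenticated_user_actor":
          // The email address is optional and nullable for this variant.
          return `unauthenticated:${actor.unauthenticated_email_address ?? "unknown"}`;
        case "system_actor":
          // The service name is only set when known.
          return `system:${actor.service ?? "unknown"}`;
        case "agent_actor":
          return `agent:${actor.agent_id}`;
        case "service_account_actor":
          return `service_account:${actor.service_account_id}`;
        default:
          // Reached at runtime for variants this sketch does not model, or when `type` is missing.
          return "other";
      }
    }
    ```

    The `default` branch keeps the helper from failing on the actor variants it leaves out.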

  - `OrgJoinRequestDismissed object`

    An admin dismissed a join request.

    - `type: optional "org_join_request_dismissed"`

      default: org_join_request_dismissed

    - `actor: APIActor or UserActor or UnauthenticatedUserActor or 9 more`

      - `APIActor object`

        - `type: optional "api_actor"`

          default: api_actor

        - `api_key_id: string`

        - `ip_address: string`

        - `user_agent: string`

      - `UserActor object`

        - `type: optional "user_actor"`

          default: user_actor

        - `email_address: string`

          format: email

        - `ip_address: string`

        - `user_agent: string`

        - `user_id: string`

      - `UnauthenticatedUserActor object`

        - `type: optional "unauthenticated_user_actor"`

          default: unauthenticated_user_actor

        - `ip_address: string`

        - `user_agent: string`

        - `unauthenticated_email_address: optional string or null`

          format: email

      - `AnthropicActor object`

        - `type: optional "anthropic_actor"`

          default: anthropic_actor

        - `email_address: optional string or null`

          format: email

      - `SystemActor object`

        Automated background processing performed by Anthropic systems, acting
        without a user or customer credential.

        - `type: optional "system_actor"`

          default: system_actor

        - `service: optional string or null`

          Name of the automated process that performed the action, when known.

      - `AgentActor object`

        An agent acting under its own identity rather than a user's.

        - `type: optional "agent_actor"`

          default: agent_actor

        - `agent_id: string`

          The agent's ID, such as "cagt_01HX...".

      - `AdminAPIKeyActor object`

        - `type: optional "admin_api_key_actor"`

          default: admin_api_key_actor

        - `admin_api_key_id: string`

        - `ip_address: string`

        - `user_agent: string`

      - `ServiceAccountActor object`

        - `type: optional "service_account_actor"`

          default: service_account_actor

        - `ip_address: string`

        - `service_account_id: string`

        - `user_agent: string`

      - `ScimDirectorySyncActor object`

        - `type: optional "scim_directory_sync_actor"`

          default: scim_directory_sync_actor

        - `directory_id: string`

        - `workos_event_id: string`

        - `idp_connection_type: optional string or null`

      - `FederatedIdentityActor object`

        A federated external workload authenticated via a verified OIDC token.

        Carries the verified issuer, subject, and audience claims from the
        presented JWT.

        - `type: optional "federated_identity_actor"`

          default: federated_identity_actor

        - `issuer: string`

        - `subject: string`

        - `audience: optional array of string`

        - `ip_address: optional string or null`

        - `user_agent: optional string or null`

      - `FederatedActor object`

        An external identity asserted by a trusted provider (a cloud-provider
        gateway or a customer-registered federation issuer), acting without an
        Anthropic-provisioned account or service account.

        - `type: optional "federated_actor"`

          default: federated_actor

        - `provider: Aws or Azure or Gcp or Oidc`

          - `Aws object`

            Asserting party: the AWS account the organization is bound to.

            - `type: optional "aws"`

              default: aws

            - `account_id: string`

            - `signed_principal: string`

              The AWS-signed ARN of the IAM principal that requested the token.

          - `Azure object`

            Asserting party: the Azure subscription the organization is bound to.

            - `type: optional "azure"`

              default: azure

            - `subscription_id: string`

          - `Gcp object`

            Asserting party: the GCP project the organization is bound to.

            - `type: optional "gcp"`

              default: gcp

            - `project_number: string`

          - `Oidc object`

            Asserting party: a customer-registered OIDC federation issuer.

            - `type: optional "oidc"`

              default: oidc

            - `issuer: optional string or null`

              The federation issuer's URL. Null when the presented credential failed verification.

        - `ip_address: optional string or null`

        - `subject: optional string or null`

          The provider's verified identifier for the caller; its form depends on the provider.

        - `user_agent: optional string or null`

      - `AttestedDeviceActor object`

        An attested mobile device authenticated via Apple App Attest.

        - `type: optional "attested_device_actor"`

          default: attested_device_actor

        - `external_client_id: string`

        - `kid_hash: string`

        - `ip_address: optional string or null`

        - `user_agent: optional string or null`

    - `id: optional string`

      Unique identifier for the activity, e.g. `activity_abcd1234`.

    - `created_at: optional string`

      When this activity occurred.

      format: date-time

    - `organization_id: optional string or null`

      ID of the organization this activity is associated with.

    - `organization_uuid: optional string or null`

      UUID of the organization where the activity occurred. Null when the activity is not tied to an organization (for example, login and logout events or calls to the Compliance API).
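
    A `FederatedActor` nests a second union under `provider`, which names the party that asserted the identity. A minimal sketch of reading it; the `Provider` type, the `assertingParty` helper, and the output strings are hypothetical.

    ```typescript
    // Hypothetical type mirroring the four provider variants.
    // The schema marks `type` optional on every provider object.
    type Provider =
      | { type?: "aws"; account_id: string; signed_principal: string }
      | { type?: "azure"; subscription_id: string }
      | { type?: "gcp"; project_number: string }
      | { type?: "oidc"; issuer?: string | null };

    // Hypothetical helper: describe who vouched for a federated caller.
    function assertingParty(provider: Provider): string {
      switch (provider.type) {
        case "aws":
          return `AWS account ${provider.account_id}`;
        case "azure":
          return `Azure subscription ${provider.subscription_id}`;
        case "gcp":
          return `GCP project ${provider.project_number}`;
        case "oidc":
          // A null issuer means the presented credential failed verification.
          if (provider.issuer === null) {
            return "OIDC issuer (verification failed)";
          }
          // The field is also optional, so it may be missing entirely.
          return `OIDC issuer ${provider.issuer ?? "(not reported)"}`;
        default:
          // Reached when `type` is missing.
          return "unknown provider";
      }
    }
    ```

    Checking `null` separately from a missing field preserves the failed-verification signal instead of folding it into a generic fallback.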

  - `OrgJoinRequestInstantApproved object`

    A join request was instantly approved.

    - `type: optional "org_join_request_instant_approved"`

      default: org_join_request_instant_approved

    - `actor: APIActor or UserActor or UnauthenticatedUserActor or 9 more`

      - `APIActor object`

        - `type: optional "api_actor"`

          default: api_actor

        - `api_key_id: string`

        - `ip_address: string`

        - `user_agent: string`

      - `UserActor object`

        - `type: optional "user_actor"`

          default: user_actor

        - `email_address: string`

          format: email

        - `ip_address: string`

        - `user_agent: string`

        - `user_id: string`

      - `UnauthenticatedUserActor object`

        - `type: optional "unauthenticated_user_actor"`

          default: unauthenticated_user_actor

        - `ip_address: string`

        - `user_agent: string`

        - `unauthenticated_email_address: optional string or null`

          format: email

      - `AnthropicActor object`

        - `type: optional "anthropic_actor"`

          default: anthropic_actor

        - `email_address: optional string or null`

          format: email

      - `SystemActor object`

        Automated background processing performed by Anthropic systems, acting
        without a user or customer credential.

        - `type: optional "system_actor"`

          default: system_actor

        - `service: optional string or null`

          Name of the automated process that performed the action, when known.

      - `AgentActor object`

        An agent acting under its own identity rather than a user's.

        - `type: optional "agent_actor"`

          default: agent_actor

        - `agent_id: string`

          The agent's ID, such as "cagt_01HX...".

      - `AdminAPIKeyActor object`

        - `type: optional "admin_api_key_actor"`

          default: admin_api_key_actor

        - `admin_api_key_id: string`

        - `ip_address: string`

        - `user_agent: string`

      - `ServiceAccountActor object`

        - `type: optional "service_account_actor"`

          default: service_account_actor

        - `ip_address: string`

        - `service_account_id: string`

        - `user_agent: string`

      - `ScimDirectorySyncActor object`

        - `type: optional "scim_directory_sync_actor"`

          default: scim_directory_sync_actor

        - `directory_id: string`

        - `workos_event_id: string`

        - `idp_connection_type: optional string or null`

      - `FederatedIdentityActor object`

        A federated external workload authenticated via a verified OIDC token.

        Carries the verified issuer, subject, and audience claims from the
        presented JWT.

        - `type: optional "federated_identity_actor"`

          default: federated_identity_actor

        - `issuer: string`

        - `subject: string`

        - `audience: optional array of string`

        - `ip_address: optional string or null`

        - `user_agent: optional string or null`

      - `FederatedActor object`

        An external identity asserted by a trusted provider (a cloud-provider
        gateway or a customer-registered federation issuer), acting without an
        Anthropic-provisioned account or service account.

        - `type: optional "federated_actor"`

          default: federated_actor

        - `provider: Aws or Azure or Gcp or Oidc`

          - `Aws object`

            Asserting party: the AWS account the organization is bound to.

            - `type: optional "aws"`

              default: aws

            - `account_id: string`

            - `signed_principal: string`

              The AWS-signed ARN of the IAM principal that requested the token.

          - `Azure object`

            Asserting party: the Azure subscription the organization is bound to.

            - `type: optional "azure"`

              default: azure

            - `subscription_id: string`

          - `Gcp object`

            Asserting party: the GCP project the organization is bound to.

            - `type: optional "gcp"`

              default: gcp

            - `project_number: string`

          - `Oidc object`

            Asserting party: a customer-registered OIDC federation issuer.

            - `type: optional "oidc"`

              default: oidc

            - `issuer: optional string or null`

              The federation issuer's URL. Null when the presented credential failed verification.

        - `ip_address: optional string or null`

        - `subject: optional string or null`

          The provider's verified identifier for the caller; its form depends on the provider.

        - `user_agent: optional string or null`

      - `AttestedDeviceActor object`

        An attested mobile device authenticated via Apple App Attest.

        - `type: optional "attested_device_actor"`

          default: attested_device_actor

        - `external_client_id: string`

        - `kid_hash: string`

        - `ip_address: optional string or null`

        - `user_agent: optional string or null`

    - `id: optional string`

      Unique identifier for the activity, e.g. `activity_abcd1234`.

    - `created_at: optional string`

      When this activity occurred.

      format: date-time

    - `organization_id: optional string or null`

      ID of the organization this activity is associated with.

    - `organization_uuid: optional string or null`

      UUID of the organization where the activity occurred. Null when the activity is not tied to an organization (for example, login and logout events or calls to the Compliance API).
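
    Because `organization_uuid` is optional and nullable, per-organization reporting needs a bucket for activities that have no organization. A minimal sketch, assuming the activities have already been fetched; the `OrgScoped` type, the `countByOrganization` helper, and the `NO_ORG` key are hypothetical.

    ```typescript
    // Hypothetical minimal view of an activity: only the field used here.
    interface OrgScoped {
      organization_uuid?: string | null;
    }

    // Hypothetical key for activities that are not tied to an organization.
    const NO_ORG = "(none)";

    // Hypothetical helper: count activities per organization UUID.
    function countByOrganization(activities: OrgScoped[]): Record<string, number> {
      const counts: Record<string, number> = {};
      for (const activity of activities) {
        // Null and missing values both land in the NO_ORG bucket.
        const key = activity.organization_uuid ?? NO_ORG;
        counts[key] = (counts[key] ?? 0) + 1;
      }
      return counts;
    }
    ```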

  - `OrgJoinRequestsBulkDismissed object`

    An admin dismissed multiple join requests in bulk.

    - `type: optional "org_join_requests_bulk_dismissed"`

      default: org_join_requests_bulk_dismissed

    - `actor: APIActor or UserActor or UnauthenticatedUserActor or 9 more`

      - `APIActor object`

        - `type: optional "api_actor"`

          default: api_actor

        - `api_key_id: string`

        - `ip_address: string`

        - `user_agent: string`

      - `UserActor object`

        - `type: optional "user_actor"`

          default: user_actor

        - `email_address: string`

          format: email

        - `ip_address: string`

        - `user_agent: string`

        - `user_id: string`

      - `UnauthenticatedUserActor object`

        - `type: optional "unauthenticated_user_actor"`

          default: unauthenticated_user_actor

        - `ip_address: string`

        - `user_agent: string`

        - `unauthenticated_email_address: optional string or null`

          format: email

      - `AnthropicActor object`

        - `type: optional "anthropic_actor"`

          default: anthropic_actor

        - `email_address: optional string or null`

          format: email

      - `SystemActor object`

        Automated background processing performed by Anthropic systems, acting
        without a user or customer credential.

        - `type: optional "system_actor"`

          default: system_actor

        - `service: optional string or null`

          Name of the automated process that performed the action, when known.

      - `AgentActor object`

        An agent acting under its own identity rather than a user's.

        - `type: optional "agent_actor"`

          default: agent_actor

        - `agent_id: string`

          The agent's ID, such as "cagt_01HX...".

      - `AdminAPIKeyActor object`

        - `type: optional "admin_api_key_actor"`

          default: admin_api_key_actor

        - `admin_api_key_id: string`

        - `ip_address: string`

        - `user_agent: string`

      - `ServiceAccountActor object`

        - `type: optional "service_account_actor"`

          default: service_account_actor

        - `ip_address: string`

        - `service_account_id: string`

        - `user_agent: string`

      - `ScimDirectorySyncActor object`

        - `type: optional "scim_directory_sync_actor"`

          default: scim_directory_sync_actor

        - `directory_id: string`

        - `workos_event_id: string`

        - `idp_connection_type: optional string or null`

      - `FederatedIdentityActor object`

        A federated external workload authenticated via a verified OIDC token.

        Carries the verified issuer, subject, and audience claims from the
        presented JWT.

        - `type: optional "federated_identity_actor"`

          default: federated_identity_actor

        - `issuer: string`

        - `subject: string`

        - `audience: optional array of string`

        - `ip_address: optional string or null`

        - `user_agent: optional string or null`

      - `FederatedActor object`

        An external identity asserted by a trusted provider (a cloud-provider
        gateway or a customer-registered federation issuer), acting without an
        Anthropic-provisioned account or service account.

        - `type: optional "federated_actor"`

          default: federated_actor

        - `provider: Aws or Azure or Gcp or Oidc`

          - `Aws object`

            Asserting party: the AWS account the organization is bound to.

            - `type: optional "aws"`

              default: aws

            - `account_id: string`

            - `signed_principal: string`

              The AWS-signed ARN of the IAM principal that requested the token.

          - `Azure object`

            Asserting party: the Azure subscription the organization is bound to.

            - `type: optional "azure"`

              default: azure

            - `subscription_id: string`

          - `Gcp object`

            Asserting party: the GCP project the organization is bound to.

            - `type: optional "gcp"`

              default: gcp

            - `project_number: string`

          - `Oidc object`

            Asserting party: a customer-registered OIDC federation issuer.

            - `type: optional "oidc"`

              default: oidc

            - `issuer: optional string or null`

              The federation issuer's URL. Null when the presented credential failed verification.

        - `ip_address: optional string or null`

        - `subject: optional string or null`

          The provider's verified identifier for the caller; its form depends on the provider.

        - `user_agent: optional string or null`

      - `AttestedDeviceActor object`

        An attested mobile device authenticated via Apple App Attest.

        - `type: optional "attested_device_actor"`

          default: attested_device_actor

        - `external_client_id: string`

        - `kid_hash: string`

        - `ip_address: optional string or null`

        - `user_agent: optional string or null`

    - `id: optional string`

      Unique identifier for the activity, e.g. `activity_abcd1234`.

    - `created_at: optional string`

      When this activity occurred.

      format: date-time

    - `organization_id: optional string or null`

      ID of the organization this activity is associated with.

    - `organization_uuid: optional string or null`

      UUID of the organization where the activity occurred. Null when the activity is not tied to an organization (for example, login and logout events or calls to the Compliance API).
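
    The five join-request activity types above can be requested together with the `activity_types[]` filter. A minimal sketch that builds the request path, assuming array parameters are sent by repeating the key once per value; the `JOIN_REQUEST_TYPES` constant and the `activitiesPath` helper are hypothetical.

    ```typescript
    // The join-request activity types documented above (note the plural
    // "requests" in the bulk variant). The constant name is hypothetical.
    const JOIN_REQUEST_TYPES = [
      "org_join_request_approved",
      "org_join_request_created",
      "org_join_request_dismissed",
      "org_join_request_instant_approved",
      "org_join_requests_bulk_dismissed",
    ];

    // Hypothetical helper: build the path and query string for a type filter.
    // Assumption: arrays are encoded by repeating the `activity_types[]` key.
    function activitiesPath(types: string[]): string {
      const key = encodeURIComponent("activity_types[]");
      const query = types
        .map((type) => `${key}=${encodeURIComponent(type)}`)
        .join("&");
      // Omit the "?" entirely when no filter is requested.
      return query ? `/v1/compliance/activities?${query}` : "/v1/compliance/activities";
    }
    ```

    Calling `activitiesPath(JOIN_REQUEST_TYPES)` yields a path with one percent-encoded `activity_types[]` pair per type.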

  - `OrgLibrarySubmissionCreated object`

    A member submitted one of their own skills or plugins for publication into the organization library.

    - `type: optional "org_library_submission_created"`

      default: org_library_submission_created

    - `actor: APIActor or UserActor or UnauthenticatedUserActor or 9 more`

      - `APIActor object`

        - `type: optional "api_actor"`

          default: api_actor

        - `api_key_id: string`

        - `ip_address: string`

        - `user_agent: string`

      - `UserActor object`

        - `type: optional "user_actor"`

          default: user_actor

        - `email_address: string`

          format: email

        - `ip_address: string`

        - `user_agent: string`

        - `user_id: string`

      - `UnauthenticatedUserActor object`

        - `type: optional "unauthenticated_user_actor"`

          default: unauthenticated_user_actor

        - `ip_address: string`

        - `user_agent: string`

        - `unauthenticated_email_address: optional string or null`

          format: email

      - `AnthropicActor object`

        - `type: optional "anthropic_actor"`

          default: anthropic_actor

        - `email_address: optional string or null`

          format: email

      - `SystemActor object`

        Automated background processing performed by Anthropic systems, acting
        without a user or customer credential.

        - `type: optional "system_actor"`

          default: system_actor

        - `service: optional string or null`

          Name of the automated process that performed the action, when known.

      - `AgentActor object`

        An agent acting under its own identity rather than a user's.

        - `type: optional "agent_actor"`

          default: agent_actor

        - `agent_id: string`

          The agent's ID, such as "cagt_01HX...".

      - `AdminAPIKeyActor object`

        - `type: optional "admin_api_key_actor"`

          default: admin_api_key_actor

        - `admin_api_key_id: string`

        - `ip_address: string`

        - `user_agent: string`

      - `ServiceAccountActor object`

        - `type: optional "service_account_actor"`

          default: service_account_actor

        - `ip_address: string`

        - `service_account_id: string`

        - `user_agent: string`

      - `ScimDirectorySyncActor object`

        - `type: optional "scim_directory_sync_actor"`

          default: scim_directory_sync_actor

        - `directory_id: string`

        - `workos_event_id: string`

        - `idp_connection_type: optional string or null`

      - `FederatedIdentityActor object`

        A federated external workload authenticated via a verified OIDC token.

        Carries the verified issuer, subject, and audience claims from the
        presented JWT.

        - `type: optional "federated_identity_actor"`

          default: federated_identity_actor

        - `issuer: string`

        - `subject: string`

        - `audience: optional array of string`

        - `ip_address: optional string or null`

        - `user_agent: optional string or null`

      - `FederatedActor object`

        An external identity asserted by a trusted provider (a cloud-provider
        gateway or a customer-registered federation issuer), acting without an
        Anthropic-provisioned account or service account.

        - `type: optional "federated_actor"`

          default: federated_actor

        - `provider: Aws or Azure or Gcp or Oidc`

          - `Aws object`

            Asserting party: the AWS account the organization is bound to.

            - `type: optional "aws"`

              default: aws

            - `account_id: string`

            - `signed_principal: string`

              The AWS-signed ARN of the IAM principal that requested the token.

          - `Azure object`

            Asserting party: the Azure subscription the organization is bound to.

            - `type: optional "azure"`

              default: azure

            - `subscription_id: string`

          - `Gcp object`

            Asserting party: the GCP project the organization is bound to.

            - `type: optional "gcp"`

              default: gcp

            - `project_number: string`

          - `Oidc object`

            Asserting party: a customer-registered OIDC federation issuer.

            - `type: optional "oidc"`

              default: oidc

            - `issuer: optional string or null`

              The federation issuer's URL. Null when the presented credential failed verification.

        - `ip_address: optional string or null`

        - `subject: optional string or null`

          The provider's verified identifier for the caller; its form depends on the provider.

        - `user_agent: optional string or null`

      - `AttestedDeviceActor object`

        An attested mobile device authenticated via Apple App Attest.

        - `type: optional "attested_device_actor"`

          default: attested_device_actor

        - `external_client_id: string`

        - `kid_hash: string`

        - `ip_address: optional string or null`

        - `user_agent: optional string or null`

    - `library_submission_id: string`

      ID of the submission.

    - `publish_policy: "off" or "open" or "review" or "unspecified"`

      The organization's Publishing setting when the submission was made: `"review"` (Requires review) or `"open"` (Open). Any decision, and whether a reviewer made it, is recorded as `org_library_submission_resolved` with the same `library_submission_id`.

      - `"off"`

      - `"open"`

      - `"review"`

      - `"unspecified"`

    - `source_kind: "plugin" or "skill" or "unspecified"`

      Whether the item was submitted as a skill or as a plugin.

      - `"plugin"`

      - `"skill"`

      - `"unspecified"`

    - `source_plugin_id: string`

      ID of the member's own skill or plugin that was submitted.

    - `source_plugin_version_id: string`

      ID of the exact version that was submitted.

    - `id: optional string`

      Unique identifier for the activity, e.g. `activity_abcd1234`.

    - `created_at: optional string`

      When this activity occurred.

      format: date-time

    - `organization_id: optional string or null`

      ID of the organization this activity is associated with.

    - `organization_uuid: optional string or null`

      UUID of the organization where the activity occurred. Null when the activity is not tied to an organization (for example, login and logout events or calls to the Compliance API).

    - `updates_published_plugin_id: optional string or null`

      ID of the existing library entry this submission proposes to update; unset for a new entry.
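
    Since a decision is recorded under the same `library_submission_id`, the created and resolved activities can be matched to find submissions with no recorded decision. A minimal sketch, assuming that the input covers every relevant page; the `LibraryActivity` type and the `unresolvedSubmissions` helper are hypothetical.

    ```typescript
    // Hypothetical minimal view of the two library submission activities.
    // Activities without a `type` or a `library_submission_id` are skipped.
    interface LibraryActivity {
      type?: "org_library_submission_created" | "org_library_submission_resolved";
      library_submission_id?: string | null;
    }

    // Hypothetical helper: IDs of submissions with no resolved activity.
    function unresolvedSubmissions(activities: LibraryActivity[]): string[] {
      // First pass: collect every ID that has at least one resolved activity.
      const resolved = new Set<string>();
      for (const activity of activities) {
        if (activity.type === "org_library_submission_resolved" && activity.library_submission_id) {
          resolved.add(activity.library_submission_id);
        }
      }
      // Second pass: keep created submissions whose ID was never resolved.
      return activities.flatMap((activity) =>
        activity.type === "org_library_submission_created" &&
        activity.library_submission_id &&
        !resolved.has(activity.library_submission_id)
          ? [activity.library_submission_id]
          : [],
      );
    }
    ```

    Using two passes makes the result independent of activity order, and the set tolerates more than one resolved activity for the same submission.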

  - `OrgLibrarySubmissionResolved object`

    A member's skill or plugin submission to the organization library was accepted or denied, or an accepted submission finished publishing.

    - `type: optional "org_library_submission_resolved"`

      default: org_library_submission_resolved

    - `actor: APIActor or UserActor or UnauthenticatedUserActor or 9 more`

      - `APIActor object`

        - `type: optional "api_actor"`

          default: api_actor

        - `api_key_id: string`

        - `ip_address: string`

        - `user_agent: string`

      - `UserActor object`

        - `type: optional "user_actor"`

          default: user_actor

        - `email_address: string`

          format: email

        - `ip_address: string`

        - `user_agent: string`

        - `user_id: string`

      - `UnauthenticatedUserActor object`

        - `type: optional "unauthenticated_user_actor"`

          default: unauthenticated_user_actor

        - `ip_address: string`

        - `user_agent: string`

        - `unauthenticated_email_address: optional string or null`

          format: email

      - `AnthropicActor object`

        - `type: optional "anthropic_actor"`

          default: anthropic_actor

        - `email_address: optional string or null`

          format: email

      - `SystemActor object`

        Automated background processing performed by Anthropic systems, acting
        without a user or customer credential.

        - `type: optional "system_actor"`

          default: system_actor

        - `service: optional string or null`

          Name of the automated process that performed the action, when known.

      - `AgentActor object`

        An agent acting under its own identity rather than a user's.

        - `type: optional "agent_actor"`

          default: agent_actor

        - `agent_id: string`

          The agent's ID, such as "cagt_01HX...".

      - `AdminAPIKeyActor object`

        - `type: optional "admin_api_key_actor"`

          default: admin_api_key_actor

        - `admin_api_key_id: string`

        - `ip_address: string`

        - `user_agent: string`

      - `ServiceAccountActor object`

        - `type: optional "service_account_actor"`

          default: service_account_actor

        - `ip_address: string`

        - `service_account_id: string`

        - `user_agent: string`

      - `ScimDirectorySyncActor object`

        - `type: optional "scim_directory_sync_actor"`

          default: scim_directory_sync_actor

        - `directory_id: string`

        - `workos_event_id: string`

        - `idp_connection_type: optional string or null`

      - `FederatedIdentityActor object`

        A federated external workload authenticated via a verified OIDC token.

        Carries the verified issuer, subject, and audience claims from the
        presented JWT.

        - `type: optional "federated_identity_actor"`

          default: federated_identity_actor

        - `issuer: string`

        - `subject: string`

        - `audience: optional array of string`

        - `ip_address: optional string or null`

        - `user_agent: optional string or null`

      - `FederatedActor object`

        An external identity asserted by a trusted provider — a cloud-provider
        gateway or a customer-registered federation issuer — acting without an
        Anthropic-provisioned account or service account.

        - `type: optional "federated_actor"`

          default: federated_actor

        - `provider: Aws or Azure or Gcp or Oidc`

          - `Aws object`

            Asserting party: the AWS account the organization is bound to.

            - `type: optional "aws"`

              default: aws

            - `account_id: string`

            - `signed_principal: string`

              The AWS-signed ARN of the IAM principal that requested the token.

          - `Azure object`

            Asserting party: the Azure subscription the organization is bound to.

            - `type: optional "azure"`

              default: azure

            - `subscription_id: string`

          - `Gcp object`

            Asserting party: the GCP project the organization is bound to.

            - `type: optional "gcp"`

              default: gcp

            - `project_number: string`

          - `Oidc object`

            Asserting party: a customer-registered OIDC federation issuer.

            - `type: optional "oidc"`

              default: oidc

            - `issuer: optional string or null`

              The federation issuer's URL. Null when the presented credential failed verification.

        - `ip_address: optional string or null`

        - `subject: optional string or null`

          The provider's verified identifier for the caller; its form depends on the provider.

        - `user_agent: optional string or null`

      - `AttestedDeviceActor object`

        An attested mobile device authenticated via Apple App Attest.

        - `type: optional "attested_device_actor"`

          default: attested_device_actor

        - `external_client_id: string`

        - `kid_hash: string`

        - `ip_address: optional string or null`

        - `user_agent: optional string or null`

    - `audience: "groups" or "organization" or "unspecified"`

      Who can see the published entry: the whole organization, or only the groups in `installation_preference_group_ids`. Set to "unspecified" on a denial, and on an accepted update that kept an existing library entry's audience.

      - `"groups"`

      - `"organization"`

      - `"unspecified"`

    - `content_hash: string`

      Hex-encoded SHA-256 digest of the version's archive as submitted. Set only on a record whose `publish_completed` is `true`, and may be empty even there. This is a digest of the content, never the content itself.

    - `decision: "accepted" or "denied" or "unspecified"`

      Whether the submission was accepted into the library or denied.

      - `"accepted"`

      - `"denied"`

      - `"unspecified"`

    - `destination_marketplace_id: string`

      The marketplace the submission was accepted into. Empty on a denial.

    - `publish_completed: boolean`

      Whether publication had completed when this record was written. If publication completed together with the acceptance, there is a single accepted record and this field is `true`. Otherwise this field is `false`; if publication completes later, a second accepted record with the same `library_submission_id` follows with this field set to `true`.

    - `published_plugin_version_id: string`

      The published version. Empty when `publish_completed` is `false`.

    - `source_plugin_id: string`

      The member's own skill or plugin that was submitted.

    - `source_plugin_version_id: string`

      The exact version that was decided on.

    - `id: optional string`

      Unique identifier for the activity, such as "activity_abcd1234".

    - `attestations: optional array of object`

      Legal attestations given with the decision, such as "safe_for_phi". Empty when none were given, and always empty on a second accepted record.

      - `type: string`

        Attestation type, such as "safe_for_phi" (acceptance of the HIPAA notice shown for the change).

      - `content_hash: string`

        Digest of the accepted legal text, which identifies its version. The value is reported by the actor's client and is not verified against a known document.

    - `created_at: optional string`

      When this activity occurred.

      format: date-time

    - `installation_preference: optional string or null`

      The installation preference the submission was accepted with: "available", "auto_install" or "required". Unset on a denial, and when an update to an existing library entry was accepted without one.

    - `installation_preference_group_ids: optional array of string`

      The groups chosen to receive the accepted entry at its `installation_preference`. When `audience` is "groups", only members of these groups can see the entry. Empty on a denial and when no groups were chosen.

    - `library_submission_id: optional string or null`

      The submission that was decided on.

    - `organization_id: optional string or null`

      ID of the organization this activity is associated with.

    - `organization_uuid: optional string or null`

      Organization UUID where the activity occurred. Null when the activity is not tied to an organization (for example, login and logout events or calls to the Compliance API).

    - `publish_policy: optional "off" or "open" or "review" or "unspecified" or null`

      How this submission was resolved, regardless of the organization's setting: "review" when a library reviewer accepted or denied it, "open" when it was accepted on submission with no reviewer.

      - `"off"`

      - `"open"`

      - `"review"`

      - `"unspecified"`

    - `reviewed_by_user_id: optional string or null`

      The library reviewer who made the decision. Unset when the submission was accepted without review (`publish_policy` is "open"), or when the reviewer's account had already been deleted at the time this record was written.

    - `submitted_by_user_id: optional string or null`

      The member who made the submission.
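
Because one accepted submission can produce two records, a consumer may want to collapse them into one per submission. The following is a minimal sketch, assuming the input is a list of decision records already parsed from JSON and that each `library_submission_id` receives one decision. The helpers `settle_decisions` and `archive_matches` and the sample IDs are hypothetical.

```python
import hashlib


def settle_decisions(activities):
    """Hypothetical helper: return one merged record per submission ID."""
    settled = {}
    attestations = {}
    for activity in activities:
        submission_id = activity.get("library_submission_id")
        if submission_id is None:
            # The field is optional, so such a record cannot be grouped.
            continue
        # The second accepted record has no attestations, so collect them all.
        attestations.setdefault(submission_id, []).extend(
            activity.get("attestations") or []
        )
        current = settled.get(submission_id)
        # Prefer the completed record, whichever order the two arrive in.
        if current is None or (
            activity["publish_completed"] and not current["publish_completed"]
        ):
            settled[submission_id] = activity
    return {
        submission_id: {**record, "attestations": attestations[submission_id]}
        for submission_id, record in settled.items()
    }


def archive_matches(activity, archive):
    """Hypothetical helper: True or False, or None if there is no digest."""
    expected = activity["content_hash"]
    if not activity["publish_completed"] or not expected:
        return None
    return hashlib.sha256(archive).hexdigest() == expected.lower()


# Hypothetical sample records, trimmed to the fields used above.
archive = b"example archive bytes"
records = [
    {
        "library_submission_id": "example-submission",
        "publish_completed": False,
        "content_hash": "",
        "attestations": [{"type": "safe_for_phi", "content_hash": "example"}],
    },
    {
        "library_submission_id": "example-submission",
        "publish_completed": True,
        "content_hash": hashlib.sha256(archive).hexdigest(),
        "attestations": [],
    },
]
settled = settle_decisions(records)
```

Returning `None` from `archive_matches` keeps a missing digest distinct from a mismatch, since `content_hash` may be empty even on a completed record.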

  - `OrgLibrarySubmissionWithdrawn object`

    A pending submission to the organization library was withdrawn before any reviewer decided on it.

    - `type: optional "org_library_submission_withdrawn"`

      default: org_library_submission_withdrawn

    - `actor: APIActor or UserActor or UnauthenticatedUserActor or 9 more`

      - `APIActor object`

        - `type: optional "api_actor"`

          default: api_actor

        - `api_key_id: string`

        - `ip_address: string`

        - `user_agent: string`

      - `UserActor object`

        - `type: optional "user_actor"`

          default: user_actor

        - `email_address: string`

          format: email

        - `ip_address: string`

        - `user_agent: string`

        - `user_id: string`

      - `UnauthenticatedUserActor object`

        - `type: optional "unauthenticated_user_actor"`

          default: unauthenticated_user_actor

        - `ip_address: string`

        - `user_agent: string`

        - `unauthenticated_email_address: optional string or null`

          format: email

      - `AnthropicActor object`

        - `type: optional "anthropic_actor"`

          default: anthropic_actor

        - `email_address: optional string or null`

          format: email

      - `SystemActor object`

        Automated background processing performed by Anthropic systems, acting
        without a user or customer credential.

        - `type: optional "system_actor"`

          default: system_actor

        - `service: optional string or null`

          Name of the automated process that performed the action, when known.

      - `AgentActor object`

        An agent acting under its own identity rather than a user's.

        - `type: optional "agent_actor"`

          default: agent_actor

        - `agent_id: string`

          The agent's ID, such as "cagt_01HX...".

      - `AdminAPIKeyActor object`

        - `type: optional "admin_api_key_actor"`

          default: admin_api_key_actor

        - `admin_api_key_id: string`

        - `ip_address: string`

        - `user_agent: string`

      - `ServiceAccountActor object`

        - `type: optional "service_account_actor"`

          default: service_account_actor

        - `ip_address: string`

        - `service_account_id: string`

        - `user_agent: string`

      - `ScimDirectorySyncActor object`

        - `type: optional "scim_directory_sync_actor"`

          default: scim_directory_sync_actor

        - `directory_id: string`

        - `workos_event_id: string`

        - `idp_connection_type: optional string or null`

      - `FederatedIdentityActor object`

        A federated external workload authenticated via a verified OIDC token.

        Carries the verified issuer, subject, and audience claims from the
        presented JWT.

        - `type: optional "federated_identity_actor"`

          default: federated_identity_actor

        - `issuer: string`

        - `subject: string`

        - `audience: optional array of string`

        - `ip_address: optional string or null`

        - `user_agent: optional string or null`

      - `FederatedActor object`

        An external identity asserted by a trusted provider — a cloud-provider
        gateway or a customer-registered federation issuer — acting without an
        Anthropic-provisioned account or service account.

        - `type: optional "federated_actor"`

          default: federated_actor

        - `provider: Aws or Azure or Gcp or Oidc`

          - `Aws object`

            Asserting party: the AWS account the organization is bound to.

            - `type: optional "aws"`

              default: aws

            - `account_id: string`

            - `signed_principal: string`

              The AWS-signed ARN of the IAM principal that requested the token.

          - `Azure object`

            Asserting party: the Azure subscription the organization is bound to.

            - `type: optional "azure"`

              default: azure

            - `subscription_id: string`

          - `Gcp object`

            Asserting party: the GCP project the organization is bound to.

            - `type: optional "gcp"`

              default: gcp

            - `project_number: string`

          - `Oidc object`

            Asserting party: a customer-registered OIDC federation issuer.

            - `type: optional "oidc"`

              default: oidc

            - `issuer: optional string or null`

              The federation issuer's URL. Null when the presented credential failed verification.

        - `ip_address: optional string or null`

        - `subject: optional string or null`

          The provider's verified identifier for the caller; its form depends on the provider.

        - `user_agent: optional string or null`

      - `AttestedDeviceActor object`

        An attested mobile device authenticated via Apple App Attest.

        - `type: optional "attested_device_actor"`

          default: attested_device_actor

        - `external_client_id: string`

        - `kid_hash: string`

        - `ip_address: optional string or null`

        - `user_agent: optional string or null`

    - `library_submission_id: string`

      The submission that was withdrawn.

    - `reason: "requester" or "source_removed" or "unspecified"`

      Why the submission was withdrawn.

      - `"requester"`

      - `"source_removed"`

      - `"unspecified"`

    - `source_kind: "plugin" or "skill" or "unspecified"`

      Whether the withdrawn item had been submitted as a skill or as a plugin.

      - `"plugin"`

      - `"skill"`

      - `"unspecified"`

    - `source_plugin_id: string`

      The member's own skill or plugin that had been submitted.

    - `source_plugin_version_id: string`

      The version that had been submitted.

    - `id: optional string`

      Unique identifier for the activity, such as "activity_abcd1234".

    - `created_at: optional string`

      When this activity occurred.

      format: date-time

    - `organization_id: optional string or null`

      ID of the organization this activity is associated with.

    - `organization_uuid: optional string or null`

      Organization UUID where the activity occurred. Null when the activity is not tied to an organization (for example, login and logout events or calls to the Compliance API).
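
The `source_kind` and `reason` fields are enough to summarize why submissions are being withdrawn. A minimal sketch, assuming activities already parsed from JSON with `type` present; the helper `count_withdrawals` and the sample records are hypothetical.

```python
from collections import Counter


def count_withdrawals(activities):
    """Hypothetical helper: count withdrawals by (source_kind, reason)."""
    return Counter(
        (activity["source_kind"], activity["reason"])
        for activity in activities
        # Assumption: `type` is present; records without it are skipped.
        if activity.get("type") == "org_library_submission_withdrawn"
    )


# Hypothetical sample records, trimmed to the fields used above.
WITHDRAWN = "org_library_submission_withdrawn"
sample = [
    {"type": WITHDRAWN, "source_kind": "skill", "reason": "requester"},
    {"type": WITHDRAWN, "source_kind": "skill", "reason": "requester"},
    {"type": WITHDRAWN, "source_kind": "plugin", "reason": "source_removed"},
    {"type": "account_deleted"},
]
counts = count_withdrawals(sample)
```

Passing this type in `activity_types[]` should let the server do the same filtering before the records are returned.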

  - `OrgMagicLinkSecondFactorToggled object`

    The organization's magic link second factor was turned on or off.

    - `type: optional "org_magic_link_second_factor_toggled"`

      default: org_magic_link_second_factor_toggled

    - `actor: APIActor or UserActor or UnauthenticatedUserActor or 9 more`

      - `APIActor object`

        - `type: optional "api_actor"`

          default: api_actor

        - `api_key_id: string`

        - `ip_address: string`

        - `user_agent: string`

      - `UserActor object`

        - `type: optional "user_actor"`

          default: user_actor

        - `email_address: string`

          format: email

        - `ip_address: string`

        - `user_agent: string`

        - `user_id: string`

      - `UnauthenticatedUserActor object`

        - `type: optional "unauthenticated_user_actor"`

          default: unauthenticated_user_actor

        - `ip_address: string`

        - `user_agent: string`

        - `unauthenticated_email_address: optional string or null`

          format: email

      - `AnthropicActor object`

        - `type: optional "anthropic_actor"`

          default: anthropic_actor

        - `email_address: optional string or null`

          format: email

      - `SystemActor object`

        Automated background processing performed by Anthropic systems, acting
        without a user or customer credential.

        - `type: optional "system_actor"`

          default: system_actor

        - `service: optional string or null`

          Name of the automated process that performed the action, when known.

      - `AgentActor object`

        An agent acting under its own identity rather than a user's.

        - `type: optional "agent_actor"`

          default: agent_actor

        - `agent_id: string`

          The agent's ID, such as "cagt_01HX...".

      - `AdminAPIKeyActor object`

        - `type: optional "admin_api_key_actor"`

          default: admin_api_key_actor

        - `admin_api_key_id: string`

        - `ip_address: string`

        - `user_agent: string`

      - `ServiceAccountActor object`

        - `type: optional "service_account_actor"`

          default: service_account_actor

        - `ip_address: string`

        - `service_account_id: string`

        - `user_agent: string`

      - `ScimDirectorySyncActor object`

        - `type: optional "scim_directory_sync_actor"`

          default: scim_directory_sync_actor

        - `directory_id: string`

        - `workos_event_id: string`

        - `idp_connection_type: optional string or null`

      - `FederatedIdentityActor object`

        A federated external workload authenticated via a verified OIDC token.

        Carries the verified issuer, subject, and audience claims from the
        presented JWT.

        - `type: optional "federated_identity_actor"`

          default: federated_identity_actor

        - `issuer: string`

        - `subject: string`

        - `audience: optional array of string`

        - `ip_address: optional string or null`

        - `user_agent: optional string or null`

      - `FederatedActor object`

        An external identity asserted by a trusted provider — a cloud-provider
        gateway or a customer-registered federation issuer — acting without an
        Anthropic-provisioned account or service account.

        - `type: optional "federated_actor"`

          default: federated_actor

        - `provider: Aws or Azure or Gcp or Oidc`

          - `Aws object`

            Asserting party: the AWS account the organization is bound to.

            - `type: optional "aws"`

              default: aws

            - `account_id: string`

            - `signed_principal: string`

              The AWS-signed ARN of the IAM principal that requested the token.

          - `Azure object`

            Asserting party: the Azure subscription the organization is bound to.

            - `type: optional "azure"`

              default: azure

            - `subscription_id: string`

          - `Gcp object`

            Asserting party: the GCP project the organization is bound to.

            - `type: optional "gcp"`

              default: gcp

            - `project_number: string`

          - `Oidc object`

            Asserting party: a customer-registered OIDC federation issuer.

            - `type: optional "oidc"`

              default: oidc

            - `issuer: optional string or null`

              The federation issuer's URL. Null when the presented credential failed verification.

        - `ip_address: optional string or null`

        - `subject: optional string or null`

          The provider's verified identifier for the caller; its form depends on the provider.

        - `user_agent: optional string or null`

      - `AttestedDeviceActor object`

        An attested mobile device authenticated via Apple App Attest.

        - `type: optional "attested_device_actor"`

          default: attested_device_actor

        - `external_client_id: string`

        - `kid_hash: string`

        - `ip_address: optional string or null`

        - `user_agent: optional string or null`

    - `enabled: boolean`

      Whether, after this change, members signing in with SSO must also complete a magic link as a second factor.

    - `id: optional string`

      Unique identifier for the activity, such as "activity_abcd1234".

    - `created_at: optional string`

      When this activity occurred.

      format: date-time

    - `organization_id: optional string or null`

      ID of the organization this activity is associated with.

    - `organization_uuid: optional string or null`

      Organization UUID where the activity occurred. Null when the activity is not tied to an organization (for example, login and logout events or calls to the Compliance API).
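
Since `enabled` holds the value after the change, the newest toggle for an organization gives its most recently recorded setting. A minimal sketch that reads `created_at` as an RFC 3339 timestamp with a UTC offset; the helper `magic_link_state` and the sample values are hypothetical.

```python
from datetime import datetime


def magic_link_state(activities):
    """Hypothetical helper: map organization UUID to the newest `enabled`."""
    latest = {}
    for activity in activities:
        if activity.get("type") != "org_magic_link_second_factor_toggled":
            continue
        org = activity.get("organization_uuid")
        created_at = activity.get("created_at")
        if org is None or created_at is None:
            # Both fields are optional; skip records that cannot be placed.
            continue
        # Python before 3.11 rejects a trailing "Z", so spell out the offset.
        when = datetime.fromisoformat(created_at.replace("Z", "+00:00"))
        if org not in latest or when > latest[org][0]:
            latest[org] = (when, activity["enabled"])
    return {org: enabled for org, (_, enabled) in latest.items()}


# Hypothetical sample records, listed newest first.
TOGGLED = "org_magic_link_second_factor_toggled"
sample = [
    {"type": TOGGLED, "organization_uuid": "example-org",
     "created_at": "2025-02-01T00:00:00Z", "enabled": True},
    {"type": TOGGLED, "organization_uuid": "example-org",
     "created_at": "2025-01-01T00:00:00Z", "enabled": False},
]
state = magic_link_state(sample)
```

An organization with no toggle in the fetched records is absent from the result, so its setting is unknown rather than off.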

  - `OrgMemberAvatarRemoved object`

    An administrator removed another member's profile picture.

    - `type: optional "org_member_avatar_removed"`

      default: org_member_avatar_removed

    - `actor: APIActor or UserActor or UnauthenticatedUserActor or 9 more`

      - `APIActor object`

        - `type: optional "api_actor"`

          default: api_actor

        - `api_key_id: string`

        - `ip_address: string`

        - `user_agent: string`

      - `UserActor object`

        - `type: optional "user_actor"`

          default: user_actor

        - `email_address: string`

          format: email

        - `ip_address: string`

        - `user_agent: string`

        - `user_id: string`

      - `UnauthenticatedUserActor object`

        - `type: optional "unauthenticated_user_actor"`

          default: unauthenticated_user_actor

        - `ip_address: string`

        - `user_agent: string`

        - `unauthenticated_email_address: optional string or null`

          format: email

      - `AnthropicActor object`

        - `type: optional "anthropic_actor"`

          default: anthropic_actor

        - `email_address: optional string or null`

          format: email

      - `SystemActor object`

        Automated background processing performed by Anthropic systems, acting
        without a user or customer credential.

        - `type: optional "system_actor"`

          default: system_actor

        - `service: optional string or null`

          Name of the automated process that performed the action, when known.

      - `AgentActor object`

        An agent acting under its own identity rather than a user's.

        - `type: optional "agent_actor"`

          default: agent_actor

        - `agent_id: string`

          The agent's ID, such as "cagt_01HX...".

      - `AdminAPIKeyActor object`

        - `type: optional "admin_api_key_actor"`

          default: admin_api_key_actor

        - `admin_api_key_id: string`

        - `ip_address: string`

        - `user_agent: string`

      - `ServiceAccountActor object`

        - `type: optional "service_account_actor"`

          default: service_account_actor

        - `ip_address: string`

        - `service_account_id: string`

        - `user_agent: string`

      - `ScimDirectorySyncActor object`

        - `type: optional "scim_directory_sync_actor"`

          default: scim_directory_sync_actor

        - `directory_id: string`

        - `workos_event_id: string`

        - `idp_connection_type: optional string or null`

      - `FederatedIdentityActor object`

        A federated external workload authenticated via a verified OIDC token.

        Carries the verified issuer, subject, and audience claims from the
        presented JWT.

        - `type: optional "federated_identity_actor"`

          default: federated_identity_actor

        - `issuer: string`

        - `subject: string`

        - `audience: optional array of string`

        - `ip_address: optional string or null`

        - `user_agent: optional string or null`

      - `FederatedActor object`

        An external identity asserted by a trusted provider — a cloud-provider
        gateway or a customer-registered federation issuer — acting without an
        Anthropic-provisioned account or service account.

        - `type: optional "federated_actor"`

          default: federated_actor

        - `provider: Aws or Azure or Gcp or Oidc`

          - `Aws object`

            Asserting party: the AWS account the organization is bound to.

            - `type: optional "aws"`

              default: aws

            - `account_id: string`

            - `signed_principal: string`

              The AWS-signed ARN of the IAM principal that requested the token.

          - `Azure object`

            Asserting party: the Azure subscription the organization is bound to.

            - `type: optional "azure"`

              default: azure

            - `subscription_id: string`

          - `Gcp object`

            Asserting party: the GCP project the organization is bound to.

            - `type: optional "gcp"`

              default: gcp

            - `project_number: string`

          - `Oidc object`

            Asserting party: a customer-registered OIDC federation issuer.

            - `type: optional "oidc"`

              default: oidc

            - `issuer: optional string or null`

              The federation issuer's URL. Null when the presented credential failed verification.

        - `ip_address: optional string or null`

        - `subject: optional string or null`

          The provider's verified identifier for the caller; its form depends on the provider.

        - `user_agent: optional string or null`

      - `AttestedDeviceActor object`

        An attested mobile device authenticated via Apple App Attest.

        - `type: optional "attested_device_actor"`

          default: attested_device_actor

        - `external_client_id: string`

        - `kid_hash: string`

        - `ip_address: optional string or null`

        - `user_agent: optional string or null`

    - `user_id: string`

      Tagged ID of the member whose profile picture was removed.

    - `id: optional string`

      Unique identifier for the activity, such as "activity_abcd1234".

    - `created_at: optional string`

      When this activity occurred.

      format: date-time

    - `organization_id: optional string or null`

      ID of the organization this activity is associated with.

    - `organization_uuid: optional string or null`

      Organization UUID where the activity occurred. Null when the activity is not tied to an organization (for example, login and logout events or calls to the Compliance API).
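
The `actor` object is a union distinguished by its `type`, and the `type` tells you which other fields are present. One way to produce a readable label, for example to report who removed a member's profile picture, is sketched below. The choice of which field identifies each variant, the label format, the helper `describe_actor`, and the sample values are assumptions.

```python
# Assumption: the field that best identifies each actor variant.
ACTOR_ID_FIELD = {
    "api_actor": "api_key_id",
    "user_actor": "user_id",
    "unauthenticated_user_actor": "unauthenticated_email_address",
    "anthropic_actor": "email_address",
    "system_actor": "service",
    "agent_actor": "agent_id",
    "admin_api_key_actor": "admin_api_key_id",
    "service_account_actor": "service_account_id",
    "scim_directory_sync_actor": "directory_id",
    "federated_identity_actor": "subject",
    "federated_actor": "subject",
    "attested_device_actor": "external_client_id",
}

# Assumption: the field that identifies each federated asserting party.
PROVIDER_ID_FIELD = {
    "aws": "account_id",
    "azure": "subscription_id",
    "gcp": "project_number",
    "oidc": "issuer",
}


def describe_actor(actor):
    """Hypothetical helper: build a short label such as 'user_actor:<id>'."""
    actor_type = actor.get("type", "unknown_actor")
    # Missing, null, and unrecognized identifiers all fall back to "unknown".
    identifier = actor.get(ACTOR_ID_FIELD.get(actor_type)) or "unknown"
    label = f"{actor_type}:{identifier}"
    if actor_type == "federated_actor":
        # A federated actor nests a second union naming the asserting party.
        provider = actor["provider"]
        kind = provider.get("type", "unknown")
        party = provider.get(PROVIDER_ID_FIELD.get(kind)) or "unknown"
        label += f" via {kind}:{party}"
    return label


# Hypothetical sample record, trimmed to the fields used here.
activity = {
    "type": "org_member_avatar_removed",
    "actor": {"type": "user_actor", "user_id": "example-admin"},
    "user_id": "example-member",
}
summary = f"{describe_actor(activity['actor'])} -> {activity['user_id']}"
```

Note that the top-level `user_id` is the affected member, while the `user_id` inside a `UserActor` belongs to the actor.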

  - `OrgMemberInvitesDisabled object`

    An administrator disabled member invites for the organization.

    - `type: optional "org_member_invites_disabled"`

      default: org_member_invites_disabled

    - `actor: APIActor or UserActor or UnauthenticatedUserActor or 9 more`

      - `APIActor object`

        - `type: optional "api_actor"`

          default: api_actor

        - `api_key_id: string`

        - `ip_address: string`

        - `user_agent: string`

      - `UserActor object`

        - `type: optional "user_actor"`

          default: user_actor

        - `email_address: string`

          format: email

        - `ip_address: string`

        - `user_agent: string`

        - `user_id: string`

      - `UnauthenticatedUserActor object`

        - `type: optional "unauthenticated_user_actor"`

          default: unauthenticated_user_actor

        - `ip_address: string`

        - `user_agent: string`

        - `unauthenticated_email_address: optional string or null`

          format: email

      - `AnthropicActor object`

        - `type: optional "anthropic_actor"`

          default: anthropic_actor

        - `email_address: optional string or null`

          format: email

      - `SystemActor object`

        Automated background processing performed by Anthropic systems, acting
        without a user or customer credential.

        - `type: optional "system_actor"`

          default: system_actor

        - `service: optional string or null`

          Name of the automated process that performed the action, when known.

      - `AgentActor object`

        An agent acting under its own identity rather than a user's.

        - `type: optional "agent_actor"`

          default: agent_actor

        - `agent_id: string`

          The agent's ID, such as "cagt_01HX...".

      - `AdminAPIKeyActor object`

        - `type: optional "admin_api_key_actor"`

          default: admin_api_key_actor

        - `admin_api_key_id: string`

        - `ip_address: string`

        - `user_agent: string`

      - `ServiceAccountActor object`

        - `type: optional "service_account_actor"`

          default: service_account_actor

        - `ip_address: string`

        - `service_account_id: string`

        - `user_agent: string`

      - `ScimDirectorySyncActor object`

        - `type: optional "scim_directory_sync_actor"`

          default: scim_directory_sync_actor

        - `directory_id: string`

        - `workos_event_id: string`

        - `idp_connection_type: optional string or null`

      - `FederatedIdentityActor object`

        A federated external workload authenticated via a verified OIDC token.

        Carries the verified issuer, subject, and audience claims from the
        presented JWT.

        - `type: optional "federated_identity_actor"`

          default: federated_identity_actor

        - `issuer: string`

        - `subject: string`

        - `audience: optional array of string`

        - `ip_address: optional string or null`

        - `user_agent: optional string or null`

      - `FederatedActor object`

        An external identity asserted by a trusted provider — a cloud-provider
        gateway or a customer-registered federation issuer — acting without an
        Anthropic-provisioned account or service account.

        - `type: optional "federated_actor"`

          default: federated_actor

        - `provider: Aws or Azure or Gcp or Oidc`

          - `Aws object`

            Asserting party: the AWS account the organization is bound to.

            - `type: optional "aws"`

              default: aws

            - `account_id: string`

            - `signed_principal: string`

              The AWS-signed ARN of the IAM principal that requested the token.

          - `Azure object`

            Asserting party: the Azure subscription the organization is bound to.

            - `type: optional "azure"`

              default: azure

            - `subscription_id: string`

          - `Gcp object`

            Asserting party: the GCP project the organization is bound to.

            - `type: optional "gcp"`

              default: gcp

            - `project_number: string`

          - `Oidc object`

            Asserting party: a customer-registered OIDC federation issuer.

            - `type: optional "oidc"`

              default: oidc

            - `issuer: optional string or null`

              The federation issuer's URL. Null when the presented credential failed verification.

        - `ip_address: optional string or null`

        - `subject: optional string or null`

          The provider's verified identifier for the caller; its form depends on the provider.

        - `user_agent: optional string or null`

      - `AttestedDeviceActor object`

        An attested mobile device authenticated via Apple App Attest.

        - `type: optional "attested_device_actor"`

          default: attested_device_actor

        - `external_client_id: string`

        - `kid_hash: string`

        - `ip_address: optional string or null`

        - `user_agent: optional string or null`

    - `id: optional string`

      Unique identifier for the activity, such as "activity_abcd1234".

    - `created_at: optional string`

      When this activity occurred.

      format: date-time

    - `organization_id: optional string or null`

      ID of the organization this activity is associated with.

    - `organization_uuid: optional string or null`

      Organization UUID where the activity occurred. Null when the activity is not tied to an organization (for example, login and logout events or calls to the Compliance API).
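
This activity has no boolean field for the new setting; the `type` itself records the direction, paired with `org_member_invites_enabled`. A minimal sketch of a chronological history for one organization, assuming `created_at` is an RFC 3339 timestamp with a UTC offset; the helper `invite_history` and the sample values are hypothetical.

```python
from datetime import datetime

# Whether member invites are allowed after each activity type.
INVITES_ALLOWED = {
    "org_member_invites_disabled": False,
    "org_member_invites_enabled": True,
}


def invite_history(activities, organization_uuid):
    """Hypothetical helper: return (time, allowed) pairs, oldest first."""
    history = []
    for activity in activities:
        allowed = INVITES_ALLOWED.get(activity.get("type"))
        created_at = activity.get("created_at")
        if allowed is None or created_at is None:
            # Skip unrelated types and records that have no timestamp.
            continue
        if activity.get("organization_uuid") != organization_uuid:
            continue
        # Python before 3.11 rejects a trailing "Z", so spell out the offset.
        when = datetime.fromisoformat(created_at.replace("Z", "+00:00"))
        history.append((when, allowed))
    return sorted(history, key=lambda entry: entry[0])


# Hypothetical sample records, listed out of order.
sample = [
    {"type": "org_member_invites_enabled", "organization_uuid": "example-org",
     "created_at": "2025-03-01T00:00:00Z"},
    {"type": "org_member_invites_disabled", "organization_uuid": "example-org",
     "created_at": "2025-01-01T00:00:00Z"},
]
history = invite_history(sample, "example-org")
```

The last entry reflects the most recent recorded change among the fetched activities.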

  - `OrgMemberInvitesEnabled object`

    An administrator enabled member invites for the organization.

    - `type: optional "org_member_invites_enabled"`

      default: org_member_invites_enabled

    - `actor: APIActor or UserActor or UnauthenticatedUserActor or 9 more`

      - `APIActor object`

        - `type: optional "api_actor"`

          default: api_actor

        - `api_key_id: string`

        - `ip_address: string`

        - `user_agent: string`

      - `UserActor object`

        - `type: optional "user_actor"`

          default: user_actor

        - `email_address: string`

          format: email

        - `ip_address: string`

        - `user_agent: string`

        - `user_id: string`

      - `UnauthenticatedUserActor object`

        - `type: optional "unauthenticated_user_actor"`

          default: unauthenticated_user_actor

        - `ip_address: string`

        - `user_agent: string`

        - `unauthenticated_email_address: optional string or null`

          format: email

      - `AnthropicActor object`

        - `type: optional "anthropic_actor"`

          default: anthropic_actor

        - `email_address: optional string or null`

          format: email

      - `SystemActor object`

        Automated background processing performed by Anthropic systems, acting
        without a user or customer credential.

        - `type: optional "system_actor"`

          default: system_actor

        - `service: optional string or null`

          Name of the automated process that performed the action, when known.

      - `AgentActor object`

        An agent acting under its own identity rather than a user's.

        - `type: optional "agent_actor"`

          default: agent_actor

        - `agent_id: string`

          The agent's ID, such as "cagt_01HX...".

      - `AdminAPIKeyActor object`

        - `type: optional "admin_api_key_actor"`

          default: admin_api_key_actor

        - `admin_api_key_id: string`

        - `ip_address: string`

        - `user_agent: string`

      - `ServiceAccountActor object`

        - `type: optional "service_account_actor"`

          default: service_account_actor

        - `ip_address: string`

        - `service_account_id: string`

        - `user_agent: string`

      - `ScimDirectorySyncActor object`

        - `type: optional "scim_directory_sync_actor"`

          default: scim_directory_sync_actor

        - `directory_id: string`

        - `workos_event_id: string`

        - `idp_connection_type: optional string or null`

      - `FederatedIdentityActor object`

        A federated external workload authenticated via a verified OIDC token.

        Carries the verified issuer, subject, and audience claims from the
        presented JWT.

        - `type: optional "federated_identity_actor"`

          default: federated_identity_actor

        - `issuer: string`

        - `subject: string`

        - `audience: optional array of string`

        - `ip_address: optional string or null`

        - `user_agent: optional string or null`

      - `FederatedActor object`

        An external identity asserted by a trusted provider — a cloud-provider
        gateway or a customer-registered federation issuer — acting without an
        Anthropic-provisioned account or service account.

        - `type: optional "federated_actor"`

          default: federated_actor

        - `provider: Aws or Azure or Gcp or Oidc`

          - `Aws object`

            Asserting party: the AWS account the organization is bound to.

            - `type: optional "aws"`

              default: aws

            - `account_id: string`

            - `signed_principal: string`

              The AWS-signed ARN of the IAM principal that requested the token.

          - `Azure object`

            Asserting party: the Azure subscription the organization is bound to.

            - `type: optional "azure"`

              default: azure

            - `subscription_id: string`

          - `Gcp object`

            Asserting party: the GCP project the organization is bound to.

            - `type: optional "gcp"`

              default: gcp

            - `project_number: string`

          - `Oidc object`

            Asserting party: a customer-registered OIDC federation issuer.

            - `type: optional "oidc"`

              default: oidc

            - `issuer: optional string or null`

              The federation issuer's URL. Null when the presented credential failed verification.

        - `ip_address: optional string or null`

        - `subject: optional string or null`

          The provider's verified identifier for the caller; its form depends on the provider.

        - `user_agent: optional string or null`

      - `AttestedDeviceActor object`

        An attested mobile device authenticated via Apple App Attest.

        - `type: optional "attested_device_actor"`

          default: attested_device_actor

        - `external_client_id: string`

        - `kid_hash: string`

        - `ip_address: optional string or null`

        - `user_agent: optional string or null`

    - `id: optional string`

      Unique identifier for the activity, e.g. `activity_abcd1234`.

    - `created_at: optional string`

      When this activity occurred.

      format: date-time

    - `organization_id: optional string or null`

      ID of the organization this activity is associated with.

    - `organization_uuid: optional string or null`

      Organization UUID where the activity occurred. Null when the activity is not tied to an organization (for example, login and logout events or calls to the Compliance API).
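
    The `actor` field is a union whose variants are distinguished by `type`. A minimal sketch of branching on it follows, covering only four of the variants. The schema marks `type` optional. The `Actor` type, the `describeActor` helper, and its output wording are hypothetical.

    ```typescript
    // Hypothetical subset of the actor union; field names come from the schema.
    type Actor =
      | { type?: "api_actor"; api_key_id: string }
      | { type?: "user_actor"; email_address: string; user_id: string }
      | { type?: "system_actor"; service?: string | null }
      | {
          type?: "federated_actor";
          provider: { type?: string };
          subject?: string | null;
        };

    // Hypothetical helper: returns a short label for an actor.
    function describeActor(actor: Actor): string {
      switch (actor.type) {
        case "api_actor":
          return `API key ${actor.api_key_id}`;
        case "user_actor":
          return `user ${actor.email_address}`;
        case "system_actor":
          // `service` is reported only when known.
          return `system process ${actor.service ?? "(unknown)"}`;
        case "federated_actor":
          return `${actor.provider.type ?? "unknown"} identity ${actor.subject ?? "(no subject)"}`;
        default:
          // Reached at runtime for variants this sketch does not model,
          // or when `type` is absent.
          return "unrecognized actor";
      }
    }
    ```

    The `default` branch lets the caller keep working when it receives one of the variants left out of the sketch.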

  - `OrgMembersExported object`

    The organization's member list was exported as CSV.

    - `type: optional "org_members_exported"`

      default: org_members_exported

    - `actor: APIActor or UserActor or UnauthenticatedUserActor or 9 more`

      - `APIActor object`

        - `type: optional "api_actor"`

          default: api_actor

        - `api_key_id: string`

        - `ip_address: string`

        - `user_agent: string`

      - `UserActor object`

        - `type: optional "user_actor"`

          default: user_actor

        - `email_address: string`

          format: email

        - `ip_address: string`

        - `user_agent: string`

        - `user_id: string`

      - `UnauthenticatedUserActor object`

        - `type: optional "unauthenticated_user_actor"`

          default: unauthenticated_user_actor

        - `ip_address: string`

        - `user_agent: string`

        - `unauthenticated_email_address: optional string or null`

          format: email

      - `AnthropicActor object`

        - `type: optional "anthropic_actor"`

          default: anthropic_actor

        - `email_address: optional string or null`

          format: email

      - `SystemActor object`

        Automated background processing performed by Anthropic systems, acting
        without a user or customer credential.

        - `type: optional "system_actor"`

          default: system_actor

        - `service: optional string or null`

          Name of the automated process that performed the action, when known.

      - `AgentActor object`

        An agent acting under its own identity rather than a user's.

        - `type: optional "agent_actor"`

          default: agent_actor

        - `agent_id: string`

          The agent's ID, such as "cagt_01HX...".

      - `AdminAPIKeyActor object`

        - `type: optional "admin_api_key_actor"`

          default: admin_api_key_actor

        - `admin_api_key_id: string`

        - `ip_address: string`

        - `user_agent: string`

      - `ServiceAccountActor object`

        - `type: optional "service_account_actor"`

          default: service_account_actor

        - `ip_address: string`

        - `service_account_id: string`

        - `user_agent: string`

      - `ScimDirectorySyncActor object`

        - `type: optional "scim_directory_sync_actor"`

          default: scim_directory_sync_actor

        - `directory_id: string`

        - `workos_event_id: string`

        - `idp_connection_type: optional string or null`

      - `FederatedIdentityActor object`

        A federated external workload authenticated via a verified OIDC token.

        Carries the verified issuer, subject, and audience claims from the
        presented JWT.

        - `type: optional "federated_identity_actor"`

          default: federated_identity_actor

        - `issuer: string`

        - `subject: string`

        - `audience: optional array of string`

        - `ip_address: optional string or null`

        - `user_agent: optional string or null`

      - `FederatedActor object`

        An external identity asserted by a trusted provider — a cloud-provider
        gateway or a customer-registered federation issuer — acting without an
        Anthropic-provisioned account or service account.

        - `type: optional "federated_actor"`

          default: federated_actor

        - `provider: Aws or Azure or Gcp or Oidc`

          - `Aws object`

            Asserting party: the AWS account the organization is bound to.

            - `type: optional "aws"`

              default: aws

            - `account_id: string`

            - `signed_principal: string`

              The AWS-signed ARN of the IAM principal that requested the token.

          - `Azure object`

            Asserting party: the Azure subscription the organization is bound to.

            - `type: optional "azure"`

              default: azure

            - `subscription_id: string`

          - `Gcp object`

            Asserting party: the GCP project the organization is bound to.

            - `type: optional "gcp"`

              default: gcp

            - `project_number: string`

          - `Oidc object`

            Asserting party: a customer-registered OIDC federation issuer.

            - `type: optional "oidc"`

              default: oidc

            - `issuer: optional string or null`

              The federation issuer's URL. Null when the presented credential failed verification.

        - `ip_address: optional string or null`

        - `subject: optional string or null`

          The provider's verified identifier for the caller; its form depends on the provider.

        - `user_agent: optional string or null`

      - `AttestedDeviceActor object`

        An attested mobile device authenticated via Apple App Attest.

        - `type: optional "attested_device_actor"`

          default: attested_device_actor

        - `external_client_id: string`

        - `kid_hash: string`

        - `ip_address: optional string or null`

        - `user_agent: optional string or null`

    - `id: optional string`

      Unique identifier for the activity, e.g. `activity_abcd1234`.

    - `created_at: optional string`

      When this activity occurred.

      format: date-time

    - `organization_id: optional string or null`

      ID of the organization this activity is associated with.

    - `organization_uuid: optional string or null`

      Organization UUID where the activity occurred. Null when the activity is not tied to an organization (for example, login and logout events or calls to the Compliance API).
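
    One way to audit member exports is to filter the request by type and pull the time and source address from each result. In this sketch, the path and the `activity_types[]` parameter come from this page, and the helper names are hypothetical.

    ```typescript
    // Hypothetical minimal view of an activity; other fields are omitted.
    interface ExportActivity {
      type?: string;
      created_at?: string;
      actor: { type?: string; ip_address?: string | null };
    }

    // Hypothetical helper: builds the request path for one activity type.
    function activitiesPath(type: string): string {
      const key = encodeURIComponent("activity_types[]");
      const query = `${key}=${encodeURIComponent(type)}`;
      return `/v1/compliance/activities?${query}`;
    }

    // Hypothetical helper: one row per member export.
    function exportRows(activities: ExportActivity[]) {
      return activities
        .filter((a) => a.type === "org_members_exported")
        .map((a) => ({
          at: a.created_at ?? null,
          // Some actor variants, such as `system_actor`, have no `ip_address`.
          ip: a.actor.ip_address ?? null,
        }));
    }
    ```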

  - `OrgModelDefaultUpdated object`

    An administrator changed the default model setting for an organization or a role.

    - `type: optional "org_model_default_updated"`

      default: org_model_default_updated

    - `action: "cleared" or "set" or "unspecified"`

      Whether the default model was set or cleared.

      - `"cleared"`

      - `"set"`

      - `"unspecified"`

    - `actor: APIActor or UserActor or UnauthenticatedUserActor or 9 more`

      - `APIActor object`

        - `type: optional "api_actor"`

          default: api_actor

        - `api_key_id: string`

        - `ip_address: string`

        - `user_agent: string`

      - `UserActor object`

        - `type: optional "user_actor"`

          default: user_actor

        - `email_address: string`

          format: email

        - `ip_address: string`

        - `user_agent: string`

        - `user_id: string`

      - `UnauthenticatedUserActor object`

        - `type: optional "unauthenticated_user_actor"`

          default: unauthenticated_user_actor

        - `ip_address: string`

        - `user_agent: string`

        - `unauthenticated_email_address: optional string or null`

          format: email

      - `AnthropicActor object`

        - `type: optional "anthropic_actor"`

          default: anthropic_actor

        - `email_address: optional string or null`

          format: email

      - `SystemActor object`

        Automated background processing performed by Anthropic systems, acting
        without a user or customer credential.

        - `type: optional "system_actor"`

          default: system_actor

        - `service: optional string or null`

          Name of the automated process that performed the action, when known.

      - `AgentActor object`

        An agent acting under its own identity rather than a user's.

        - `type: optional "agent_actor"`

          default: agent_actor

        - `agent_id: string`

          The agent's ID, such as "cagt_01HX...".

      - `AdminAPIKeyActor object`

        - `type: optional "admin_api_key_actor"`

          default: admin_api_key_actor

        - `admin_api_key_id: string`

        - `ip_address: string`

        - `user_agent: string`

      - `ServiceAccountActor object`

        - `type: optional "service_account_actor"`

          default: service_account_actor

        - `ip_address: string`

        - `service_account_id: string`

        - `user_agent: string`

      - `ScimDirectorySyncActor object`

        - `type: optional "scim_directory_sync_actor"`

          default: scim_directory_sync_actor

        - `directory_id: string`

        - `workos_event_id: string`

        - `idp_connection_type: optional string or null`

      - `FederatedIdentityActor object`

        A federated external workload authenticated via a verified OIDC token.

        Carries the verified issuer, subject, and audience claims from the
        presented JWT.

        - `type: optional "federated_identity_actor"`

          default: federated_identity_actor

        - `issuer: string`

        - `subject: string`

        - `audience: optional array of string`

        - `ip_address: optional string or null`

        - `user_agent: optional string or null`

      - `FederatedActor object`

        An external identity asserted by a trusted provider — a cloud-provider
        gateway or a customer-registered federation issuer — acting without an
        Anthropic-provisioned account or service account.

        - `type: optional "federated_actor"`

          default: federated_actor

        - `provider: Aws or Azure or Gcp or Oidc`

          - `Aws object`

            Asserting party: the AWS account the organization is bound to.

            - `type: optional "aws"`

              default: aws

            - `account_id: string`

            - `signed_principal: string`

              The AWS-signed ARN of the IAM principal that requested the token.

          - `Azure object`

            Asserting party: the Azure subscription the organization is bound to.

            - `type: optional "azure"`

              default: azure

            - `subscription_id: string`

          - `Gcp object`

            Asserting party: the GCP project the organization is bound to.

            - `type: optional "gcp"`

              default: gcp

            - `project_number: string`

          - `Oidc object`

            Asserting party: a customer-registered OIDC federation issuer.

            - `type: optional "oidc"`

              default: oidc

            - `issuer: optional string or null`

              The federation issuer's URL. Null when the presented credential failed verification.

        - `ip_address: optional string or null`

        - `subject: optional string or null`

          The provider's verified identifier for the caller; its form depends on the provider.

        - `user_agent: optional string or null`

      - `AttestedDeviceActor object`

        An attested mobile device authenticated via Apple App Attest.

        - `type: optional "attested_device_actor"`

          default: attested_device_actor

        - `external_client_id: string`

        - `kid_hash: string`

        - `ip_address: optional string or null`

        - `user_agent: optional string or null`

    - `override_user_selection: boolean`

      Whether the default is enforced. An enforced default resets members' own model selections at the start of each new conversation.

    - `principal_id: string`

      Tagged ID of the organization or role the default applies to.

    - `principal_type: "org" or "rbac_role" or "unspecified"`

      Whether the default applies to the whole organization or to a single role.

      - `"org"`

      - `"rbac_role"`

      - `"unspecified"`

    - `id: optional string`

      Unique identifier for the activity, e.g. `activity_abcd1234`.

    - `created_at: optional string`

      When this activity occurred.

      format: date-time

    - `default_model: optional string or null`

      The model set as the default, when `action` is `"set"`.

    - `model_access: optional array of object`

      The per-model access overrides set for this principal. Absent when no overrides are configured.

      - `api_name: string`

        The model this access override applies to.

      - `enabled: boolean`

        Whether members of this organization or role may select the model.

      - `max_effort_level: optional string or null`

        The highest effort level members may select for this model, when the level is capped.

    - `organization_id: optional string or null`

      ID of the organization this activity is associated with.

    - `organization_uuid: optional string or null`

      Organization UUID where the activity occurred. Null when the activity is not tied to an organization (for example, login and logout events or calls to the Compliance API).
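
    `action`, `default_model`, `override_user_selection`, and `model_access` are easiest to read together. This minimal sketch summarizes one activity. The field names come from the schema, while the interface, the helper names, and the summary wording are hypothetical.

    ```typescript
    // Hypothetical view of the fields this sketch reads.
    interface ModelDefaultUpdate {
      action: "cleared" | "set" | "unspecified";
      override_user_selection: boolean;
      principal_id: string;
      principal_type: "org" | "rbac_role" | "unspecified";
      default_model?: string | null;
      model_access?: { api_name: string; enabled: boolean }[];
    }

    // Hypothetical helper: one-line summary of the change.
    function summarizeDefault(a: ModelDefaultUpdate): string {
      const scope = `${a.principal_type} ${a.principal_id}`;
      if (a.action === "set") {
        // `default_model` is documented for the "set" action.
        const mode = a.override_user_selection ? "enforced" : "not enforced";
        return `${scope}: default set to ${a.default_model ?? "(not reported)"} (${mode})`;
      }
      return a.action === "cleared"
        ? `${scope}: default cleared`
        : `${scope}: action unspecified`;
    }

    // Hypothetical helper: models that members may not select.
    // An absent `model_access` means no overrides, so the result is empty.
    function disabledModels(a: ModelDefaultUpdate): string[] {
      return (a.model_access ?? []).filter((m) => !m.enabled).map((m) => m.api_name);
    }
    ```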

  - `OrgModelLowAgenticModeUpdated object`

    An administrator turned efficient mode for unified Chat and Cowork on or off for an organization or a role.

    - `type: optional "org_model_low_agentic_mode_updated"`

      default: org_model_low_agentic_mode_updated

    - `actor: APIActor or UserActor or UnauthenticatedUserActor or 9 more`

      - `APIActor object`

        - `type: optional "api_actor"`

          default: api_actor

        - `api_key_id: string`

        - `ip_address: string`

        - `user_agent: string`

      - `UserActor object`

        - `type: optional "user_actor"`

          default: user_actor

        - `email_address: string`

          format: email

        - `ip_address: string`

        - `user_agent: string`

        - `user_id: string`

      - `UnauthenticatedUserActor object`

        - `type: optional "unauthenticated_user_actor"`

          default: unauthenticated_user_actor

        - `ip_address: string`

        - `user_agent: string`

        - `unauthenticated_email_address: optional string or null`

          format: email

      - `AnthropicActor object`

        - `type: optional "anthropic_actor"`

          default: anthropic_actor

        - `email_address: optional string or null`

          format: email

      - `SystemActor object`

        Automated background processing performed by Anthropic systems, acting
        without a user or customer credential.

        - `type: optional "system_actor"`

          default: system_actor

        - `service: optional string or null`

          Name of the automated process that performed the action, when known.

      - `AgentActor object`

        An agent acting under its own identity rather than a user's.

        - `type: optional "agent_actor"`

          default: agent_actor

        - `agent_id: string`

          The agent's ID, such as "cagt_01HX...".

      - `AdminAPIKeyActor object`

        - `type: optional "admin_api_key_actor"`

          default: admin_api_key_actor

        - `admin_api_key_id: string`

        - `ip_address: string`

        - `user_agent: string`

      - `ServiceAccountActor object`

        - `type: optional "service_account_actor"`

          default: service_account_actor

        - `ip_address: string`

        - `service_account_id: string`

        - `user_agent: string`

      - `ScimDirectorySyncActor object`

        - `type: optional "scim_directory_sync_actor"`

          default: scim_directory_sync_actor

        - `directory_id: string`

        - `workos_event_id: string`

        - `idp_connection_type: optional string or null`

      - `FederatedIdentityActor object`

        A federated external workload authenticated via a verified OIDC token.

        Carries the verified issuer, subject, and audience claims from the
        presented JWT.

        - `type: optional "federated_identity_actor"`

          default: federated_identity_actor

        - `issuer: string`

        - `subject: string`

        - `audience: optional array of string`

        - `ip_address: optional string or null`

        - `user_agent: optional string or null`

      - `FederatedActor object`

        An external identity asserted by a trusted provider — a cloud-provider
        gateway or a customer-registered federation issuer — acting without an
        Anthropic-provisioned account or service account.

        - `type: optional "federated_actor"`

          default: federated_actor

        - `provider: Aws or Azure or Gcp or Oidc`

          - `Aws object`

            Asserting party: the AWS account the organization is bound to.

            - `type: optional "aws"`

              default: aws

            - `account_id: string`

            - `signed_principal: string`

              The AWS-signed ARN of the IAM principal that requested the token.

          - `Azure object`

            Asserting party: the Azure subscription the organization is bound to.

            - `type: optional "azure"`

              default: azure

            - `subscription_id: string`

          - `Gcp object`

            Asserting party: the GCP project the organization is bound to.

            - `type: optional "gcp"`

              default: gcp

            - `project_number: string`

          - `Oidc object`

            Asserting party: a customer-registered OIDC federation issuer.

            - `type: optional "oidc"`

              default: oidc

            - `issuer: optional string or null`

              The federation issuer's URL. Null when the presented credential failed verification.

        - `ip_address: optional string or null`

        - `subject: optional string or null`

          The provider's verified identifier for the caller; its form depends on the provider.

        - `user_agent: optional string or null`

      - `AttestedDeviceActor object`

        An attested mobile device authenticated via Apple App Attest.

        - `type: optional "attested_device_actor"`

          default: attested_device_actor

        - `external_client_id: string`

        - `kid_hash: string`

        - `ip_address: optional string or null`

        - `user_agent: optional string or null`

    - `enabled: boolean`

      Whether efficient mode for unified Chat and Cowork is now turned on for the organization or role.

    - `principal_id: string`

      Tagged ID of the organization or role the change applies to.

    - `principal_type: "org" or "rbac_role" or "unspecified"`

      Whether the change applies to the whole organization or to a single role.

      - `"org"`

      - `"rbac_role"`

      - `"unspecified"`

    - `id: optional string`

      Unique identifier for the activity, e.g. `activity_abcd1234`.

    - `created_at: optional string`

      When this activity occurred.

      format: date-time

    - `organization_id: optional string or null`

      ID of the organization this activity is associated with.

    - `organization_uuid: optional string or null`

      Organization UUID where the activity occurred. Null when the activity is not tied to an organization (for example, login and logout events or calls to the Compliance API).
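
    Because `enabled` records the state after the change, the newest activity for a principal indicates its last recorded setting. This sketch assumes the input holds every activity of this type for the period of interest and that activities without `created_at` can be skipped. The helper name and the key format are hypothetical.

    ```typescript
    // Hypothetical view of the fields this sketch reads.
    interface EfficientModeUpdate {
      enabled: boolean;
      principal_id: string;
      principal_type: "org" | "rbac_role" | "unspecified";
      created_at?: string;
    }

    // Hypothetical helper: last recorded `enabled` value per principal.
    function latestState(updates: EfficientModeUpdate[]): Record<string, boolean> {
      const newest: Record<string, number> = {};
      const state: Record<string, boolean> = {};
      for (const u of updates) {
        // Assumption: undated activities cannot be ordered, so skip them.
        if (u.created_at === undefined) continue;
        const key = `${u.principal_type}:${u.principal_id}`; // hypothetical key format
        const at = Date.parse(u.created_at);
        if (newest[key] === undefined || at > newest[key]) {
          newest[key] = at;
          state[key] = u.enabled;
        }
      }
      return state;
    }
    ```

    Comparing timestamps avoids depending on the order in which the feed returns activities.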

  - `OrgModelRouterUpdated object`

    An administrator turned the model router for unified Chat and Cowork on or off for an organization or a role.

    - `type: optional "org_model_router_updated"`

      default: org_model_router_updated

    - `actor: APIActor or UserActor or UnauthenticatedUserActor or 9 more`

      - `APIActor object`

        - `type: optional "api_actor"`

          default: api_actor

        - `api_key_id: string`

        - `ip_address: string`

        - `user_agent: string`

      - `UserActor object`

        - `type: optional "user_actor"`

          default: user_actor

        - `email_address: string`

          format: email

        - `ip_address: string`

        - `user_agent: string`

        - `user_id: string`

      - `UnauthenticatedUserActor object`

        - `type: optional "unauthenticated_user_actor"`

          default: unauthenticated_user_actor

        - `ip_address: string`

        - `user_agent: string`

        - `unauthenticated_email_address: optional string or null`

          format: email

      - `AnthropicActor object`

        - `type: optional "anthropic_actor"`

          default: anthropic_actor

        - `email_address: optional string or null`

          format: email

      - `SystemActor object`

        Automated background processing performed by Anthropic systems, acting
        without a user or customer credential.

        - `type: optional "system_actor"`

          default: system_actor

        - `service: optional string or null`

          Name of the automated process that performed the action, when known.

      - `AgentActor object`

        An agent acting under its own identity rather than a user's.

        - `type: optional "agent_actor"`

          default: agent_actor

        - `agent_id: string`

          The agent's ID, such as "cagt_01HX...".

      - `AdminAPIKeyActor object`

        - `type: optional "admin_api_key_actor"`

          default: admin_api_key_actor

        - `admin_api_key_id: string`

        - `ip_address: string`

        - `user_agent: string`

      - `ServiceAccountActor object`

        - `type: optional "service_account_actor"`

          default: service_account_actor

        - `ip_address: string`

        - `service_account_id: string`

        - `user_agent: string`

      - `ScimDirectorySyncActor object`

        - `type: optional "scim_directory_sync_actor"`

          default: scim_directory_sync_actor

        - `directory_id: string`

        - `workos_event_id: string`

        - `idp_connection_type: optional string or null`

      - `FederatedIdentityActor object`

        A federated external workload authenticated via a verified OIDC token.

        Carries the verified issuer, subject, and audience claims from the
        presented JWT.

        - `type: optional "federated_identity_actor"`

          default: federated_identity_actor

        - `issuer: string`

        - `subject: string`

        - `audience: optional array of string`

        - `ip_address: optional string or null`

        - `user_agent: optional string or null`

      - `FederatedActor object`

        An external identity asserted by a trusted provider — a cloud-provider
        gateway or a customer-registered federation issuer — acting without an
        Anthropic-provisioned account or service account.

        - `type: optional "federated_actor"`

          default: federated_actor

        - `provider: Aws or Azure or Gcp or Oidc`

          - `Aws object`

            Asserting party: the AWS account the organization is bound to.

            - `type: optional "aws"`

              default: aws

            - `account_id: string`

            - `signed_principal: string`

              The AWS-signed ARN of the IAM principal that requested the token.

          - `Azure object`

            Asserting party: the Azure subscription the organization is bound to.

            - `type: optional "azure"`

              default: azure

            - `subscription_id: string`

          - `Gcp object`

            Asserting party: the GCP project the organization is bound to.

            - `type: optional "gcp"`

              default: gcp

            - `project_number: string`

          - `Oidc object`

            Asserting party: a customer-registered OIDC federation issuer.

            - `type: optional "oidc"`

              default: oidc

            - `issuer: optional string or null`

              The federation issuer's URL. Null when the presented credential failed verification.

        - `ip_address: optional string or null`

        - `subject: optional string or null`

          The provider's verified identifier for the caller; its form depends on the provider.

        - `user_agent: optional string or null`

      - `AttestedDeviceActor object`

        An attested mobile device authenticated via Apple App Attest.

        - `type: optional "attested_device_actor"`

          default: attested_device_actor

        - `external_client_id: string`

        - `kid_hash: string`

        - `ip_address: optional string or null`

        - `user_agent: optional string or null`

    - `enabled: boolean`

      Whether the model router for unified Chat and Cowork is now turned on for the organization or role.

    - `principal_id: string`

      Tagged ID of the organization or role the change applies to.

    - `principal_type: "org" or "rbac_role" or "unspecified"`

      Whether the change applies to the whole organization or to a single role.

      - `"org"`

      - `"rbac_role"`

      - `"unspecified"`

    - `id: optional string`

      Unique identifier for the activity, e.g. `activity_abcd1234`.

    - `created_at: optional string`

      When this activity occurred.

      format: date-time

    - `enabled_for_admins: optional boolean or null`

      Whether the model router is now selected for the built-in Admin role. When it is selected, `enabled` is `false`. Null if this update did not change that selection.

    - `enabled_for_owners: optional boolean or null`

      Whether the model router is now selected for the built-in Owner and Primary Owner roles. When it is selected, `enabled` is `false`. Null if this update did not change that selection.

    - `organization_id: optional string or null`

      ID of the organization this activity is associated with.

    - `organization_uuid: optional string or null`

      Organization UUID where the activity occurred. Null when the activity is not tied to an organization (for example, login and logout events or calls to the Compliance API).
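
    `enabled_for_admins` and `enabled_for_owners` each have three states, so a plain truthiness check would treat "not selected" and "unchanged" as the same. This minimal sketch keeps them apart. It reports an omitted field separately from null, and the type and helper names are hypothetical.

    ```typescript
    // Hypothetical view of the fields this sketch reads.
    interface RouterUpdate {
      enabled: boolean;
      enabled_for_admins?: boolean | null;
      enabled_for_owners?: boolean | null;
    }

    type RoleChange = "selected" | "not selected" | "unchanged" | "not reported";

    // Hypothetical helper. Null means this update did not change the selection.
    // An omitted field is reported separately.
    function roleChange(value: boolean | null | undefined): RoleChange {
      if (value === undefined) return "not reported";
      if (value === null) return "unchanged";
      return value ? "selected" : "not selected";
    }

    // Hypothetical helper: reports all three router fields together.
    // `enabled` is false whenever a built-in role is selected, so it does not
    // by itself show that the router is off for admins or owners.
    function describeRouterUpdate(u: RouterUpdate) {
      return {
        enabled: u.enabled,
        admins: roleChange(u.enabled_for_admins),
        owners: roleChange(u.enabled_for_owners),
      };
    }
    ```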

  - `OrgOfficeAgentsOtlpSettingsUpdated object`

    The organization's OpenTelemetry monitoring export settings for Office agents were updated.

    - `type: optional "org_office_agents_otlp_settings_updated"`

      default: org_office_agents_otlp_settings_updated

    - `actor: APIActor or UserActor or UnauthenticatedUserActor or 9 more`

      - `APIActor object`

        - `type: optional "api_actor"`

          default: api_actor

        - `api_key_id: string`

        - `ip_address: string`

        - `user_agent: string`

      - `UserActor object`

        - `type: optional "user_actor"`

          default: user_actor

        - `email_address: string`

          format: email

        - `ip_address: string`

        - `user_agent: string`

        - `user_id: string`

      - `UnauthenticatedUserActor object`

        - `type: optional "unauthenticated_user_actor"`

          default: unauthenticated_user_actor

        - `ip_address: string`

        - `user_agent: string`

        - `unauthenticated_email_address: optional string or null`

          format: email

      - `AnthropicActor object`

        - `type: optional "anthropic_actor"`

          default: anthropic_actor

        - `email_address: optional string or null`

          format: email

      - `SystemActor object`

        Automated background processing performed by Anthropic systems, acting
        without a user or customer credential.

        - `type: optional "system_actor"`

          default: system_actor

        - `service: optional string or null`

          Name of the automated process that performed the action, when known.

      - `AgentActor object`

        An agent acting under its own identity rather than a user's.

        - `type: optional "agent_actor"`

          default: agent_actor

        - `agent_id: string`

          The agent's ID, such as "cagt_01HX...".

      - `AdminAPIKeyActor object`

        - `type: optional "admin_api_key_actor"`

          default: admin_api_key_actor

        - `admin_api_key_id: string`

        - `ip_address: string`

        - `user_agent: string`

      - `ServiceAccountActor object`

        - `type: optional "service_account_actor"`

          default: service_account_actor

        - `ip_address: string`

        - `service_account_id: string`

        - `user_agent: string`

      - `ScimDirectorySyncActor object`

        - `type: optional "scim_directory_sync_actor"`

          default: scim_directory_sync_actor

        - `directory_id: string`

        - `workos_event_id: string`

        - `idp_connection_type: optional string or null`

      - `FederatedIdentityActor object`

        A federated external workload authenticated via a verified OIDC token.

        Carries the verified issuer, subject, and audience claims from the
        presented JWT.

        - `type: optional "federated_identity_actor"`

          default: federated_identity_actor

        - `issuer: string`

        - `subject: string`

        - `audience: optional array of string`

        - `ip_address: optional string or null`

        - `user_agent: optional string or null`

      - `FederatedActor object`

        An external identity asserted by a trusted provider — a cloud-provider
        gateway or a customer-registered federation issuer — acting without an
        Anthropic-provisioned account or service account.

        - `type: optional "federated_actor"`

          default: federated_actor

        - `provider: Aws or Azure or Gcp or Oidc`

          - `Aws object`

            Asserting party: the AWS account the organization is bound to.

            - `type: optional "aws"`

              default: aws

            - `account_id: string`

            - `signed_principal: string`

              The AWS-signed ARN of the IAM principal that requested the token.

          - `Azure object`

            Asserting party: the Azure subscription the organization is bound to.

            - `type: optional "azure"`

              default: azure

            - `subscription_id: string`

          - `Gcp object`

            Asserting party: the GCP project the organization is bound to.

            - `type: optional "gcp"`

              default: gcp

            - `project_number: string`

          - `Oidc object`

            Asserting party: a customer-registered OIDC federation issuer.

            - `type: optional "oidc"`

              default: oidc

            - `issuer: optional string or null`

              The federation issuer's URL. Null when the presented credential failed verification.

        - `ip_address: optional string or null`

        - `subject: optional string or null`

          The provider's verified identifier for the caller; its form depends on the provider.

        - `user_agent: optional string or null`

      - `AttestedDeviceActor object`

        An attested mobile device authenticated via Apple App Attest.

        - `type: optional "attested_device_actor"`

          default: attested_device_actor

        - `external_client_id: string`

        - `kid_hash: string`

        - `ip_address: optional string or null`

        - `user_agent: optional string or null`

    - `id: optional string`

      Unique identifier for the activity, e.g. `activity_abcd1234`.

    - `created_at: optional string`

      When this activity occurred.

      format: date-time

    - `new_otlp_protocol: optional string or null`

      The OpenTelemetry export protocol after the change. Null if the protocol is unset or was not itself modified by this update.

    - `organization_id: optional string or null`

      ID of the organization this activity is associated with.

    - `organization_uuid: optional string or null`

      Organization UUID where the activity occurred. Null when the activity is not tied to an organization (for example, login and logout events or calls to the Compliance API).

    - `otlp_endpoint_change: optional "changed" or "cleared" or "set" or "unspecified" or null`

      Whether the OpenTelemetry export endpoint was set, changed, or cleared. `"set"` is recorded when an endpoint is saved where there was none, `"changed"` when a saved endpoint is replaced by a different value, and `"cleared"` when a saved endpoint is removed. Null if this update did not modify the endpoint. The endpoint itself is never included.

      - `"changed"`

      - `"cleared"`

      - `"set"`

      - `"unspecified"`

    - `otlp_headers_change: optional "cleared" or "set" or "unspecified" or null`

      Whether the OpenTelemetry export headers were set or cleared. `"set"` is recorded for any non-empty submission, including resubmission of an unchanged value. Header values are never included. Null if this update did not set or clear the headers.

      - `"cleared"`

      - `"set"`

      - `"unspecified"`

    - `previous_otlp_protocol: optional string or null`

      The OpenTelemetry export protocol before the change. Null if the protocol was previously unset or was not itself modified by this update.
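
The OpenTelemetry fields above use null to mean "not touched by this update" (for the protocol fields, null can also mean the protocol is unset), so a consumer has to check each one separately. The following is a minimal sketch of turning them into a readable summary, assuming the activity has already been parsed from JSON into a `dict`. The helper name `describe_otlp_update` and the protocol value `"grpc"` are hypothetical.

```python
def describe_otlp_update(activity: dict) -> list:
    """Hypothetical helper: list the OTLP settings this update touched."""
    changes = []

    # Null means the endpoint was not modified.
    endpoint = activity.get("otlp_endpoint_change")
    if endpoint is not None:
        changes.append(f"endpoint {endpoint}")

    # "set" may also mean an unchanged value was resubmitted.
    headers = activity.get("otlp_headers_change")
    if headers is not None:
        changes.append(f"headers {headers}")

    # When both values are null there is no protocol change to report.
    old = activity.get("previous_otlp_protocol")
    new = activity.get("new_otlp_protocol")
    if old != new:
        changes.append(f"protocol {old or 'unset'} -> {new or 'unset'}")

    return changes


# "grpc" is only an illustrative protocol value.
example = {
    "otlp_endpoint_change": "set",
    "otlp_headers_change": None,
    "previous_otlp_protocol": None,
    "new_otlp_protocol": "grpc",
}
print(describe_otlp_update(example))
```

Because endpoint and header values are never included, a summary like this can say that a setting changed but not what it changed to.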

  - `OrgParentJoinProposalCreated object`

    A proposal for an organization to join a parent organization was created.

    - `type: optional "org_parent_join_proposal_created"`

      default: org_parent_join_proposal_created

    - `actor: APIActor or UserActor or UnauthenticatedUserActor or 9 more`

      - `APIActor object`

        - `type: optional "api_actor"`

          default: api_actor

        - `api_key_id: string`

        - `ip_address: string`

        - `user_agent: string`

      - `UserActor object`

        - `type: optional "user_actor"`

          default: user_actor

        - `email_address: string`

          format: email

        - `ip_address: string`

        - `user_agent: string`

        - `user_id: string`

      - `UnauthenticatedUserActor object`

        - `type: optional "unauthenticated_user_actor"`

          default: unauthenticated_user_actor

        - `ip_address: string`

        - `user_agent: string`

        - `unauthenticated_email_address: optional string or null`

          format: email

      - `AnthropicActor object`

        - `type: optional "anthropic_actor"`

          default: anthropic_actor

        - `email_address: optional string or null`

          format: email

      - `SystemActor object`

        Automated background processing performed by Anthropic systems, acting
        without a user or customer credential.

        - `type: optional "system_actor"`

          default: system_actor

        - `service: optional string or null`

          Name of the automated process that performed the action, when known.

      - `AgentActor object`

        An agent acting under its own identity rather than a user's.

        - `type: optional "agent_actor"`

          default: agent_actor

        - `agent_id: string`

          The agent's ID, such as "cagt_01HX...".

      - `AdminAPIKeyActor object`

        - `type: optional "admin_api_key_actor"`

          default: admin_api_key_actor

        - `admin_api_key_id: string`

        - `ip_address: string`

        - `user_agent: string`

      - `ServiceAccountActor object`

        - `type: optional "service_account_actor"`

          default: service_account_actor

        - `ip_address: string`

        - `service_account_id: string`

        - `user_agent: string`

      - `ScimDirectorySyncActor object`

        - `type: optional "scim_directory_sync_actor"`

          default: scim_directory_sync_actor

        - `directory_id: string`

        - `workos_event_id: string`

        - `idp_connection_type: optional string or null`

      - `FederatedIdentityActor object`

        A federated external workload authenticated via a verified OIDC token.

        Carries the verified issuer, subject, and audience claims from the
        presented JWT.

        - `type: optional "federated_identity_actor"`

          default: federated_identity_actor

        - `issuer: string`

        - `subject: string`

        - `audience: optional array of string`

        - `ip_address: optional string or null`

        - `user_agent: optional string or null`

      - `FederatedActor object`

        An external identity asserted by a trusted provider — a cloud-provider
        gateway or a customer-registered federation issuer — acting without an
        Anthropic-provisioned account or service account.

        - `type: optional "federated_actor"`

          default: federated_actor

        - `provider: Aws or Azure or Gcp or Oidc`

          - `Aws object`

            Asserting party: the AWS account the organization is bound to.

            - `type: optional "aws"`

              default: aws

            - `account_id: string`

            - `signed_principal: string`

              The AWS-signed ARN of the IAM principal that requested the token.

          - `Azure object`

            Asserting party: the Azure subscription the organization is bound to.

            - `type: optional "azure"`

              default: azure

            - `subscription_id: string`

          - `Gcp object`

            Asserting party: the GCP project the organization is bound to.

            - `type: optional "gcp"`

              default: gcp

            - `project_number: string`

          - `Oidc object`

            Asserting party: a customer-registered OIDC federation issuer.

            - `type: optional "oidc"`

              default: oidc

            - `issuer: optional string or null`

              The federation issuer's URL. Null when the presented credential failed verification.

        - `ip_address: optional string or null`

        - `subject: optional string or null`

          The provider's verified identifier for the caller; its form depends on the provider.

        - `user_agent: optional string or null`

      - `AttestedDeviceActor object`

        An attested mobile device authenticated via Apple App Attest.

        - `type: optional "attested_device_actor"`

          default: attested_device_actor

        - `external_client_id: string`

        - `kid_hash: string`

        - `ip_address: optional string or null`

        - `user_agent: optional string or null`

    - `id: optional string`

      Unique identifier for the activity, e.g. `activity_abcd1234`.

    - `created_at: optional string`

      When this activity occurred.

      format: date-time

    - `incoming_organization_uuid: optional string or null`

      The UUID of the organization proposed to join the parent organization. Not set on events recorded before this field existed.

    - `organization_id: optional string or null`

      ID of the organization this activity is associated with.

    - `organization_uuid: optional string or null`

      Organization UUID where the activity occurred. Null when the activity is not tied to an organization (for example, login and logout events or calls to the Compliance API).

    - `incoming_organization_id: optional string or null`

      **Deprecated**

      The ID of the organization proposed to join the parent organization, e.g. "org_01HX...". Not set on events recorded before this field existed. Use `incoming_organization_uuid` instead.
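
A join-proposal event may carry the current field, the deprecated field, or neither (on older events). One way to handle all three cases is sketched here, assuming a parsed JSON `dict`; the helper name `incoming_organization` and the sample values are hypothetical.

```python
def incoming_organization(activity: dict):
    """Hypothetical helper: return (kind, value) for the joining organization."""
    # Prefer the non-deprecated UUID field.
    uuid = activity.get("incoming_organization_uuid")
    if uuid is not None:
        return ("uuid", uuid)

    # Fall back to the deprecated ID field if it is the only one present.
    legacy_id = activity.get("incoming_organization_id")
    if legacy_id is not None:
        return ("id", legacy_id)

    # Events recorded before these fields existed carry neither.
    return None


# Assumption: both values below are made-up placeholders.
event = {
    "type": "org_parent_join_proposal_created",
    "incoming_organization_uuid": "00000000-0000-0000-0000-000000000001",
    "incoming_organization_id": "org_example",
}
print(incoming_organization(event))
```

Returning the kind alongside the value keeps callers from comparing a UUID against an organization ID by mistake.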

  - `OrgParentSearchPerformed object`

    An organization parent search was performed.

    - `type: optional "org_parent_search_performed"`

      default: org_parent_search_performed

    - `actor: APIActor or UserActor or UnauthenticatedUserActor or 9 more`

      - `APIActor object`

        - `type: optional "api_actor"`

          default: api_actor

        - `api_key_id: string`

        - `ip_address: string`

        - `user_agent: string`

      - `UserActor object`

        - `type: optional "user_actor"`

          default: user_actor

        - `email_address: string`

          format: email

        - `ip_address: string`

        - `user_agent: string`

        - `user_id: string`

      - `UnauthenticatedUserActor object`

        - `type: optional "unauthenticated_user_actor"`

          default: unauthenticated_user_actor

        - `ip_address: string`

        - `user_agent: string`

        - `unauthenticated_email_address: optional string or null`

          format: email

      - `AnthropicActor object`

        - `type: optional "anthropic_actor"`

          default: anthropic_actor

        - `email_address: optional string or null`

          format: email

      - `SystemActor object`

        Automated background processing performed by Anthropic systems, acting
        without a user or customer credential.

        - `type: optional "system_actor"`

          default: system_actor

        - `service: optional string or null`

          Name of the automated process that performed the action, when known.

      - `AgentActor object`

        An agent acting under its own identity rather than a user's.

        - `type: optional "agent_actor"`

          default: agent_actor

        - `agent_id: string`

          The agent's ID, such as "cagt_01HX...".

      - `AdminAPIKeyActor object`

        - `type: optional "admin_api_key_actor"`

          default: admin_api_key_actor

        - `admin_api_key_id: string`

        - `ip_address: string`

        - `user_agent: string`

      - `ServiceAccountActor object`

        - `type: optional "service_account_actor"`

          default: service_account_actor

        - `ip_address: string`

        - `service_account_id: string`

        - `user_agent: string`

      - `ScimDirectorySyncActor object`

        - `type: optional "scim_directory_sync_actor"`

          default: scim_directory_sync_actor

        - `directory_id: string`

        - `workos_event_id: string`

        - `idp_connection_type: optional string or null`

      - `FederatedIdentityActor object`

        A federated external workload authenticated via a verified OIDC token.

        Carries the verified issuer, subject, and audience claims from the
        presented JWT.

        - `type: optional "federated_identity_actor"`

          default: federated_identity_actor

        - `issuer: string`

        - `subject: string`

        - `audience: optional array of string`

        - `ip_address: optional string or null`

        - `user_agent: optional string or null`

      - `FederatedActor object`

        An external identity asserted by a trusted provider — a cloud-provider
        gateway or a customer-registered federation issuer — acting without an
        Anthropic-provisioned account or service account.

        - `type: optional "federated_actor"`

          default: federated_actor

        - `provider: Aws or Azure or Gcp or Oidc`

          - `Aws object`

            Asserting party: the AWS account the organization is bound to.

            - `type: optional "aws"`

              default: aws

            - `account_id: string`

            - `signed_principal: string`

              The AWS-signed ARN of the IAM principal that requested the token.

          - `Azure object`

            Asserting party: the Azure subscription the organization is bound to.

            - `type: optional "azure"`

              default: azure

            - `subscription_id: string`

          - `Gcp object`

            Asserting party: the GCP project the organization is bound to.

            - `type: optional "gcp"`

              default: gcp

            - `project_number: string`

          - `Oidc object`

            Asserting party: a customer-registered OIDC federation issuer.

            - `type: optional "oidc"`

              default: oidc

            - `issuer: optional string or null`

              The federation issuer's URL. Null when the presented credential failed verification.

        - `ip_address: optional string or null`

        - `subject: optional string or null`

          The provider's verified identifier for the caller; its form depends on the provider.

        - `user_agent: optional string or null`

      - `AttestedDeviceActor object`

        An attested mobile device authenticated via Apple App Attest.

        - `type: optional "attested_device_actor"`

          default: attested_device_actor

        - `external_client_id: string`

        - `kid_hash: string`

        - `ip_address: optional string or null`

        - `user_agent: optional string or null`

    - `id: optional string`

      Unique identifier for the activity, e.g. `activity_abcd1234`.

    - `created_at: optional string`

      When this activity occurred.

      format: date-time

    - `organization_id: optional string or null`

      ID of the organization this activity is associated with.

    - `organization_uuid: optional string or null`

      Organization UUID where the activity occurred. Null when the activity is not tied to an organization (for example, login and logout events or calls to the Compliance API).
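
The `actor` field is a union whose variants are told apart by `type`, and the field that identifies the caller depends on the variant. A minimal sketch of producing one label per actor follows. The field names come from the schema above, but the choice of which field to treat as the identifier, the names `ID_FIELD` and `actor_label`, and the sample values are assumptions.

```python
# Assumption: the field chosen per actor type is one reasonable identifier,
# not a mapping defined by the API.
# `anthropic_actor` has no entry because its `email_address` is always null.
ID_FIELD = {
    "api_actor": "api_key_id",
    "user_actor": "user_id",
    "unauthenticated_user_actor": "unauthenticated_email_address",
    "system_actor": "service",
    "agent_actor": "agent_id",
    "admin_api_key_actor": "admin_api_key_id",
    "service_account_actor": "service_account_id",
    "scim_directory_sync_actor": "directory_id",
    "federated_identity_actor": "subject",
    "federated_actor": "subject",
    "attested_device_actor": "external_client_id",
}


def actor_label(actor: dict) -> str:
    """Hypothetical helper: format an actor as '<type>:<identifier>'."""
    kind = actor.get("type")
    field = ID_FIELD.get(kind)
    if field is None:
        # `type` is optional, and unlisted types are handled defensively.
        return f"{kind or 'unknown'}:?"
    # Some identifying fields are optional or nullable.
    return f"{kind}:{actor.get(field) or '?'}"


print(actor_label({"type": "user_actor", "user_id": "user_example"}))
```

A lookup table keeps the dispatch in one place, and the fallback branch avoids raising on an actor the table does not cover.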

  - `OrgProductDataDeletionRequested object`

    Deletion of a product's data for all members of the organization was requested.

    - `type: optional "org_product_data_deletion_requested"`

      default: org_product_data_deletion_requested

    - `actor: APIActor or UserActor or UnauthenticatedUserActor or 9 more`

      - `APIActor object`

        - `type: optional "api_actor"`

          default: api_actor

        - `api_key_id: string`

        - `ip_address: string`

        - `user_agent: string`

      - `UserActor object`

        - `type: optional "user_actor"`

          default: user_actor

        - `email_address: string`

          format: email

        - `ip_address: string`

        - `user_agent: string`

        - `user_id: string`

      - `UnauthenticatedUserActor object`

        - `type: optional "unauthenticated_user_actor"`

          default: unauthenticated_user_actor

        - `ip_address: string`

        - `user_agent: string`

        - `unauthenticated_email_address: optional string or null`

          format: email

      - `AnthropicActor object`

        - `type: optional "anthropic_actor"`

          default: anthropic_actor

        - `email_address: optional string or null`

          format: email

      - `SystemActor object`

        Automated background processing performed by Anthropic systems, acting
        without a user or customer credential.

        - `type: optional "system_actor"`

          default: system_actor

        - `service: optional string or null`

          Name of the automated process that performed the action, when known.

      - `AgentActor object`

        An agent acting under its own identity rather than a user's.

        - `type: optional "agent_actor"`

          default: agent_actor

        - `agent_id: string`

          The agent's ID, such as "cagt_01HX...".

      - `AdminAPIKeyActor object`

        - `type: optional "admin_api_key_actor"`

          default: admin_api_key_actor

        - `admin_api_key_id: string`

        - `ip_address: string`

        - `user_agent: string`

      - `ServiceAccountActor object`

        - `type: optional "service_account_actor"`

          default: service_account_actor

        - `ip_address: string`

        - `service_account_id: string`

        - `user_agent: string`

      - `ScimDirectorySyncActor object`

        - `type: optional "scim_directory_sync_actor"`

          default: scim_directory_sync_actor

        - `directory_id: string`

        - `workos_event_id: string`

        - `idp_connection_type: optional string or null`

      - `FederatedIdentityActor object`

        A federated external workload authenticated via a verified OIDC token.

        Carries the verified issuer, subject, and audience claims from the
        presented JWT.

        - `type: optional "federated_identity_actor"`

          default: federated_identity_actor

        - `issuer: string`

        - `subject: string`

        - `audience: optional array of string`

        - `ip_address: optional string or null`

        - `user_agent: optional string or null`

      - `FederatedActor object`

        An external identity asserted by a trusted provider — a cloud-provider
        gateway or a customer-registered federation issuer — acting without an
        Anthropic-provisioned account or service account.

        - `type: optional "federated_actor"`

          default: federated_actor

        - `provider: Aws or Azure or Gcp or Oidc`

          - `Aws object`

            Asserting party: the AWS account the organization is bound to.

            - `type: optional "aws"`

              default: aws

            - `account_id: string`

            - `signed_principal: string`

              The AWS-signed ARN of the IAM principal that requested the token.

          - `Azure object`

            Asserting party: the Azure subscription the organization is bound to.

            - `type: optional "azure"`

              default: azure

            - `subscription_id: string`

          - `Gcp object`

            Asserting party: the GCP project the organization is bound to.

            - `type: optional "gcp"`

              default: gcp

            - `project_number: string`

          - `Oidc object`

            Asserting party: a customer-registered OIDC federation issuer.

            - `type: optional "oidc"`

              default: oidc

            - `issuer: optional string or null`

              The federation issuer's URL. Null when the presented credential failed verification.

        - `ip_address: optional string or null`

        - `subject: optional string or null`

          The provider's verified identifier for the caller; its form depends on the provider.

        - `user_agent: optional string or null`

      - `AttestedDeviceActor object`

        An attested mobile device authenticated via Apple App Attest.

        - `type: optional "attested_device_actor"`

          default: attested_device_actor

        - `external_client_id: string`

        - `kid_hash: string`

        - `ip_address: optional string or null`

        - `user_agent: optional string or null`

    - `product: "claude_duet" or "unspecified"`

      The product whose data is to be deleted.

      - `"claude_duet"`

      - `"unspecified"`

    - `id: optional string`

      Unique identifier for the activity, e.g. `activity_abcd1234`.

    - `created_at: optional string`

      When this activity occurred.

      format: date-time

    - `organization_id: optional string or null`

      ID of the organization this activity is associated with.

    - `organization_uuid: optional string or null`

      Organization UUID where the activity occurred. Null when the activity is not tied to an organization (for example, login and logout events or calls to the Compliance API).
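
To audit deletion requests, a client could filter the feed on this type with `activity_types[]` and then group the results by `product`. The sketch here only builds the request path and groups already-parsed activities; authentication, the HTTP call, and paging are left out. The helper names and the sample IDs are hypothetical.

```python
from collections import defaultdict
from urllib.parse import urlencode

DELETION_TYPE = "org_product_data_deletion_requested"


def activities_path(types: list) -> str:
    """Hypothetical helper: repeat activity_types[] once per requested type."""
    query = urlencode([("activity_types[]", t) for t in types])
    return f"/v1/compliance/activities?{query}"


def deletions_by_product(activities: list) -> dict:
    """Hypothetical helper: map each product to its deletion-request IDs."""
    grouped = defaultdict(list)
    for activity in activities:
        if activity.get("type") == DELETION_TYPE:
            # `product` is required on this type; `id` is optional.
            grouped[activity["product"]].append(activity.get("id"))
    return dict(grouped)


# Assumption: sample IDs are placeholders.
page = [
    {"type": DELETION_TYPE, "product": "claude_duet", "id": "activity_1"},
    {"type": DELETION_TYPE, "product": "unspecified", "id": "activity_2"},
]
print(activities_path([DELETION_TYPE]))
print(deletions_by_product(page))
```

`urlencode` percent-encodes the square brackets in the parameter name as `%5B%5D`.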

  - `OrgPurviewSensitivityLabelUpdated object`

    A Microsoft Purview sensitivity label was added to or removed from the organization's list of blocked labels.

    - `type: optional "org_purview_sensitivity_label_updated"`

      default: org_purview_sensitivity_label_updated

    - `action: "blocked" or "unblocked" or "unspecified"`

      `"blocked"` when the label was added to the organization's list of blocked labels; `"unblocked"` when it was removed from that list, either individually or as part of unlinking the tenant.

      - `"blocked"`

      - `"unblocked"`

      - `"unspecified"`

    - `actor: APIActor or UserActor or UnauthenticatedUserActor or 9 more`

      - `APIActor object`

        - `type: optional "api_actor"`

          default: api_actor

        - `api_key_id: string`

        - `ip_address: string`

        - `user_agent: string`

      - `UserActor object`

        - `type: optional "user_actor"`

          default: user_actor

        - `email_address: string`

          format: email

        - `ip_address: string`

        - `user_agent: string`

        - `user_id: string`

      - `UnauthenticatedUserActor object`

        - `type: optional "unauthenticated_user_actor"`

          default: unauthenticated_user_actor

        - `ip_address: string`

        - `user_agent: string`

        - `unauthenticated_email_address: optional string or null`

          format: email

      - `AnthropicActor object`

        - `type: optional "anthropic_actor"`

          default: anthropic_actor

        - `email_address: optional string or null`

          format: email

      - `SystemActor object`

        Automated background processing performed by Anthropic systems, acting
        without a user or customer credential.

        - `type: optional "system_actor"`

          default: system_actor

        - `service: optional string or null`

          Name of the automated process that performed the action, when known.

      - `AgentActor object`

        An agent acting under its own identity rather than a user's.

        - `type: optional "agent_actor"`

          default: agent_actor

        - `agent_id: string`

          The agent's ID, such as "cagt_01HX...".

      - `AdminAPIKeyActor object`

        - `type: optional "admin_api_key_actor"`

          default: admin_api_key_actor

        - `admin_api_key_id: string`

        - `ip_address: string`

        - `user_agent: string`

      - `ServiceAccountActor object`

        - `type: optional "service_account_actor"`

          default: service_account_actor

        - `ip_address: string`

        - `service_account_id: string`

        - `user_agent: string`

      - `ScimDirectorySyncActor object`

        - `type: optional "scim_directory_sync_actor"`

          default: scim_directory_sync_actor

        - `directory_id: string`

        - `workos_event_id: string`

        - `idp_connection_type: optional string or null`

      - `FederatedIdentityActor object`

        A federated external workload authenticated via a verified OIDC token.

        Carries the verified issuer, subject, and audience claims from the
        presented JWT.

        - `type: optional "federated_identity_actor"`

          default: federated_identity_actor

        - `issuer: string`

        - `subject: string`

        - `audience: optional array of string`

        - `ip_address: optional string or null`

        - `user_agent: optional string or null`

      - `FederatedActor object`

        An external identity asserted by a trusted provider — a cloud-provider
        gateway or a customer-registered federation issuer — acting without an
        Anthropic-provisioned account or service account.

        - `type: optional "federated_actor"`

          default: federated_actor

        - `provider: Aws or Azure or Gcp or Oidc`

          - `Aws object`

            Asserting party: the AWS account the organization is bound to.

            - `type: optional "aws"`

              default: aws

            - `account_id: string`

            - `signed_principal: string`

              The AWS-signed ARN of the IAM principal that requested the token.

          - `Azure object`

            Asserting party: the Azure subscription the organization is bound to.

            - `type: optional "azure"`

              default: azure

            - `subscription_id: string`

          - `Gcp object`

            Asserting party: the GCP project the organization is bound to.

            - `type: optional "gcp"`

              default: gcp

            - `project_number: string`

          - `Oidc object`

            Asserting party: a customer-registered OIDC federation issuer.

            - `type: optional "oidc"`

              default: oidc

            - `issuer: optional string or null`

              The federation issuer's URL. Null when the presented credential failed verification.

        - `ip_address: optional string or null`

        - `subject: optional string or null`

          The provider's verified identifier for the caller; its form depends on the provider.

        - `user_agent: optional string or null`

      - `AttestedDeviceActor object`

        An attested mobile device authenticated via Apple App Attest.

        - `type: optional "attested_device_actor"`

          default: attested_device_actor

        - `external_client_id: string`

        - `kid_hash: string`

        - `ip_address: optional string or null`

        - `user_agent: optional string or null`

    - `entra_tenant_id: string`

      Directory (tenant) ID of the Microsoft Entra tenant that the label belongs to.

    - `label_id: string`

      ID of the sensitivity label in Microsoft Purview.

    - `id: optional string`

      Unique identifier for the activity, e.g. `activity_abcd1234`.

    - `created_at: optional string`

      When this activity occurred.

      format: date-time

    - `organization_id: optional string or null`

      ID of the organization this activity is associated with.

    - `organization_uuid: optional string or null`

      Organization UUID where the activity occurred. Null when the activity is not tied to an organization (for example, login and logout events or calls to the Compliance API).
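
Each event records a single add or remove, so the blocked list at a point in time can be approximated by replaying events in order. This is a minimal sketch, assuming the input covers one organization's full history, every event has `created_at` set, and timestamps are ISO 8601 with a UTC offset or `Z`. The helper name `blocked_labels` and the sample values are hypothetical.

```python
from datetime import datetime


def blocked_labels(activities: list) -> set:
    """Hypothetical helper: replay label events into (tenant, label) pairs."""

    def when(activity: dict) -> datetime:
        # Assumption: created_at is present. Normalize "Z" for older Pythons.
        return datetime.fromisoformat(activity["created_at"].replace("Z", "+00:00"))

    blocked = set()
    for activity in sorted(activities, key=when):
        key = (activity["entra_tenant_id"], activity["label_id"])
        if activity["action"] == "blocked":
            blocked.add(key)
        elif activity["action"] == "unblocked":
            blocked.discard(key)
        # "unspecified" carries no direction, so it leaves the set unchanged.
    return blocked


# Assumption: tenant and label IDs are placeholders; input order is arbitrary.
events = [
    {"action": "unblocked", "entra_tenant_id": "t1", "label_id": "a",
     "created_at": "2025-01-03T00:00:00Z"},
    {"action": "blocked", "entra_tenant_id": "t1", "label_id": "a",
     "created_at": "2025-01-01T00:00:00Z"},
    {"action": "blocked", "entra_tenant_id": "t1", "label_id": "b",
     "created_at": "2025-01-02T00:00:00Z"},
]
print(blocked_labels(events))
```

Keying on both `entra_tenant_id` and `label_id` keeps labels from different tenants separate.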

  - `OrgSSOAddInitiated object`

    Organization SSO setup was initiated.

    - `type: optional "org_sso_add_initiated"`

      default: org_sso_add_initiated

    - `actor: APIActor or UserActor or UnauthenticatedUserActor or 9 more`

      - `APIActor object`

        - `type: optional "api_actor"`

          default: api_actor

        - `api_key_id: string`

        - `ip_address: string`

        - `user_agent: string`

      - `UserActor object`

        - `type: optional "user_actor"`

          default: user_actor

        - `email_address: string`

          format: email

        - `ip_address: string`

        - `user_agent: string`

        - `user_id: string`

      - `UnauthenticatedUserActor object`

        - `type: optional "unauthenticated_user_actor"`

          default: unauthenticated_user_actor

        - `ip_address: string`

        - `user_agent: string`

        - `unauthenticated_email_address: optional string or null`

          format: email

      - `AnthropicActor object`

        - `type: optional "anthropic_actor"`

          default: anthropic_actor

        - `email_address: optional string or null`

          format: email

      - `SystemActor object`

        Automated background processing performed by Anthropic systems, acting
        without a user or customer credential.

        - `type: optional "system_actor"`

          default: system_actor

        - `service: optional string or null`

          Name of the automated process that performed the action, when known.

      - `AgentActor object`

        An agent acting under its own identity rather than a user's.

        - `type: optional "agent_actor"`

          default: agent_actor

        - `agent_id: string`

          The agent's ID, such as "cagt_01HX...".

      - `AdminAPIKeyActor object`

        - `type: optional "admin_api_key_actor"`

          default: admin_api_key_actor

        - `admin_api_key_id: string`

        - `ip_address: string`

        - `user_agent: string`

      - `ServiceAccountActor object`

        - `type: optional "service_account_actor"`

          default: service_account_actor

        - `ip_address: string`

        - `service_account_id: string`

        - `user_agent: string`

      - `ScimDirectorySyncActor object`

        - `type: optional "scim_directory_sync_actor"`

          default: scim_directory_sync_actor

        - `directory_id: string`

        - `workos_event_id: string`

        - `idp_connection_type: optional string or null`

      - `FederatedIdentityActor object`

        A federated external workload authenticated via a verified OIDC token.

        Carries the verified issuer, subject, and audience claims from the
        presented JWT.

        - `type: optional "federated_identity_actor"`

          default: federated_identity_actor

        - `issuer: string`

        - `subject: string`

        - `audience: optional array of string`

        - `ip_address: optional string or null`

        - `user_agent: optional string or null`

      - `FederatedActor object`

        An external identity asserted by a trusted provider — a cloud-provider
        gateway or a customer-registered federation issuer — acting without an
        Anthropic-provisioned account or service account.

        - `type: optional "federated_actor"`

          default: federated_actor

        - `provider: Aws or Azure or Gcp or Oidc`

          - `Aws object`

            Asserting party: the AWS account the organization is bound to.

            - `type: optional "aws"`

              default: aws

            - `account_id: string`

            - `signed_principal: string`

              The AWS-signed ARN of the IAM principal that requested the token.

          - `Azure object`

            Asserting party: the Azure subscription the organization is bound to.

            - `type: optional "azure"`

              default: azure

            - `subscription_id: string`

          - `Gcp object`

            Asserting party: the GCP project the organization is bound to.

            - `type: optional "gcp"`

              default: gcp

            - `project_number: string`

          - `Oidc object`

            Asserting party: a customer-registered OIDC federation issuer.

            - `type: optional "oidc"`

              default: oidc

            - `issuer: optional string or null`

              The federation issuer's URL. Null when the presented credential failed verification.

        - `ip_address: optional string or null`

        - `subject: optional string or null`

          The provider's verified identifier for the caller; its form depends on the provider.

        - `user_agent: optional string or null`

      - `AttestedDeviceActor object`

        An attested mobile device authenticated via Apple App Attest.

        - `type: optional "attested_device_actor"`

          default: attested_device_actor

        - `external_client_id: string`

        - `kid_hash: string`

        - `ip_address: optional string or null`

        - `user_agent: optional string or null`

    - `id: optional string`

      Unique identifier for the activity, e.g. "activity_abcd1234".

    - `created_at: optional string`

      When this activity occurred.

      format: date-time

    - `organization_id: optional string or null`

      ID of the organization this activity is associated with.

    - `organization_uuid: optional string or null`

      UUID of the organization where the activity occurred. Null when the activity is not tied to an organization (for example, login and logout events or calls to the Compliance API).
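
    Because `type` is optional on each `provider` variant of `FederatedActor`, a client may need another way to tell the variants apart. The sketch below is one possible approach: it narrows on the required field unique to each cloud provider and treats what remains as OIDC. The `describeProvider` helper, its output strings, and the sample values are hypothetical.

    ```typescript
    // Field names mirror the `provider` schema; `type` may be omitted.
    type Provider =
      | { type?: "aws"; account_id: string; signed_principal: string }
      | { type?: "azure"; subscription_id: string }
      | { type?: "gcp"; project_number: string }
      | { type?: "oidc"; issuer?: string | null };

    // Hypothetical helper: returns a short label for the asserting party.
    function describeProvider(provider: Provider): string {
      if ("account_id" in provider) {
        return `AWS account ${provider.account_id} (${provider.signed_principal})`;
      }
      if ("subscription_id" in provider) {
        return `Azure subscription ${provider.subscription_id}`;
      }
      if ("project_number" in provider) {
        return `GCP project ${provider.project_number}`;
      }
      // Only the OIDC variant remains. A null issuer means verification failed.
      if (provider.issuer === null) {
        return "OIDC credential that failed verification";
      }
      return `OIDC issuer ${provider.issuer ?? "(not reported)"}`;
    }

    // Hypothetical sample values.
    console.log(describeProvider({ type: "gcp", project_number: "123456789" }));
    console.log(describeProvider({ type: "oidc", issuer: null }));
    ```

    The sketch keeps a null `issuer` separate from a missing one, since only null is documented as a failed verification.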

  - `OrgSSOConnectionActivated object`

    An SSO connection for the organization was activated.

    - `type: optional "org_sso_connection_activated"`

      default: org_sso_connection_activated

    - `actor: APIActor or UserActor or UnauthenticatedUserActor or 9 more`

      - `APIActor object`

        - `type: optional "api_actor"`

          default: api_actor

        - `api_key_id: string`

        - `ip_address: string`

        - `user_agent: string`

      - `UserActor object`

        - `type: optional "user_actor"`

          default: user_actor

        - `email_address: string`

          format: email

        - `ip_address: string`

        - `user_agent: string`

        - `user_id: string`

      - `UnauthenticatedUserActor object`

        - `type: optional "unauthenticated_user_actor"`

          default: unauthenticated_user_actor

        - `ip_address: string`

        - `user_agent: string`

        - `unauthenticated_email_address: optional string or null`

          format: email

      - `AnthropicActor object`

        - `type: optional "anthropic_actor"`

          default: anthropic_actor

        - `email_address: optional string or null`

          format: email

      - `SystemActor object`

        Automated background processing performed by Anthropic systems, acting
        without a user or customer credential.

        - `type: optional "system_actor"`

          default: system_actor

        - `service: optional string or null`

          Name of the automated process that performed the action, when known.

      - `AgentActor object`

        An agent acting under its own identity rather than a user's.

        - `type: optional "agent_actor"`

          default: agent_actor

        - `agent_id: string`

          The agent's ID, such as "cagt_01HX...".

      - `AdminAPIKeyActor object`

        - `type: optional "admin_api_key_actor"`

          default: admin_api_key_actor

        - `admin_api_key_id: string`

        - `ip_address: string`

        - `user_agent: string`

      - `ServiceAccountActor object`

        - `type: optional "service_account_actor"`

          default: service_account_actor

        - `ip_address: string`

        - `service_account_id: string`

        - `user_agent: string`

      - `ScimDirectorySyncActor object`

        - `type: optional "scim_directory_sync_actor"`

          default: scim_directory_sync_actor

        - `directory_id: string`

        - `workos_event_id: string`

        - `idp_connection_type: optional string or null`

      - `FederatedIdentityActor object`

        A federated external workload authenticated via a verified OIDC token.

        Carries the verified issuer, subject, and audience claims from the
        presented JWT.

        - `type: optional "federated_identity_actor"`

          default: federated_identity_actor

        - `issuer: string`

        - `subject: string`

        - `audience: optional array of string`

        - `ip_address: optional string or null`

        - `user_agent: optional string or null`

      - `FederatedActor object`

        An external identity asserted by a trusted provider — a cloud-provider
        gateway or a customer-registered federation issuer — acting without an
        Anthropic-provisioned account or service account.

        - `type: optional "federated_actor"`

          default: federated_actor

        - `provider: Aws or Azure or Gcp or Oidc`

          - `Aws object`

            Asserting party: the AWS account the organization is bound to.

            - `type: optional "aws"`

              default: aws

            - `account_id: string`

            - `signed_principal: string`

              The AWS-signed ARN of the IAM principal that requested the token.

          - `Azure object`

            Asserting party: the Azure subscription the organization is bound to.

            - `type: optional "azure"`

              default: azure

            - `subscription_id: string`

          - `Gcp object`

            Asserting party: the GCP project the organization is bound to.

            - `type: optional "gcp"`

              default: gcp

            - `project_number: string`

          - `Oidc object`

            Asserting party: a customer-registered OIDC federation issuer.

            - `type: optional "oidc"`

              default: oidc

            - `issuer: optional string or null`

              The federation issuer's URL. Null when the presented credential failed verification.

        - `ip_address: optional string or null`

        - `subject: optional string or null`

          The provider's verified identifier for the caller; its form depends on the provider.

        - `user_agent: optional string or null`

      - `AttestedDeviceActor object`

        An attested mobile device authenticated via Apple App Attest.

        - `type: optional "attested_device_actor"`

          default: attested_device_actor

        - `external_client_id: string`

        - `kid_hash: string`

        - `ip_address: optional string or null`

        - `user_agent: optional string or null`

    - `id: optional string`

      Unique identifier for the activity, e.g. "activity_abcd1234".

    - `connection_id: optional string or null`

      Identifier of the SSO connection that was activated.

    - `connection_type: optional string or null`

      The type of SSO connection that was activated, e.g. "OktaSAML" or "GenericOIDC".

    - `created_at: optional string`

      When this activity occurred.

      format: date-time

    - `organization_id: optional string or null`

      ID of the organization this activity is associated with.

    - `organization_uuid: optional string or null`

      UUID of the organization where the activity occurred. Null when the activity is not tied to an organization (for example, login and logout events or calls to the Compliance API).
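
    A minimal sketch of requesting only activation activities and summarizing one result. It assumes the `type` value is accepted by `activity_types[]` and that array parameters are sent by repeating the key. The helpers `activitiesPath` and `summarizeActivation` and the sample connection ID are hypothetical.

    ```typescript
    // Subset of the OrgSSOConnectionActivated fields.
    interface ConnectionActivated {
      type?: "org_sso_connection_activated";
      connection_id?: string | null;
      connection_type?: string | null;
    }

    // Hypothetical helper. Assumption: one `activity_types[]` pair per value.
    function activitiesPath(types: string[]): string {
      const key = encodeURIComponent("activity_types[]");
      const query = types.map((t) => `${key}=${encodeURIComponent(t)}`).join("&");
      return `/v1/compliance/activities?${query}`;
    }

    // Hypothetical helper: both fields may be null or missing, so each has a fallback.
    function summarizeActivation(activity: ConnectionActivated): string {
      const connectionType = activity.connection_type ?? "unknown type";
      const connectionId = activity.connection_id ?? "unknown connection";
      return `${connectionId} activated (${connectionType})`;
    }

    console.log(activitiesPath(["org_sso_connection_activated"]));
    // "conn_a" is a hypothetical connection ID.
    console.log(summarizeActivation({ connection_id: "conn_a", connection_type: "OktaSAML" }));
    ```

    `connection_type` stays a plain string here because the listed values are examples rather than a closed set.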

  - `OrgSSOConnectionDeactivated object`

    An SSO connection for the organization was deactivated.

    - `type: optional "org_sso_connection_deactivated"`

      default: org_sso_connection_deactivated

    - `actor: APIActor or UserActor or UnauthenticatedUserActor or 9 more`

      - `APIActor object`

        - `type: optional "api_actor"`

          default: api_actor

        - `api_key_id: string`

        - `ip_address: string`

        - `user_agent: string`

      - `UserActor object`

        - `type: optional "user_actor"`

          default: user_actor

        - `email_address: string`

          format: email

        - `ip_address: string`

        - `user_agent: string`

        - `user_id: string`

      - `UnauthenticatedUserActor object`

        - `type: optional "unauthenticated_user_actor"`

          default: unauthenticated_user_actor

        - `ip_address: string`

        - `user_agent: string`

        - `unauthenticated_email_address: optional string or null`

          format: email

      - `AnthropicActor object`

        - `type: optional "anthropic_actor"`

          default: anthropic_actor

        - `email_address: optional string or null`

          format: email

      - `SystemActor object`

        Automated background processing performed by Anthropic systems, acting
        without a user or customer credential.

        - `type: optional "system_actor"`

          default: system_actor

        - `service: optional string or null`

          Name of the automated process that performed the action, when known.

      - `AgentActor object`

        An agent acting under its own identity rather than a user's.

        - `type: optional "agent_actor"`

          default: agent_actor

        - `agent_id: string`

          The agent's ID, such as "cagt_01HX...".

      - `AdminAPIKeyActor object`

        - `type: optional "admin_api_key_actor"`

          default: admin_api_key_actor

        - `admin_api_key_id: string`

        - `ip_address: string`

        - `user_agent: string`

      - `ServiceAccountActor object`

        - `type: optional "service_account_actor"`

          default: service_account_actor

        - `ip_address: string`

        - `service_account_id: string`

        - `user_agent: string`

      - `ScimDirectorySyncActor object`

        - `type: optional "scim_directory_sync_actor"`

          default: scim_directory_sync_actor

        - `directory_id: string`

        - `workos_event_id: string`

        - `idp_connection_type: optional string or null`

      - `FederatedIdentityActor object`

        A federated external workload authenticated via a verified OIDC token.

        Carries the verified issuer, subject, and audience claims from the
        presented JWT.

        - `type: optional "federated_identity_actor"`

          default: federated_identity_actor

        - `issuer: string`

        - `subject: string`

        - `audience: optional array of string`

        - `ip_address: optional string or null`

        - `user_agent: optional string or null`

      - `FederatedActor object`

        An external identity asserted by a trusted provider — a cloud-provider
        gateway or a customer-registered federation issuer — acting without an
        Anthropic-provisioned account or service account.

        - `type: optional "federated_actor"`

          default: federated_actor

        - `provider: Aws or Azure or Gcp or Oidc`

          - `Aws object`

            Asserting party: the AWS account the organization is bound to.

            - `type: optional "aws"`

              default: aws

            - `account_id: string`

            - `signed_principal: string`

              The AWS-signed ARN of the IAM principal that requested the token.

          - `Azure object`

            Asserting party: the Azure subscription the organization is bound to.

            - `type: optional "azure"`

              default: azure

            - `subscription_id: string`

          - `Gcp object`

            Asserting party: the GCP project the organization is bound to.

            - `type: optional "gcp"`

              default: gcp

            - `project_number: string`

          - `Oidc object`

            Asserting party: a customer-registered OIDC federation issuer.

            - `type: optional "oidc"`

              default: oidc

            - `issuer: optional string or null`

              The federation issuer's URL. Null when the presented credential failed verification.

        - `ip_address: optional string or null`

        - `subject: optional string or null`

          The provider's verified identifier for the caller; its form depends on the provider.

        - `user_agent: optional string or null`

      - `AttestedDeviceActor object`

        An attested mobile device authenticated via Apple App Attest.

        - `type: optional "attested_device_actor"`

          default: attested_device_actor

        - `external_client_id: string`

        - `kid_hash: string`

        - `ip_address: optional string or null`

        - `user_agent: optional string or null`

    - `id: optional string`

      Unique identifier for the activity, e.g. "activity_abcd1234".

    - `connection_id: optional string or null`

      Identifier of the SSO connection that was deactivated.

    - `created_at: optional string`

      When this activity occurred.

      format: date-time

    - `organization_id: optional string or null`

      ID of the organization this activity is associated with.

    - `organization_uuid: optional string or null`

      UUID of the organization where the activity occurred. Null when the activity is not tied to an organization (for example, login and logout events or calls to the Compliance API).
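
    Unlike the activation activity, this one has no `connection_type` field. One way to recover it is to match on `connection_id` against activation activities, as sketched below under the assumption that a connection keeps the same ID across its activities. The `findConnectionType` helper and the sample IDs are hypothetical.

    ```typescript
    // Subsets of the activation and deactivation fields.
    interface Activation {
      connection_id?: string | null;
      connection_type?: string | null;
    }

    interface Deactivation {
      connection_id?: string | null;
    }

    // Hypothetical helper. Assumption: connection_id is stable across activities.
    // Returns the first known type among matching activations, or null.
    function findConnectionType(
      deactivation: Deactivation,
      activations: Activation[],
    ): string | null {
      if (deactivation.connection_id == null) {
        return null; // Nothing to match on.
      }
      for (const activation of activations) {
        if (
          activation.connection_id === deactivation.connection_id &&
          activation.connection_type != null
        ) {
          return activation.connection_type;
        }
      }
      return null;
    }

    // Hypothetical sample data.
    const activations: Activation[] = [
      { connection_id: "conn_a", connection_type: "OktaSAML" },
      { connection_id: "conn_b", connection_type: "GenericOIDC" },
    ];
    console.log(findConnectionType({ connection_id: "conn_b" }, activations)); // GenericOIDC
    ```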

  - `OrgSSOConnectionDeleted object`

    An SSO connection for the organization was deleted.

    - `type: optional "org_sso_connection_deleted"`

      default: org_sso_connection_deleted

    - `actor: APIActor or UserActor or UnauthenticatedUserActor or 9 more`

      - `APIActor object`

        - `type: optional "api_actor"`

          default: api_actor

        - `api_key_id: string`

        - `ip_address: string`

        - `user_agent: string`

      - `UserActor object`

        - `type: optional "user_actor"`

          default: user_actor

        - `email_address: string`

          format: email

        - `ip_address: string`

        - `user_agent: string`

        - `user_id: string`

      - `UnauthenticatedUserActor object`

        - `type: optional "unauthenticated_user_actor"`

          default: unauthenticated_user_actor

        - `ip_address: string`

        - `user_agent: string`

        - `unauthenticated_email_address: optional string or null`

          format: email

      - `AnthropicActor object`

        - `type: optional "anthropic_actor"`

          default: anthropic_actor

        - `email_address: optional string or null`

          format: email

      - `SystemActor object`

        Automated background processing performed by Anthropic systems, acting
        without a user or customer credential.

        - `type: optional "system_actor"`

          default: system_actor

        - `service: optional string or null`

          Name of the automated process that performed the action, when known.

      - `AgentActor object`

        An agent acting under its own identity rather than a user's.

        - `type: optional "agent_actor"`

          default: agent_actor

        - `agent_id: string`

          The agent's ID, such as "cagt_01HX...".

      - `AdminAPIKeyActor object`

        - `type: optional "admin_api_key_actor"`

          default: admin_api_key_actor

        - `admin_api_key_id: string`

        - `ip_address: string`

        - `user_agent: string`

      - `ServiceAccountActor object`

        - `type: optional "service_account_actor"`

          default: service_account_actor

        - `ip_address: string`

        - `service_account_id: string`

        - `user_agent: string`

      - `ScimDirectorySyncActor object`

        - `type: optional "scim_directory_sync_actor"`

          default: scim_directory_sync_actor

        - `directory_id: string`

        - `workos_event_id: string`

        - `idp_connection_type: optional string or null`

      - `FederatedIdentityActor object`

        A federated external workload authenticated via a verified OIDC token.

        Carries the verified issuer, subject, and audience claims from the
        presented JWT.

        - `type: optional "federated_identity_actor"`

          default: federated_identity_actor

        - `issuer: string`

        - `subject: string`

        - `audience: optional array of string`

        - `ip_address: optional string or null`

        - `user_agent: optional string or null`

      - `FederatedActor object`

        An external identity asserted by a trusted provider — a cloud-provider
        gateway or a customer-registered federation issuer — acting without an
        Anthropic-provisioned account or service account.

        - `type: optional "federated_actor"`

          default: federated_actor

        - `provider: Aws or Azure or Gcp or Oidc`

          - `Aws object`

            Asserting party: the AWS account the organization is bound to.

            - `type: optional "aws"`

              default: aws

            - `account_id: string`

            - `signed_principal: string`

              The AWS-signed ARN of the IAM principal that requested the token.

          - `Azure object`

            Asserting party: the Azure subscription the organization is bound to.

            - `type: optional "azure"`

              default: azure

            - `subscription_id: string`

          - `Gcp object`

            Asserting party: the GCP project the organization is bound to.

            - `type: optional "gcp"`

              default: gcp

            - `project_number: string`

          - `Oidc object`

            Asserting party: a customer-registered OIDC federation issuer.

            - `type: optional "oidc"`

              default: oidc

            - `issuer: optional string or null`

              The federation issuer's URL. Null when the presented credential failed verification.

        - `ip_address: optional string or null`

        - `subject: optional string or null`

          The provider's verified identifier for the caller; its form depends on the provider.

        - `user_agent: optional string or null`

      - `AttestedDeviceActor object`

        An attested mobile device authenticated via Apple App Attest.

        - `type: optional "attested_device_actor"`

          default: attested_device_actor

        - `external_client_id: string`

        - `kid_hash: string`

        - `ip_address: optional string or null`

        - `user_agent: optional string or null`

    - `id: optional string`

      Unique identifier for the activity, e.g. "activity_abcd1234".

    - `connection_id: optional string or null`

      Identifier of the SSO connection that was deleted.

    - `created_at: optional string`

      When this activity occurred.

      format: date-time

    - `organization_id: optional string or null`

      ID of the organization this activity is associated with.

    - `organization_uuid: optional string or null`

      UUID of the organization where the activity occurred. Null when the activity is not tied to an organization (for example, login and logout events or calls to the Compliance API).
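
    The activated, deactivated, and deleted activities all carry `connection_id` and `created_at`, so they can be folded into a last-seen state per connection. The sketch below assumes `connection_id` is stable across activities and makes no assumption about response order. The state names, the `latestStates` helper, and the sample data are hypothetical.

    ```typescript
    // Hypothetical state names for the three SSO connection activity types.
    type ConnectionState = "active" | "inactive" | "deleted";

    const STATE_BY_TYPE: Record<string, ConnectionState | undefined> = {
      org_sso_connection_activated: "active",
      org_sso_connection_deactivated: "inactive",
      org_sso_connection_deleted: "deleted",
    };

    interface ConnectionActivity {
      type?: string;
      created_at?: string;
      connection_id?: string | null;
    }

    // Hypothetical helper: keeps the newest activity for each connection_id.
    // Assumption: connection_id is stable across activities.
    function latestStates(activities: ConnectionActivity[]) {
      const latest: Record<string, { at: number; state: ConnectionState }> = {};
      for (const activity of activities) {
        const state = activity.type === undefined ? undefined : STATE_BY_TYPE[activity.type];
        // Skip unrelated types and records missing the fields needed here.
        if (state === undefined || activity.connection_id == null || !activity.created_at) {
          continue;
        }
        const at = Date.parse(activity.created_at);
        if (isNaN(at)) {
          continue; // Unparseable timestamp.
        }
        const seen = latest[activity.connection_id];
        if (seen === undefined || at > seen.at) {
          latest[activity.connection_id] = { at, state };
        }
      }
      return latest;
    }

    // Hypothetical sample data, deliberately out of chronological order.
    const states = latestStates([
      { type: "org_sso_connection_deleted", connection_id: "conn_a", created_at: "2025-03-01T00:00:00Z" },
      { type: "org_sso_connection_activated", connection_id: "conn_a", created_at: "2025-01-01T00:00:00Z" },
      { type: "org_sso_connection_activated", connection_id: "conn_b", created_at: "2025-02-01T00:00:00Z" },
    ]);
    console.log(states["conn_a"].state, states["conn_b"].state); // deleted active
    ```

    Records without `type` are skipped because the deactivated and deleted shapes otherwise have the same fields.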

  - `OrgSSOGroupRoleMappingsUpdated object`

    The organization's SSO group-to-role mappings were updated.

    - `type: optional "org_sso_group_role_mappings_updated"`

      default: org_sso_group_role_mappings_updated

    - `actor: APIActor or UserActor or UnauthenticatedUserActor or 9 more`

      - `APIActor object`

        - `type: optional "api_actor"`

          default: api_actor

        - `api_key_id: string`

        - `ip_address: string`

        - `user_agent: string`

      - `UserActor object`

        - `type: optional "user_actor"`

          default: user_actor

        - `email_address: string`

          format: email

        - `ip_address: string`

        - `user_agent: string`

        - `user_id: string`

      - `UnauthenticatedUserActor object`

        - `type: optional "unauthenticated_user_actor"`

          default: unauthenticated_user_actor

        - `ip_address: string`

        - `user_agent: string`

        - `unauthenticated_email_address: optional string or null`

          format: email

      - `AnthropicActor object`

        - `type: optional "anthropic_actor"`

          default: anthropic_actor

        - `email_address: optional string or null`

          format: email

      - `SystemActor object`

        Automated background processing performed by Anthropic systems, acting
        without a user or customer credential.

        - `type: optional "system_actor"`

          default: system_actor

        - `service: optional string or null`

          Name of the automated process that performed the action, when known.

      - `AgentActor object`

        An agent acting under its own identity rather than a user's.

        - `type: optional "agent_actor"`

          default: agent_actor

        - `agent_id: string`

          The agent's ID, such as "cagt_01HX...".

      - `AdminAPIKeyActor object`

        - `type: optional "admin_api_key_actor"`

          default: admin_api_key_actor

        - `admin_api_key_id: string`

        - `ip_address: string`

        - `user_agent: string`

      - `ServiceAccountActor object`

        - `type: optional "service_account_actor"`

          default: service_account_actor

        - `ip_address: string`

        - `service_account_id: string`

        - `user_agent: string`

      - `ScimDirectorySyncActor object`

        - `type: optional "scim_directory_sync_actor"`

          default: scim_directory_sync_actor

        - `directory_id: string`

        - `workos_event_id: string`

        - `idp_connection_type: optional string or null`

      - `FederatedIdentityActor object`

        A federated external workload authenticated via a verified OIDC token.

        Carries the verified issuer, subject, and audience claims from the
        presented JWT.

        - `type: optional "federated_identity_actor"`

          default: federated_identity_actor

        - `issuer: string`

        - `subject: string`

        - `audience: optional array of string`

        - `ip_address: optional string or null`

        - `user_agent: optional string or null`

      - `FederatedActor object`

        An external identity asserted by a trusted provider — a cloud-provider
        gateway or a customer-registered federation issuer — acting without an
        Anthropic-provisioned account or service account.

        - `type: optional "federated_actor"`

          default: federated_actor

        - `provider: Aws or Azure or Gcp or Oidc`

          - `Aws object`

            Asserting party: the AWS account the organization is bound to.

            - `type: optional "aws"`

              default: aws

            - `account_id: string`

            - `signed_principal: string`

              The AWS-signed ARN of the IAM principal that requested the token.

          - `Azure object`

            Asserting party: the Azure subscription the organization is bound to.

            - `type: optional "azure"`

              default: azure

            - `subscription_id: string`

          - `Gcp object`

            Asserting party: the GCP project the organization is bound to.

            - `type: optional "gcp"`

              default: gcp

            - `project_number: string`

          - `Oidc object`

            Asserting party: a customer-registered OIDC federation issuer.

            - `type: optional "oidc"`

              default: oidc

            - `issuer: optional string or null`

              The federation issuer's URL. Null when the presented credential failed verification.

        - `ip_address: optional string or null`

        - `subject: optional string or null`

          The provider's verified identifier for the caller; its form depends on the provider.

        - `user_agent: optional string or null`

      - `AttestedDeviceActor object`

        An attested mobile device authenticated via Apple App Attest.

        - `type: optional "attested_device_actor"`

          default: attested_device_actor

        - `external_client_id: string`

        - `kid_hash: string`

        - `ip_address: optional string or null`

        - `user_agent: optional string or null`

    - `id: optional string`

      Unique identifier for the activity, e.g. "activity_abcd1234".

    - `created_at: optional string`

      When this activity occurred.

      format: date-time

    - `organization_id: optional string or null`

      ID of the organization this activity is associated with.

    - `organization_uuid: optional string or null`

      UUID of the organization where the activity occurred. Null when the activity is not tied to an organization (for example, login and logout events or calls to the Compliance API).
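
    This activity lists no fields describing the mappings themselves, so `actor` is the main detail to report. A minimal sketch of labeling all 12 actor variants follows; it treats `type` as optional on the actor (as the schema marks it) and keeps only the fields it reads. The `actorLabel` helper, its label format, and the sample values are hypothetical.

    ```typescript
    // `type` acts as the discriminant, and the schema marks it optional.
    type Actor =
      | { type?: "api_actor"; api_key_id: string }
      | { type?: "user_actor"; email_address: string }
      | { type?: "unauthenticated_user_actor"; unauthenticated_email_address?: string | null }
      | { type?: "anthropic_actor"; email_address?: string | null }
      | { type?: "system_actor"; service?: string | null }
      | { type?: "agent_actor"; agent_id: string }
      | { type?: "admin_api_key_actor"; admin_api_key_id: string }
      | { type?: "service_account_actor"; service_account_id: string }
      | { type?: "scim_directory_sync_actor"; directory_id: string }
      | { type?: "federated_identity_actor"; issuer: string; subject: string }
      | { type?: "federated_actor"; subject?: string | null }
      | { type?: "attested_device_actor"; external_client_id: string };

    // Hypothetical helper: picks one identifying value per variant.
    function actorLabel(actor: Actor): string {
      switch (actor.type) {
        case "api_actor":
          return `API key ${actor.api_key_id}`;
        case "user_actor":
          return `user ${actor.email_address}`;
        case "unauthenticated_user_actor":
          return `unauthenticated user ${actor.unauthenticated_email_address ?? "(unknown)"}`;
        case "anthropic_actor":
          return `Anthropic ${actor.email_address ?? "(unknown)"}`;
        case "system_actor":
          return `system process ${actor.service ?? "(unknown)"}`;
        case "agent_actor":
          return `agent ${actor.agent_id}`;
        case "admin_api_key_actor":
          return `admin API key ${actor.admin_api_key_id}`;
        case "service_account_actor":
          return `service account ${actor.service_account_id}`;
        case "scim_directory_sync_actor":
          return `SCIM directory ${actor.directory_id}`;
        case "federated_identity_actor":
          return `workload ${actor.subject} from ${actor.issuer}`;
        case "federated_actor":
          return `federated identity ${actor.subject ?? "(unknown)"}`;
        case "attested_device_actor":
          return `attested device ${actor.external_client_id}`;
        case undefined:
          return "actor (unknown)";
      }
    }

    // Hypothetical sample value.
    console.log(actorLabel({ type: "user_actor", email_address: "admin@example.com" }));
    ```

    With strict type checking, adding a variant to `Actor` without a matching `case` is reported as a missing return.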

  - `OrgSSOProvisioningModeChanged object`

    The organization's SSO provisioning mode was changed.

    - `type: optional "org_sso_provisioning_mode_changed"`

      default: org_sso_provisioning_mode_changed

    - `actor: APIActor or UserActor or UnauthenticatedUserActor or 9 more`

      - `APIActor object`

        - `type: optional "api_actor"`

          default: api_actor

        - `api_key_id: string`

        - `ip_address: string`

        - `user_agent: string`

      - `UserActor object`

        - `type: optional "user_actor"`

          default: user_actor

        - `email_address: string`

          format: email

        - `ip_address: string`

        - `user_agent: string`

        - `user_id: string`

      - `UnauthenticatedUserActor object`

        - `type: optional "unauthenticated_user_actor"`

          default: unauthenticated_user_actor

        - `ip_address: string`

        - `user_agent: string`

        - `unauthenticated_email_address: optional string or null`

          format: email

      - `AnthropicActor object`

        - `type: optional "anthropic_actor"`

          default: anthropic_actor

        - `email_address: optional string or null`

          format: email

      - `SystemActor object`

        Automated background processing performed by Anthropic systems, acting
        without a user or customer credential.

        - `type: optional "system_actor"`

          default: system_actor

        - `service: optional string or null`

          Name of the automated process that performed the action, when known.

      - `AgentActor object`

        An agent acting under its own identity rather than a user's.

        - `type: optional "agent_actor"`

          default: agent_actor

        - `agent_id: string`

          The agent's ID, such as "cagt_01HX...".

      - `AdminAPIKeyActor object`

        - `type: optional "admin_api_key_actor"`

          default: admin_api_key_actor

        - `admin_api_key_id: string`

        - `ip_address: string`

        - `user_agent: string`

      - `ServiceAccountActor object`

        - `type: optional "service_account_actor"`

          default: service_account_actor

        - `ip_address: string`

        - `service_account_id: string`

        - `user_agent: string`

      - `ScimDirectorySyncActor object`

        - `type: optional "scim_directory_sync_actor"`

          default: scim_directory_sync_actor

        - `directory_id: string`

        - `workos_event_id: string`

        - `idp_connection_type: optional string or null`

      - `FederatedIdentityActor object`

        A federated external workload authenticated via a verified OIDC token.

        Carries the verified issuer, subject, and audience claims from the
        presented JWT.

        - `type: optional "federated_identity_actor"`

          default: federated_identity_actor

        - `issuer: string`

        - `subject: string`

        - `audience: optional array of string`

        - `ip_address: optional string or null`

        - `user_agent: optional string or null`

      - `FederatedActor object`

        An external identity asserted by a trusted provider — a cloud-provider
        gateway or a customer-registered federation issuer — acting without an
        Anthropic-provisioned account or service account.

        - `type: optional "federated_actor"`

          default: federated_actor

        - `provider: Aws or Azure or Gcp or Oidc`

          - `Aws object`

            Asserting party: the AWS account the organization is bound to.

            - `type: optional "aws"`

              default: aws

            - `account_id: string`

            - `signed_principal: string`

              The AWS-signed ARN of the IAM principal that requested the token.

          - `Azure object`

            Asserting party: the Azure subscription the organization is bound to.

            - `type: optional "azure"`

              default: azure

            - `subscription_id: string`

          - `Gcp object`

            Asserting party: the GCP project the organization is bound to.

            - `type: optional "gcp"`

              default: gcp

            - `project_number: string`

          - `Oidc object`

            Asserting party: a customer-registered OIDC federation issuer.

            - `type: optional "oidc"`

              default: oidc

            - `issuer: optional string or null`

              The federation issuer's URL. Null when the presented credential failed verification.

        - `ip_address: optional string or null`

        - `subject: optional string or null`

          The provider's verified identifier for the caller; its form depends on the provider.

        - `user_agent: optional string or null`

      - `AttestedDeviceActor object`

        An attested mobile device authenticated via Apple App Attest.

        - `type: optional "attested_device_actor"`

          default: attested_device_actor

        - `external_client_id: string`

        - `kid_hash: string`

        - `ip_address: optional string or null`

        - `user_agent: optional string or null`

    - `id: optional string`

      Unique identifier for the activity, e.g. "activity_abcd1234".

    - `created_at: optional string`

      When this activity occurred.

      format: date-time

    - `new_mode: optional string or null`

      The SSO provisioning mode after this change, e.g. "LOGIN_ONLY", "JIT_PERMISSIVE", "JIT_ADVANCED", "SCIM_PERMISSIVE", or "SCIM_ADVANCED".

    - `organization_id: optional string or null`

      ID of the organization this activity is associated with.

    - `organization_uuid: optional string or null`

      UUID of the organization where the activity occurred. Null when the activity is not tied to an organization (for example, login and logout events or calls to the Compliance API).

    - `previous_mode: optional string or null`

      The SSO provisioning mode before this change, e.g. "LOGIN_ONLY", "JIT_PERMISSIVE", "JIT_ADVANCED", "SCIM_PERMISSIVE", or "SCIM_ADVANCED".
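
    Comparing `previous_mode` with `new_mode` shows the direction of a change. The sketch below flags a move away from SCIM provisioning, assuming the text before the first underscore names the mode family, as it does in the listed example values. The helpers `modeFamily` and `movedOffScim` are hypothetical.

    ```typescript
    // Subset of the OrgSSOProvisioningModeChanged fields.
    interface ProvisioningModeChanged {
      previous_mode?: string | null;
      new_mode?: string | null;
    }

    // Hypothetical helper. Assumption: the prefix before the first "_" is the
    // mode family, e.g. "SCIM" for "SCIM_ADVANCED". Returns null when unknown.
    function modeFamily(mode: string | null | undefined): string | null {
      return mode == null ? null : mode.split("_")[0];
    }

    // Hypothetical helper: true only when both modes are known and the
    // change goes from a SCIM mode to a non-SCIM mode.
    function movedOffScim(activity: ProvisioningModeChanged): boolean {
      const before = modeFamily(activity.previous_mode);
      const after = modeFamily(activity.new_mode);
      return before === "SCIM" && after !== null && after !== "SCIM";
    }

    console.log(movedOffScim({ previous_mode: "SCIM_ADVANCED", new_mode: "JIT_PERMISSIVE" })); // true
    console.log(movedOffScim({ previous_mode: "SCIM_PERMISSIVE", new_mode: "SCIM_ADVANCED" })); // false
    ```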

  - `OrgSSOScimWelcomeEmailToggled object`

    The organization's welcome email for SCIM-provisioned users was turned on or off.

    - `type: optional "org_sso_scim_welcome_email_toggled"`

      default: org_sso_scim_welcome_email_toggled

    - `actor: APIActor or UserActor or UnauthenticatedUserActor or 9 more`

      - `APIActor object`

        - `type: optional "api_actor"`

          default: api_actor

        - `api_key_id: string`

        - `ip_address: string`

        - `user_agent: string`

      - `UserActor object`

        - `type: optional "user_actor"`

          default: user_actor

        - `email_address: string`

          format: email

        - `ip_address: string`

        - `user_agent: string`

        - `user_id: string`

      - `UnauthenticatedUserActor object`

        - `type: optional "unauthenticated_user_actor"`

          default: unauthenticated_user_actor

        - `ip_address: string`

        - `user_agent: string`

        - `unauthenticated_email_address: optional string or null`

          format: email

      - `AnthropicActor object`

        - `type: optional "anthropic_actor"`

          default: anthropic_actor

        - `email_address: optional string or null`

          format: email

      - `SystemActor object`

        Automated background processing performed by Anthropic systems, acting
        without a user or customer credential.

        - `type: optional "system_actor"`

          default: system_actor

        - `service: optional string or null`

          Name of the automated process that performed the action, when known.

      - `AgentActor object`

        An agent acting under its own identity rather than a user's.

        - `type: optional "agent_actor"`

          default: agent_actor

        - `agent_id: string`

          The agent's ID, such as "cagt_01HX...".

      - `AdminAPIKeyActor object`

        - `type: optional "admin_api_key_actor"`

          default: admin_api_key_actor

        - `admin_api_key_id: string`

        - `ip_address: string`

        - `user_agent: string`

      - `ServiceAccountActor object`

        - `type: optional "service_account_actor"`

          default: service_account_actor

        - `ip_address: string`

        - `service_account_id: string`

        - `user_agent: string`

      - `ScimDirectorySyncActor object`

        - `type: optional "scim_directory_sync_actor"`

          default: scim_directory_sync_actor

        - `directory_id: string`

        - `workos_event_id: string`

        - `idp_connection_type: optional string or null`

      - `FederatedIdentityActor object`

        A federated external workload authenticated via a verified OIDC token.

        Carries the verified issuer, subject, and audience claims from the
        presented JWT.

        - `type: optional "federated_identity_actor"`

          default: federated_identity_actor

        - `issuer: string`

        - `subject: string`

        - `audience: optional array of string`

        - `ip_address: optional string or null`

        - `user_agent: optional string or null`

      - `FederatedActor object`

        An external identity asserted by a trusted provider — a cloud-provider
        gateway or a customer-registered federation issuer — acting without an
        Anthropic-provisioned account or service account.

        - `type: optional "federated_actor"`

          default: federated_actor

        - `provider: Aws or Azure or Gcp or Oidc`

          - `Aws object`

            Asserting party: the AWS account the organization is bound to.

            - `type: optional "aws"`

              default: aws

            - `account_id: string`

            - `signed_principal: string`

              The AWS-signed ARN of the IAM principal that requested the token.

          - `Azure object`

            Asserting party: the Azure subscription the organization is bound to.

            - `type: optional "azure"`

              default: azure

            - `subscription_id: string`

          - `Gcp object`

            Asserting party: the GCP project the organization is bound to.

            - `type: optional "gcp"`

              default: gcp

            - `project_number: string`

          - `Oidc object`

            Asserting party: a customer-registered OIDC federation issuer.

            - `type: optional "oidc"`

              default: oidc

            - `issuer: optional string or null`

              The federation issuer's URL. Null when the presented credential failed verification.

        - `ip_address: optional string or null`

        - `subject: optional string or null`

          The provider's verified identifier for the caller; its form depends on the provider.

        - `user_agent: optional string or null`

      - `AttestedDeviceActor object`

        An attested mobile device authenticated via Apple App Attest.

        - `type: optional "attested_device_actor"`

          default: attested_device_actor

        - `external_client_id: string`

        - `kid_hash: string`

        - `ip_address: optional string or null`

        - `user_agent: optional string or null`

    - `enabled: boolean`

      Whether the SCIM welcome email is enabled after this change.

    - `id: optional string`

      Unique identifier for the activity, e.g. "activity_abcd1234".

    - `created_at: optional string`

      When this activity occurred.

      format: date-time

    - `organization_id: optional string or null`

      ID of the organization this activity is associated with.

    - `organization_uuid: optional string or null`

      Organization UUID where the activity occurred. Null when the activity is not tied to an organization (for example, login and logout events or calls to the Compliance API).

    - `previous_enabled: optional boolean or null`

      Whether the SCIM welcome email was enabled before this change.
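
The `actor` field is a union of twelve object shapes told apart by `type`, and the field that holds the identifier depends on the shape. A minimal sketch of reducing any actor to a single log label follows. The `describe_actor` helper, the choice of identifying field per actor type, and the sample values are assumptions for illustration.

```python
from typing import Any

# Assumption: the field chosen below is the most useful identifier per type.
# `anthropic_actor` has no entry because its `email_address` is always null.
ACTOR_ID_FIELD = {
    "api_actor": "api_key_id",
    "user_actor": "user_id",
    "unauthenticated_user_actor": "unauthenticated_email_address",
    "system_actor": "service",
    "agent_actor": "agent_id",
    "admin_api_key_actor": "admin_api_key_id",
    "service_account_actor": "service_account_id",
    "scim_directory_sync_actor": "directory_id",
    "federated_identity_actor": "subject",
    "federated_actor": "subject",
    "attested_device_actor": "external_client_id",
}


def describe_actor(actor: dict[str, Any]) -> str:
    """Hypothetical helper: build a "type:identifier" label for an actor."""
    kind = actor.get("type", "unknown")
    field = ACTOR_ID_FIELD.get(kind)
    # Several identifiers are optional or nullable, so fall back to "unknown".
    value = actor.get(field) if field else None
    label = f"{kind}:{value or 'unknown'}"
    if kind == "federated_actor":
        # The form of `subject` depends on the provider, so record it too.
        label += f" via {actor['provider'].get('type', 'unknown')}"
    return label


# Hypothetical sample values.
sample = {"type": "federated_actor", "subject": "svc-1", "provider": {"type": "gcp"}}
print(describe_actor(sample))  # federated_actor:svc-1 via gcp
```

Using a lookup table with a fallback means an unrecognized actor type yields a label instead of an error.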

  - `OrgSSOSeatTierAssignmentToggled object`

    The organization's SSO seat tier assignment was turned on or off.

    - `type: optional "org_sso_seat_tier_assignment_toggled"`

      default: org_sso_seat_tier_assignment_toggled

    - `actor: APIActor or UserActor or UnauthenticatedUserActor or 9 more`

      - `APIActor object`

        - `type: optional "api_actor"`

          default: api_actor

        - `api_key_id: string`

        - `ip_address: string`

        - `user_agent: string`

      - `UserActor object`

        - `type: optional "user_actor"`

          default: user_actor

        - `email_address: string`

          format: email

        - `ip_address: string`

        - `user_agent: string`

        - `user_id: string`

      - `UnauthenticatedUserActor object`

        - `type: optional "unauthenticated_user_actor"`

          default: unauthenticated_user_actor

        - `ip_address: string`

        - `user_agent: string`

        - `unauthenticated_email_address: optional string or null`

          format: email

      - `AnthropicActor object`

        - `type: optional "anthropic_actor"`

          default: anthropic_actor

        - `email_address: optional string or null`

          format: email

      - `SystemActor object`

        Automated background processing performed by Anthropic systems, acting
        without a user or customer credential.

        - `type: optional "system_actor"`

          default: system_actor

        - `service: optional string or null`

          Name of the automated process that performed the action, when known.

      - `AgentActor object`

        An agent acting under its own identity rather than a user's.

        - `type: optional "agent_actor"`

          default: agent_actor

        - `agent_id: string`

          The agent's ID, such as "cagt_01HX...".

      - `AdminAPIKeyActor object`

        - `type: optional "admin_api_key_actor"`

          default: admin_api_key_actor

        - `admin_api_key_id: string`

        - `ip_address: string`

        - `user_agent: string`

      - `ServiceAccountActor object`

        - `type: optional "service_account_actor"`

          default: service_account_actor

        - `ip_address: string`

        - `service_account_id: string`

        - `user_agent: string`

      - `ScimDirectorySyncActor object`

        - `type: optional "scim_directory_sync_actor"`

          default: scim_directory_sync_actor

        - `directory_id: string`

        - `workos_event_id: string`

        - `idp_connection_type: optional string or null`

      - `FederatedIdentityActor object`

        A federated external workload authenticated via a verified OIDC token.

        Carries the verified issuer, subject, and audience claims from the
        presented JWT.

        - `type: optional "federated_identity_actor"`

          default: federated_identity_actor

        - `issuer: string`

        - `subject: string`

        - `audience: optional array of string`

        - `ip_address: optional string or null`

        - `user_agent: optional string or null`

      - `FederatedActor object`

        An external identity asserted by a trusted provider — a cloud-provider
        gateway or a customer-registered federation issuer — acting without an
        Anthropic-provisioned account or service account.

        - `type: optional "federated_actor"`

          default: federated_actor

        - `provider: Aws or Azure or Gcp or Oidc`

          - `Aws object`

            Asserting party: the AWS account the organization is bound to.

            - `type: optional "aws"`

              default: aws

            - `account_id: string`

            - `signed_principal: string`

              The AWS-signed ARN of the IAM principal that requested the token.

          - `Azure object`

            Asserting party: the Azure subscription the organization is bound to.

            - `type: optional "azure"`

              default: azure

            - `subscription_id: string`

          - `Gcp object`

            Asserting party: the GCP project the organization is bound to.

            - `type: optional "gcp"`

              default: gcp

            - `project_number: string`

          - `Oidc object`

            Asserting party: a customer-registered OIDC federation issuer.

            - `type: optional "oidc"`

              default: oidc

            - `issuer: optional string or null`

              The federation issuer's URL. Null when the presented credential failed verification.

        - `ip_address: optional string or null`

        - `subject: optional string or null`

          The provider's verified identifier for the caller; its form depends on the provider.

        - `user_agent: optional string or null`

      - `AttestedDeviceActor object`

        An attested mobile device authenticated via Apple App Attest.

        - `type: optional "attested_device_actor"`

          default: attested_device_actor

        - `external_client_id: string`

        - `kid_hash: string`

        - `ip_address: optional string or null`

        - `user_agent: optional string or null`

    - `enabled: boolean`

      Whether SSO seat tier assignment is enabled after this change.

    - `id: optional string`

      Unique identifier for the activity, e.g. "activity_abcd1234".

    - `created_at: optional string`

      When this activity occurred.

      format: date-time

    - `organization_id: optional string or null`

      ID of the organization this activity is associated with.

    - `organization_uuid: optional string or null`

      Organization UUID where the activity occurred. Null when the activity is not tied to an organization (for example, login and logout events or calls to the Compliance API).

    - `previous_enabled: optional boolean or null`

      Whether SSO seat tier assignment was enabled before this change.
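
The SCIM welcome email and seat tier assignment activities share the same `enabled` and `previous_enabled` pair, where only the earlier value can be missing or null. A minimal sketch of rendering that transition, assuming a hypothetical `describe_toggle` helper and display labels chosen for illustration:

```python
from typing import Any

# Assumption: display labels are illustrative, not part of the API.
SETTING_LABEL = {
    "org_sso_scim_welcome_email_toggled": "SCIM welcome email",
    "org_sso_seat_tier_assignment_toggled": "SSO seat tier assignment",
}
STATE = {True: "on", False: "off", None: "unknown"}


def describe_toggle(activity: dict[str, Any]) -> str:
    """Hypothetical helper: format the before and after state of a toggle."""
    label = SETTING_LABEL.get(activity.get("type"), "setting")
    # A missing or null previous_enabled is shown as unknown, not as off.
    before = STATE[activity.get("previous_enabled")]
    after = STATE[activity["enabled"]]
    return f"{label}: {before} -> {after}"


event = {
    "type": "org_sso_seat_tier_assignment_toggled",
    "enabled": True,
    "previous_enabled": False,
}
print(describe_toggle(event))  # SSO seat tier assignment: off -> on
```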

  - `OrgSSOSeatTierMappingsUpdated object`

    The organization's SSO seat tier mappings were updated.

    - `type: optional "org_sso_seat_tier_mappings_updated"`

      default: org_sso_seat_tier_mappings_updated

    - `actor: APIActor or UserActor or UnauthenticatedUserActor or 9 more`

      - `APIActor object`

        - `type: optional "api_actor"`

          default: api_actor

        - `api_key_id: string`

        - `ip_address: string`

        - `user_agent: string`

      - `UserActor object`

        - `type: optional "user_actor"`

          default: user_actor

        - `email_address: string`

          format: email

        - `ip_address: string`

        - `user_agent: string`

        - `user_id: string`

      - `UnauthenticatedUserActor object`

        - `type: optional "unauthenticated_user_actor"`

          default: unauthenticated_user_actor

        - `ip_address: string`

        - `user_agent: string`

        - `unauthenticated_email_address: optional string or null`

          format: email

      - `AnthropicActor object`

        - `type: optional "anthropic_actor"`

          default: anthropic_actor

        - `email_address: optional string or null`

          format: email

      - `SystemActor object`

        Automated background processing performed by Anthropic systems, acting
        without a user or customer credential.

        - `type: optional "system_actor"`

          default: system_actor

        - `service: optional string or null`

          Name of the automated process that performed the action, when known.

      - `AgentActor object`

        An agent acting under its own identity rather than a user's.

        - `type: optional "agent_actor"`

          default: agent_actor

        - `agent_id: string`

          The agent's ID, such as "cagt_01HX...".

      - `AdminAPIKeyActor object`

        - `type: optional "admin_api_key_actor"`

          default: admin_api_key_actor

        - `admin_api_key_id: string`

        - `ip_address: string`

        - `user_agent: string`

      - `ServiceAccountActor object`

        - `type: optional "service_account_actor"`

          default: service_account_actor

        - `ip_address: string`

        - `service_account_id: string`

        - `user_agent: string`

      - `ScimDirectorySyncActor object`

        - `type: optional "scim_directory_sync_actor"`

          default: scim_directory_sync_actor

        - `directory_id: string`

        - `workos_event_id: string`

        - `idp_connection_type: optional string or null`

      - `FederatedIdentityActor object`

        A federated external workload authenticated via a verified OIDC token.

        Carries the verified issuer, subject, and audience claims from the
        presented JWT.

        - `type: optional "federated_identity_actor"`

          default: federated_identity_actor

        - `issuer: string`

        - `subject: string`

        - `audience: optional array of string`

        - `ip_address: optional string or null`

        - `user_agent: optional string or null`

      - `FederatedActor object`

        An external identity asserted by a trusted provider — a cloud-provider
        gateway or a customer-registered federation issuer — acting without an
        Anthropic-provisioned account or service account.

        - `type: optional "federated_actor"`

          default: federated_actor

        - `provider: Aws or Azure or Gcp or Oidc`

          - `Aws object`

            Asserting party: the AWS account the organization is bound to.

            - `type: optional "aws"`

              default: aws

            - `account_id: string`

            - `signed_principal: string`

              The AWS-signed ARN of the IAM principal that requested the token.

          - `Azure object`

            Asserting party: the Azure subscription the organization is bound to.

            - `type: optional "azure"`

              default: azure

            - `subscription_id: string`

          - `Gcp object`

            Asserting party: the GCP project the organization is bound to.

            - `type: optional "gcp"`

              default: gcp

            - `project_number: string`

          - `Oidc object`

            Asserting party: a customer-registered OIDC federation issuer.

            - `type: optional "oidc"`

              default: oidc

            - `issuer: optional string or null`

              The federation issuer's URL. Null when the presented credential failed verification.

        - `ip_address: optional string or null`

        - `subject: optional string or null`

          The provider's verified identifier for the caller; its form depends on the provider.

        - `user_agent: optional string or null`

      - `AttestedDeviceActor object`

        An attested mobile device authenticated via Apple App Attest.

        - `type: optional "attested_device_actor"`

          default: attested_device_actor

        - `external_client_id: string`

        - `kid_hash: string`

        - `ip_address: optional string or null`

        - `user_agent: optional string or null`

    - `id: optional string`

      Unique identifier for the activity, e.g. "activity_abcd1234".

    - `created_at: optional string`

      When this activity occurred.

      format: date-time

    - `current_mappings: optional array of object or null`

      Mappings from identity provider groups to seat tiers after this change.

      - `idp_group_name: string`

        Name of the identity provider group.

      - `seat_tier: optional string or null`

        Seat tier assigned to members of the identity provider group, or null if the mapping assigns no seat.

    - `organization_id: optional string or null`

      ID of the organization this activity is associated with.

    - `organization_uuid: optional string or null`

      Organization UUID where the activity occurred. Null when the activity is not tied to an organization (for example, login and logout events or calls to the Compliance API).

    - `previous_mappings: optional array of object or null`

      Mappings from identity provider groups to seat tiers before this change.

      - `idp_group_name: string`

        Name of the identity provider group.

      - `seat_tier: optional string or null`

        Seat tier assigned to members of the identity provider group, or null if the mapping assigns no seat.
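
The activity carries the mappings before and after the change rather than a delta, so a reviewer may want to compute the difference. The following minimal sketch collects the tiers listed for each `idp_group_name` and returns `None` when either array is null or absent. The `diff_mappings` helper, group names, and tier names are hypothetical.

```python
from typing import Any, Optional


def diff_mappings(activity: dict[str, Any]) -> Optional[dict[str, dict]]:
    """Hypothetical helper: report added, removed, and changed mappings."""

    def index(mappings: list[dict[str, Any]]) -> dict[str, set[Optional[str]]]:
        # Collect every tier listed for each group name.
        tiers: dict[str, set[Optional[str]]] = {}
        for m in mappings:
            tiers.setdefault(m["idp_group_name"], set()).add(m.get("seat_tier"))
        return tiers

    previous = activity.get("previous_mappings")
    current = activity.get("current_mappings")
    if previous is None or current is None:
        return None

    before, after = index(previous), index(current)
    return {
        "added": {g: after[g] for g in sorted(after.keys() - before.keys())},
        "removed": {g: before[g] for g in sorted(before.keys() - after.keys())},
        # Groups present on both sides whose tier differs, as (old, new).
        "changed": {
            g: (before[g], after[g])
            for g in sorted(before.keys() & after.keys())
            if before[g] != after[g]
        },
    }


# Hypothetical sample values.
diff = diff_mappings({
    "previous_mappings": [{"idp_group_name": "eng", "seat_tier": "tier_a"}],
    "current_mappings": [
        {"idp_group_name": "eng", "seat_tier": None},
        {"idp_group_name": "ops", "seat_tier": "tier_b"},
    ],
})
print(diff["changed"])  # {'eng': ({'tier_a'}, {None})}
```

A mapping whose `seat_tier` is null still exists and assigns no seat, so the sketch reports it as changed rather than removed.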

  - `OrgSSOToggled object`

    The organization's SSO was turned on or off.

    - `type: optional "org_sso_toggled"`

      default: org_sso_toggled

    - `actor: APIActor or UserActor or UnauthenticatedUserActor or 9 more`

      - `APIActor object`

        - `type: optional "api_actor"`

          default: api_actor

        - `api_key_id: string`

        - `ip_address: string`

        - `user_agent: string`

      - `UserActor object`

        - `type: optional "user_actor"`

          default: user_actor

        - `email_address: string`

          format: email

        - `ip_address: string`

        - `user_agent: string`

        - `user_id: string`

      - `UnauthenticatedUserActor object`

        - `type: optional "unauthenticated_user_actor"`

          default: unauthenticated_user_actor

        - `ip_address: string`

        - `user_agent: string`

        - `unauthenticated_email_address: optional string or null`

          format: email

      - `AnthropicActor object`

        - `type: optional "anthropic_actor"`

          default: anthropic_actor

        - `email_address: optional string or null`

          format: email

      - `SystemActor object`

        Automated background processing performed by Anthropic systems, acting
        without a user or customer credential.

        - `type: optional "system_actor"`

          default: system_actor

        - `service: optional string or null`

          Name of the automated process that performed the action, when known.

      - `AgentActor object`

        An agent acting under its own identity rather than a user's.

        - `type: optional "agent_actor"`

          default: agent_actor

        - `agent_id: string`

          The agent's ID, such as "cagt_01HX...".

      - `AdminAPIKeyActor object`

        - `type: optional "admin_api_key_actor"`

          default: admin_api_key_actor

        - `admin_api_key_id: string`

        - `ip_address: string`

        - `user_agent: string`

      - `ServiceAccountActor object`

        - `type: optional "service_account_actor"`

          default: service_account_actor

        - `ip_address: string`

        - `service_account_id: string`

        - `user_agent: string`

      - `ScimDirectorySyncActor object`

        - `type: optional "scim_directory_sync_actor"`

          default: scim_directory_sync_actor

        - `directory_id: string`

        - `workos_event_id: string`

        - `idp_connection_type: optional string or null`

      - `FederatedIdentityActor object`

        A federated external workload authenticated via a verified OIDC token.

        Carries the verified issuer, subject, and audience claims from the
        presented JWT.

        - `type: optional "federated_identity_actor"`

          default: federated_identity_actor

        - `issuer: string`

        - `subject: string`

        - `audience: optional array of string`

        - `ip_address: optional string or null`

        - `user_agent: optional string or null`

      - `FederatedActor object`

        An external identity asserted by a trusted provider — a cloud-provider
        gateway or a customer-registered federation issuer — acting without an
        Anthropic-provisioned account or service account.

        - `type: optional "federated_actor"`

          default: federated_actor

        - `provider: Aws or Azure or Gcp or Oidc`

          - `Aws object`

            Asserting party: the AWS account the organization is bound to.

            - `type: optional "aws"`

              default: aws

            - `account_id: string`

            - `signed_principal: string`

              The AWS-signed ARN of the IAM principal that requested the token.

          - `Azure object`

            Asserting party: the Azure subscription the organization is bound to.

            - `type: optional "azure"`

              default: azure

            - `subscription_id: string`

          - `Gcp object`

            Asserting party: the GCP project the organization is bound to.

            - `type: optional "gcp"`

              default: gcp

            - `project_number: string`

          - `Oidc object`

            Asserting party: a customer-registered OIDC federation issuer.

            - `type: optional "oidc"`

              default: oidc

            - `issuer: optional string or null`

              The federation issuer's URL. Null when the presented credential failed verification.

        - `ip_address: optional string or null`

        - `subject: optional string or null`

          The provider's verified identifier for the caller; its form depends on the provider.

        - `user_agent: optional string or null`

      - `AttestedDeviceActor object`

        An attested mobile device authenticated via Apple App Attest.

        - `type: optional "attested_device_actor"`

          default: attested_device_actor

        - `external_client_id: string`

        - `kid_hash: string`

        - `ip_address: optional string or null`

        - `user_agent: optional string or null`

    - `enabled: boolean`

      Whether SSO login is enforced after this change.

    - `id: optional string`

      Unique identifier for the activity, e.g. "activity_abcd1234".

    - `created_at: optional string`

      When this activity occurred.

      format: date-time

    - `organization_id: optional string or null`

      ID of the organization this activity is associated with.

    - `organization_uuid: optional string or null`

      Organization UUID where the activity occurred. Null when the activity is not tied to an organization (for example, login and logout events or calls to the Compliance API).
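
`org_sso_toggled` lists only `enabled`, with no field for the earlier value. One way to approximate the earlier value is to order the activities by `created_at` and carry the last state forward per organization. This is a minimal sketch, assuming RFC 3339 timestamps and a complete set of activities for the period; `sso_transitions` and the sample values are hypothetical.

```python
from datetime import datetime
from typing import Any, Optional


def sso_transitions(
    activities: list[dict[str, Any]],
) -> list[tuple[Optional[str], Optional[bool], bool]]:
    """Hypothetical helper: return (organization, before, after) tuples."""
    events = [
        a for a in activities
        if a.get("type") == "org_sso_toggled" and a.get("created_at")
    ]
    # Assumption: RFC 3339 timestamps; "Z" is rewritten for older Python versions.
    events.sort(
        key=lambda a: datetime.fromisoformat(a["created_at"].replace("Z", "+00:00"))
    )
    last: dict[Optional[str], bool] = {}
    result = []
    for event in events:
        org = event.get("organization_uuid")
        # The first event seen for an organization has no known earlier state.
        result.append((org, last.get(org), event["enabled"]))
        last[org] = event["enabled"]
    return result


# Hypothetical sample values, deliberately out of order.
feed = [
    {"type": "org_sso_toggled", "organization_uuid": "org-1",
     "enabled": False, "created_at": "2025-02-01T00:00:00Z"},
    {"type": "org_sso_toggled", "organization_uuid": "org-1",
     "enabled": True, "created_at": "2025-01-01T00:00:00Z"},
]
print(sso_transitions(feed))  # [('org-1', None, True), ('org-1', True, False)]
```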

  - `OrgSecurityControlAttestationUpdated object`

    An administrator recorded, changed, renewed, or cleared the organization's attestation for a security control, or the attestation was ended automatically.

    - `type: optional "org_security_control_attestation_updated"`

      default: org_security_control_attestation_updated

    - `action: "attested" or "changed" or "cleared" or 3 more`

      What happened to the attestation.

      - `"attested"`

        An administrator recorded an attestation for a control that had none.

      - `"changed"`

        An administrator replaced the attestation, either with another status or, when `status` and `previous_status` are equal, with the same status, as with `renewed`.

      - `"cleared"`

        An administrator removed the attestation.

      - `"lapsed"`

        The attestation was ended automatically, not by an administrator. This activity can be recorded later than the change that ended the attestation, and not every change that could end an attestation was followed by this activity.

      - `"renewed"`

        An administrator saved the attestation again with the same status. Such a save can also be recorded as `changed`.

      - `"unspecified"`

        Not used. No activity is recorded with this value.

    - `actor: APIActor or UserActor or UnauthenticatedUserActor or 9 more`

      - `APIActor object`

        - `type: optional "api_actor"`

          default: api_actor

        - `api_key_id: string`

        - `ip_address: string`

        - `user_agent: string`

      - `UserActor object`

        - `type: optional "user_actor"`

          default: user_actor

        - `email_address: string`

          format: email

        - `ip_address: string`

        - `user_agent: string`

        - `user_id: string`

      - `UnauthenticatedUserActor object`

        - `type: optional "unauthenticated_user_actor"`

          default: unauthenticated_user_actor

        - `ip_address: string`

        - `user_agent: string`

        - `unauthenticated_email_address: optional string or null`

          format: email

      - `AnthropicActor object`

        - `type: optional "anthropic_actor"`

          default: anthropic_actor

        - `email_address: optional string or null`

          format: email

      - `SystemActor object`

        Automated background processing performed by Anthropic systems, acting
        without a user or customer credential.

        - `type: optional "system_actor"`

          default: system_actor

        - `service: optional string or null`

          Name of the automated process that performed the action, when known.

      - `AgentActor object`

        An agent acting under its own identity rather than a user's.

        - `type: optional "agent_actor"`

          default: agent_actor

        - `agent_id: string`

          The agent's ID, such as "cagt_01HX...".

      - `AdminAPIKeyActor object`

        - `type: optional "admin_api_key_actor"`

          default: admin_api_key_actor

        - `admin_api_key_id: string`

        - `ip_address: string`

        - `user_agent: string`

      - `ServiceAccountActor object`

        - `type: optional "service_account_actor"`

          default: service_account_actor

        - `ip_address: string`

        - `service_account_id: string`

        - `user_agent: string`

      - `ScimDirectorySyncActor object`

        - `type: optional "scim_directory_sync_actor"`

          default: scim_directory_sync_actor

        - `directory_id: string`

        - `workos_event_id: string`

        - `idp_connection_type: optional string or null`

      - `FederatedIdentityActor object`

        A federated external workload authenticated via a verified OIDC token.

        Carries the verified issuer, subject, and audience claims from the
        presented JWT.

        - `type: optional "federated_identity_actor"`

          default: federated_identity_actor

        - `issuer: string`

        - `subject: string`

        - `audience: optional array of string`

        - `ip_address: optional string or null`

        - `user_agent: optional string or null`

      - `FederatedActor object`

        An external identity asserted by a trusted provider — a cloud-provider
        gateway or a customer-registered federation issuer — acting without an
        Anthropic-provisioned account or service account.

        - `type: optional "federated_actor"`

          default: federated_actor

        - `provider: Aws or Azure or Gcp or Oidc`

          - `Aws object`

            Asserting party: the AWS account the organization is bound to.

            - `type: optional "aws"`

              default: aws

            - `account_id: string`

            - `signed_principal: string`

              The AWS-signed ARN of the IAM principal that requested the token.

          - `Azure object`

            Asserting party: the Azure subscription the organization is bound to.

            - `type: optional "azure"`

              default: azure

            - `subscription_id: string`

          - `Gcp object`

            Asserting party: the GCP project the organization is bound to.

            - `type: optional "gcp"`

              default: gcp

            - `project_number: string`

          - `Oidc object`

            Asserting party: a customer-registered OIDC federation issuer.

            - `type: optional "oidc"`

              default: oidc

            - `issuer: optional string or null`

              The federation issuer's URL. Null when the presented credential failed verification.

        - `ip_address: optional string or null`

        - `subject: optional string or null`

          The provider's verified identifier for the caller; its form depends on the provider.

        - `user_agent: optional string or null`

      - `AttestedDeviceActor object`

        An attested mobile device authenticated via Apple App Attest.

        - `type: optional "attested_device_actor"`

          default: attested_device_actor

        - `external_client_id: string`

        - `kid_hash: string`

        - `ip_address: optional string or null`

        - `user_agent: optional string or null`

    - `control: string`

      The identifier of the security control the attestation applies to, for example "oauth_conditional_access".

    - `id: optional string`

      Unique identifier for the activity, e.g. "activity_abcd1234".

    - `created_at: optional string`

      When this activity occurred.

      format: date-time

    - `organization_id: optional string or null`

      ID of the organization this activity is associated with.

    - `organization_uuid: optional string or null`

      Organization UUID where the activity occurred. Null when the activity is not tied to an organization (for example, login and logout events or calls to the Compliance API).

    - `previous_status: optional "accepted_risk" or "completed" or "control_failed" or "unspecified" or null`

      The status before this change; absent when `action` is `"attested"`.

      - `"accepted_risk"`

        An administrator attested that the organization accepts the risk of not meeting the control.

      - `"completed"`

        An administrator attested that the organization meets the control.

      - `"control_failed"`

        An administrator attested that the organization does not meet the control.

      - `"unspecified"`

        Not used. No activity is recorded with this value.

    - `review_date: optional string or null`

      The UTC day (ISO 8601 date) on which the attestation was due to stop taking effect; absent when it had no end date or was cleared.

    - `status: optional "accepted_risk" or "completed" or "control_failed" or "unspecified" or null`

      The attested status; absent when the attestation was cleared.

      - `"accepted_risk"`

        An administrator attested that the organization accepts the risk of not meeting the control.

      - `"completed"`

        An administrator attested that the organization meets the control.

      - `"control_failed"`

        An administrator attested that the organization does not meet the control.

      - `"unspecified"`

        Not used. No activity is recorded with this value.
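
Two details of this activity affect how it is read: a same-status save can arrive as either `renewed` or `changed`, and `review_date` bounds how long an attestation applies. A minimal sketch handling both follows. The helpers `effective_action` and `may_be_in_effect` are hypothetical.

```python
from datetime import date
from typing import Any


def effective_action(activity: dict[str, Any]) -> str:
    """Hypothetical helper: report a same-status "changed" as "renewed"."""
    action, status = activity["action"], activity.get("status")
    if (
        action == "changed"
        and status is not None
        and status == activity.get("previous_status")
    ):
        return "renewed"
    return action


def may_be_in_effect(latest: dict[str, Any], today_utc: date) -> bool:
    """Hypothetical helper: check the latest activity seen for one control."""
    if latest["action"] in ("cleared", "lapsed"):
        return False
    review = latest.get("review_date")
    # review_date is the UTC day the attestation was due to stop taking effect.
    return review is None or today_utc <= date.fromisoformat(review)


# Hypothetical sample values.
latest = {
    "action": "changed",
    "control": "oauth_conditional_access",
    "status": "completed",
    "previous_status": "completed",
    "review_date": "2025-06-30",
}
print(effective_action(latest))  # renewed
print(may_be_in_effect(latest, date(2025, 6, 1)))  # True
```

Since a `lapsed` activity can arrive late or not at all, a `True` result suggests only that no end has been observed in the feed.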

  - `OrgSyncDeletingSynchronizedFilesStarted object`

    The organization started deleting synchronized files.

    - `type: optional "org_sync_deleting_synchronized_files_started"`

      default: org_sync_deleting_synchronized_files_started

    - `actor: APIActor or UserActor or UnauthenticatedUserActor or 9 more`

      - `APIActor object`

        - `type: optional "api_actor"`

          default: api_actor

        - `api_key_id: string`

        - `ip_address: string`

        - `user_agent: string`

      - `UserActor object`

        - `type: optional "user_actor"`

          default: user_actor

        - `email_address: string`

          format: email

        - `ip_address: string`

        - `user_agent: string`

        - `user_id: string`

      - `UnauthenticatedUserActor object`

        - `type: optional "unauthenticated_user_actor"`

          default: unauthenticated_user_actor

        - `ip_address: string`

        - `user_agent: string`

        - `unauthenticated_email_address: optional string or null`

          format: email

      - `AnthropicActor object`

        - `type: optional "anthropic_actor"`

          default: anthropic_actor

        - `email_address: optional string or null`

          format: email

      - `SystemActor object`

        Automated background processing performed by Anthropic systems, acting
        without a user or customer credential.

        - `type: optional "system_actor"`

          default: system_actor

        - `service: optional string or null`

          Name of the automated process that performed the action, when known.

      - `AgentActor object`

        An agent acting under its own identity rather than a user's.

        - `type: optional "agent_actor"`

          default: agent_actor

        - `agent_id: string`

          The agent's ID, such as "cagt_01HX...".

      - `AdminAPIKeyActor object`

        - `type: optional "admin_api_key_actor"`

          default: admin_api_key_actor

        - `admin_api_key_id: string`

        - `ip_address: string`

        - `user_agent: string`

      - `ServiceAccountActor object`

        - `type: optional "service_account_actor"`

          default: service_account_actor

        - `ip_address: string`

        - `service_account_id: string`

        - `user_agent: string`

      - `ScimDirectorySyncActor object`

        - `type: optional "scim_directory_sync_actor"`

          default: scim_directory_sync_actor

        - `directory_id: string`

        - `workos_event_id: string`

        - `idp_connection_type: optional string or null`

      - `FederatedIdentityActor object`

        A federated external workload authenticated via a verified OIDC token.

        Carries the verified issuer, subject, and audience claims from the
        presented JWT.

        - `type: optional "federated_identity_actor"`

          default: federated_identity_actor

        - `issuer: string`

        - `subject: string`

        - `audience: optional array of string`

        - `ip_address: optional string or null`

        - `user_agent: optional string or null`

      - `FederatedActor object`

        An external identity asserted by a trusted provider (a cloud-provider
        gateway or a customer-registered federation issuer), acting without an
        Anthropic-provisioned account or service account.

        - `type: optional "federated_actor"`

          default: federated_actor

        - `provider: Aws or Azure or Gcp or Oidc`

          - `Aws object`

            Asserting party: the AWS account the organization is bound to.

            - `type: optional "aws"`

              default: aws

            - `account_id: string`

            - `signed_principal: string`

              The AWS-signed ARN of the IAM principal that requested the token.

          - `Azure object`

            Asserting party: the Azure subscription the organization is bound to.

            - `type: optional "azure"`

              default: azure

            - `subscription_id: string`

          - `Gcp object`

            Asserting party: the GCP project the organization is bound to.

            - `type: optional "gcp"`

              default: gcp

            - `project_number: string`

          - `Oidc object`

            Asserting party: a customer-registered OIDC federation issuer.

            - `type: optional "oidc"`

              default: oidc

            - `issuer: optional string or null`

              The federation issuer's URL. Null when the presented credential failed verification.

        - `ip_address: optional string or null`

        - `subject: optional string or null`

          The provider's verified identifier for the caller; its form depends on the provider.

        - `user_agent: optional string or null`

      - `AttestedDeviceActor object`

        An attested mobile device authenticated via Apple App Attest.

        - `type: optional "attested_device_actor"`

          default: attested_device_actor

        - `external_client_id: string`

        - `kid_hash: string`

        - `ip_address: optional string or null`

        - `user_agent: optional string or null`

    - `id: optional string`

      Unique identifier for the activity, e.g. `activity_abcd1234`.

    - `created_at: optional string`

      When this activity occurred.

      format: date-time

    - `organization_id: optional string or null`

      ID of the organization this activity is associated with.

    - `organization_uuid: optional string or null`

      UUID of the organization where the activity occurred. Null when the activity is not tied to an organization (for example, login and logout events or calls to the Compliance API).
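
    The `actor` variants carry different identifying fields, and `FederatedActor` nests a second union in `provider`. One way to reduce both to a display string is to switch on `type`. This is a sketch that keeps `type` optional on every variant (the schema marks it optional with a default); the trimmed types, the helper names, and the choice of identifying field per variant are illustrative.

    ```typescript
    // Hypothetical types: each variant keeps only the fields read below.
    // `type` is optional, as in the schema.
    type Provider =
      | { type?: "aws"; account_id: string }
      | { type?: "azure"; subscription_id: string }
      | { type?: "gcp"; project_number: string }
      | { type?: "oidc"; issuer?: string | null };

    type Actor =
      | { type?: "api_actor"; api_key_id: string }
      | { type?: "user_actor"; user_id: string }
      | {
          type?: "unauthenticated_user_actor";
          unauthenticated_email_address?: string | null;
        }
      | { type?: "anthropic_actor"; email_address?: string | null }
      | { type?: "system_actor"; service?: string | null }
      | { type?: "agent_actor"; agent_id: string }
      | { type?: "admin_api_key_actor"; admin_api_key_id: string }
      | { type?: "service_account_actor"; service_account_id: string }
      | { type?: "scim_directory_sync_actor"; directory_id: string }
      | { type?: "federated_identity_actor"; issuer: string; subject: string }
      | { type?: "federated_actor"; provider: Provider; subject?: string | null }
      | { type?: "attested_device_actor"; external_client_id: string };

    // Hypothetical helper: names the party that asserted a federated identity.
    function assertingParty(provider: Provider): string {
      switch (provider.type) {
        case "aws":
          return `aws:${provider.account_id}`;
        case "azure":
          return `azure:${provider.subscription_id}`;
        case "gcp":
          return `gcp:${provider.project_number}`;
        case "oidc":
          // A null issuer means the credential failed verification.
          return `oidc:${provider.issuer ?? "unverified"}`;
        default:
          // Fall back when `type` is missing or not listed here.
          return "unknown";
      }
    }

    // Hypothetical helper: returns null when the variant has no identifier set.
    function actorIdentifier(actor: Actor): string | null {
      switch (actor.type) {
        case "api_actor":
          return actor.api_key_id;
        case "user_actor":
          return actor.user_id;
        case "unauthenticated_user_actor":
          return actor.unauthenticated_email_address ?? null;
        case "anthropic_actor":
          return actor.email_address ?? null;
        case "system_actor":
          return actor.service ?? null;
        case "agent_actor":
          return actor.agent_id;
        case "admin_api_key_actor":
          return actor.admin_api_key_id;
        case "service_account_actor":
          return actor.service_account_id;
        case "scim_directory_sync_actor":
          return actor.directory_id;
        case "federated_identity_actor":
          // Pair the subject with its issuer to keep the two claims together.
          return `${actor.issuer} ${actor.subject}`;
        case "federated_actor":
          return `${assertingParty(actor.provider)} ${actor.subject ?? "unknown"}`;
        case "attested_device_actor":
          return actor.external_client_id;
        default:
          // Fall back to null for a missing type or one this sketch does not list.
          return null;
      }
    }
    ```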

  - `OrgSyncSynchronizedFilesDeleted object`

    The organization's synchronized files were deleted.

    - `type: optional "org_sync_synchronized_files_deleted"`

      default: org_sync_synchronized_files_deleted

    - `actor: APIActor or UserActor or UnauthenticatedUserActor or 9 more`

      - `APIActor object`

        - `type: optional "api_actor"`

          default: api_actor

        - `api_key_id: string`

        - `ip_address: string`

        - `user_agent: string`

      - `UserActor object`

        - `type: optional "user_actor"`

          default: user_actor

        - `email_address: string`

          format: email

        - `ip_address: string`

        - `user_agent: string`

        - `user_id: string`

      - `UnauthenticatedUserActor object`

        - `type: optional "unauthenticated_user_actor"`

          default: unauthenticated_user_actor

        - `ip_address: string`

        - `user_agent: string`

        - `unauthenticated_email_address: optional string or null`

          format: email

      - `AnthropicActor object`

        - `type: optional "anthropic_actor"`

          default: anthropic_actor

        - `email_address: optional string or null`

          format: email

      - `SystemActor object`

        Automated background processing performed by Anthropic systems, acting
        without a user or customer credential.

        - `type: optional "system_actor"`

          default: system_actor

        - `service: optional string or null`

          Name of the automated process that performed the action, when known.

      - `AgentActor object`

        An agent acting under its own identity rather than a user's.

        - `type: optional "agent_actor"`

          default: agent_actor

        - `agent_id: string`

          The agent's ID, such as "cagt_01HX...".

      - `AdminAPIKeyActor object`

        - `type: optional "admin_api_key_actor"`

          default: admin_api_key_actor

        - `admin_api_key_id: string`

        - `ip_address: string`

        - `user_agent: string`

      - `ServiceAccountActor object`

        - `type: optional "service_account_actor"`

          default: service_account_actor

        - `ip_address: string`

        - `service_account_id: string`

        - `user_agent: string`

      - `ScimDirectorySyncActor object`

        - `type: optional "scim_directory_sync_actor"`

          default: scim_directory_sync_actor

        - `directory_id: string`

        - `workos_event_id: string`

        - `idp_connection_type: optional string or null`

      - `FederatedIdentityActor object`

        A federated external workload authenticated via a verified OIDC token.

        Carries the verified issuer, subject, and audience claims from the
        presented JWT.

        - `type: optional "federated_identity_actor"`

          default: federated_identity_actor

        - `issuer: string`

        - `subject: string`

        - `audience: optional array of string`

        - `ip_address: optional string or null`

        - `user_agent: optional string or null`

      - `FederatedActor object`

        An external identity asserted by a trusted provider (a cloud-provider
        gateway or a customer-registered federation issuer), acting without an
        Anthropic-provisioned account or service account.

        - `type: optional "federated_actor"`

          default: federated_actor

        - `provider: Aws or Azure or Gcp or Oidc`

          - `Aws object`

            Asserting party: the AWS account the organization is bound to.

            - `type: optional "aws"`

              default: aws

            - `account_id: string`

            - `signed_principal: string`

              The AWS-signed ARN of the IAM principal that requested the token.

          - `Azure object`

            Asserting party: the Azure subscription the organization is bound to.

            - `type: optional "azure"`

              default: azure

            - `subscription_id: string`

          - `Gcp object`

            Asserting party: the GCP project the organization is bound to.

            - `type: optional "gcp"`

              default: gcp

            - `project_number: string`

          - `Oidc object`

            Asserting party: a customer-registered OIDC federation issuer.

            - `type: optional "oidc"`

              default: oidc

            - `issuer: optional string or null`

              The federation issuer's URL. Null when the presented credential failed verification.

        - `ip_address: optional string or null`

        - `subject: optional string or null`

          The provider's verified identifier for the caller; its form depends on the provider.

        - `user_agent: optional string or null`

      - `AttestedDeviceActor object`

        An attested mobile device authenticated via Apple App Attest.

        - `type: optional "attested_device_actor"`

          default: attested_device_actor

        - `external_client_id: string`

        - `kid_hash: string`

        - `ip_address: optional string or null`

        - `user_agent: optional string or null`

    - `id: optional string`

      Unique identifier for the activity, e.g. `activity_abcd1234`.

    - `created_at: optional string`

      When this activity occurred.

      format: date-time

    - `organization_id: optional string or null`

      ID of the organization this activity is associated with.

    - `organization_uuid: optional string or null`

      UUID of the organization where the activity occurred. Null when the activity is not tied to an organization (for example, login and logout events or calls to the Compliance API).

  - `OrgTaintAdded object`

    A compliance marker (taint) was added to an organization, for example the marker that records its HIPAA configuration.

    - `type: optional "org_taint_added"`

      default: org_taint_added

    - `actor: APIActor or UserActor or UnauthenticatedUserActor or 9 more`

      - `APIActor object`

        - `type: optional "api_actor"`

          default: api_actor

        - `api_key_id: string`

        - `ip_address: string`

        - `user_agent: string`

      - `UserActor object`

        - `type: optional "user_actor"`

          default: user_actor

        - `email_address: string`

          format: email

        - `ip_address: string`

        - `user_agent: string`

        - `user_id: string`

      - `UnauthenticatedUserActor object`

        - `type: optional "unauthenticated_user_actor"`

          default: unauthenticated_user_actor

        - `ip_address: string`

        - `user_agent: string`

        - `unauthenticated_email_address: optional string or null`

          format: email

      - `AnthropicActor object`

        - `type: optional "anthropic_actor"`

          default: anthropic_actor

        - `email_address: optional string or null`

          format: email

      - `SystemActor object`

        Automated background processing performed by Anthropic systems, acting
        without a user or customer credential.

        - `type: optional "system_actor"`

          default: system_actor

        - `service: optional string or null`

          Name of the automated process that performed the action, when known.

      - `AgentActor object`

        An agent acting under its own identity rather than a user's.

        - `type: optional "agent_actor"`

          default: agent_actor

        - `agent_id: string`

          The agent's ID, such as "cagt_01HX...".

      - `AdminAPIKeyActor object`

        - `type: optional "admin_api_key_actor"`

          default: admin_api_key_actor

        - `admin_api_key_id: string`

        - `ip_address: string`

        - `user_agent: string`

      - `ServiceAccountActor object`

        - `type: optional "service_account_actor"`

          default: service_account_actor

        - `ip_address: string`

        - `service_account_id: string`

        - `user_agent: string`

      - `ScimDirectorySyncActor object`

        - `type: optional "scim_directory_sync_actor"`

          default: scim_directory_sync_actor

        - `directory_id: string`

        - `workos_event_id: string`

        - `idp_connection_type: optional string or null`

      - `FederatedIdentityActor object`

        A federated external workload authenticated via a verified OIDC token.

        Carries the verified issuer, subject, and audience claims from the
        presented JWT.

        - `type: optional "federated_identity_actor"`

          default: federated_identity_actor

        - `issuer: string`

        - `subject: string`

        - `audience: optional array of string`

        - `ip_address: optional string or null`

        - `user_agent: optional string or null`

      - `FederatedActor object`

        An external identity asserted by a trusted provider (a cloud-provider
        gateway or a customer-registered federation issuer), acting without an
        Anthropic-provisioned account or service account.

        - `type: optional "federated_actor"`

          default: federated_actor

        - `provider: Aws or Azure or Gcp or Oidc`

          - `Aws object`

            Asserting party: the AWS account the organization is bound to.

            - `type: optional "aws"`

              default: aws

            - `account_id: string`

            - `signed_principal: string`

              The AWS-signed ARN of the IAM principal that requested the token.

          - `Azure object`

            Asserting party: the Azure subscription the organization is bound to.

            - `type: optional "azure"`

              default: azure

            - `subscription_id: string`

          - `Gcp object`

            Asserting party: the GCP project the organization is bound to.

            - `type: optional "gcp"`

              default: gcp

            - `project_number: string`

          - `Oidc object`

            Asserting party: a customer-registered OIDC federation issuer.

            - `type: optional "oidc"`

              default: oidc

            - `issuer: optional string or null`

              The federation issuer's URL. Null when the presented credential failed verification.

        - `ip_address: optional string or null`

        - `subject: optional string or null`

          The provider's verified identifier for the caller; its form depends on the provider.

        - `user_agent: optional string or null`

      - `AttestedDeviceActor object`

        An attested mobile device authenticated via Apple App Attest.

        - `type: optional "attested_device_actor"`

          default: attested_device_actor

        - `external_client_id: string`

        - `kid_hash: string`

        - `ip_address: optional string or null`

        - `user_agent: optional string or null`

    - `id: optional string`

      Unique identifier for the activity, e.g. `activity_abcd1234`.

    - `created_at: optional string`

      When this activity occurred.

      format: date-time

    - `organization_id: optional string or null`

      ID of the organization this activity is associated with.

    - `organization_uuid: optional string or null`

      UUID of the organization where the activity occurred. Null when the activity is not tied to an organization (for example, login and logout events or calls to the Compliance API).

    - `taint: optional string or null`

      The marker that was added, for example the HIPAA marker.

    - `workspace_id: optional string or null`

      Tagged ID of the workspace the marker was applied to. Unset when applied at organization scope.
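
    The marker's scope is implied by whether `workspace_id` is set. A minimal sketch that makes the scope explicit, where `TaintAdded`, `TaintScope`, and `taintScope` are hypothetical names:

    ```typescript
    // Hypothetical type: only the fields this sketch reads.
    interface TaintAdded {
      organization_id?: string | null;
      workspace_id?: string | null;
    }

    type TaintScope =
      | { level: "workspace"; id: string }
      | { level: "organization"; id: string | null };

    // Hypothetical helper: resolves where the marker was applied.
    function taintScope(activity: TaintAdded): TaintScope {
      if (activity.workspace_id != null) {
        return { level: "workspace", id: activity.workspace_id };
      }
      // An unset workspace_id means organization scope.
      return { level: "organization", id: activity.organization_id ?? null };
    }
    ```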

  - `OrgTaintRemoved object`

    A compliance marker (taint) was removed from an organization.

    - `type: optional "org_taint_removed"`

      default: org_taint_removed

    - `actor: APIActor or UserActor or UnauthenticatedUserActor or 9 more`

      - `APIActor object`

        - `type: optional "api_actor"`

          default: api_actor

        - `api_key_id: string`

        - `ip_address: string`

        - `user_agent: string`

      - `UserActor object`

        - `type: optional "user_actor"`

          default: user_actor

        - `email_address: string`

          format: email

        - `ip_address: string`

        - `user_agent: string`

        - `user_id: string`

      - `UnauthenticatedUserActor object`

        - `type: optional "unauthenticated_user_actor"`

          default: unauthenticated_user_actor

        - `ip_address: string`

        - `user_agent: string`

        - `unauthenticated_email_address: optional string or null`

          format: email

      - `AnthropicActor object`

        - `type: optional "anthropic_actor"`

          default: anthropic_actor

        - `email_address: optional string or null`

          format: email

      - `SystemActor object`

        Automated background processing performed by Anthropic systems, acting
        without a user or customer credential.

        - `type: optional "system_actor"`

          default: system_actor

        - `service: optional string or null`

          Name of the automated process that performed the action, when known.

      - `AgentActor object`

        An agent acting under its own identity rather than a user's.

        - `type: optional "agent_actor"`

          default: agent_actor

        - `agent_id: string`

          The agent's ID, such as "cagt_01HX...".

      - `AdminAPIKeyActor object`

        - `type: optional "admin_api_key_actor"`

          default: admin_api_key_actor

        - `admin_api_key_id: string`

        - `ip_address: string`

        - `user_agent: string`

      - `ServiceAccountActor object`

        - `type: optional "service_account_actor"`

          default: service_account_actor

        - `ip_address: string`

        - `service_account_id: string`

        - `user_agent: string`

      - `ScimDirectorySyncActor object`

        - `type: optional "scim_directory_sync_actor"`

          default: scim_directory_sync_actor

        - `directory_id: string`

        - `workos_event_id: string`

        - `idp_connection_type: optional string or null`

      - `FederatedIdentityActor object`

        A federated external workload authenticated via a verified OIDC token.

        Carries the verified issuer, subject, and audience claims from the
        presented JWT.

        - `type: optional "federated_identity_actor"`

          default: federated_identity_actor

        - `issuer: string`

        - `subject: string`

        - `audience: optional array of string`

        - `ip_address: optional string or null`

        - `user_agent: optional string or null`

      - `FederatedActor object`

        An external identity asserted by a trusted provider (a cloud-provider
        gateway or a customer-registered federation issuer), acting without an
        Anthropic-provisioned account or service account.

        - `type: optional "federated_actor"`

          default: federated_actor

        - `provider: Aws or Azure or Gcp or Oidc`

          - `Aws object`

            Asserting party: the AWS account the organization is bound to.

            - `type: optional "aws"`

              default: aws

            - `account_id: string`

            - `signed_principal: string`

              The AWS-signed ARN of the IAM principal that requested the token.

          - `Azure object`

            Asserting party: the Azure subscription the organization is bound to.

            - `type: optional "azure"`

              default: azure

            - `subscription_id: string`

          - `Gcp object`

            Asserting party: the GCP project the organization is bound to.

            - `type: optional "gcp"`

              default: gcp

            - `project_number: string`

          - `Oidc object`

            Asserting party: a customer-registered OIDC federation issuer.

            - `type: optional "oidc"`

              default: oidc

            - `issuer: optional string or null`

              The federation issuer's URL. Null when the presented credential failed verification.

        - `ip_address: optional string or null`

        - `subject: optional string or null`

          The provider's verified identifier for the caller; its form depends on the provider.

        - `user_agent: optional string or null`

      - `AttestedDeviceActor object`

        An attested mobile device authenticated via Apple App Attest.

        - `type: optional "attested_device_actor"`

          default: attested_device_actor

        - `external_client_id: string`

        - `kid_hash: string`

        - `ip_address: optional string or null`

        - `user_agent: optional string or null`

    - `id: optional string`

      Unique identifier for the activity, e.g. `activity_abcd1234`.

    - `created_at: optional string`

      When this activity occurred.

      format: date-time

    - `organization_id: optional string or null`

      ID of the organization this activity is associated with.

    - `organization_uuid: optional string or null`

      UUID of the organization where the activity occurred. Null when the activity is not tied to an organization (for example, login and logout events or calls to the Compliance API).

    - `taint: optional string or null`

      The marker that was removed, for example the HIPAA marker.
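
    To review marker history, a request can filter on both `org_taint_added` and `org_taint_removed` with `activity_types[]`. A minimal sketch that builds only the request path, assuming the array is sent by repeating the parameter once per value; `activitiesPath` is a hypothetical helper, and the host and authentication headers are left out.

    ```typescript
    // Hypothetical helper: request path filtered to the given activity types.
    function activitiesPath(activityTypes: string[]): string {
      const params = new URLSearchParams();
      for (const activityType of activityTypes) {
        // Assumption: array values are sent as repeated parameters.
        params.append("activity_types[]", activityType);
      }
      // URLSearchParams percent-encodes the brackets as %5B and %5D.
      return `/v1/compliance/activities?${params.toString()}`;
    }

    const taintHistoryPath = activitiesPath([
      "org_taint_added",
      "org_taint_removed",
    ]);
    ```

    Unlike `OrgTaintAdded`, this object lists no `workspace_id`, so a removal cannot be matched to a workspace-scoped addition from these fields alone.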

  - `OrgUserDeleted object`

    A user was removed from the organization.

    - `type: optional "org_user_deleted"`

      default: org_user_deleted

    - `actor: APIActor or UserActor or UnauthenticatedUserActor or 9 more`

      - `APIActor object`

        - `type: optional "api_actor"`

          default: api_actor

        - `api_key_id: string`

        - `ip_address: string`

        - `user_agent: string`

      - `UserActor object`

        - `type: optional "user_actor"`

          default: user_actor

        - `email_address: string`

          format: email

        - `ip_address: string`

        - `user_agent: string`

        - `user_id: string`

      - `UnauthenticatedUserActor object`

        - `type: optional "unauthenticated_user_actor"`

          default: unauthenticated_user_actor

        - `ip_address: string`

        - `user_agent: string`

        - `unauthenticated_email_address: optional string or null`

          format: email

      - `AnthropicActor object`

        - `type: optional "anthropic_actor"`

          default: anthropic_actor

        - `email_address: optional string or null`

          format: email

      - `SystemActor object`

        Automated background processing performed by Anthropic systems, acting
        without a user or customer credential.

        - `type: optional "system_actor"`

          default: system_actor

        - `service: optional string or null`

          Name of the automated process that performed the action, when known.

      - `AgentActor object`

        An agent acting under its own identity rather than a user's.

        - `type: optional "agent_actor"`

          default: agent_actor

        - `agent_id: string`

          The agent's ID, such as "cagt_01HX...".

      - `AdminAPIKeyActor object`

        - `type: optional "admin_api_key_actor"`

          default: admin_api_key_actor

        - `admin_api_key_id: string`

        - `ip_address: string`

        - `user_agent: string`

      - `ServiceAccountActor object`

        - `type: optional "service_account_actor"`

          default: service_account_actor

        - `ip_address: string`

        - `service_account_id: string`

        - `user_agent: string`

      - `ScimDirectorySyncActor object`

        - `type: optional "scim_directory_sync_actor"`

          default: scim_directory_sync_actor

        - `directory_id: string`

        - `workos_event_id: string`

        - `idp_connection_type: optional string or null`

      - `FederatedIdentityActor object`

        A federated external workload authenticated via a verified OIDC token.

        Carries the verified issuer, subject, and audience claims from the
        presented JWT.

        - `type: optional "federated_identity_actor"`

          default: federated_identity_actor

        - `issuer: string`

        - `subject: string`

        - `audience: optional array of string`

        - `ip_address: optional string or null`

        - `user_agent: optional string or null`

      - `FederatedActor object`

        An external identity asserted by a trusted provider (a cloud-provider
        gateway or a customer-registered federation issuer), acting without an
        Anthropic-provisioned account or service account.

        - `type: optional "federated_actor"`

          default: federated_actor

        - `provider: Aws or Azure or Gcp or Oidc`

          - `Aws object`

            Asserting party: the AWS account the organization is bound to.

            - `type: optional "aws"`

              default: aws

            - `account_id: string`

            - `signed_principal: string`

              The AWS-signed ARN of the IAM principal that requested the token.

          - `Azure object`

            Asserting party: the Azure subscription the organization is bound to.

            - `type: optional "azure"`

              default: azure

            - `subscription_id: string`

          - `Gcp object`

            Asserting party: the GCP project the organization is bound to.

            - `type: optional "gcp"`

              default: gcp

            - `project_number: string`

          - `Oidc object`

            Asserting party: a customer-registered OIDC federation issuer.

            - `type: optional "oidc"`

              default: oidc

            - `issuer: optional string or null`

              The federation issuer's URL. Null when the presented credential failed verification.

        - `ip_address: optional string or null`

        - `subject: optional string or null`

          The provider's verified identifier for the caller; its form depends on the provider.

        - `user_agent: optional string or null`

      - `AttestedDeviceActor object`

        An attested mobile device authenticated via Apple App Attest.

        - `type: optional "attested_device_actor"`

          default: attested_device_actor

        - `external_client_id: string`

        - `kid_hash: string`

        - `ip_address: optional string or null`

        - `user_agent: optional string or null`

    - `id: optional string`

      Unique identifier for the activity, e.g. `activity_abcd1234`.

    - `created_at: optional string`

      When this activity occurred.

      format: date-time

    - `deleted_user_email: optional string or null`

      Email address of the member who was removed, when known.

    - `deleted_user_id: optional string or null`

      Tagged ID of the member who was removed from the organization, e.g. "user_01HX...".

    - `organization_id: optional string or null`

      ID of the organization this activity is associated with.

    - `organization_uuid: optional string or null`

      UUID of the organization where the activity occurred. Null when the activity is not tied to an organization (for example, login and logout events or calls to the Compliance API).
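
    Both `deleted_user_email` and `deleted_user_id` can be missing, so a report needs a fallback order. A minimal sketch, assuming the email is preferred for readability; `UserDeleted`, `removedMemberLabel`, and the placeholder text are hypothetical.

    ```typescript
    // Hypothetical type: only the fields this sketch reads.
    interface UserDeleted {
      deleted_user_email?: string | null;
      deleted_user_id?: string | null;
    }

    // Hypothetical helper: labels the removed member, not the actor.
    function removedMemberLabel(activity: UserDeleted): string {
      // Assumption: prefer the email, then the tagged ID, then a placeholder.
      return (
        activity.deleted_user_email ??
        activity.deleted_user_id ??
        "unknown member"
      );
    }
    ```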

  - `OrgUserInviteAccepted object`

    A user invite to the organization was accepted.

    - `type: optional "org_user_invite_accepted"`

      default: org_user_invite_accepted

    - `actor: APIActor or UserActor or UnauthenticatedUserActor or 9 more`

      - `APIActor object`

        - `type: optional "api_actor"`

          default: api_actor

        - `api_key_id: string`

        - `ip_address: string`

        - `user_agent: string`

      - `UserActor object`

        - `type: optional "user_actor"`

          default: user_actor

        - `email_address: string`

          format: email

        - `ip_address: string`

        - `user_agent: string`

        - `user_id: string`

      - `UnauthenticatedUserActor object`

        - `type: optional "unauthenticated_user_actor"`

          default: unauthenticated_user_actor

        - `ip_address: string`

        - `user_agent: string`

        - `unauthenticated_email_address: optional string or null`

          format: email

      - `AnthropicActor object`

        - `type: optional "anthropic_actor"`

          default: anthropic_actor

        - `email_address: optional string or null`

          format: email

      - `SystemActor object`

        Automated background processing performed by Anthropic systems, acting
        without a user or customer credential.

        - `type: optional "system_actor"`

          default: system_actor

        - `service: optional string or null`

          Name of the automated process that performed the action, when known.

      - `AgentActor object`

        An agent acting under its own identity rather than a user's.

        - `type: optional "agent_actor"`

          default: agent_actor

        - `agent_id: string`

          The agent's ID, such as "cagt_01HX...".

      - `AdminAPIKeyActor object`

        - `type: optional "admin_api_key_actor"`

          default: admin_api_key_actor

        - `admin_api_key_id: string`

        - `ip_address: string`

        - `user_agent: string`

      - `ServiceAccountActor object`

        - `type: optional "service_account_actor"`

          default: service_account_actor

        - `ip_address: string`

        - `service_account_id: string`

        - `user_agent: string`

      - `ScimDirectorySyncActor object`

        - `type: optional "scim_directory_sync_actor"`

          default: scim_directory_sync_actor

        - `directory_id: string`

        - `workos_event_id: string`

        - `idp_connection_type: optional string or null`

      - `FederatedIdentityActor object`

        A federated external workload authenticated via a verified OIDC token.

        Carries the verified issuer, subject, and audience claims from the
        presented JWT.

        - `type: optional "federated_identity_actor"`

          default: federated_identity_actor

        - `issuer: string`

        - `subject: string`

        - `audience: optional array of string`

        - `ip_address: optional string or null`

        - `user_agent: optional string or null`

      - `FederatedActor object`

        An external identity asserted by a trusted provider (a cloud-provider
        gateway or a customer-registered federation issuer), acting without an
        Anthropic-provisioned account or service account.

        - `type: optional "federated_actor"`

          default: federated_actor

        - `provider: Aws or Azure or Gcp or Oidc`

          - `Aws object`

            Asserting party: the AWS account the organization is bound to.

            - `type: optional "aws"`

              default: aws

            - `account_id: string`

            - `signed_principal: string`

              The AWS-signed ARN of the IAM principal that requested the token.

          - `Azure object`

            Asserting party: the Azure subscription the organization is bound to.

            - `type: optional "azure"`

              default: azure

            - `subscription_id: string`

          - `Gcp object`

            Asserting party: the GCP project the organization is bound to.

            - `type: optional "gcp"`

              default: gcp

            - `project_number: string`

          - `Oidc object`

            Asserting party: a customer-registered OIDC federation issuer.

            - `type: optional "oidc"`

              default: oidc

            - `issuer: optional string or null`

              The federation issuer's URL. Null when the presented credential failed verification.

        - `ip_address: optional string or null`

        - `subject: optional string or null`

          The provider's verified identifier for the caller; its form depends on the provider.

        - `user_agent: optional string or null`

      - `AttestedDeviceActor object`

        An attested mobile device authenticated via Apple App Attest.

        - `type: optional "attested_device_actor"`

          default: attested_device_actor

        - `external_client_id: string`

        - `kid_hash: string`

        - `ip_address: optional string or null`

        - `user_agent: optional string or null`
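
      For a `FederatedActor`, the field that names the asserting party depends on the `provider` variant. A minimal sketch of one way to read it; the `assertingParty` helper and its label format are hypothetical.

      ```typescript
      // Shapes mirror the `provider` variants; `type` is optional, as in the schema.
      type Provider =
        | { type?: "aws"; account_id: string; signed_principal: string }
        | { type?: "azure"; subscription_id: string }
        | { type?: "gcp"; project_number: string }
        | { type?: "oidc"; issuer?: string | null };

      // Hypothetical helper: builds a short "provider:identifier" label.
      function assertingParty(provider: Provider): string {
        switch (provider.type) {
          case "aws":
            return `aws:${provider.account_id}`;
          case "azure":
            return `azure:${provider.subscription_id}`;
          case "gcp":
            return `gcp:${provider.project_number}`;
          case "oidc":
            // A null issuer means the presented credential failed verification.
            if (provider.issuer === null) return "oidc:unverified";
            // An omitted issuer is reported separately from an explicit null.
            return `oidc:${provider.issuer ?? "unknown"}`;
          default:
            // Fall back when `type` is missing or not listed here.
            return "unknown";
        }
      }
      ```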

    - `id: optional string`

      Unique identifier for the activity, e.g. `activity_abcd1234`.

    - `created_at: optional string`

      When this activity occurred.

      format: date-time

    - `invite_id: optional string or null`

      Tagged ID of the invite that was accepted.

    - `organization_id: optional string or null`

      ID of the organization this activity is associated with.

    - `organization_uuid: optional string or null`

      Organization UUID where the activity occurred. Null when the activity is not tied to an organization (for example, login and logout events or calls to the Compliance API).

    - `rbac_group_ids: optional array of string or null`

      RBAC group IDs the user was added to on acceptance, as confirmed by the group service. Absent when the invite carried no groups, and on rows written before this field was recorded.
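
    Because `rbac_group_ids` is absent both on older rows and on invites with no groups, a missing value does not prove that no groups were granted. A minimal sketch that keeps that ambiguity explicit; `groupsOnAcceptance` and `GroupResult` are hypothetical names.

    ```typescript
    // Hypothetical result type: either confirmed IDs or "nothing recorded".
    type GroupResult = { recorded: true; ids: string[] } | { recorded: false };

    function groupsOnAcceptance(activity: {
      rbac_group_ids?: string[] | null;
    }): GroupResult {
      const ids = activity.rbac_group_ids;
      // Absent: an older row or an invite without groups. This field alone
      // cannot tell the two cases apart. A null value holds no IDs either.
      if (ids === undefined || ids === null) return { recorded: false };
      return { recorded: true, ids };
    }
    ```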

  - `OrgUserInviteDeleted object`

    An organization user invite was deleted.

    - `type: optional "org_user_invite_deleted"`

      default: org_user_invite_deleted

    - `actor: APIActor or UserActor or UnauthenticatedUserActor or 9 more`

      - `APIActor object`

        - `type: optional "api_actor"`

          default: api_actor

        - `api_key_id: string`

        - `ip_address: string`

        - `user_agent: string`

      - `UserActor object`

        - `type: optional "user_actor"`

          default: user_actor

        - `email_address: string`

          format: email

        - `ip_address: string`

        - `user_agent: string`

        - `user_id: string`

      - `UnauthenticatedUserActor object`

        - `type: optional "unauthenticated_user_actor"`

          default: unauthenticated_user_actor

        - `ip_address: string`

        - `user_agent: string`

        - `unauthenticated_email_address: optional string or null`

          format: email

      - `AnthropicActor object`

        - `type: optional "anthropic_actor"`

          default: anthropic_actor

        - `email_address: optional string or null`

          format: email

      - `SystemActor object`

        Automated background processing performed by Anthropic systems, acting
        without a user or customer credential.

        - `type: optional "system_actor"`

          default: system_actor

        - `service: optional string or null`

          Name of the automated process that performed the action, when known.

      - `AgentActor object`

        An agent acting under its own identity rather than a user's.

        - `type: optional "agent_actor"`

          default: agent_actor

        - `agent_id: string`

          The agent's ID, such as "cagt_01HX...".

      - `AdminAPIKeyActor object`

        - `type: optional "admin_api_key_actor"`

          default: admin_api_key_actor

        - `admin_api_key_id: string`

        - `ip_address: string`

        - `user_agent: string`

      - `ServiceAccountActor object`

        - `type: optional "service_account_actor"`

          default: service_account_actor

        - `ip_address: string`

        - `service_account_id: string`

        - `user_agent: string`

      - `ScimDirectorySyncActor object`

        - `type: optional "scim_directory_sync_actor"`

          default: scim_directory_sync_actor

        - `directory_id: string`

        - `workos_event_id: string`

        - `idp_connection_type: optional string or null`

      - `FederatedIdentityActor object`

        A federated external workload authenticated via a verified OIDC token.

        Carries the verified issuer, subject, and audience claims from the
        presented JWT.

        - `type: optional "federated_identity_actor"`

          default: federated_identity_actor

        - `issuer: string`

        - `subject: string`

        - `audience: optional array of string`

        - `ip_address: optional string or null`

        - `user_agent: optional string or null`

      - `FederatedActor object`

        An external identity, asserted by a trusted provider (a cloud-provider
        gateway or a customer-registered federation issuer), that acts without
        an Anthropic-provisioned account or service account.

        - `type: optional "federated_actor"`

          default: federated_actor

        - `provider: Aws or Azure or Gcp or Oidc`

          - `Aws object`

            Asserting party: the AWS account the organization is bound to.

            - `type: optional "aws"`

              default: aws

            - `account_id: string`

            - `signed_principal: string`

              The AWS-signed ARN of the IAM principal that requested the token.

          - `Azure object`

            Asserting party: the Azure subscription the organization is bound to.

            - `type: optional "azure"`

              default: azure

            - `subscription_id: string`

          - `Gcp object`

            Asserting party: the GCP project the organization is bound to.

            - `type: optional "gcp"`

              default: gcp

            - `project_number: string`

          - `Oidc object`

            Asserting party: a customer-registered OIDC federation issuer.

            - `type: optional "oidc"`

              default: oidc

            - `issuer: optional string or null`

              The federation issuer's URL. Null when the presented credential failed verification.

        - `ip_address: optional string or null`

        - `subject: optional string or null`

          The provider's verified identifier for the caller; its form depends on the provider.

        - `user_agent: optional string or null`

      - `AttestedDeviceActor object`

        An attested mobile device authenticated via Apple App Attest.

        - `type: optional "attested_device_actor"`

          default: attested_device_actor

        - `external_client_id: string`

        - `kid_hash: string`

        - `ip_address: optional string or null`

        - `user_agent: optional string or null`
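
      The `actor` variants share no common ID field, so a client has to branch on `type`. A minimal sketch; the `actorId` helper and the choice of which field stands in as the identifier are illustrative, and only the fields it reads are declared.

      ```typescript
      // Partial shapes: only the fields read below. `type` is optional, as in the schema.
      type Actor =
        | { type?: "api_actor"; api_key_id: string }
        | { type?: "user_actor"; user_id: string }
        | { type?: "unauthenticated_user_actor"; unauthenticated_email_address?: string | null }
        | { type?: "anthropic_actor"; email_address?: string | null }
        | { type?: "system_actor"; service?: string | null }
        | { type?: "agent_actor"; agent_id: string }
        | { type?: "admin_api_key_actor"; admin_api_key_id: string }
        | { type?: "service_account_actor"; service_account_id: string }
        | { type?: "scim_directory_sync_actor"; directory_id: string }
        | { type?: "federated_identity_actor"; subject: string }
        | { type?: "federated_actor"; subject?: string | null }
        | { type?: "attested_device_actor"; external_client_id: string };

      // Hypothetical helper: returns one identifying value, or null if none is set.
      function actorId(actor: Actor): string | null {
        switch (actor.type) {
          case "api_actor":
            return actor.api_key_id;
          case "user_actor":
            return actor.user_id;
          case "unauthenticated_user_actor":
            return actor.unauthenticated_email_address ?? null;
          case "anthropic_actor":
            return actor.email_address ?? null;
          case "system_actor":
            return actor.service ?? null;
          case "agent_actor":
            return actor.agent_id;
          case "admin_api_key_actor":
            return actor.admin_api_key_id;
          case "service_account_actor":
            return actor.service_account_id;
          case "scim_directory_sync_actor":
            return actor.directory_id;
          case "federated_identity_actor":
            return actor.subject;
          case "federated_actor":
            return actor.subject ?? null;
          case "attested_device_actor":
            return actor.external_client_id;
          default:
            // Missing or unrecognized types at runtime fall through to null.
            return null;
        }
      }
      ```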

    - `id: optional string`

      Unique identifier for the activity, e.g. `activity_abcd1234`.

    - `created_at: optional string`

      When this activity occurred.

      format: date-time

    - `invite_id: optional string or null`

      Tagged ID of the invite that was deleted.

    - `organization_id: optional string or null`

      ID of the organization this activity is associated with.

    - `organization_uuid: optional string or null`

      Organization UUID where the activity occurred. Null when the activity is not tied to an organization (for example, login and logout events or calls to the Compliance API).

  - `OrgUserInviteReSent object`

    An organization user invite was re-sent.

    - `type: optional "org_user_invite_re_sent"`

      default: org_user_invite_re_sent

    - `actor: APIActor or UserActor or UnauthenticatedUserActor or 9 more`

      - `APIActor object`

        - `type: optional "api_actor"`

          default: api_actor

        - `api_key_id: string`

        - `ip_address: string`

        - `user_agent: string`

      - `UserActor object`

        - `type: optional "user_actor"`

          default: user_actor

        - `email_address: string`

          format: email

        - `ip_address: string`

        - `user_agent: string`

        - `user_id: string`

      - `UnauthenticatedUserActor object`

        - `type: optional "unauthenticated_user_actor"`

          default: unauthenticated_user_actor

        - `ip_address: string`

        - `user_agent: string`

        - `unauthenticated_email_address: optional string or null`

          format: email

      - `AnthropicActor object`

        - `type: optional "anthropic_actor"`

          default: anthropic_actor

        - `email_address: optional string or null`

          format: email

      - `SystemActor object`

        Automated background processing performed by Anthropic systems, acting
        without a user or customer credential.

        - `type: optional "system_actor"`

          default: system_actor

        - `service: optional string or null`

          Name of the automated process that performed the action, when known.

      - `AgentActor object`

        An agent acting under its own identity rather than a user's.

        - `type: optional "agent_actor"`

          default: agent_actor

        - `agent_id: string`

          The agent's ID, such as "cagt_01HX...".

      - `AdminAPIKeyActor object`

        - `type: optional "admin_api_key_actor"`

          default: admin_api_key_actor

        - `admin_api_key_id: string`

        - `ip_address: string`

        - `user_agent: string`

      - `ServiceAccountActor object`

        - `type: optional "service_account_actor"`

          default: service_account_actor

        - `ip_address: string`

        - `service_account_id: string`

        - `user_agent: string`

      - `ScimDirectorySyncActor object`

        - `type: optional "scim_directory_sync_actor"`

          default: scim_directory_sync_actor

        - `directory_id: string`

        - `workos_event_id: string`

        - `idp_connection_type: optional string or null`

      - `FederatedIdentityActor object`

        A federated external workload authenticated via a verified OIDC token.

        Carries the verified issuer, subject, and audience claims from the
        presented JWT.

        - `type: optional "federated_identity_actor"`

          default: federated_identity_actor

        - `issuer: string`

        - `subject: string`

        - `audience: optional array of string`

        - `ip_address: optional string or null`

        - `user_agent: optional string or null`

      - `FederatedActor object`

        An external identity, asserted by a trusted provider (a cloud-provider
        gateway or a customer-registered federation issuer), that acts without
        an Anthropic-provisioned account or service account.

        - `type: optional "federated_actor"`

          default: federated_actor

        - `provider: Aws or Azure or Gcp or Oidc`

          - `Aws object`

            Asserting party: the AWS account the organization is bound to.

            - `type: optional "aws"`

              default: aws

            - `account_id: string`

            - `signed_principal: string`

              The AWS-signed ARN of the IAM principal that requested the token.

          - `Azure object`

            Asserting party: the Azure subscription the organization is bound to.

            - `type: optional "azure"`

              default: azure

            - `subscription_id: string`

          - `Gcp object`

            Asserting party: the GCP project the organization is bound to.

            - `type: optional "gcp"`

              default: gcp

            - `project_number: string`

          - `Oidc object`

            Asserting party: a customer-registered OIDC federation issuer.

            - `type: optional "oidc"`

              default: oidc

            - `issuer: optional string or null`

              The federation issuer's URL. Null when the presented credential failed verification.

        - `ip_address: optional string or null`

        - `subject: optional string or null`

          The provider's verified identifier for the caller; its form depends on the provider.

        - `user_agent: optional string or null`

      - `AttestedDeviceActor object`

        An attested mobile device authenticated via Apple App Attest.

        - `type: optional "attested_device_actor"`

          default: attested_device_actor

        - `external_client_id: string`

        - `kid_hash: string`

        - `ip_address: optional string or null`

        - `user_agent: optional string or null`

    - `id: optional string`

      Unique identifier for the activity, e.g. `activity_abcd1234`.

    - `created_at: optional string`

      When this activity occurred.

      format: date-time

    - `invited_email: optional string or null`

      Email address the invite was re-sent to.

    - `invited_role: optional string or null`

      Role the invited user will receive on joining.

    - `invited_seat_tier: optional string or null`

      Seat tier the invited user will receive on joining.

    - `organization_id: optional string or null`

      ID of the organization this activity is associated with.

    - `organization_uuid: optional string or null`

      Organization UUID where the activity occurred. Null when the activity is not tied to an organization (for example, login and logout events or calls to the Compliance API).
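
    This activity lists no `invite_id`, so repeated re-sends can only be related through other fields. A minimal sketch that counts them per organization and email address, assuming addresses can be compared case-insensitively; `countResends` and its key format are hypothetical.

    ```typescript
    // Partial shape: only the fields used for grouping.
    interface ReSentActivity {
      invited_email?: string | null;
      organization_uuid?: string | null;
    }

    // Hypothetical helper: maps "organization|email" to a re-send count.
    function countResends(activities: ReSentActivity[]): Record<string, number> {
      const counts: Record<string, number> = {};
      for (const activity of activities) {
        // Without an address there is nothing to group on, so skip the row.
        if (!activity.invited_email) continue;
        const org = activity.organization_uuid ?? "none";
        // Assumption: email addresses match case-insensitively.
        const key = `${org}|${activity.invited_email.toLowerCase()}`;
        counts[key] = (counts[key] ?? 0) + 1;
      }
      return counts;
    }
    ```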

  - `OrgUserInviteRejected object`

    An organization user invite was rejected.

    - `type: optional "org_user_invite_rejected"`

      default: org_user_invite_rejected

    - `actor: APIActor or UserActor or UnauthenticatedUserActor or 9 more`

      - `APIActor object`

        - `type: optional "api_actor"`

          default: api_actor

        - `api_key_id: string`

        - `ip_address: string`

        - `user_agent: string`

      - `UserActor object`

        - `type: optional "user_actor"`

          default: user_actor

        - `email_address: string`

          format: email

        - `ip_address: string`

        - `user_agent: string`

        - `user_id: string`

      - `UnauthenticatedUserActor object`

        - `type: optional "unauthenticated_user_actor"`

          default: unauthenticated_user_actor

        - `ip_address: string`

        - `user_agent: string`

        - `unauthenticated_email_address: optional string or null`

          format: email

      - `AnthropicActor object`

        - `type: optional "anthropic_actor"`

          default: anthropic_actor

        - `email_address: optional string or null`

          format: email

      - `SystemActor object`

        Automated background processing performed by Anthropic systems, acting
        without a user or customer credential.

        - `type: optional "system_actor"`

          default: system_actor

        - `service: optional string or null`

          Name of the automated process that performed the action, when known.

      - `AgentActor object`

        An agent acting under its own identity rather than a user's.

        - `type: optional "agent_actor"`

          default: agent_actor

        - `agent_id: string`

          The agent's ID, such as "cagt_01HX...".

      - `AdminAPIKeyActor object`

        - `type: optional "admin_api_key_actor"`

          default: admin_api_key_actor

        - `admin_api_key_id: string`

        - `ip_address: string`

        - `user_agent: string`

      - `ServiceAccountActor object`

        - `type: optional "service_account_actor"`

          default: service_account_actor

        - `ip_address: string`

        - `service_account_id: string`

        - `user_agent: string`

      - `ScimDirectorySyncActor object`

        - `type: optional "scim_directory_sync_actor"`

          default: scim_directory_sync_actor

        - `directory_id: string`

        - `workos_event_id: string`

        - `idp_connection_type: optional string or null`

      - `FederatedIdentityActor object`

        A federated external workload authenticated via a verified OIDC token.

        Carries the verified issuer, subject, and audience claims from the
        presented JWT.

        - `type: optional "federated_identity_actor"`

          default: federated_identity_actor

        - `issuer: string`

        - `subject: string`

        - `audience: optional array of string`

        - `ip_address: optional string or null`

        - `user_agent: optional string or null`

      - `FederatedActor object`

        An external identity, asserted by a trusted provider (a cloud-provider
        gateway or a customer-registered federation issuer), that acts without
        an Anthropic-provisioned account or service account.

        - `type: optional "federated_actor"`

          default: federated_actor

        - `provider: Aws or Azure or Gcp or Oidc`

          - `Aws object`

            Asserting party: the AWS account the organization is bound to.

            - `type: optional "aws"`

              default: aws

            - `account_id: string`

            - `signed_principal: string`

              The AWS-signed ARN of the IAM principal that requested the token.

          - `Azure object`

            Asserting party: the Azure subscription the organization is bound to.

            - `type: optional "azure"`

              default: azure

            - `subscription_id: string`

          - `Gcp object`

            Asserting party: the GCP project the organization is bound to.

            - `type: optional "gcp"`

              default: gcp

            - `project_number: string`

          - `Oidc object`

            Asserting party: a customer-registered OIDC federation issuer.

            - `type: optional "oidc"`

              default: oidc

            - `issuer: optional string or null`

              The federation issuer's URL. Null when the presented credential failed verification.

        - `ip_address: optional string or null`

        - `subject: optional string or null`

          The provider's verified identifier for the caller; its form depends on the provider.

        - `user_agent: optional string or null`

      - `AttestedDeviceActor object`

        An attested mobile device authenticated via Apple App Attest.

        - `type: optional "attested_device_actor"`

          default: attested_device_actor

        - `external_client_id: string`

        - `kid_hash: string`

        - `ip_address: optional string or null`

        - `user_agent: optional string or null`

    - `id: optional string`

      Unique identifier for the activity, e.g. `activity_abcd1234`.

    - `created_at: optional string`

      When this activity occurred.

      format: date-time

    - `invite_id: optional string or null`

      Tagged ID of the invite that was rejected.

    - `organization_id: optional string or null`

      ID of the organization this activity is associated with.

    - `organization_uuid: optional string or null`

      Organization UUID where the activity occurred. Null when the activity is not tied to an organization (for example, login and logout events or calls to the Compliance API).
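
    The `type` values can be passed to the `activity_types[]` query parameter, for example to list only invites that were rejected or deleted. A minimal sketch that builds the request path, assuming the parameter is repeated once per value; `activitiesPath` is a hypothetical helper, and the host and authentication are left out.

    ```typescript
    // Hypothetical helper: builds the path and query string for a type filter.
    function activitiesPath(types: string[]): string {
      const base = "/v1/compliance/activities";
      if (types.length === 0) return base;
      // Assumption: array values are sent by repeating `activity_types[]`.
      const key = encodeURIComponent("activity_types[]");
      const query = types
        .map((type) => `${key}=${encodeURIComponent(type)}`)
        .join("&");
      return `${base}?${query}`;
    }

    // Invites that were rejected or deleted.
    const closedInvitesPath = activitiesPath([
      "org_user_invite_rejected",
      "org_user_invite_deleted",
    ]);
    ```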

  - `OrgUserInviteSent object`

    An organization user invite was sent.

    - `type: optional "org_user_invite_sent"`

      default: org_user_invite_sent

    - `actor: APIActor or UserActor or UnauthenticatedUserActor or 9 more`

      - `APIActor object`

        - `type: optional "api_actor"`

          default: api_actor

        - `api_key_id: string`

        - `ip_address: string`

        - `user_agent: string`

      - `UserActor object`

        - `type: optional "user_actor"`

          default: user_actor

        - `email_address: string`

          format: email

        - `ip_address: string`

        - `user_agent: string`

        - `user_id: string`

      - `UnauthenticatedUserActor object`

        - `type: optional "unauthenticated_user_actor"`

          default: unauthenticated_user_actor

        - `ip_address: string`

        - `user_agent: string`

        - `unauthenticated_email_address: optional string or null`

          format: email

      - `AnthropicActor object`

        - `type: optional "anthropic_actor"`

          default: anthropic_actor

        - `email_address: optional string or null`

          format: email

      - `SystemActor object`

        Automated background processing performed by Anthropic systems, acting
        without a user or customer credential.

        - `type: optional "system_actor"`

          default: system_actor

        - `service: optional string or null`

          Name of the automated process that performed the action, when known.

      - `AgentActor object`

        An agent acting under its own identity rather than a user's.

        - `type: optional "agent_actor"`

          default: agent_actor

        - `agent_id: string`

          The agent's ID, such as "cagt_01HX...".

      - `AdminAPIKeyActor object`

        - `type: optional "admin_api_key_actor"`

          default: admin_api_key_actor

        - `admin_api_key_id: string`

        - `ip_address: string`

        - `user_agent: string`

      - `ServiceAccountActor object`

        - `type: optional "service_account_actor"`

          default: service_account_actor

        - `ip_address: string`

        - `service_account_id: string`

        - `user_agent: string`

      - `ScimDirectorySyncActor object`

        - `type: optional "scim_directory_sync_actor"`

          default: scim_directory_sync_actor

        - `directory_id: string`

        - `workos_event_id: string`

        - `idp_connection_type: optional string or null`

      - `FederatedIdentityActor object`

        A federated external workload authenticated via a verified OIDC token.

        Carries the verified issuer, subject, and audience claims from the
        presented JWT.

        - `type: optional "federated_identity_actor"`

          default: federated_identity_actor

        - `issuer: string`

        - `subject: string`

        - `audience: optional array of string`

        - `ip_address: optional string or null`

        - `user_agent: optional string or null`

      - `FederatedActor object`

        An external identity, asserted by a trusted provider (a cloud-provider
        gateway or a customer-registered federation issuer), that acts without
        an Anthropic-provisioned account or service account.

        - `type: optional "federated_actor"`

          default: federated_actor

        - `provider: Aws or Azure or Gcp or Oidc`

          - `Aws object`

            Asserting party: the AWS account the organization is bound to.

            - `type: optional "aws"`

              default: aws

            - `account_id: string`

            - `signed_principal: string`

              The AWS-signed ARN of the IAM principal that requested the token.

          - `Azure object`

            Asserting party: the Azure subscription the organization is bound to.

            - `type: optional "azure"`

              default: azure

            - `subscription_id: string`

          - `Gcp object`

            Asserting party: the GCP project the organization is bound to.

            - `type: optional "gcp"`

              default: gcp

            - `project_number: string`

          - `Oidc object`

            Asserting party: a customer-registered OIDC federation issuer.

            - `type: optional "oidc"`

              default: oidc

            - `issuer: optional string or null`

              The federation issuer's URL. Null when the presented credential failed verification.

        - `ip_address: optional string or null`

        - `subject: optional string or null`

          The provider's verified identifier for the caller; its form depends on the provider.

        - `user_agent: optional string or null`

      - `AttestedDeviceActor object`

        An attested mobile device authenticated via Apple App Attest.

        - `type: optional "attested_device_actor"`

          default: attested_device_actor

        - `external_client_id: string`

        - `kid_hash: string`

        - `ip_address: optional string or null`

        - `user_agent: optional string or null`

    - `id: optional string`

      Unique identifier for the activity, e.g. `activity_abcd1234`.

    - `created_at: optional string`

      When this activity occurred.

      format: date-time

    - `invited_email: optional string or null`

      Email address the invite was sent to.

    - `invited_rbac_group_ids: optional array of string or null`

      RBAC group IDs the invited user will be added to on joining.

    - `invited_role: optional string or null`

      Role the invited user will receive on joining.

    - `invited_seat_tier: optional string or null`

      Seat tier the invited user will receive on joining.

    - `organization_id: optional string or null`

      ID of the organization this activity is associated with.

    - `organization_uuid: optional string or null`

      Organization UUID where the activity occurred. Null when the activity is not tied to an organization (for example, login and logout events or calls to the Compliance API).
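
    Sent and re-sent activities both report a role and seat tier, but only the sent activity lists `invited_rbac_group_ids`. A minimal sketch that replays them in time order to estimate the latest terms offered to one address, assuming the input covers a single organization and taking the groups from the most recent sent activity; `latestTerms` and `InviteTerms` are hypothetical names.

    ```typescript
    // Partial shape shared by sent and re-sent activities; `type` is assumed present.
    interface InviteActivity {
      type: "org_user_invite_sent" | "org_user_invite_re_sent";
      created_at?: string;
      invited_email?: string | null;
      invited_role?: string | null;
      invited_seat_tier?: string | null;
      invited_rbac_group_ids?: string[] | null;
    }

    // Hypothetical summary of what the invite offers.
    interface InviteTerms {
      role: string | null;
      seatTier: string | null;
      groupIds: string[] | null;
    }

    function latestTerms(activities: InviteActivity[], email: string): InviteTerms {
      const time = (a: InviteActivity): number => Date.parse(a.created_at ?? "");
      // Keep rows for this address that have a parseable timestamp, oldest first.
      const ordered = activities
        .filter((a) => a.invited_email === email && !isNaN(time(a)))
        .sort((a, b) => time(a) - time(b));

      let terms: InviteTerms = { role: null, seatTier: null, groupIds: null };
      for (const a of ordered) {
        if (a.type === "org_user_invite_sent") {
          // A new invite replaces everything seen so far.
          terms = {
            role: a.invited_role ?? null,
            seatTier: a.invited_seat_tier ?? null,
            groupIds: a.invited_rbac_group_ids ?? null,
          };
        } else {
          // A re-sent activity lists no groups, so groupIds comes from the last sent activity.
          terms.role = a.invited_role ?? terms.role;
          terms.seatTier = a.invited_seat_tier ?? terms.seatTier;
        }
      }
      return terms;
    }
    ```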

  - `OrgUserLeft object`

    A user removed themselves from the organization.

    - `type: optional "org_user_left"`

      default: org_user_left

    - `actor: APIActor or UserActor or UnauthenticatedUserActor or 9 more`

      - `APIActor object`

        - `type: optional "api_actor"`

          default: api_actor

        - `api_key_id: string`

        - `ip_address: string`

        - `user_agent: string`

      - `UserActor object`

        - `type: optional "user_actor"`

          default: user_actor

        - `email_address: string`

          format: email

        - `ip_address: string`

        - `user_agent: string`

        - `user_id: string`

      - `UnauthenticatedUserActor object`

        - `type: optional "unauthenticated_user_actor"`

          default: unauthenticated_user_actor

        - `ip_address: string`

        - `user_agent: string`

        - `unauthenticated_email_address: optional string or null`

          format: email

      - `AnthropicActor object`

        - `type: optional "anthropic_actor"`

          default: anthropic_actor

        - `email_address: optional string or null`

          format: email

      - `SystemActor object`

        Automated background processing performed by Anthropic systems, acting
        without a user or customer credential.

        - `type: optional "system_actor"`

          default: system_actor

        - `service: optional string or null`

          Name of the automated process that performed the action, when known.

      - `AgentActor object`

        An agent acting under its own identity rather than a user's.

        - `type: optional "agent_actor"`

          default: agent_actor

        - `agent_id: string`

          The agent's ID, such as "cagt_01HX...".

      - `AdminAPIKeyActor object`

        - `type: optional "admin_api_key_actor"`

          default: admin_api_key_actor

        - `admin_api_key_id: string`

        - `ip_address: string`

        - `user_agent: string`

      - `ServiceAccountActor object`

        - `type: optional "service_account_actor"`

          default: service_account_actor

        - `ip_address: string`

        - `service_account_id: string`

        - `user_agent: string`

      - `ScimDirectorySyncActor object`

        - `type: optional "scim_directory_sync_actor"`

          default: scim_directory_sync_actor

        - `directory_id: string`

        - `workos_event_id: string`

        - `idp_connection_type: optional string or null`

      - `FederatedIdentityActor object`

        A federated external workload authenticated via a verified OIDC token.

        Carries the verified issuer, subject, and audience claims from the
        presented JWT.

        - `type: optional "federated_identity_actor"`

          default: federated_identity_actor

        - `issuer: string`

        - `subject: string`

        - `audience: optional array of string`

        - `ip_address: optional string or null`

        - `user_agent: optional string or null`

      - `FederatedActor object`

        An external identity, asserted by a trusted provider (a cloud-provider
        gateway or a customer-registered federation issuer), that acts without
        an Anthropic-provisioned account or service account.

        - `type: optional "federated_actor"`

          default: federated_actor

        - `provider: Aws or Azure or Gcp or Oidc`

          - `Aws object`

            Asserting party: the AWS account the organization is bound to.

            - `type: optional "aws"`

              default: aws

            - `account_id: string`

            - `signed_principal: string`

              The AWS-signed ARN of the IAM principal that requested the token.

          - `Azure object`

            Asserting party: the Azure subscription the organization is bound to.

            - `type: optional "azure"`

              default: azure

            - `subscription_id: string`

          - `Gcp object`

            Asserting party: the GCP project the organization is bound to.

            - `type: optional "gcp"`

              default: gcp

            - `project_number: string`

          - `Oidc object`

            Asserting party: a customer-registered OIDC federation issuer.

            - `type: optional "oidc"`

              default: oidc

            - `issuer: optional string or null`

              The federation issuer's URL. Null when the presented credential failed verification.

        - `ip_address: optional string or null`

        - `subject: optional string or null`

          The provider's verified identifier for the caller; its form depends on the provider.

        - `user_agent: optional string or null`

      - `AttestedDeviceActor object`

        An attested mobile device authenticated via Apple App Attest.

        - `type: optional "attested_device_actor"`

          default: attested_device_actor

        - `external_client_id: string`

        - `kid_hash: string`

        - `ip_address: optional string or null`

        - `user_agent: optional string or null`

    - `id: optional string`

      Unique identifier for the activity, e.g. `activity_abcd1234`.

    - `created_at: optional string`

      When this activity occurred.

      format: date-time

    - `organization_id: optional string or null`

      ID of the organization this activity is associated with.

    - `organization_uuid: optional string or null`

      Organization UUID where the activity occurred. Null when the activity is not tied to an organization (for example, login and logout events or calls to the Compliance API).

    - `previous_role: optional string or null`

      The role the member held in the organization before leaving, e.g. "user" or "admin".
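
    `previous_role` and `created_at` together can single out departures worth reviewing. A minimal sketch that keeps admin departures at or after a cutoff, assuming the role string matches `"admin"` exactly; `adminDepartures` is a hypothetical helper.

    ```typescript
    // Partial shape: only the fields used by the filter.
    interface LeftActivity {
      type?: string;
      created_at?: string;
      previous_role?: string | null;
    }

    // Hypothetical helper: admin departures at or after `since`.
    function adminDepartures(activities: LeftActivity[], since: Date): LeftActivity[] {
      return activities.filter(
        (a) =>
          a.type === "org_user_left" &&
          // Assumption: exact, case-sensitive match on the role name.
          a.previous_role === "admin" &&
          // A missing timestamp parses to NaN, so the comparison is false.
          Date.parse(a.created_at ?? "") >= since.getTime()
      );
    }
    ```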

  - `OrgUserSharesRetained object`

    A member left or was removed from the organization while still sharing projects, skills, plugins, or chats, and those shares were kept.

    - `type: optional "org_user_shares_retained"`

      default: org_user_shares_retained

    - `actor: APIActor or UserActor or UnauthenticatedUserActor or 9 more`

      - `APIActor object`

        - `type: optional "api_actor"`

          default: api_actor

        - `api_key_id: string`

        - `ip_address: string`

        - `user_agent: string`

      - `UserActor object`

        - `type: optional "user_actor"`

          default: user_actor

        - `email_address: string`

          format: email

        - `ip_address: string`

        - `user_agent: string`

        - `user_id: string`

      - `UnauthenticatedUserActor object`

        - `type: optional "unauthenticated_user_actor"`

          default: unauthenticated_user_actor

        - `ip_address: string`

        - `user_agent: string`

        - `unauthenticated_email_address: optional string or null`

          format: email

      - `AnthropicActor object`

        - `type: optional "anthropic_actor"`

          default: anthropic_actor

        - `email_address: optional string or null`

          format: email

      - `SystemActor object`

        Automated background processing performed by Anthropic systems, acting
        without a user or customer credential.

        - `type: optional "system_actor"`

          default: system_actor

        - `service: optional string or null`

          Name of the automated process that performed the action, when known.

      - `AgentActor object`

        An agent acting under its own identity rather than a user's.

        - `type: optional "agent_actor"`

          default: agent_actor

        - `agent_id: string`

          The agent's ID, such as "cagt_01HX...".

      - `AdminAPIKeyActor object`

        - `type: optional "admin_api_key_actor"`

          default: admin_api_key_actor

        - `admin_api_key_id: string`

        - `ip_address: string`

        - `user_agent: string`

      - `ServiceAccountActor object`

        - `type: optional "service_account_actor"`

          default: service_account_actor

        - `ip_address: string`

        - `service_account_id: string`

        - `user_agent: string`

      - `ScimDirectorySyncActor object`

        - `type: optional "scim_directory_sync_actor"`

          default: scim_directory_sync_actor

        - `directory_id: string`

        - `workos_event_id: string`

        - `idp_connection_type: optional string or null`

      - `FederatedIdentityActor object`

        A federated external workload authenticated via a verified OIDC token.

        Carries the verified issuer, subject, and audience claims from the
        presented JWT.

        - `type: optional "federated_identity_actor"`

          default: federated_identity_actor

        - `issuer: string`

        - `subject: string`

        - `audience: optional array of string`

        - `ip_address: optional string or null`

        - `user_agent: optional string or null`

      - `FederatedActor object`

        An external identity asserted by a trusted provider — a cloud-provider
        gateway or a customer-registered federation issuer — acting without an
        Anthropic-provisioned account or service account.

        - `type: optional "federated_actor"`

          default: federated_actor

        - `provider: Aws or Azure or Gcp or Oidc`

          - `Aws object`

            Asserting party: the AWS account the organization is bound to.

            - `type: optional "aws"`

              default: aws

            - `account_id: string`

            - `signed_principal: string`

              The AWS-signed ARN of the IAM principal that requested the token.

          - `Azure object`

            Asserting party: the Azure subscription the organization is bound to.

            - `type: optional "azure"`

              default: azure

            - `subscription_id: string`

          - `Gcp object`

            Asserting party: the GCP project the organization is bound to.

            - `type: optional "gcp"`

              default: gcp

            - `project_number: string`

          - `Oidc object`

            Asserting party: a customer-registered OIDC federation issuer.

            - `type: optional "oidc"`

              default: oidc

            - `issuer: optional string or null`

              The federation issuer's URL. Null when the presented credential failed verification.

        - `ip_address: optional string or null`

        - `subject: optional string or null`

          The provider's verified identifier for the caller; its form depends on the provider.

        - `user_agent: optional string or null`

      - `AttestedDeviceActor object`

        An attested mobile device authenticated via Apple App Attest.

        - `type: optional "attested_device_actor"`

          default: attested_device_actor

        - `external_client_id: string`

        - `kid_hash: string`

        - `ip_address: optional string or null`

        - `user_agent: optional string or null`

    - `resource_count: number`

      Number of distinct resources the member had shared that are still shared. Counting stops at a fixed limit, so treat this value as a lower bound when `truncated` is true. It can exceed the number of IDs listed below.

    - `share_count: number`

      Number of shares kept across those resources, one per audience a resource is shared with. Counting stops at the same limit as `resource_count`, so treat this value as a lower bound when `truncated` is true.

    - `truncated: boolean`

      True when the ID lists omit some still-shared resources, or when the counts stopped at their limit.

    - `user_id: string`

      Tagged ID of the member who left or was removed.

    - `id: optional string`

      Unique identifier for the activity, e.g. "activity_abcd1234".

    - `claude_chat_ids: optional array of string`

      Tagged IDs of chats among the still-shared resources.

    - `claude_project_ids: optional array of string`

      Tagged IDs of projects among the still-shared resources. The four ID lists (`claude_chat_ids`, `claude_project_ids`, `plugin_ids`, and `skill_ids`) together hold at most the first 50 resources.

    - `created_at: optional string`

      When this activity occurred.

      format: date-time

    - `organization_id: optional string or null`

      ID of the organization this activity is associated with.

    - `organization_uuid: optional string or null`

      Organization UUID where the activity occurred. Null when the activity is not tied to an organization (for example, login and logout events or calls to the Compliance API).

    - `plugin_ids: optional array of string`

      Tagged IDs of plugins among the still-shared resources.

    - `skill_ids: optional array of string`

      Tagged IDs of skills among the still-shared resources.
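
    The counts, the ID lists, and `truncated` are meant to be read together. The sketch below shows one way to summarize this activity without overstating its precision. It models only a subset of the fields, and the `summarizeRetainedShares` helper and its message format are hypothetical.

    ```typescript
    // Subset of the org_user_shares_retained fields.
    interface OrgUserSharesRetained {
      user_id: string;
      resource_count: number;
      share_count: number;
      truncated: boolean;
      claude_chat_ids?: string[];
      claude_project_ids?: string[];
      plugin_ids?: string[];
      skill_ids?: string[];
    }

    // Hypothetical helper: builds a one-line summary of the activity.
    function summarizeRetainedShares(activity: OrgUserSharesRetained): string {
      // The four lists are optional and together hold at most 50 IDs.
      const listedIds = [
        ...(activity.claude_chat_ids ?? []),
        ...(activity.claude_project_ids ?? []),
        ...(activity.plugin_ids ?? []),
        ...(activity.skill_ids ?? []),
      ];
      // When truncated is true, report both counts as lower bounds.
      const prefix = activity.truncated ? "at least " : "";
      return (
        `${activity.user_id}: ${prefix}${activity.resource_count} resources, ` +
        `${prefix}${activity.share_count} shares, ${listedIds.length} IDs listed`
      );
    }
    ```

    The summary reports `resource_count` rather than the combined list length, since the lists can be shorter than the count.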

  - `OrgUserTrustedDevicesRevoked object`

    An organization admin revoked a member's trusted devices and signed the member out of all active sessions.

    - `type: optional "org_user_trusted_devices_revoked"`

      default: org_user_trusted_devices_revoked

    - `actor: APIActor or UserActor or UnauthenticatedUserActor or 9 more`

      - `APIActor object`

        - `type: optional "api_actor"`

          default: api_actor

        - `api_key_id: string`

        - `ip_address: string`

        - `user_agent: string`

      - `UserActor object`

        - `type: optional "user_actor"`

          default: user_actor

        - `email_address: string`

          format: email

        - `ip_address: string`

        - `user_agent: string`

        - `user_id: string`

      - `UnauthenticatedUserActor object`

        - `type: optional "unauthenticated_user_actor"`

          default: unauthenticated_user_actor

        - `ip_address: string`

        - `user_agent: string`

        - `unauthenticated_email_address: optional string or null`

          format: email

      - `AnthropicActor object`

        - `type: optional "anthropic_actor"`

          default: anthropic_actor

        - `email_address: optional string or null`

          format: email

      - `SystemActor object`

        Automated background processing performed by Anthropic systems, acting
        without a user or customer credential.

        - `type: optional "system_actor"`

          default: system_actor

        - `service: optional string or null`

          Name of the automated process that performed the action, when known.

      - `AgentActor object`

        An agent acting under its own identity rather than a user's.

        - `type: optional "agent_actor"`

          default: agent_actor

        - `agent_id: string`

          The agent's ID, such as "cagt_01HX...".

      - `AdminAPIKeyActor object`

        - `type: optional "admin_api_key_actor"`

          default: admin_api_key_actor

        - `admin_api_key_id: string`

        - `ip_address: string`

        - `user_agent: string`

      - `ServiceAccountActor object`

        - `type: optional "service_account_actor"`

          default: service_account_actor

        - `ip_address: string`

        - `service_account_id: string`

        - `user_agent: string`

      - `ScimDirectorySyncActor object`

        - `type: optional "scim_directory_sync_actor"`

          default: scim_directory_sync_actor

        - `directory_id: string`

        - `workos_event_id: string`

        - `idp_connection_type: optional string or null`

      - `FederatedIdentityActor object`

        A federated external workload authenticated via a verified OIDC token.

        Carries the verified issuer, subject, and audience claims from the
        presented JWT.

        - `type: optional "federated_identity_actor"`

          default: federated_identity_actor

        - `issuer: string`

        - `subject: string`

        - `audience: optional array of string`

        - `ip_address: optional string or null`

        - `user_agent: optional string or null`

      - `FederatedActor object`

        An external identity asserted by a trusted provider — a cloud-provider
        gateway or a customer-registered federation issuer — acting without an
        Anthropic-provisioned account or service account.

        - `type: optional "federated_actor"`

          default: federated_actor

        - `provider: Aws or Azure or Gcp or Oidc`

          - `Aws object`

            Asserting party: the AWS account the organization is bound to.

            - `type: optional "aws"`

              default: aws

            - `account_id: string`

            - `signed_principal: string`

              The AWS-signed ARN of the IAM principal that requested the token.

          - `Azure object`

            Asserting party: the Azure subscription the organization is bound to.

            - `type: optional "azure"`

              default: azure

            - `subscription_id: string`

          - `Gcp object`

            Asserting party: the GCP project the organization is bound to.

            - `type: optional "gcp"`

              default: gcp

            - `project_number: string`

          - `Oidc object`

            Asserting party: a customer-registered OIDC federation issuer.

            - `type: optional "oidc"`

              default: oidc

            - `issuer: optional string or null`

              The federation issuer's URL. Null when the presented credential failed verification.

        - `ip_address: optional string or null`

        - `subject: optional string or null`

          The provider's verified identifier for the caller; its form depends on the provider.

        - `user_agent: optional string or null`

      - `AttestedDeviceActor object`

        An attested mobile device authenticated via Apple App Attest.

        - `type: optional "attested_device_actor"`

          default: attested_device_actor

        - `external_client_id: string`

        - `kid_hash: string`

        - `ip_address: optional string or null`

        - `user_agent: optional string or null`

    - `completed: boolean`

      Whether the operation completed fully. False means the attempt revoked the counted devices and sessions but failed before finishing.

    - `devices_revoked_count: number`

      Number of trusted devices revoked.

    - `sessions_revoked_count: number`

      Number of active sessions the member was signed out of.

    - `user_id: string`

      Tagged ID of the member whose trusted devices were revoked.

    - `id: optional string`

      Unique identifier for the activity, e.g. "activity_abcd1234".

    - `created_at: optional string`

      When this activity occurred.

      format: date-time

    - `organization_id: optional string or null`

      ID of the organization this activity is associated with.

    - `organization_uuid: optional string or null`

      Organization UUID where the activity occurred. Null when the activity is not tied to an organization (for example, login and logout events or calls to the Compliance API).
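
    An activity with `completed` set to false still reports credentials that were revoked, so it describes a partial result rather than a no-op. As a minimal sketch, the hypothetical `describeIncompleteRevocations` helper below picks out those attempts; treating them as worth review is an assumption about the consumer's workflow.

    ```typescript
    // Subset of the org_user_trusted_devices_revoked fields.
    interface OrgUserTrustedDevicesRevoked {
      user_id: string;
      completed: boolean;
      devices_revoked_count: number;
      sessions_revoked_count: number;
    }

    // Hypothetical helper: describes each attempt that failed before finishing.
    // Assumption: the consumer wants to review these attempts.
    function describeIncompleteRevocations(
      activities: OrgUserTrustedDevicesRevoked[],
    ): string[] {
      return activities
        .filter((activity) => !activity.completed)
        .map(
          (activity) =>
            `${activity.user_id}: incomplete after revoking ` +
            `${activity.devices_revoked_count} devices and ` +
            `${activity.sessions_revoked_count} sessions`,
        );
    }
    ```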

  - `OrgUserViewed object`

    An organization user was viewed.

    - `type: optional "org_user_viewed"`

      default: org_user_viewed

    - `actor: APIActor or UserActor or UnauthenticatedUserActor or 9 more`

      - `APIActor object`

        - `type: optional "api_actor"`

          default: api_actor

        - `api_key_id: string`

        - `ip_address: string`

        - `user_agent: string`

      - `UserActor object`

        - `type: optional "user_actor"`

          default: user_actor

        - `email_address: string`

          format: email

        - `ip_address: string`

        - `user_agent: string`

        - `user_id: string`

      - `UnauthenticatedUserActor object`

        - `type: optional "unauthenticated_user_actor"`

          default: unauthenticated_user_actor

        - `ip_address: string`

        - `user_agent: string`

        - `unauthenticated_email_address: optional string or null`

          format: email

      - `AnthropicActor object`

        - `type: optional "anthropic_actor"`

          default: anthropic_actor

        - `email_address: optional string or null`

          format: email

      - `SystemActor object`

        Automated background processing performed by Anthropic systems, acting
        without a user or customer credential.

        - `type: optional "system_actor"`

          default: system_actor

        - `service: optional string or null`

          Name of the automated process that performed the action, when known.

      - `AgentActor object`

        An agent acting under its own identity rather than a user's.

        - `type: optional "agent_actor"`

          default: agent_actor

        - `agent_id: string`

          The agent's ID, such as "cagt_01HX...".

      - `AdminAPIKeyActor object`

        - `type: optional "admin_api_key_actor"`

          default: admin_api_key_actor

        - `admin_api_key_id: string`

        - `ip_address: string`

        - `user_agent: string`

      - `ServiceAccountActor object`

        - `type: optional "service_account_actor"`

          default: service_account_actor

        - `ip_address: string`

        - `service_account_id: string`

        - `user_agent: string`

      - `ScimDirectorySyncActor object`

        - `type: optional "scim_directory_sync_actor"`

          default: scim_directory_sync_actor

        - `directory_id: string`

        - `workos_event_id: string`

        - `idp_connection_type: optional string or null`

      - `FederatedIdentityActor object`

        A federated external workload authenticated via a verified OIDC token.

        Carries the verified issuer, subject, and audience claims from the
        presented JWT.

        - `type: optional "federated_identity_actor"`

          default: federated_identity_actor

        - `issuer: string`

        - `subject: string`

        - `audience: optional array of string`

        - `ip_address: optional string or null`

        - `user_agent: optional string or null`

      - `FederatedActor object`

        An external identity asserted by a trusted provider — a cloud-provider
        gateway or a customer-registered federation issuer — acting without an
        Anthropic-provisioned account or service account.

        - `type: optional "federated_actor"`

          default: federated_actor

        - `provider: Aws or Azure or Gcp or Oidc`

          - `Aws object`

            Asserting party: the AWS account the organization is bound to.

            - `type: optional "aws"`

              default: aws

            - `account_id: string`

            - `signed_principal: string`

              The AWS-signed ARN of the IAM principal that requested the token.

          - `Azure object`

            Asserting party: the Azure subscription the organization is bound to.

            - `type: optional "azure"`

              default: azure

            - `subscription_id: string`

          - `Gcp object`

            Asserting party: the GCP project the organization is bound to.

            - `type: optional "gcp"`

              default: gcp

            - `project_number: string`

          - `Oidc object`

            Asserting party: a customer-registered OIDC federation issuer.

            - `type: optional "oidc"`

              default: oidc

            - `issuer: optional string or null`

              The federation issuer's URL. Null when the presented credential failed verification.

        - `ip_address: optional string or null`

        - `subject: optional string or null`

          The provider's verified identifier for the caller; its form depends on the provider.

        - `user_agent: optional string or null`

      - `AttestedDeviceActor object`

        An attested mobile device authenticated via Apple App Attest.

        - `type: optional "attested_device_actor"`

          default: attested_device_actor

        - `external_client_id: string`

        - `kid_hash: string`

        - `ip_address: optional string or null`

        - `user_agent: optional string or null`

    - `user_id: string`

      Tagged ID of the viewed user.

    - `id: optional string`

      Unique identifier for the activity, e.g. "activity_abcd1234".

    - `created_at: optional string`

      When this activity occurred.

      format: date-time

    - `organization_id: optional string or null`

      ID of the organization this activity is associated with.

    - `organization_uuid: optional string or null`

      Organization UUID where the activity occurred. Null when the activity is not tied to an organization (for example, login and logout events or calls to the Compliance API).
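
    Here `user_id` names the user who was viewed, while `actor` identifies who did the viewing. The sketch below branches on the actor's `type` for four of the actor variants; the `describeActor` and `describeView` helpers and their labels are hypothetical.

    ```typescript
    // Four of the actor variants; the others are omitted for brevity.
    type Actor =
      | { type?: "api_actor"; api_key_id: string; ip_address: string; user_agent: string }
      | {
          type?: "user_actor";
          email_address: string;
          ip_address: string;
          user_agent: string;
          user_id: string;
        }
      | { type?: "system_actor"; service?: string | null }
      | { type?: "agent_actor"; agent_id: string };

    // Hypothetical helper: returns a short label for the actor.
    function describeActor(actor: Actor): string {
      switch (actor.type) {
        case "api_actor":
          return `API key ${actor.api_key_id}`;
        case "user_actor":
          return `user ${actor.email_address}`;
        case "system_actor":
          return `system process ${actor.service ?? "(unknown)"}`;
        case "agent_actor":
          return `agent ${actor.agent_id}`;
        default:
          // Reached when type is absent or names a variant not modeled here.
          return "other actor";
      }
    }

    // Hypothetical helper: combines the actor with the viewed user's ID.
    function describeView(activity: { actor: Actor; user_id: string }): string {
      return `${describeActor(activity.actor)} viewed ${activity.user_id}`;
    }
    ```

    The `default` branch matters because the schema marks `type` as optional.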

  - `OrgUsersListed object`

    Organization users were listed.

    - `type: optional "org_users_listed"`

      default: org_users_listed

    - `actor: APIActor or UserActor or UnauthenticatedUserActor or 9 more`

      - `APIActor object`

        - `type: optional "api_actor"`

          default: api_actor

        - `api_key_id: string`

        - `ip_address: string`

        - `user_agent: string`

      - `UserActor object`

        - `type: optional "user_actor"`

          default: user_actor

        - `email_address: string`

          format: email

        - `ip_address: string`

        - `user_agent: string`

        - `user_id: string`

      - `UnauthenticatedUserActor object`

        - `type: optional "unauthenticated_user_actor"`

          default: unauthenticated_user_actor

        - `ip_address: string`

        - `user_agent: string`

        - `unauthenticated_email_address: optional string or null`

          format: email

      - `AnthropicActor object`

        - `type: optional "anthropic_actor"`

          default: anthropic_actor

        - `email_address: optional string or null`

          format: email

      - `SystemActor object`

        Automated background processing performed by Anthropic systems, acting
        without a user or customer credential.

        - `type: optional "system_actor"`

          default: system_actor

        - `service: optional string or null`

          Name of the automated process that performed the action, when known.

      - `AgentActor object`

        An agent acting under its own identity rather than a user's.

        - `type: optional "agent_actor"`

          default: agent_actor

        - `agent_id: string`

          The agent's ID, such as "cagt_01HX...".

      - `AdminAPIKeyActor object`

        - `type: optional "admin_api_key_actor"`

          default: admin_api_key_actor

        - `admin_api_key_id: string`

        - `ip_address: string`

        - `user_agent: string`

      - `ServiceAccountActor object`

        - `type: optional "service_account_actor"`

          default: service_account_actor

        - `ip_address: string`

        - `service_account_id: string`

        - `user_agent: string`

      - `ScimDirectorySyncActor object`

        - `type: optional "scim_directory_sync_actor"`

          default: scim_directory_sync_actor

        - `directory_id: string`

        - `workos_event_id: string`

        - `idp_connection_type: optional string or null`

      - `FederatedIdentityActor object`

        A federated external workload authenticated via a verified OIDC token.

        Carries the verified issuer, subject, and audience claims from the
        presented JWT.

        - `type: optional "federated_identity_actor"`

          default: federated_identity_actor

        - `issuer: string`

        - `subject: string`

        - `audience: optional array of string`

        - `ip_address: optional string or null`

        - `user_agent: optional string or null`

      - `FederatedActor object`

        An external identity asserted by a trusted provider — a cloud-provider
        gateway or a customer-registered federation issuer — acting without an
        Anthropic-provisioned account or service account.

        - `type: optional "federated_actor"`

          default: federated_actor

        - `provider: Aws or Azure or Gcp or Oidc`

          - `Aws object`

            Asserting party: the AWS account the organization is bound to.

            - `type: optional "aws"`

              default: aws

            - `account_id: string`

            - `signed_principal: string`

              The AWS-signed ARN of the IAM principal that requested the token.

          - `Azure object`

            Asserting party: the Azure subscription the organization is bound to.

            - `type: optional "azure"`

              default: azure

            - `subscription_id: string`

          - `Gcp object`

            Asserting party: the GCP project the organization is bound to.

            - `type: optional "gcp"`

              default: gcp

            - `project_number: string`

          - `Oidc object`

            Asserting party: a customer-registered OIDC federation issuer.

            - `type: optional "oidc"`

              default: oidc

            - `issuer: optional string or null`

              The federation issuer's URL. Null when the presented credential failed verification.

        - `ip_address: optional string or null`

        - `subject: optional string or null`

          The provider's verified identifier for the caller; its form depends on the provider.

        - `user_agent: optional string or null`

      - `AttestedDeviceActor object`

        An attested mobile device authenticated via Apple App Attest.

        - `type: optional "attested_device_actor"`

          default: attested_device_actor

        - `external_client_id: string`

        - `kid_hash: string`

        - `ip_address: optional string or null`

        - `user_agent: optional string or null`

    - `id: optional string`

      Unique identifier for the activity, e.g. "activity_abcd1234".

    - `created_at: optional string`

      When this activity occurred.

      format: date-time

    - `organization_id: optional string or null`

      ID of the organization this activity is associated with.

    - `organization_uuid: optional string or null`

      Organization UUID where the activity occurred. Null when the activity is not tied to an organization (for example, login and logout events or calls to the Compliance API).
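
    When the actor is a `FederatedActor`, its `provider` field identifies the asserting party, and each provider variant carries different fields. One possible approach, sketched below with a hypothetical `describeAssertingParty` helper, tells the variants apart by their required fields so that it also works when the optional `type` is absent.

    ```typescript
    // The four provider variants of a FederatedActor.
    type Provider =
      | { type?: "aws"; account_id: string; signed_principal: string }
      | { type?: "azure"; subscription_id: string }
      | { type?: "gcp"; project_number: string }
      | { type?: "oidc"; issuer?: string | null };

    // Hypothetical helper: labels the asserting party.
    function describeAssertingParty(provider: Provider): string {
      if ("account_id" in provider) {
        return `AWS account ${provider.account_id} (${provider.signed_principal})`;
      }
      if ("subscription_id" in provider) {
        return `Azure subscription ${provider.subscription_id}`;
      }
      if ("project_number" in provider) {
        return `GCP project ${provider.project_number}`;
      }
      // Only the OIDC variant remains; a null issuer means verification failed.
      if (provider.issuer === null) {
        return "OIDC credential that failed verification";
      }
      return `OIDC issuer ${provider.issuer ?? "(not reported)"}`;
    }
    ```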

  - `OrgWarningAppealSubmitted object`

    A member sent Anthropic a request to review a usage policy warning.

    - `type: optional "org_warning_appeal_submitted"`

      default: org_warning_appeal_submitted

    - `actor: APIActor or UserActor or UnauthenticatedUserActor or 9 more`

      - `APIActor object`

        - `type: optional "api_actor"`

          default: api_actor

        - `api_key_id: string`

        - `ip_address: string`

        - `user_agent: string`

      - `UserActor object`

        - `type: optional "user_actor"`

          default: user_actor

        - `email_address: string`

          format: email

        - `ip_address: string`

        - `user_agent: string`

        - `user_id: string`

      - `UnauthenticatedUserActor object`

        - `type: optional "unauthenticated_user_actor"`

          default: unauthenticated_user_actor

        - `ip_address: string`

        - `user_agent: string`

        - `unauthenticated_email_address: optional string or null`

          format: email

      - `AnthropicActor object`

        - `type: optional "anthropic_actor"`

          default: anthropic_actor

        - `email_address: optional string or null`

          format: email

      - `SystemActor object`

        Automated background processing performed by Anthropic systems, acting
        without a user or customer credential.

        - `type: optional "system_actor"`

          default: system_actor

        - `service: optional string or null`

          Name of the automated process that performed the action, when known.

      - `AgentActor object`

        An agent acting under its own identity rather than a user's.

        - `type: optional "agent_actor"`

          default: agent_actor

        - `agent_id: string`

          The agent's ID, such as "cagt_01HX...".

      - `AdminAPIKeyActor object`

        - `type: optional "admin_api_key_actor"`

          default: admin_api_key_actor

        - `admin_api_key_id: string`

        - `ip_address: string`

        - `user_agent: string`

      - `ServiceAccountActor object`

        - `type: optional "service_account_actor"`

          default: service_account_actor

        - `ip_address: string`

        - `service_account_id: string`

        - `user_agent: string`

      - `ScimDirectorySyncActor object`

        - `type: optional "scim_directory_sync_actor"`

          default: scim_directory_sync_actor

        - `directory_id: string`

        - `workos_event_id: string`

        - `idp_connection_type: optional string or null`

      - `FederatedIdentityActor object`

        A federated external workload authenticated via a verified OIDC token.

        Carries the verified issuer, subject, and audience claims from the
        presented JWT.

        - `type: optional "federated_identity_actor"`

          default: federated_identity_actor

        - `issuer: string`

        - `subject: string`

        - `audience: optional array of string`

        - `ip_address: optional string or null`

        - `user_agent: optional string or null`

      - `FederatedActor object`

        An external identity asserted by a trusted provider — a cloud-provider
        gateway or a customer-registered federation issuer — acting without an
        Anthropic-provisioned account or service account.

        - `type: optional "federated_actor"`

          default: federated_actor

        - `provider: Aws or Azure or Gcp or Oidc`

          - `Aws object`

            Asserting party: the AWS account the organization is bound to.

            - `type: optional "aws"`

              default: aws

            - `account_id: string`

            - `signed_principal: string`

              The AWS-signed ARN of the IAM principal that requested the token.

          - `Azure object`

            Asserting party: the Azure subscription the organization is bound to.

            - `type: optional "azure"`

              default: azure

            - `subscription_id: string`

          - `Gcp object`

            Asserting party: the GCP project the organization is bound to.

            - `type: optional "gcp"`

              default: gcp

            - `project_number: string`

          - `Oidc object`

            Asserting party: a customer-registered OIDC federation issuer.

            - `type: optional "oidc"`

              default: oidc

            - `issuer: optional string or null`

              The federation issuer's URL. Null when the presented credential failed verification.

        - `ip_address: optional string or null`

        - `subject: optional string or null`

          The provider's verified identifier for the caller; its form depends on the provider.

        - `user_agent: optional string or null`

      - `AttestedDeviceActor object`

        An attested mobile device authenticated via Apple App Attest.

        - `type: optional "attested_device_actor"`

          default: attested_device_actor

        - `external_client_id: string`

        - `kid_hash: string`

        - `ip_address: optional string or null`

        - `user_agent: optional string or null`

    - `warning_appeal_id: string`

      Tagged ID of the review request, e.g. "wapl_01HX...".

    - `id: optional string`

      Unique identifier for the activity, e.g. "activity_abcd1234".

    - `created_at: optional string`

      When this activity occurred.

      format: date-time

    - `organization_id: optional string or null`

      ID of the organization this activity is associated with.

    - `organization_uuid: optional string or null`

      Organization UUID where the activity occurred. Null when the activity is not tied to an organization (for example, login and logout events or calls to the Compliance API).
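
    To retrieve only these activities, a request can filter on `activity_types[]` and then read `warning_appeal_id` from each entry in `data`. This is a minimal sketch that builds the request path and extracts the IDs without sending a request. The helper names are hypothetical, and it assumes the array parameter is sent as one repeated, percent-encoded key per value.

    ```typescript
    const APPEAL_TYPE = "org_warning_appeal_submitted";

    // Hypothetical helper: builds the request path for a set of activity types.
    // Assumption: the array is serialized as a repeated activity_types[] key.
    function buildActivitiesPath(activityTypes: string[]): string {
      const params = new URLSearchParams();
      for (const activityType of activityTypes) {
        params.append("activity_types[]", activityType);
      }
      return `/v1/compliance/activities?${params.toString()}`;
    }

    // Hypothetical helper: collects appeal IDs from one page of `data`.
    function collectAppealIds(
      data: Array<{ type?: string; warning_appeal_id?: string }>,
    ): string[] {
      const ids: string[] = [];
      for (const activity of data) {
        if (activity.type === APPEAL_TYPE && activity.warning_appeal_id) {
          ids.push(activity.warning_appeal_id);
        }
      }
      return ids;
    }
    ```

    Run `collectAppealIds` on every page until `has_more` is `false`.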

  - `OrgWorkAcrossAppsDisabled object`

    The organization's "Let Claude work across apps" setting was turned off.

    - `type: optional "org_work_across_apps_disabled"`

      default: org_work_across_apps_disabled

    - `actor: APIActor or UserActor or UnauthenticatedUserActor or 9 more`

      - `APIActor object`

        - `type: optional "api_actor"`

          default: api_actor

        - `api_key_id: string`

        - `ip_address: string`

        - `user_agent: string`

      - `UserActor object`

        - `type: optional "user_actor"`

          default: user_actor

        - `email_address: string`

          format: email

        - `ip_address: string`

        - `user_agent: string`

        - `user_id: string`

      - `UnauthenticatedUserActor object`

        - `type: optional "unauthenticated_user_actor"`

          default: unauthenticated_user_actor

        - `ip_address: string`

        - `user_agent: string`

        - `unauthenticated_email_address: optional string or null`

          format: email

      - `AnthropicActor object`

        - `type: optional "anthropic_actor"`

          default: anthropic_actor

        - `email_address: optional string or null`

          format: email

      - `SystemActor object`

        Automated background processing performed by Anthropic systems, acting
        without a user or customer credential.

        - `type: optional "system_actor"`

          default: system_actor

        - `service: optional string or null`

          Name of the automated process that performed the action, when known.

      - `AgentActor object`

        An agent acting under its own identity rather than a user's.

        - `type: optional "agent_actor"`

          default: agent_actor

        - `agent_id: string`

          The agent's ID, such as "cagt_01HX...".

      - `AdminAPIKeyActor object`

        - `type: optional "admin_api_key_actor"`

          default: admin_api_key_actor

        - `admin_api_key_id: string`

        - `ip_address: string`

        - `user_agent: string`

      - `ServiceAccountActor object`

        - `type: optional "service_account_actor"`

          default: service_account_actor

        - `ip_address: string`

        - `service_account_id: string`

        - `user_agent: string`

      - `ScimDirectorySyncActor object`

        - `type: optional "scim_directory_sync_actor"`

          default: scim_directory_sync_actor

        - `directory_id: string`

        - `workos_event_id: string`

        - `idp_connection_type: optional string or null`

      - `FederatedIdentityActor object`

        A federated external workload authenticated via a verified OIDC token.

        Carries the verified issuer, subject, and audience claims from the
        presented JWT.

        - `type: optional "federated_identity_actor"`

          default: federated_identity_actor

        - `issuer: string`

        - `subject: string`

        - `audience: optional array of string`

        - `ip_address: optional string or null`

        - `user_agent: optional string or null`

      - `FederatedActor object`

        An external identity asserted by a trusted provider — a cloud-provider
        gateway or a customer-registered federation issuer — acting without an
        Anthropic-provisioned account or service account.

        - `type: optional "federated_actor"`

          default: federated_actor

        - `provider: Aws or Azure or Gcp or Oidc`

          - `Aws object`

            Asserting party: the AWS account the organization is bound to.

            - `type: optional "aws"`

              default: aws

            - `account_id: string`

            - `signed_principal: string`

              The AWS-signed ARN of the IAM principal that requested the token.

          - `Azure object`

            Asserting party: the Azure subscription the organization is bound to.

            - `type: optional "azure"`

              default: azure

            - `subscription_id: string`

          - `Gcp object`

            Asserting party: the GCP project the organization is bound to.

            - `type: optional "gcp"`

              default: gcp

            - `project_number: string`

          - `Oidc object`

            Asserting party: a customer-registered OIDC federation issuer.

            - `type: optional "oidc"`

              default: oidc

            - `issuer: optional string or null`

              The federation issuer's URL. Null when the presented credential failed verification.

        - `ip_address: optional string or null`

        - `subject: optional string or null`

          The provider's verified identifier for the caller; its form depends on the provider.

        - `user_agent: optional string or null`

      - `AttestedDeviceActor object`

        An attested mobile device authenticated via Apple App Attest.

        - `type: optional "attested_device_actor"`

          default: attested_device_actor

        - `external_client_id: string`

        - `kid_hash: string`

        - `ip_address: optional string or null`

        - `user_agent: optional string or null`

    - `id: optional string`

      Unique identifier for the activity, e.g. `activity_abcd1234`.

    - `created_at: optional string`

      When this activity occurred.

      format: date-time

    - `current_value: optional boolean or null`

      The setting's value immediately after this change.

    - `organization_id: optional string or null`

      ID of the organization this activity is associated with.

    - `organization_uuid: optional string or null`

      Organization UUID where the activity occurred. Null when the activity is not tied to an organization (for example, login and logout events or calls to the Compliance API).

    - `previous_value: optional boolean or null`

      The setting's value immediately before this change.
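
The `actor` field is a union whose variants carry different identifying fields, so a consumer typically branches on `actor.type`. The following is a minimal sketch that builds a one-line label for an actor, assuming the activity has already been decoded from JSON into a dictionary. The helper `describe_actor`, the label format, and the choice of which field best identifies each variant are illustrative assumptions; only the type values and field names come from the schema.

```python
from typing import Any

# Assumption: one "most identifying" field is picked per actor variant.
ACTOR_ID_FIELD = {
    "api_actor": "api_key_id",
    "user_actor": "user_id",
    "unauthenticated_user_actor": "unauthenticated_email_address",
    "anthropic_actor": "email_address",
    "system_actor": "service",
    "agent_actor": "agent_id",
    "admin_api_key_actor": "admin_api_key_id",
    "service_account_actor": "service_account_id",
    "scim_directory_sync_actor": "directory_id",
    "federated_identity_actor": "subject",
    "federated_actor": "subject",
    "attested_device_actor": "external_client_id",
}

# Field naming the asserting party for each `federated_actor` provider.
PROVIDER_ID_FIELD = {
    "aws": "account_id",
    "azure": "subscription_id",
    "gcp": "project_number",
    "oidc": "issuer",
}


def describe_actor(actor: dict[str, Any]) -> str:
    """Hypothetical helper: return a short label such as 'type:id'."""
    kind = actor.get("type", "unknown")  # `type` is optional in the schema
    field = ACTOR_ID_FIELD.get(kind)
    value = actor.get(field) if field else None
    label = f"{kind}:{value or '-'}"  # '-' marks a missing or null value

    if kind == "federated_actor":
        # Append the provider that asserted the identity.
        provider = actor["provider"]
        p_kind = provider.get("type", "unknown")
        p_field = PROVIDER_ID_FIELD.get(p_kind)
        p_value = provider.get(p_field) if p_field else None
        label += f" via {p_kind}:{p_value or '-'}"
    return label
```

Falling back to a placeholder instead of raising keeps the sketch usable for nullable fields such as `service` or the OIDC `issuer`, and for actor types it does not recognize.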

  - `OrgWorkAcrossAppsEnabled object`

    The organization's "Let Claude work across apps" setting was turned on.

    - `type: optional "org_work_across_apps_enabled"`

      default: org_work_across_apps_enabled

    - `actor: APIActor or UserActor or UnauthenticatedUserActor or 9 more`

      - `APIActor object`

        - `type: optional "api_actor"`

          default: api_actor

        - `api_key_id: string`

        - `ip_address: string`

        - `user_agent: string`

      - `UserActor object`

        - `type: optional "user_actor"`

          default: user_actor

        - `email_address: string`

          format: email

        - `ip_address: string`

        - `user_agent: string`

        - `user_id: string`

      - `UnauthenticatedUserActor object`

        - `type: optional "unauthenticated_user_actor"`

          default: unauthenticated_user_actor

        - `ip_address: string`

        - `user_agent: string`

        - `unauthenticated_email_address: optional string or null`

          format: email

      - `AnthropicActor object`

        - `type: optional "anthropic_actor"`

          default: anthropic_actor

        - `email_address: optional string or null`

          format: email

      - `SystemActor object`

        Automated background processing performed by Anthropic systems, acting
        without a user or customer credential.

        - `type: optional "system_actor"`

          default: system_actor

        - `service: optional string or null`

          Name of the automated process that performed the action, when known.

      - `AgentActor object`

        An agent acting under its own identity rather than a user's.

        - `type: optional "agent_actor"`

          default: agent_actor

        - `agent_id: string`

          The agent's ID, such as "cagt_01HX...".

      - `AdminAPIKeyActor object`

        - `type: optional "admin_api_key_actor"`

          default: admin_api_key_actor

        - `admin_api_key_id: string`

        - `ip_address: string`

        - `user_agent: string`

      - `ServiceAccountActor object`

        - `type: optional "service_account_actor"`

          default: service_account_actor

        - `ip_address: string`

        - `service_account_id: string`

        - `user_agent: string`

      - `ScimDirectorySyncActor object`

        - `type: optional "scim_directory_sync_actor"`

          default: scim_directory_sync_actor

        - `directory_id: string`

        - `workos_event_id: string`

        - `idp_connection_type: optional string or null`

      - `FederatedIdentityActor object`

        A federated external workload authenticated via a verified OIDC token.

        Carries the verified issuer, subject, and audience claims from the
        presented JWT.

        - `type: optional "federated_identity_actor"`

          default: federated_identity_actor

        - `issuer: string`

        - `subject: string`

        - `audience: optional array of string`

        - `ip_address: optional string or null`

        - `user_agent: optional string or null`

      - `FederatedActor object`

        An external identity asserted by a trusted provider — a cloud-provider
        gateway or a customer-registered federation issuer — acting without an
        Anthropic-provisioned account or service account.

        - `type: optional "federated_actor"`

          default: federated_actor

        - `provider: Aws or Azure or Gcp or Oidc`

          - `Aws object`

            Asserting party: the AWS account the organization is bound to.

            - `type: optional "aws"`

              default: aws

            - `account_id: string`

            - `signed_principal: string`

              The AWS-signed ARN of the IAM principal that requested the token.

          - `Azure object`

            Asserting party: the Azure subscription the organization is bound to.

            - `type: optional "azure"`

              default: azure

            - `subscription_id: string`

          - `Gcp object`

            Asserting party: the GCP project the organization is bound to.

            - `type: optional "gcp"`

              default: gcp

            - `project_number: string`

          - `Oidc object`

            Asserting party: a customer-registered OIDC federation issuer.

            - `type: optional "oidc"`

              default: oidc

            - `issuer: optional string or null`

              The federation issuer's URL. Null when the presented credential failed verification.

        - `ip_address: optional string or null`

        - `subject: optional string or null`

          The provider's verified identifier for the caller; its form depends on the provider.

        - `user_agent: optional string or null`

      - `AttestedDeviceActor object`

        An attested mobile device authenticated via Apple App Attest.

        - `type: optional "attested_device_actor"`

          default: attested_device_actor

        - `external_client_id: string`

        - `kid_hash: string`

        - `ip_address: optional string or null`

        - `user_agent: optional string or null`

    - `id: optional string`

      Unique identifier for the activity, e.g. `activity_abcd1234`.

    - `created_at: optional string`

      When this activity occurred.

      format: date-time

    - `current_value: optional boolean or null`

      The setting's value immediately after this change.

    - `organization_id: optional string or null`

      ID of the organization this activity is associated with.

    - `organization_uuid: optional string or null`

      Organization UUID where the activity occurred. Null when the activity is not tied to an organization (for example, login and logout events or calls to the Compliance API).

    - `previous_value: optional boolean or null`

      The setting's value immediately before this change.
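
Both `previous_value` and `current_value` are optional and nullable, so a missing value should not be read as `false`. A minimal sketch of rendering the transition for an `org_work_across_apps_enabled` activity follows. The helper `describe_change`, the output wording, and the reading of `true` as "on" are assumptions for illustration.

```python
from typing import Any, Optional


def _state(value: Optional[bool]) -> str:
    # Assumption: True means the setting is on, False means it is off.
    # None covers both a null value and an absent field.
    if value is None:
        return "unknown"
    return "on" if value else "off"


def describe_change(activity: dict[str, Any]) -> str:
    """Hypothetical helper: render 'previous -> current' for a boolean setting."""
    before = _state(activity.get("previous_value"))
    after = _state(activity.get("current_value"))
    return f"{before} -> {after}"


# Illustrative activity with only the fields this sketch reads.
example = {
    "type": "org_work_across_apps_enabled",
    "previous_value": False,
    "current_value": True,
}
print(describe_change(example))  # off -> on
```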

  - `OrgWorkspacePolicyUpdated object`

    An organization updated its Workspace Policy. Each policy field is included only when the organization is enabled for it.

    - `type: optional "org_workspace_policy_updated"`

      default: org_workspace_policy_updated

    - `actor: APIActor or UserActor or UnauthenticatedUserActor or 9 more`

      - `APIActor object`

        - `type: optional "api_actor"`

          default: api_actor

        - `api_key_id: string`

        - `ip_address: string`

        - `user_agent: string`

      - `UserActor object`

        - `type: optional "user_actor"`

          default: user_actor

        - `email_address: string`

          format: email

        - `ip_address: string`

        - `user_agent: string`

        - `user_id: string`

      - `UnauthenticatedUserActor object`

        - `type: optional "unauthenticated_user_actor"`

          default: unauthenticated_user_actor

        - `ip_address: string`

        - `user_agent: string`

        - `unauthenticated_email_address: optional string or null`

          format: email

      - `AnthropicActor object`

        - `type: optional "anthropic_actor"`

          default: anthropic_actor

        - `email_address: optional string or null`

          format: email

      - `SystemActor object`

        Automated background processing performed by Anthropic systems, acting
        without a user or customer credential.

        - `type: optional "system_actor"`

          default: system_actor

        - `service: optional string or null`

          Name of the automated process that performed the action, when known.

      - `AgentActor object`

        An agent acting under its own identity rather than a user's.

        - `type: optional "agent_actor"`

          default: agent_actor

        - `agent_id: string`

          The agent's ID, such as "cagt_01HX...".

      - `AdminAPIKeyActor object`

        - `type: optional "admin_api_key_actor"`

          default: admin_api_key_actor

        - `admin_api_key_id: string`

        - `ip_address: string`

        - `user_agent: string`

      - `ServiceAccountActor object`

        - `type: optional "service_account_actor"`

          default: service_account_actor

        - `ip_address: string`

        - `service_account_id: string`

        - `user_agent: string`

      - `ScimDirectorySyncActor object`

        - `type: optional "scim_directory_sync_actor"`

          default: scim_directory_sync_actor

        - `directory_id: string`

        - `workos_event_id: string`

        - `idp_connection_type: optional string or null`

      - `FederatedIdentityActor object`

        A federated external workload authenticated via a verified OIDC token.

        Carries the verified issuer, subject, and audience claims from the
        presented JWT.

        - `type: optional "federated_identity_actor"`

          default: federated_identity_actor

        - `issuer: string`

        - `subject: string`

        - `audience: optional array of string`

        - `ip_address: optional string or null`

        - `user_agent: optional string or null`

      - `FederatedActor object`

        An external identity asserted by a trusted provider — a cloud-provider
        gateway or a customer-registered federation issuer — acting without an
        Anthropic-provisioned account or service account.

        - `type: optional "federated_actor"`

          default: federated_actor

        - `provider: Aws or Azure or Gcp or Oidc`

          - `Aws object`

            Asserting party: the AWS account the organization is bound to.

            - `type: optional "aws"`

              default: aws

            - `account_id: string`

            - `signed_principal: string`

              The AWS-signed ARN of the IAM principal that requested the token.

          - `Azure object`

            Asserting party: the Azure subscription the organization is bound to.

            - `type: optional "azure"`

              default: azure

            - `subscription_id: string`

          - `Gcp object`

            Asserting party: the GCP project the organization is bound to.

            - `type: optional "gcp"`

              default: gcp

            - `project_number: string`

          - `Oidc object`

            Asserting party: a customer-registered OIDC federation issuer.

            - `type: optional "oidc"`

              default: oidc

            - `issuer: optional string or null`

              The federation issuer's URL. Null when the presented credential failed verification.

        - `ip_address: optional string or null`

        - `subject: optional string or null`

          The provider's verified identifier for the caller; its form depends on the provider.

        - `user_agent: optional string or null`

      - `AttestedDeviceActor object`

        An attested mobile device authenticated via Apple App Attest.

        - `type: optional "attested_device_actor"`

          default: attested_device_actor

        - `external_client_id: string`

        - `kid_hash: string`

        - `ip_address: optional string or null`

        - `user_agent: optional string or null`

    - `id: optional string`

      Unique identifier for the activity, e.g. `activity_abcd1234`.

    - `created_at: optional string`

      When this activity occurred.

      format: date-time

    - `external_key: optional Optional or RequiredAny or RequiredSpecific or null`

      The policy after the update: whether a Workspace that retains inference data must have a customer-managed key, and which keys it may use.

      - `Optional object`

        A Workspace is not required to have a customer-managed key.

        - `type: optional "optional"`

          default: optional

      - `RequiredAny object`

        A Workspace that retains inference data must have a customer-managed key; any key is allowed.

        - `type: optional "required_any"`

          default: required_any

      - `RequiredSpecific object`

        A Workspace that retains inference data must use a listed customer-managed key, or one bound to its user profile.

        - `type: optional "required_specific"`

          default: required_specific

        - `external_key_ids: optional array of string`

          Tagged IDs, in order, of the keys a Workspace may use that are not bound to a user profile.

    - `human_review: optional Optional or RequiredEnabled or RequiredDisabled or null`

      The policy after the update: whether a Workspace that retains inference data must have human review on or off.

      - `Optional object`

        A Workspace may have human review on or off.

        - `type: optional "optional"`

          default: optional

        - `default: "disabled" or "enabled" or "unspecified"`

          The policy's default human review setting. It neither restricts nor changes any Workspace.

          - `"disabled"`

          - `"enabled"`

          - `"unspecified"`

      - `RequiredEnabled object`

        A Workspace that retains inference data must have human review on.

        - `type: optional "required_enabled"`

          default: required_enabled

      - `RequiredDisabled object`

        A Workspace that retains inference data must have human review off.

        - `type: optional "required_disabled"`

          default: required_disabled

    - `organization_id: optional string or null`

      ID of the organization this activity is associated with.

    - `organization_uuid: optional string or null`

      Organization UUID where the activity occurred. Null when the activity is not tied to an organization (for example, login and logout events or calls to the Compliance API).

    - `safeguards_storage: optional Optional or RequiredAny or RequiredSpecific or null`

      The policy after the update: whether a Workspace that retains inference data must keep its safeguards data in External Storage, and which storage it may use.

      - `Optional object`

        A Workspace is not required to use External Storage for its safeguards data.

        - `type: optional "optional"`

          default: optional

      - `RequiredAny object`

        A Workspace that retains inference data must use External Storage for its safeguards data; any storage is allowed.

        - `type: optional "required_any"`

          default: required_any

      - `RequiredSpecific object`

        A Workspace that retains inference data must keep its safeguards data in listed External Storage, or in storage bound to its user profile.

        - `type: optional "required_specific"`

          default: required_specific

        - `external_storage_ids: optional array of string`

          Tagged IDs of the External Storage not bound to a user profile that a Workspace may use for this purpose, in order

    - `transcripts_storage: optional Optional or RequiredAny or RequiredSpecific or null`

      The policy after the update: whether a Workspace that retains inference data must keep copies of its transcripts and cases in External Storage, and which storage it may use.

      - `Optional object`

        A Workspace is not required to use External Storage for copies of its transcripts and cases.

        - `type: optional "optional"`

          default: optional

      - `RequiredAny object`

        A Workspace that retains inference data must use External Storage for copies of its transcripts and cases; any storage is allowed.

        - `type: optional "required_any"`

          default: required_any

      - `RequiredSpecific object`

        A Workspace that retains inference data must keep copies of its transcripts and cases in listed External Storage, or in storage bound to its user profile.

        - `type: optional "required_specific"`

          default: required_specific

        - `external_storage_ids: optional array of string`

          Tagged IDs, in order, of the External Storage a Workspace may use for copies of its transcripts and cases that is not bound to a user profile.
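
The `external_key`, `safeguards_storage`, and `transcripts_storage` fields share one three-way shape, and `human_review` follows a similar pattern. The following is a minimal sketch of how a reader of this activity might interpret those variants against a Workspace's configuration; it is not the service's enforcement logic. The helpers `resource_allowed` and `human_review_allowed`, their parameters, and the sample IDs are hypothetical, and the Workspace's own state is assumed to come from elsewhere.

```python
from typing import Any, Optional


def resource_allowed(
    rule: Optional[dict[str, Any]],
    ids_field: str,              # "external_key_ids" or "external_storage_ids"
    retains_data: bool,          # hypothetical: Workspace retains inference data
    resource_id: Optional[str],  # hypothetical: key or storage in use, if any
    bound_to_profile: bool = False,  # hypothetical: bound to its user profile
) -> Optional[bool]:
    """Hypothetical helper. None means the activity does not say."""
    if rule is None:
        return None  # field absent or null
    kind = rule.get("type")
    if kind == "optional" or not retains_data:
        return True  # requirements only apply when inference data is retained
    if kind == "required_any":
        return resource_id is not None
    if kind == "required_specific":
        if resource_id is None:
            return False
        return bound_to_profile or resource_id in rule.get(ids_field, [])
    return None  # unrecognized variant


def human_review_allowed(
    rule: Optional[dict[str, Any]], retains_data: bool, review_on: bool
) -> Optional[bool]:
    """Hypothetical helper for the `human_review` field."""
    if rule is None:
        return None
    kind = rule.get("type")
    if kind == "optional" or not retains_data:
        return True  # the `default` value does not restrict any Workspace
    if kind == "required_enabled":
        return review_on
    if kind == "required_disabled":
        return not review_on
    return None


# Illustrative rule with a made-up key ID.
key_rule = {"type": "required_specific", "external_key_ids": ["key_a"]}
print(resource_allowed(key_rule, "external_key_ids", True, "key_b"))  # False
```

Returning `None` for an absent field keeps "not reported in this activity" distinct from "not required".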

  - `OrganizationAddressUpdated object`

    The organization's billing or shipping address was updated.

    - `type: optional "organization_address_updated"`

      default: organization_address_updated

    - `actor: APIActor or UserActor or UnauthenticatedUserActor or 9 more`

      - `APIActor object`

        - `type: optional "api_actor"`

          default: api_actor

        - `api_key_id: string`

        - `ip_address: string`

        - `user_agent: string`

      - `UserActor object`

        - `type: optional "user_actor"`

          default: user_actor

        - `email_address: string`

          format: email

        - `ip_address: string`

        - `user_agent: string`

        - `user_id: string`

      - `UnauthenticatedUserActor object`

        - `type: optional "unauthenticated_user_actor"`

          default: unauthenticated_user_actor

        - `ip_address: string`

        - `user_agent: string`

        - `unauthenticated_email_address: optional string or null`

          format: email

      - `AnthropicActor object`

        - `type: optional "anthropic_actor"`

          default: anthropic_actor

        - `email_address: optional string or null`

          format: email

      - `SystemActor object`

        Automated background processing performed by Anthropic systems, acting
        without a user or customer credential.

        - `type: optional "system_actor"`

          default: system_actor

        - `service: optional string or null`

          Name of the automated process that performed the action, when known.

      - `AgentActor object`

        An agent acting under its own identity rather than a user's.

        - `type: optional "agent_actor"`

          default: agent_actor

        - `agent_id: string`

          The agent's ID, such as "cagt_01HX...".

      - `AdminAPIKeyActor object`

        - `type: optional "admin_api_key_actor"`

          default: admin_api_key_actor

        - `admin_api_key_id: string`

        - `ip_address: string`

        - `user_agent: string`

      - `ServiceAccountActor object`

        - `type: optional "service_account_actor"`

          default: service_account_actor

        - `ip_address: string`

        - `service_account_id: string`

        - `user_agent: string`

      - `ScimDirectorySyncActor object`

        - `type: optional "scim_directory_sync_actor"`

          default: scim_directory_sync_actor

        - `directory_id: string`

        - `workos_event_id: string`

        - `idp_connection_type: optional string or null`

      - `FederatedIdentityActor object`

        A federated external workload authenticated via a verified OIDC token.

        Carries the verified issuer, subject, and audience claims from the
        presented JWT.

        - `type: optional "federated_identity_actor"`

          default: federated_identity_actor

        - `issuer: string`

        - `subject: string`

        - `audience: optional array of string`

        - `ip_address: optional string or null`

        - `user_agent: optional string or null`

      - `FederatedActor object`

        An external identity asserted by a trusted provider — a cloud-provider
        gateway or a customer-registered federation issuer — acting without an
        Anthropic-provisioned account or service account.

        - `type: optional "federated_actor"`

          default: federated_actor

        - `provider: Aws or Azure or Gcp or Oidc`

          - `Aws object`

            Asserting party: the AWS account the organization is bound to.

            - `type: optional "aws"`

              default: aws

            - `account_id: string`

            - `signed_principal: string`

              The AWS-signed ARN of the IAM principal that requested the token.

          - `Azure object`

            Asserting party: the Azure subscription the organization is bound to.

            - `type: optional "azure"`

              default: azure

            - `subscription_id: string`

          - `Gcp object`

            Asserting party: the GCP project the organization is bound to.

            - `type: optional "gcp"`

              default: gcp

            - `project_number: string`

          - `Oidc object`

            Asserting party: a customer-registered OIDC federation issuer.

            - `type: optional "oidc"`

              default: oidc

            - `issuer: optional string or null`

              The federation issuer's URL. Null when the presented credential failed verification.

        - `ip_address: optional string or null`

        - `subject: optional string or null`

          The provider's verified identifier for the caller; its form depends on the provider.

        - `user_agent: optional string or null`

      - `AttestedDeviceActor object`

        An attested mobile device authenticated via Apple App Attest.

        - `type: optional "attested_device_actor"`

          default: attested_device_actor

        - `external_client_id: string`

        - `kid_hash: string`

        - `ip_address: optional string or null`

        - `user_agent: optional string or null`

    - `id: optional string`

      Unique identifier for the activity, e.g. `activity_abcd1234`.

    - `billing_address_updated: optional boolean or null`

      Whether the billing address was updated.

    - `billing_name_updated: optional boolean or null`

      Whether the billing name was updated.

    - `created_at: optional string`

      When this activity occurred.

      format: date-time

    - `organization_id: optional string or null`

      ID of the organization this activity is associated with.

    - `organization_uuid: optional string or null`

      Organization UUID where the activity occurred. Null when the activity is not tied to an organization (for example, login and logout events or calls to the Compliance API).

    - `shipping_address_updated: optional boolean or null`

      Whether the shipping address was updated.

    - `shipping_name_updated: optional boolean or null`

      Whether the shipping name was updated.
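
An `organization_address_updated` activity reports which parts changed through four nullable boolean flags. A minimal sketch of collecting the changed parts follows, assuming a decoded activity dictionary. The helper `changed_parts` and its return format are illustrative.

```python
from typing import Any

# The four flags documented for this activity type.
FLAGS = (
    "billing_address_updated",
    "billing_name_updated",
    "shipping_address_updated",
    "shipping_name_updated",
)


def changed_parts(activity: dict[str, Any]) -> list[str]:
    """Hypothetical helper: names of the parts whose flag is explicitly true."""
    suffix = "_updated"
    # `is True` skips false, null, and absent flags alike.
    return [flag[: -len(suffix)] for flag in FLAGS if activity.get(flag) is True]


# Illustrative activity with only the fields this sketch reads.
example = {
    "type": "organization_address_updated",
    "billing_address_updated": True,
    "billing_name_updated": False,
    "shipping_name_updated": None,
}
print(changed_parts(example))  # ['billing_address']
```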

  - `OrganizationIconDeleted object`

    The organization's custom icon was deleted.

    - `type: optional "organization_icon_deleted"`

      default: organization_icon_deleted

    - `actor: APIActor or UserActor or UnauthenticatedUserActor or 9 more`

      - `APIActor object`

        - `type: optional "api_actor"`

          default: api_actor

        - `api_key_id: string`

        - `ip_address: string`

        - `user_agent: string`

      - `UserActor object`

        - `type: optional "user_actor"`

          default: user_actor

        - `email_address: string`

          format: email

        - `ip_address: string`

        - `user_agent: string`

        - `user_id: string`

      - `UnauthenticatedUserActor object`

        - `type: optional "unauthenticated_user_actor"`

          default: unauthenticated_user_actor

        - `ip_address: string`

        - `user_agent: string`

        - `unauthenticated_email_address: optional string or null`

          format: email

      - `AnthropicActor object`

        - `type: optional "anthropic_actor"`

          default: anthropic_actor

        - `email_address: optional string or null`

          format: email

      - `SystemActor object`

        Automated background processing performed by Anthropic systems, acting
        without a user or customer credential.

        - `type: optional "system_actor"`

          default: system_actor

        - `service: optional string or null`

          Name of the automated process that performed the action, when known.

      - `AgentActor object`

        An agent acting under its own identity rather than a user's.

        - `type: optional "agent_actor"`

          default: agent_actor

        - `agent_id: string`

          The agent's ID, such as "cagt_01HX...".

      - `AdminAPIKeyActor object`

        - `type: optional "admin_api_key_actor"`

          default: admin_api_key_actor

        - `admin_api_key_id: string`

        - `ip_address: string`

        - `user_agent: string`

      - `ServiceAccountActor object`

        - `type: optional "service_account_actor"`

          default: service_account_actor

        - `ip_address: string`

        - `service_account_id: string`

        - `user_agent: string`

      - `ScimDirectorySyncActor object`

        - `type: optional "scim_directory_sync_actor"`

          default: scim_directory_sync_actor

        - `directory_id: string`

        - `workos_event_id: string`

        - `idp_connection_type: optional string or null`

      - `FederatedIdentityActor object`

        A federated external workload authenticated via a verified OIDC token.

        Carries the verified issuer, subject, and audience claims from the
        presented JWT.

        - `type: optional "federated_identity_actor"`

          default: federated_identity_actor

        - `issuer: string`

        - `subject: string`

        - `audience: optional array of string`

        - `ip_address: optional string or null`

        - `user_agent: optional string or null`

      - `FederatedActor object`

        An external identity asserted by a trusted provider — a cloud-provider
        gateway or a customer-registered federation issuer — acting without an
        Anthropic-provisioned account or service account.

        - `type: optional "federated_actor"`

          default: federated_actor

        - `provider: Aws or Azure or Gcp or Oidc`

          - `Aws object`

            Asserting party: the AWS account the organization is bound to.

            - `type: optional "aws"`

              default: aws

            - `account_id: string`

            - `signed_principal: string`

              The AWS-signed ARN of the IAM principal that requested the token.

          - `Azure object`

            Asserting party: the Azure subscription the organization is bound to.

            - `type: optional "azure"`

              default: azure

            - `subscription_id: string`

          - `Gcp object`

            Asserting party: the GCP project the organization is bound to.

            - `type: optional "gcp"`

              default: gcp

            - `project_number: string`

          - `Oidc object`

            Asserting party: a customer-registered OIDC federation issuer.

            - `type: optional "oidc"`

              default: oidc

            - `issuer: optional string or null`

              The federation issuer's URL. Null when the presented credential failed verification.

        - `ip_address: optional string or null`

        - `subject: optional string or null`

          The provider's verified identifier for the caller; its form depends on the provider.

        - `user_agent: optional string or null`

      - `AttestedDeviceActor object`

        An attested mobile device authenticated via Apple App Attest.

        - `type: optional "attested_device_actor"`

          default: attested_device_actor

        - `external_client_id: string`

        - `kid_hash: string`

        - `ip_address: optional string or null`

        - `user_agent: optional string or null`

    - `id: optional string`

      Unique identifier for the activity, e.g. `activity_abcd1234`.

    - `created_at: optional string`

      When this activity occurred.

      format: date-time

    - `organization_id: optional string or null`

      ID of the organization this activity is associated with.

    - `organization_uuid: optional string or null`

      Organization UUID where the activity occurred. Null when the activity is not tied to an organization (for example, login and logout events or calls to the Compliance API).
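
To retrieve only icon changes, the activity `type` values can be passed to the `activity_types[]` filter. The following is a minimal sketch that builds the request path, assuming array parameters are sent by repeating the key. The helper `activities_path` is hypothetical, and the host, authentication, and paging are left out.

```python
from urllib.parse import urlencode


def activities_path(activity_types: list[str]) -> str:
    """Hypothetical helper: path and query string for a type-filtered request."""
    # Assumption: each value is sent as its own `activity_types[]` pair.
    pairs = [("activity_types[]", value) for value in activity_types]
    # urlencode percent-encodes the square brackets in the key.
    return "/v1/compliance/activities?" + urlencode(pairs)


path = activities_path(["organization_icon_deleted", "organization_icon_updated"])
print(path)
```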

  - `OrganizationIconUpdated object`

    The organization's custom icon was uploaded or replaced.

    - `type: optional "organization_icon_updated"`

      default: organization_icon_updated

    - `actor: APIActor or UserActor or UnauthenticatedUserActor or 9 more`

      - `APIActor object`

        - `type: optional "api_actor"`

          default: api_actor

        - `api_key_id: string`

        - `ip_address: string`

        - `user_agent: string`

      - `UserActor object`

        - `type: optional "user_actor"`

          default: user_actor

        - `email_address: string`

          format: email

        - `ip_address: string`

        - `user_agent: string`

        - `user_id: string`

      - `UnauthenticatedUserActor object`

        - `type: optional "unauthenticated_user_actor"`

          default: unauthenticated_user_actor

        - `ip_address: string`

        - `user_agent: string`

        - `unauthenticated_email_address: optional string or null`

          format: email

      - `AnthropicActor object`

        - `type: optional "anthropic_actor"`

          default: anthropic_actor

        - `email_address: optional string or null`

          format: email

      - `SystemActor object`

        Automated background processing performed by Anthropic systems, acting
        without a user or customer credential.

        - `type: optional "system_actor"`

          default: system_actor

        - `service: optional string or null`

          Name of the automated process that performed the action, when known.

      - `AgentActor object`

        An agent acting under its own identity rather than a user's.

        - `type: optional "agent_actor"`

          default: agent_actor

        - `agent_id: string`

          The agent's ID, such as "cagt_01HX...".

      - `AdminAPIKeyActor object`

        - `type: optional "admin_api_key_actor"`

          default: admin_api_key_actor

        - `admin_api_key_id: string`

        - `ip_address: string`

        - `user_agent: string`

      - `ServiceAccountActor object`

        - `type: optional "service_account_actor"`

          default: service_account_actor

        - `ip_address: string`

        - `service_account_id: string`

        - `user_agent: string`

      - `ScimDirectorySyncActor object`

        - `type: optional "scim_directory_sync_actor"`

          default: scim_directory_sync_actor

        - `directory_id: string`

        - `workos_event_id: string`

        - `idp_connection_type: optional string or null`

      - `FederatedIdentityActor object`

        A federated external workload authenticated via a verified OIDC token.

        Carries the verified issuer, subject, and audience claims from the
        presented JWT.

        - `type: optional "federated_identity_actor"`

          default: federated_identity_actor

        - `issuer: string`

        - `subject: string`

        - `audience: optional array of string`

        - `ip_address: optional string or null`

        - `user_agent: optional string or null`

      - `FederatedActor object`

        An external identity asserted by a trusted provider (a cloud-provider
        gateway or a customer-registered federation issuer), acting without an
        Anthropic-provisioned account or service account.

        - `type: optional "federated_actor"`

          default: federated_actor

        - `provider: Aws or Azure or Gcp or Oidc`

          - `Aws object`

            Asserting party: the AWS account the organization is bound to.

            - `type: optional "aws"`

              default: aws

            - `account_id: string`

            - `signed_principal: string`

              The AWS-signed ARN of the IAM principal that requested the token.

          - `Azure object`

            Asserting party: the Azure subscription the organization is bound to.

            - `type: optional "azure"`

              default: azure

            - `subscription_id: string`

          - `Gcp object`

            Asserting party: the GCP project the organization is bound to.

            - `type: optional "gcp"`

              default: gcp

            - `project_number: string`

          - `Oidc object`

            Asserting party: a customer-registered OIDC federation issuer.

            - `type: optional "oidc"`

              default: oidc

            - `issuer: optional string or null`

              The federation issuer's URL. Null when the presented credential failed verification.

        - `ip_address: optional string or null`

        - `subject: optional string or null`

          The provider's verified identifier for the caller; its form depends on the provider.

        - `user_agent: optional string or null`
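
        Each `provider` variant identifies the asserting party with a different field, so a consumer would typically branch on `provider.type`. A minimal sketch, assuming `type` is present even though the schema marks it optional; `describeProvider`, its output strings, and the sample value are hypothetical.

        ```typescript
        // Assumption: `type` is always populated (the schema marks it optional).
        type Provider =
          | { type: "aws"; account_id: string; signed_principal: string }
          | { type: "azure"; subscription_id: string }
          | { type: "gcp"; project_number: string }
          | { type: "oidc"; issuer?: string | null };

        // Hypothetical helper: names the party that asserted the identity.
        function describeProvider(provider: Provider): string {
          switch (provider.type) {
            case "aws":
              return `AWS account ${provider.account_id} (${provider.signed_principal})`;
            case "azure":
              return `Azure subscription ${provider.subscription_id}`;
            case "gcp":
              return `GCP project ${provider.project_number}`;
            case "oidc":
              // A null issuer means the presented credential failed verification.
              if (provider.issuer === null) return "OIDC issuer (verification failed)";
              return `OIDC issuer ${provider.issuer ?? "(not reported)"}`;
          }
        }

        console.log(describeProvider({ type: "oidc", issuer: null }));
        // OIDC issuer (verification failed)
        ```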

      - `AttestedDeviceActor object`

        An attested mobile device authenticated via Apple App Attest.

        - `type: optional "attested_device_actor"`

          default: attested_device_actor

        - `external_client_id: string`

        - `kid_hash: string`

        - `ip_address: optional string or null`

        - `user_agent: optional string or null`
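
      The twelve actor variants share no common identifier, so an audit view has to pick one per variant. A minimal sketch that treats `actor` as a union discriminated by `type`, assuming `type` is present even though the schema marks it optional; `actorLabel`, the choice of identifier per variant, and the sample value are hypothetical.

      ```typescript
      // Only the identifying fields are modeled.
      // Assumption: `type` is always populated (the schema marks it optional).
      type Actor =
        | { type: "api_actor"; api_key_id: string }
        | { type: "user_actor"; user_id: string; email_address: string }
        | { type: "unauthenticated_user_actor"; unauthenticated_email_address?: string | null }
        | { type: "anthropic_actor"; email_address?: string | null }
        | { type: "system_actor"; service?: string | null }
        | { type: "agent_actor"; agent_id: string }
        | { type: "admin_api_key_actor"; admin_api_key_id: string }
        | { type: "service_account_actor"; service_account_id: string }
        | { type: "scim_directory_sync_actor"; directory_id: string }
        | { type: "federated_identity_actor"; issuer: string; subject: string }
        | { type: "federated_actor"; subject?: string | null }
        | { type: "attested_device_actor"; external_client_id: string };

      // Hypothetical helper: returns one display identifier per actor variant.
      function actorLabel(actor: Actor): string {
        switch (actor.type) {
          case "api_actor":
            return actor.api_key_id;
          case "user_actor":
            return actor.email_address;
          case "unauthenticated_user_actor":
            return actor.unauthenticated_email_address ?? "unauthenticated user";
          case "anthropic_actor":
            return actor.email_address ?? "Anthropic";
          case "system_actor":
            return actor.service ?? "Anthropic system";
          case "agent_actor":
            return actor.agent_id;
          case "admin_api_key_actor":
            return actor.admin_api_key_id;
          case "service_account_actor":
            return actor.service_account_id;
          case "scim_directory_sync_actor":
            return actor.directory_id;
          case "federated_identity_actor":
            // A subject is only meaningful together with its issuer.
            return `${actor.subject} @ ${actor.issuer}`;
          case "federated_actor":
            return actor.subject ?? "federated caller";
          case "attested_device_actor":
            return actor.external_client_id;
        }
      }

      console.log(actorLabel({ type: "system_actor", service: null })); // Anthropic system
      ```

      With `strictNullChecks` enabled, leaving out a `default` case makes the compiler flag any variant added to the union but not handled in the switch.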

    - `id: optional string`

      Unique identifier for the activity, for example `activity_abcd1234`.

    - `created_at: optional string`

      When this activity occurred.

      format: date-time

    - `organization_id: optional string or null`

      ID of the organization this activity is associated with.

    - `organization_uuid: optional string or null`

      Organization UUID where the activity occurred. Null when the activity is not tied to an organization (for example, login and logout events or calls to the Compliance API).
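
    This activity carries no fields describing the icon itself, so `type` and `created_at` are what locate a change in time. A minimal sketch that finds the most recent icon change in a list of parsed activities, assuming `created_at` is in a format `Date.parse` accepts; `latestIconChange` and the sample values are hypothetical.

    ```typescript
    interface ActivitySummary {
      type?: string;
      id?: string;
      created_at?: string; // format: date-time
    }

    // Hypothetical helper: returns the newest icon update, if any.
    function latestIconChange(activities: ActivitySummary[]): ActivitySummary | undefined {
      let latest: ActivitySummary | undefined;
      let latestTime = -Infinity;
      for (const activity of activities) {
        // Skip other activity types and entries without a timestamp.
        if (activity.type !== "organization_icon_updated" || !activity.created_at) continue;
        // Assumption: the timestamp is parseable by Date.parse.
        const time = Date.parse(activity.created_at);
        if (time > latestTime) {
          latestTime = time;
          latest = activity;
        }
      }
      return latest;
    }

    // Hypothetical sample values.
    const newestIcon = latestIconChange([
      { type: "organization_icon_updated", id: "activity_a", created_at: "2025-01-01T00:00:00Z" },
      { type: "organization_icon_updated", id: "activity_b", created_at: "2025-02-01T00:00:00Z" },
      { type: "account_deleted", id: "activity_c", created_at: "2025-03-01T00:00:00Z" },
    ]);
    console.log(newestIcon?.id); // activity_b
    ```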

  - `ClaudeOrganizationSettingsUpdated object`

    Organization settings were updated.

    - `type: optional "claude_organization_settings_updated"`

      default: claude_organization_settings_updated

    - `actor: APIActor or UserActor or UnauthenticatedUserActor or 9 more`

      - `APIActor object`

        - `type: optional "api_actor"`

          default: api_actor

        - `api_key_id: string`

        - `ip_address: string`

        - `user_agent: string`

      - `UserActor object`

        - `type: optional "user_actor"`

          default: user_actor

        - `email_address: string`

          format: email

        - `ip_address: string`

        - `user_agent: string`

        - `user_id: string`

      - `UnauthenticatedUserActor object`

        - `type: optional "unauthenticated_user_actor"`

          default: unauthenticated_user_actor

        - `ip_address: string`

        - `user_agent: string`

        - `unauthenticated_email_address: optional string or null`

          format: email

      - `AnthropicActor object`

        - `type: optional "anthropic_actor"`

          default: anthropic_actor

        - `email_address: optional string or null`

          format: email

      - `SystemActor object`

        Automated background processing performed by Anthropic systems, acting
        without a user or customer credential.

        - `type: optional "system_actor"`

          default: system_actor

        - `service: optional string or null`

          Name of the automated process that performed the action, when known.

      - `AgentActor object`

        An agent acting under its own identity rather than a user's.

        - `type: optional "agent_actor"`

          default: agent_actor

        - `agent_id: string`

          The agent's ID, such as "cagt_01HX...".

      - `AdminAPIKeyActor object`

        - `type: optional "admin_api_key_actor"`

          default: admin_api_key_actor

        - `admin_api_key_id: string`

        - `ip_address: string`

        - `user_agent: string`

      - `ServiceAccountActor object`

        - `type: optional "service_account_actor"`

          default: service_account_actor

        - `ip_address: string`

        - `service_account_id: string`

        - `user_agent: string`

      - `ScimDirectorySyncActor object`

        - `type: optional "scim_directory_sync_actor"`

          default: scim_directory_sync_actor

        - `directory_id: string`

        - `workos_event_id: string`

        - `idp_connection_type: optional string or null`

      - `FederatedIdentityActor object`

        A federated external workload authenticated via a verified OIDC token.

        Carries the verified issuer, subject, and audience claims from the
        presented JWT.

        - `type: optional "federated_identity_actor"`

          default: federated_identity_actor

        - `issuer: string`

        - `subject: string`

        - `audience: optional array of string`

        - `ip_address: optional string or null`

        - `user_agent: optional string or null`

      - `FederatedActor object`

        An external identity asserted by a trusted provider (a cloud-provider
        gateway or a customer-registered federation issuer), acting without an
        Anthropic-provisioned account or service account.

        - `type: optional "federated_actor"`

          default: federated_actor

        - `provider: Aws or Azure or Gcp or Oidc`

          - `Aws object`

            Asserting party: the AWS account the organization is bound to.

            - `type: optional "aws"`

              default: aws

            - `account_id: string`

            - `signed_principal: string`

              The AWS-signed ARN of the IAM principal that requested the token.

          - `Azure object`

            Asserting party: the Azure subscription the organization is bound to.

            - `type: optional "azure"`

              default: azure

            - `subscription_id: string`

          - `Gcp object`

            Asserting party: the GCP project the organization is bound to.

            - `type: optional "gcp"`

              default: gcp

            - `project_number: string`

          - `Oidc object`

            Asserting party: a customer-registered OIDC federation issuer.

            - `type: optional "oidc"`

              default: oidc

            - `issuer: optional string or null`

              The federation issuer's URL. Null when the presented credential failed verification.

        - `ip_address: optional string or null`

        - `subject: optional string or null`

          The provider's verified identifier for the caller; its form depends on the provider.

        - `user_agent: optional string or null`

      - `AttestedDeviceActor object`

        An attested mobile device authenticated via Apple App Attest.

        - `type: optional "attested_device_actor"`

          default: attested_device_actor

        - `external_client_id: string`

        - `kid_hash: string`

        - `ip_address: optional string or null`

        - `user_agent: optional string or null`

    - `updates: array of Name or Capabilities or RedactContent or 187 more`

      - `Name object`

        The organization name setting was changed.

        - `type: optional "name"`

          default: name

        - `current_value: optional string or null`

          Setting value immediately after this change

        - `previous_value: optional string or null`

          Setting value immediately before this change
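
        Like most entries in `updates`, `Name` pairs a `type` with `previous_value` and `current_value`, so one generic formatter can cover many settings. A minimal sketch, assuming an omitted value can be shown the same way as null; `formatUpdate` and the sample names are hypothetical.

        ```typescript
        interface SettingUpdate {
          type?: string;
          previous_value?: unknown;
          current_value?: unknown;
        }

        // Hypothetical helper: renders an update as "type: before -> after".
        function formatUpdate(update: SettingUpdate): string {
          // Assumption: an omitted value is displayed the same way as null.
          const before = JSON.stringify(update.previous_value ?? null);
          const after = JSON.stringify(update.current_value ?? null);
          return `${update.type ?? "unknown"}: ${before} -> ${after}`;
        }

        // Hypothetical sample values.
        console.log(formatUpdate({ type: "name", previous_value: "Acme", current_value: "Acme Corp" }));
        // name: "Acme" -> "Acme Corp"
        ```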

      - `Capabilities object`

        The organization capabilities setting was changed.

        - `type: optional "capabilities"`

          default: capabilities

        - `current_value: optional array of string or null`

          Setting value immediately after this change

        - `previous_value: optional array of string or null`

          Setting value immediately before this change
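
        For settings whose value is an array of strings, the values before and after the change can be compared to find which entries were added or removed. A minimal sketch, assuming order does not matter and null can be treated as an empty list; `diffStringLists` and the sample entries are hypothetical.

        ```typescript
        type StringList = string[] | null | undefined;

        // Hypothetical helper: reports entries present on only one side.
        function diffStringLists(previous: StringList, current: StringList) {
          // Assumption: null or omitted values behave like an empty list.
          const before = previous ?? [];
          const after = current ?? [];
          return {
            added: after.filter((item) => before.indexOf(item) === -1),
            removed: before.filter((item) => after.indexOf(item) === -1),
          };
        }

        // Hypothetical sample entries, not real capability names.
        const listDiff = diffStringLists(["alpha", "beta"], ["beta", "gamma"]);
        console.log(`added: ${listDiff.added.join(",")}; removed: ${listDiff.removed.join(",")}`);
        // added: gamma; removed: alpha
        ```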

      - `RedactContent object`

        The organization content-redaction setting was changed.

        - `type: optional "redact_content"`

          default: redact_content

        - `current_value: optional boolean or null`

          Setting value immediately after this change

        - `previous_value: optional boolean or null`

          Setting value immediately before this change

      - `PublicProjectsEnabled object`

        The public projects setting was changed for the organization.

        - `type: optional "public_projects_enabled"`

          default: public_projects_enabled

        - `current_value: optional boolean or null`

          Setting value immediately after this change

        - `previous_value: optional boolean or null`

          Setting value immediately before this change

      - `WebSearchEnabled object`

        The web search setting was changed.

        - `type: optional "web_search_enabled"`

          default: web_search_enabled

        - `current_value: optional boolean or null`

          Setting value immediately after this change

        - `previous_value: optional boolean or null`

          Setting value immediately before this change

      - `GeolocationEnabled object`

        The geolocation setting was changed.

        - `type: optional "geolocation_enabled"`

          default: geolocation_enabled

        - `current_value: optional boolean or null`

          Setting value immediately after this change

        - `previous_value: optional boolean or null`

          Setting value immediately before this change

      - `EnabledSaffron object`

        The memory setting was changed for the organization.

        - `type: optional "enabled_saffron"`

          default: enabled_saffron

        - `current_value: optional boolean or null`

          Setting value immediately after this change

        - `previous_value: optional boolean or null`

          Setting value immediately before this change

      - `DataRetentionPeriods object`

        The data retention periods setting was changed for the organization.

        - `type: optional "data_retention_periods"`

          default: data_retention_periods

        - `current_value: optional array of object or null`

          Setting value immediately after this change

          - `data_type: "all" or "artifact_private" or "artifact_shared" or 2 more`

            - `"all"`

            - `"artifact_private"`

            - `"artifact_shared"`

            - `"chat"`

            - `"project"`

          - `duration: number`

            minimum: -2147483648, maximum: 2147483647

          - `timescale: "day" or "indefinite" or "month"`

            - `"day"`

            - `"indefinite"`

            - `"month"`

        - `previous_value: optional array of object or null`

          Setting value immediately before this change

          - `data_type: "all" or "artifact_private" or "artifact_shared" or 2 more`

            - `"all"`

            - `"artifact_private"`

            - `"artifact_shared"`

            - `"chat"`

            - `"project"`

          - `duration: number`

            minimum: -2147483648, maximum: 2147483647

          - `timescale: "day" or "indefinite" or "month"`

            - `"day"`

            - `"indefinite"`

            - `"month"`
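
        Retention values are lists of periods, so matching entries by `data_type` shows which periods actually changed. A minimal sketch, assuming at most one entry per `data_type` and that `duration` can be ignored when `timescale` is `"indefinite"`; the helper names and sample durations are hypothetical.

        ```typescript
        interface RetentionPeriod {
          data_type: "all" | "artifact_private" | "artifact_shared" | "chat" | "project";
          duration: number;
          timescale: "day" | "indefinite" | "month";
        }
        type Periods = RetentionPeriod[] | null | undefined;

        // Hypothetical helper: maps each data type to a readable period.
        // Assumption: at most one entry per data_type.
        function indexPeriods(periods: Periods): Record<string, string> {
          const index: Record<string, string> = {};
          for (const period of periods ?? []) {
            // Assumption: duration is not meaningful for "indefinite".
            index[period.data_type] =
              period.timescale === "indefinite"
                ? "indefinite"
                : `${period.duration} ${period.timescale}(s)`;
          }
          return index;
        }

        // Hypothetical helper: lists only the data types whose period differs.
        function retentionChanges(previous: Periods, current: Periods): string[] {
          const before = indexPeriods(previous);
          const after = indexPeriods(current);
          return Object.keys({ ...before, ...after })
            .sort()
            .filter((key) => before[key] !== after[key])
            .map((key) => `${key}: ${before[key] ?? "unset"} -> ${after[key] ?? "unset"}`);
        }

        // Hypothetical sample values.
        const retentionDiff = retentionChanges(
          [{ data_type: "chat", duration: 0, timescale: "indefinite" }],
          [{ data_type: "chat", duration: 90, timescale: "day" }],
        );
        console.log(retentionDiff.join("\n")); // chat: indefinite -> 90 day(s)
        ```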

      - `MembersLimit object`

        The members limit setting was changed for the organization.

        - `type: optional "members_limit"`

          default: members_limit

        - `current_value: optional number or null`

          Setting value immediately after this change

        - `previous_value: optional number or null`

          Setting value immediately before this change

      - `ClaudeAPIInArtifactsEnabled object`

        The Claude API in Artifacts setting was changed.

        - `type: optional "claude_api_in_artifacts_enabled"`

          default: claude_api_in_artifacts_enabled

        - `current_value: optional boolean or null`

          Setting value immediately after this change

        - `previous_value: optional boolean or null`

          Setting value immediately before this change

      - `SupportContactMode object`

        The support contact routing mode setting was changed for the organization.

        - `type: optional "support_contact_mode"`

          default: support_contact_mode

        - `current_value: optional "ai_support_only" or "human_support_restricted" or "unspecified" or null`

          Setting value immediately after this change

          - `"ai_support_only"`

          - `"human_support_restricted"`

          - `"unspecified"`

        - `previous_value: optional "ai_support_only" or "human_support_restricted" or "unspecified" or null`

          Setting value immediately before this change

          - `"ai_support_only"`

          - `"human_support_restricted"`

          - `"unspecified"`

      - `SupportContactAlwaysIncludeAdminsOwners object`

        The setting that always includes admins and owners as support contacts was changed for the organization.

        - `type: optional "support_contact_always_include_admins_owners"`

          default: support_contact_always_include_admins_owners

        - `current_value: optional boolean or null`

          Setting value immediately after this change

        - `previous_value: optional boolean or null`

          Setting value immediately before this change

      - `SupportContactDesignatedGroups object`

        The support contact designated groups setting was changed for the organization.

        - `type: optional "support_contact_designated_groups"`

          default: support_contact_designated_groups

        - `current_value: optional array of string or null`

          Setting value immediately after this change

        - `previous_value: optional array of string or null`

          Setting value immediately before this change

      - `SubscriptionItemQuotas object`

        The organization's subscription seat quotas were changed.

        - `type: optional "subscription_item_quotas"`

          default: subscription_item_quotas

        - `current_value: optional map[number] or null`

          Map of seat type to quantity immediately after this change. A null quantity means the item is unlimited or unmetered.

        - `previous_value: optional map[number] or null`

          Map of seat type to quantity immediately before this change. A null quantity means the item was unlimited or unmetered.
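
        A null quantity is not the same as zero or a missing key, so a quota diff should keep the three cases apart. A minimal sketch, assuming a missing key means the seat type was not listed; the helper names and seat-type keys are hypothetical.

        ```typescript
        // A null quantity means unlimited or unmetered.
        type Quotas = Record<string, number | null>;

        // Hypothetical helper: distinguishes missing, null, and numeric quantities.
        function formatQuota(quotas: Quotas, seatType: string): string {
          if (!(seatType in quotas)) return "not listed"; // assumption about missing keys
          const quantity = quotas[seatType];
          return quantity === null ? "unlimited" : String(quantity);
        }

        // Hypothetical helper: lists the seat types whose quota changed.
        function quotaChanges(previous?: Quotas | null, current?: Quotas | null): string[] {
          const before = previous ?? {};
          const after = current ?? {};
          return Object.keys({ ...before, ...after })
            .sort()
            .filter((key) => formatQuota(before, key) !== formatQuota(after, key))
            .map((key) => `${key}: ${formatQuota(before, key)} -> ${formatQuota(after, key)}`);
        }

        // Hypothetical seat types.
        const quotaDiff = quotaChanges({ tier_a: 10, tier_b: 5 }, { tier_a: null, tier_b: 5 });
        console.log(quotaDiff.join("\n")); // tier_a: 10 -> unlimited
        ```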

      - `MembersBulkSeatTierAssignment object`

        All organization members were assigned the specified seat tier.

        - `type: optional "members_bulk_seat_tier_assignment"`

          default: members_bulk_seat_tier_assignment

        - `current_value: optional string or null`

          The seat tier assigned to every member.

        - `member_count: optional number or null`

          Number of members whose seat tier was changed

        - `previous_value: optional string or null`

          Not populated, because members may have held different seat tiers before the bulk assignment.

      - `ClaudeCodeWebEnabled object`

        The Claude Code cloud sessions setting was changed for the organization.

        - `type: optional "claude_code_web_enabled"`

          default: claude_code_web_enabled

        - `current_value: optional boolean or null`

          Setting value immediately after this change

        - `previous_value: optional boolean or null`

          Setting value immediately before this change

      - `ClaudeCodeDesktopBypassPermissionsEnabled object`

        The Claude Code Desktop bypass-permissions mode setting was changed for the organization.

        - `type: optional "claude_code_desktop_bypass_permissions_enabled"`

          default: claude_code_desktop_bypass_permissions_enabled

        - `current_value: optional boolean or null`

          Setting value immediately after this change

        - `previous_value: optional boolean or null`

          Setting value immediately before this change

      - `ClaudeCodeDesktopAutoPermissionsEnabled object`

        The Claude Code Desktop auto-permissions mode setting was changed for the organization.

        - `type: optional "claude_code_desktop_auto_permissions_enabled"`

          default: claude_code_desktop_auto_permissions_enabled

        - `current_value: optional boolean or null`

          Setting value immediately after this change

        - `previous_value: optional boolean or null`

          Setting value immediately before this change

      - `SkillsEnabled object`

        The Claude.ai skills setting was changed for the organization.

        - `type: optional "skills_enabled"`

          default: skills_enabled

        - `current_value: optional boolean or null`

          Setting value immediately after this change

        - `previous_value: optional boolean or null`

          Setting value immediately before this change

      - `WorkbenchCompletionFeedbackEnabled object`

        The Workbench completion feedback setting was changed for the organization.

        - `type: optional "workbench_completion_feedback_enabled"`

          default: workbench_completion_feedback_enabled

        - `current_value: optional boolean or null`

          Setting value immediately after this change

        - `previous_value: optional boolean or null`

          Setting value immediately before this change

      - `ClaudeAICompletionFeedbackEnabled object`

        The Claude.ai completion feedback setting was changed for the organization.

        - `type: optional "claude_ai_completion_feedback_enabled"`

          default: claude_ai_completion_feedback_enabled

        - `current_value: optional boolean or null`

          Setting value immediately after this change

        - `previous_value: optional boolean or null`

          Setting value immediately before this change

      - `ClaudeAIIntegrationSharingEnabled object`

        The Claude.ai integration sharing setting was changed for the organization.

        - `type: optional "claude_ai_integration_sharing_enabled"`

          default: claude_ai_integration_sharing_enabled

        - `current_value: optional boolean or null`

          Setting value immediately after this change

        - `previous_value: optional boolean or null`

          Setting value immediately before this change

      - `ClaudeAIChatSharingEnabled object`

        The Claude.ai chat sharing setting was changed for the organization.

        - `type: optional "claude_ai_chat_sharing_enabled"`

          default: claude_ai_chat_sharing_enabled

        - `current_value: optional boolean or null`

          Setting value immediately after this change

        - `previous_value: optional boolean or null`

          Setting value immediately before this change

      - `ClaudeAIChatExternalSharingEnabled object`

        The Claude.ai external chat sharing setting (inviting addresses outside the organization) was changed for the organization.

        - `type: optional "claude_ai_chat_external_sharing_enabled"`

          default: claude_ai_chat_external_sharing_enabled

        - `current_value: optional boolean or null`

          Setting value immediately after this change

        - `previous_value: optional boolean or null`

          Setting value immediately before this change

      - `ClaudeAICcrSharingEnabled object`

        The Claude.ai remote Claude Code session sharing setting was changed for the organization.

        - `type: optional "claude_ai_ccr_sharing_enabled"`

          default: claude_ai_ccr_sharing_enabled

        - `current_value: optional boolean or null`

          Setting value immediately after this change

        - `previous_value: optional boolean or null`

          Setting value immediately before this change

      - `ClaudeAICcrSupportSharingEnabled object`

        The Anthropic support access setting for Claude Code sessions was changed for the organization.

        - `type: optional "claude_ai_ccr_support_sharing_enabled"`

          default: claude_ai_ccr_support_sharing_enabled

        - `current_value: optional boolean or null`

          Setting value immediately after this change

        - `previous_value: optional boolean or null`

          Setting value immediately before this change

      - `BatchesDownloadUiVisibility object`

        The batches download UI visibility setting was changed for the organization.

        - `type: optional "batches_download_ui_visibility"`

          default: batches_download_ui_visibility

        - `current_value: optional "all" or "none" or "selected" or "unspecified" or null`

          Setting value immediately after this change

          - `"all"`

          - `"none"`

          - `"selected"`

          - `"unspecified"`

        - `previous_value: optional "all" or "none" or "selected" or "unspecified" or null`

          Setting value immediately before this change

          - `"all"`

          - `"none"`

          - `"selected"`

          - `"unspecified"`

      - `AllowedInviteDomains object`

        The allowed invite domains setting was changed for the organization.

        - `type: optional "allowed_invite_domains"`

          default: allowed_invite_domains

        - `current_value: optional array of string or null`

          Setting value immediately after this change

        - `previous_value: optional array of string or null`

          Setting value immediately before this change

      - `WebSearchAPISettings object`

        The web search API setting was changed for the organization.

        - `type: optional "web_search_api_settings"`

          default: web_search_api_settings

        - `current_value: optional object or null`

          Setting value immediately after this change

          - `domain_filters: object or null`

            Allowed and blocked domain filters shared by the `web_search` and `web_fetch` tools.

            - `allowed_domains: optional array of string or null`

            - `blocked_domains: optional array of string or null`

          - `is_enabled: boolean`

        - `previous_value: optional object or null`

          Setting value immediately before this change

          - `domain_filters: object or null`

            Allowed and blocked domain filters shared by the `web_search` and `web_fetch` tools.

            - `allowed_domains: optional array of string or null`

            - `blocked_domains: optional array of string or null`

          - `is_enabled: boolean`

      - `WebFetchAPISettings object`

        The web fetch API setting was changed for the organization.

        - `type: optional "web_fetch_api_settings"`

          default: web_fetch_api_settings

        - `current_value: optional object or null`

          Setting value immediately after this change

          - `domain_filters: object or null`

            Allowed and blocked domain filters shared by the `web_search` and `web_fetch` tools.

            - `allowed_domains: optional array of string or null`

            - `blocked_domains: optional array of string or null`

          - `is_enabled: boolean`

        - `previous_value: optional object or null`

          Setting value immediately before this change

          - `domain_filters: object or null`

            Allowed and blocked domain filters shared by the `web_search` and `web_fetch` tools.

            - `allowed_domains: optional array of string or null`

            - `blocked_domains: optional array of string or null`

          - `is_enabled: boolean`
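
        `WebSearchAPISettings` and `WebFetchAPISettings` use the same value shape, with nullable objects at two levels, so one function can summarize either. A minimal sketch; `webToolChanges`, its messages, and the sample domain are hypothetical.

        ```typescript
        interface WebToolSettings {
          domain_filters: {
            allowed_domains?: string[] | null;
            blocked_domains?: string[] | null;
          } | null;
          is_enabled: boolean;
        }
        type MaybeSettings = WebToolSettings | null | undefined;

        // Hypothetical helper: describes toggles and domain list edits.
        function webToolChanges(previous: MaybeSettings, current: MaybeSettings): string[] {
          const changes: string[] = [];
          if (previous?.is_enabled !== current?.is_enabled) {
            changes.push(`is_enabled: ${previous?.is_enabled ?? "unset"} -> ${current?.is_enabled ?? "unset"}`);
          }
          for (const field of ["allowed_domains", "blocked_domains"] as const) {
            // A null or omitted list has no domains for this helper to compare.
            const before = previous?.domain_filters?.[field] ?? [];
            const after = current?.domain_filters?.[field] ?? [];
            for (const domain of after) {
              if (before.indexOf(domain) === -1) changes.push(`${field}: +${domain}`);
            }
            for (const domain of before) {
              if (after.indexOf(domain) === -1) changes.push(`${field}: -${domain}`);
            }
          }
          return changes;
        }

        // Hypothetical sample values.
        const webDiff = webToolChanges(
          { domain_filters: null, is_enabled: false },
          { domain_filters: { blocked_domains: ["example.com"] }, is_enabled: true },
        );
        console.log(webDiff.join("; "));
        // is_enabled: false -> true; blocked_domains: +example.com
        ```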

      - `DefaultWorkspaceSettings object`

        The default workspace setting was changed for the organization.

        - `type: optional "default_workspace_settings"`

          default: default_workspace_settings

        - `current_value: optional object or null`

          Setting value immediately after this change

          - `enable_api_keys: optional boolean`

            default: true

        - `previous_value: optional object or null`

          Setting value immediately before this change

          - `enable_api_keys: optional boolean`

            default: true
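
        Since `enable_api_keys` is optional with a default of `true`, an object that omits the field should not be read as disabled. A minimal sketch, assuming a null or omitted settings object leaves the value unknown; `apiKeysEnabled` is a hypothetical helper.

        ```typescript
        interface WorkspaceDefaults {
          enable_api_keys?: boolean;
        }

        // Hypothetical helper: applies the documented default of true.
        function apiKeysEnabled(value?: WorkspaceDefaults | null): boolean | undefined {
          // Assumption: with no settings object, the value cannot be determined.
          if (value === null || value === undefined) return undefined;
          return value.enable_api_keys ?? true;
        }

        console.log(apiKeysEnabled({})); // true
        ```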

      - `BatchesDownloadUiEnabledWorkspaceIDs object`

        The list of workspace IDs for which the batches download UI is enabled was changed for the organization.

        - `type: optional "batches_download_ui_enabled_workspace_ids"`

          default: batches_download_ui_enabled_workspace_ids

        - `current_value: optional array of string or null`

          Setting value immediately after this change

        - `previous_value: optional array of string or null`

          Setting value immediately before this change

      - `ClaudeCodeManagedSettings object`

        The organization's Claude Code managed settings were changed.

        The settings' contents are not returned: `previous_value` and
        `current_value` are always null. When present, `settings_uuid`,
        `previous_version`, and `current_version` identify the settings and
        their version numbers before and after the change.

        - `type: optional "claude_code_managed_settings"`

          default: claude_code_managed_settings

        - `current_value: optional map[unknown] or null`

        - `current_version: optional number or null`

        - `previous_value: optional map[unknown] or null`

        - `previous_version: optional number or null`

        - `settings_uuid: optional string or null`
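
        Because both values are always null for this update, comparing them reveals nothing; the version fields carry the useful information. A minimal sketch of a version-based summary; `describeManagedSettings`, its fallback text, and the sample values are hypothetical.

        ```typescript
        interface ManagedSettingsUpdate {
          type?: "claude_code_managed_settings";
          settings_uuid?: string | null;
          previous_version?: number | null;
          current_version?: number | null;
        }

        // Hypothetical helper: summarizes the change from IDs and versions only,
        // since previous_value and current_value are always null here.
        function describeManagedSettings(update: ManagedSettingsUpdate): string {
          const id = update.settings_uuid ?? "unknown settings";
          const before = update.previous_version ?? "?";
          const after = update.current_version ?? "?";
          return `${id}: version ${before} -> ${after}`;
        }

        // Hypothetical sample values.
        console.log(
          describeManagedSettings({ settings_uuid: "settings-1", previous_version: 3, current_version: 4 }),
        );
        // settings-1: version 3 -> 4
        ```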

      - `AccountSessionDurationSeconds object`

        The enterprise account session duration setting (in seconds) was changed.

        - `type: optional "account_session_duration_seconds"`

          default: account_session_duration_seconds

        - `current_value: optional number or null`

          Setting value immediately after this change

        - `previous_value: optional number or null`

          Setting value immediately before this change

      - `VcsConnections object`

        The organization's version control system (VCS) connections, such as GitHub, were changed.

        - `type: optional "vcs_connections"`

          default: vcs_connections

        - `current_value: optional array of object or null`

          Setting value immediately after this change

          - `type: "github"`

            The version control system provider.

          - `org_name: string`

          - `metadata: optional map[string] or null`

          - `org_id: optional string or null`

        - `previous_value: optional array of object or null`

          Setting value immediately before this change

          - `type: "github"`

            The version control system provider.

          - `org_name: string`

          - `metadata: optional map[string] or null`

          - `org_id: optional string or null`
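
        To see which connections were created or removed, entries need a key that is present on both sides. A minimal sketch that matches on `type` and `org_name`, since `org_id` is optional; the matching rule, `connectionChanges`, and the sample names are assumptions.

        ```typescript
        interface VcsConnection {
          type: "github";
          org_name: string;
          org_id?: string | null;
        }
        type Connections = VcsConnection[] | null | undefined;

        // Hypothetical helper: reports connections present on only one side.
        function connectionChanges(previous: Connections, current: Connections) {
          // Assumption: type plus org_name identifies a connection.
          const keyOf = (connection: VcsConnection) => `${connection.type}:${connection.org_name}`;
          const before = (previous ?? []).map(keyOf);
          const after = (current ?? []).map(keyOf);
          return {
            connected: after.filter((key) => before.indexOf(key) === -1),
            disconnected: before.filter((key) => after.indexOf(key) === -1),
          };
        }

        // Hypothetical sample values.
        const vcsDiff = connectionChanges(null, [{ type: "github", org_name: "example-org" }]);
        console.log(vcsDiff.connected.join(", ")); // github:example-org
        ```

        With this key, a change to `org_name` would appear as one removal and one addition.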

      - `DisabledAdminRequestTypes object`

        The set of disabled admin request types was changed.

        - `type: optional "disabled_admin_request_types"`

          default: disabled_admin_request_types

        - `current_value: optional array of string or null`

          Setting value immediately after this change

        - `previous_value: optional array of string or null`

          Setting value immediately before this change

      - `MemberUsageDashboardVisible object`

        The member usage dashboard visibility setting was changed for the organization.

        - `type: optional "member_usage_dashboard_visible"`

          default: member_usage_dashboard_visible

        - `current_value: optional boolean or null`

          Setting value immediately after this change

        - `previous_value: optional boolean or null`

          Setting value immediately before this change

      - `SmartReportsEnabled object`

        The setting that turns on Smart Reports (reports on how the organization uses Claude) was changed for the organization.

        - `type: optional "smart_reports_enabled"`

          default: smart_reports_enabled

        - `current_value: optional boolean or null`

          Setting value immediately after this change

        - `previous_value: optional boolean or null`

          Setting value immediately before this change. Null means the setting had not been set for the organization, so the plan default applied.

      - `MemberUsageRingEnabled object`

        The setting that shows members a usage ring in the message box was changed for the organization.

        - `type: optional "member_usage_ring_enabled"`

          default: member_usage_ring_enabled

        - `current_value: optional boolean or null`

          Setting value immediately after this change

        - `previous_value: optional boolean or null`

          Setting value immediately before this change. Null means the setting had not been set for the organization, which is treated as off.

      - `BrowserCaptchaAttemptsEnabled object`

        The setting that lets members have Claude attempt websites' CAPTCHAs and other human-verification checks in its browsers was changed for the organization.

        - `type: optional "browser_captcha_attempts_enabled"`

          default: browser_captcha_attempts_enabled

        - `current_value: optional boolean or null`

          Setting value immediately after this change

        - `previous_value: optional boolean or null`

          Setting value immediately before this change. Null means the setting had not been set for the organization, so the default applied.

      - `BrowserSignInCodeLookupEnabled object`

        The setting that lets members have Claude, in its browsers, find one-time sign-in codes and offer them for approval was changed for the organization.

        - `type: optional "browser_sign_in_code_lookup_enabled"`

          default: browser_sign_in_code_lookup_enabled

        - `current_value: optional boolean or null`

          Setting value immediately after this change

        - `previous_value: optional boolean or null`

          Setting value immediately before this change. Null means the setting had not been set for the organization, so the default applied.

      - `CodeExecutionNetworkEgressEnabled object`

        The code execution network access setting was changed for the organization.

        - `type: optional "code_execution_network_egress_enabled"`

          default: code_execution_network_egress_enabled

        - `current_value: optional boolean or null`

          Setting value immediately after this change

        - `previous_value: optional boolean or null`

          Setting value immediately before this change

      - `CodeExecutionDomainAllowlistChanged object`

        The code execution domain allowlist setting was changed for the organization.

        - `type: optional "code_execution_domain_allowlist_changed"`

          default: code_execution_domain_allowlist_changed

        - `current_value: optional array of string or null`

          Setting value immediately after this change

        - `previous_value: optional array of string or null`

          Setting value immediately before this change
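
        Because the change carries the value both before and after, a client can derive which domains were added or removed. This is a minimal sketch with a hypothetical `diffAllowlist` helper; it assumes each array is the full list and entries compare as exact strings, and it returns null when either side is missing, since this variant does not define what null means.

        ```typescript
        interface DomainAllowlistChange {
          current_value?: string[] | null;
          previous_value?: string[] | null;
        }

        // Hypothetical helper. Assumes full lists and exact string comparison.
        function diffAllowlist(
          change: DomainAllowlistChange,
        ): { added: string[]; removed: string[] } | null {
          const current = change.current_value;
          const previous = change.previous_value;
          // No diff is computed when either side is null or omitted.
          if (current == null || previous == null) {
            return null;
          }
          const before = new Set(previous);
          const after = new Set(current);
          return {
            added: current.filter((domain) => !before.has(domain)),
            removed: previous.filter((domain) => !after.has(domain)),
          };
        }
        ```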

      - `CodeExecutionDomainAllowlistTemplateChanged object`

        The code execution domain allowlist template setting was changed for the organization.

        - `type: optional "code_execution_domain_allowlist_template_changed"`

          default: code_execution_domain_allowlist_template_changed

        - `current_value: optional "custom" or "full_egress" or "package_managers" or "unspecified" or null`

          Setting value immediately after this change

          - `"custom"`

          - `"full_egress"`

          - `"package_managers"`

          - `"unspecified"`

        - `previous_value: optional "custom" or "full_egress" or "package_managers" or "unspecified" or null`

          Setting value immediately before this change

          - `"custom"`

          - `"full_egress"`

          - `"package_managers"`

          - `"unspecified"`

      - `ChatEnabled object`

        The chat setting was changed for the organization.

        - `type: optional "chat_enabled"`

          default: chat_enabled

        - `current_value: optional boolean or null`

          Setting value immediately after this change

        - `previous_value: optional boolean or null`

          Setting value immediately before this change

      - `ClaudeCodeQuickWebSetupEnabled object`

        The Claude Code quick web setup setting was changed for the organization.

        - `type: optional "claude_code_quick_web_setup_enabled"`

          default: claude_code_quick_web_setup_enabled

        - `current_value: optional boolean or null`

          Setting value immediately after this change

        - `previous_value: optional boolean or null`

          Setting value immediately before this change

      - `ClaudeCodeTeamMemoryMode object`

        The Claude Code team memory mode setting was changed for the organization.

        - `type: optional "claude_code_team_memory_mode"`

          default: claude_code_team_memory_mode

        - `current_value: optional "all_org_members" or "github_repo" or "off" or 2 more or null`

          Setting value immediately after this change

          - `"all_org_members"`

          - `"github_repo"`

          - `"off"`

          - `"specific_groups"`

          - `"unspecified"`

        - `previous_value: optional "all_org_members" or "github_repo" or "off" or 2 more or null`

          Setting value immediately before this change

          - `"all_org_members"`

          - `"github_repo"`

          - `"off"`

          - `"specific_groups"`

          - `"unspecified"`

      - `BrowserExtensionSettings object`

        The browser extension setting was changed for the organization.

        - `type: optional "browser_extension_settings"`

          default: browser_extension_settings

        - `current_value: optional map[unknown] or null`

          Setting value immediately after this change

        - `previous_value: optional map[unknown] or null`

          Setting value immediately before this change
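
        The keys of a `map[unknown]` value are not specified, so one option is to report which top-level keys differ without interpreting them. The sketch below uses a hypothetical `changedKeys` helper and assumes that a null or omitted map can be treated as empty.

        ```typescript
        type SettingMap = Record<string, unknown>;

        // Hypothetical helper: lists top-level keys that were added, removed, or modified.
        function changedKeys(
          previous?: SettingMap | null,
          current?: SettingMap | null,
        ): string[] {
          // Assumption: null or omitted is treated as an empty map.
          const before = previous ?? {};
          const after = current ?? {};
          const keys = new Set(Object.keys(before).concat(Object.keys(after)));
          // Values are compared by their JSON serialization.
          return Array.from(keys)
            .filter((key) => JSON.stringify(before[key]) !== JSON.stringify(after[key]))
            .sort();
        }
        ```

        Comparing serialized values is sensitive to key order in nested objects, so a stricter client might use a deep-equality check instead.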

      - `IsDesktopExtensionAllowlistEnabled object`

        The desktop extension allowlist setting was changed for the organization.

        - `type: optional "is_desktop_extension_allowlist_enabled"`

          default: is_desktop_extension_allowlist_enabled

        - `current_value: optional boolean or null`

          Setting value immediately after this change

        - `previous_value: optional boolean or null`

          Setting value immediately before this change

      - `AllowMemberDataExport object`

        The per-member self-serve data export setting was changed for the organization.

        - `type: optional "allow_member_data_export"`

          default: allow_member_data_export

        - `current_value: optional boolean or null`

          Setting value immediately after this change

        - `previous_value: optional boolean or null`

          Setting value immediately before this change

      - `ClaudeAIDesignEnabled object`

        The Claude Design setting was changed for the organization.

        - `type: optional "claude_ai_design_enabled"`

          default: claude_ai_design_enabled

        - `current_value: optional boolean or null`

          Setting value immediately after this change

        - `previous_value: optional boolean or null`

          Setting value immediately before this change

      - `ClaudeScienceEnabled object`

        The setting that turns the standalone Claude Science desktop app on or off for the organization was changed.

        - `type: optional "claude_science_enabled"`

          default: claude_science_enabled

        - `current_value: optional boolean or null`

          Setting value immediately after this change

        - `previous_value: optional boolean or null`

          Setting value immediately before this change

      - `ClaudeScienceMemoryEnabled object`

        The memory setting for the standalone Claude Science desktop app was changed for the organization.

        - `type: optional "claude_science_memory_enabled"`

          default: claude_science_memory_enabled

        - `current_value: optional boolean or null`

          Setting value immediately after this change

        - `previous_value: optional boolean or null`

          Setting value immediately before this change

      - `ClaudeScienceCustomConnectorsEnabled object`

        The custom connectors setting for the standalone Claude Science desktop app was changed for the organization.

        - `type: optional "claude_science_custom_connectors_enabled"`

          default: claude_science_custom_connectors_enabled

        - `current_value: optional boolean or null`

          Setting value immediately after this change

        - `previous_value: optional boolean or null`

          Setting value immediately before this change

      - `ClaudeScienceCustomSkillsEnabled object`

        The custom skills setting for the standalone Claude Science desktop app was changed for the organization.

        - `type: optional "claude_science_custom_skills_enabled"`

          default: claude_science_custom_skills_enabled

        - `current_value: optional boolean or null`

          Setting value immediately after this change

        - `previous_value: optional boolean or null`

          Setting value immediately before this change

      - `ClaudeScienceManagedNetworkAllowlistEnabled object`

        The setting that lets the organization, rather than each member, manage the network allowlist for the standalone Claude Science desktop app was changed for the organization.

        - `type: optional "claude_science_managed_network_allowlist_enabled"`

          default: claude_science_managed_network_allowlist_enabled

        - `current_value: optional boolean or null`

          Setting value immediately after this change

        - `previous_value: optional boolean or null`

          Setting value immediately before this change

      - `ClaudeScienceSSHHostsEnabled object`

        The Claude Science SSH hosts setting was changed for the organization.

        - `type: optional "claude_science_ssh_hosts_enabled"`

          default: claude_science_ssh_hosts_enabled

        - `current_value: optional boolean or null`

          Setting value immediately after this change

        - `previous_value: optional boolean or null`

          Setting value immediately before this change

      - `ClaudeScienceModalEnabled object`

        The setting that lets members connect Modal cloud compute in the standalone Claude Science desktop app was changed for the organization.

        - `type: optional "claude_science_modal_enabled"`

          default: claude_science_modal_enabled

        - `current_value: optional boolean or null`

          Setting value immediately after this change

        - `previous_value: optional boolean or null`

          Setting value immediately before this change

      - `ClaudeScienceScientificModelEndpointsEnabled object`

        The scientific model endpoints setting for the standalone Claude Science desktop app was changed for the organization.

        - `type: optional "claude_science_scientific_model_endpoints_enabled"`

          default: claude_science_scientific_model_endpoints_enabled

        - `current_value: optional boolean or null`

          Setting value immediately after this change

        - `previous_value: optional boolean or null`

          Setting value immediately before this change

      - `ClaudeScienceNetworkAllowlistChanged object`

        The hostnames on the organization's network allowlist for the standalone Claude Science desktop app were changed. The allowlist applies to members while the organization manages it.

        - `type: optional "claude_science_network_allowlist_changed"`

          default: claude_science_network_allowlist_changed

        - `current_value: optional array of string or null`

          Setting value immediately after this change: the organization's complete saved allowlist (both built-in and custom domains) as lowercase hostnames, each optionally prefixed with `*.`. Null means no list is saved (this change reset it), so Claude Science's built-in allowlist applies; an empty list means the saved list contains no domains.

        - `previous_value: optional array of string or null`

          Setting value immediately before this change: the organization's complete saved allowlist (both built-in and custom domains) as lowercase hostnames, each optionally prefixed with `*.`. Null means no list was saved at that point (never saved, or since reset), so Claude Science's built-in allowlist applied; an empty list means the saved list contained no domains.
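
        Null and an empty list are distinct states for this allowlist, so collapsing them (for example with `value ?? []`) would lose information. A minimal sketch that keeps them apart follows; `AllowlistState`, `allowlistState`, and `wasReset` are hypothetical names, and both values are assumed to be present.

        ```typescript
        // Hypothetical type: either the built-in allowlist or a saved list.
        type AllowlistState =
          | { kind: "built_in" }
          | { kind: "saved"; hostnames: string[] };

        // Hypothetical helper. An empty array is still a saved list.
        function allowlistState(value: string[] | null): AllowlistState {
          return value === null
            ? { kind: "built_in" }
            : { kind: "saved", hostnames: value };
        }

        // Hypothetical helper: true when a saved list was cleared back to the
        // built-in allowlist. Assumes neither field is omitted.
        function wasReset(previous: string[] | null, current: string[] | null): boolean {
          return (
            allowlistState(previous).kind === "saved" &&
            allowlistState(current).kind === "built_in"
          );
        }
        ```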

      - `ClaudeScienceModalWorkspaceAllowlistChanged object`

        The Modal cloud compute workspace allowlist setting for the standalone Claude Science desktop app was changed for the organization.

        - `type: optional "claude_science_modal_workspace_allowlist_changed"`

          default: claude_science_modal_workspace_allowlist_changed

        - `current_value: optional array of string or null`

          Setting value immediately after this change: the Modal workspace names members can connect to. Null or an empty list means any workspace is allowed.

        - `previous_value: optional array of string or null`

          Setting value immediately before this change: the Modal workspace names members could connect to. Null or an empty list means any workspace was allowed.
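
        For this allowlist, null and an empty list mean the same thing: any workspace is allowed. A minimal sketch of that rule, using a hypothetical `isWorkspaceAllowed` helper:

        ```typescript
        // Hypothetical helper.
        function isWorkspaceAllowed(
          allowlist: string[] | null,
          workspace: string,
        ): boolean {
          // Null or an empty list places no restriction on workspaces.
          if (allowlist === null || allowlist.length === 0) {
            return true;
          }
          return allowlist.includes(workspace);
        }
        ```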

      - `ClaudeSciencePackageMirrorCondaChannelChanged object`

        The Claude Science package mirror setting for the conda channel was changed for the organization.

        - `type: optional "claude_science_package_mirror_conda_channel_changed"`

          default: claude_science_package_mirror_conda_channel_changed

        - `current_value: optional string or null`

          Setting value immediately after this change: the HTTPS URL of the organization's conda channel mirror, as saved (scheme, host, any non-default port, and path). The setting does not accept a username, password, query string, or fragment in the URL. Null means none is set.

        - `previous_value: optional string or null`

          Setting value immediately before this change: the HTTPS URL of the organization's conda channel mirror, as saved (scheme, host, any non-default port, and path). The setting does not accept a username, password, query string, or fragment in the URL. Null means none was set.

      - `ClaudeSciencePackageMirrorPipIndexChanged object`

        The Claude Science package mirror setting for the Python package index was changed for the organization.

        - `type: optional "claude_science_package_mirror_pip_index_changed"`

          default: claude_science_package_mirror_pip_index_changed

        - `current_value: optional string or null`

          Setting value immediately after this change: the HTTPS URL of the organization's Python (pip) package index mirror, as saved (scheme, host, any non-default port, and path). The setting does not accept a username, password, query string, or fragment in the URL. Null means none is set.

        - `previous_value: optional string or null`

          Setting value immediately before this change: the HTTPS URL of the organization's Python (pip) package index mirror, as saved (scheme, host, any non-default port, and path). The setting does not accept a username, password, query string, or fragment in the URL. Null means none was set.
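
        The conda and pip mirror URLs share the same stated constraints, which can be sketched as a check on the standard `URL` class. The `matchesMirrorUrlRules` helper is hypothetical and covers only the rules listed here.

        ```typescript
        // Hypothetical helper: checks only the documented constraints.
        function matchesMirrorUrlRules(raw: string): boolean {
          let url: URL;
          try {
            url = new URL(raw);
          } catch {
            return false; // Not a parseable absolute URL.
          }
          return (
            url.protocol === "https:" &&
            url.username === "" &&
            url.password === "" &&
            // Check the raw text so a bare "?" or "#" is also rejected.
            !raw.includes("?") &&
            !raw.includes("#")
          );
        }
        ```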

      - `ClaudeAISkillPluginsScanningEnabled object`

        The skill and plugin security scanning setting was changed for the organization.

        - `type: optional "claude_ai_skill_plugins_scanning_enabled"`

          default: claude_ai_skill_plugins_scanning_enabled

        - `current_value: optional boolean or null`

          Setting value immediately after this change

        - `previous_value: optional boolean or null`

          Setting value immediately before this change

      - `ArtifactPublishingEnabled object`

        The Artifact publishing setting was changed for the organization.

        - `type: optional "artifact_publishing_enabled"`

          default: artifact_publishing_enabled

        - `current_value: optional boolean or null`

          Setting value immediately after this change

        - `previous_value: optional boolean or null`

          Setting value immediately before this change

      - `ArtifactExternalSharingEnabled object`

        The Artifact external sharing setting was changed for the organization.

        - `type: optional "artifact_external_sharing_enabled"`

          default: artifact_external_sharing_enabled

        - `current_value: optional boolean or null`

          Setting value immediately after this change

        - `previous_value: optional boolean or null`

          Setting value immediately before this change

      - `ArtifactPresenceEnabled object`

        The Artifact presence setting was changed for the organization.

        - `type: optional "artifact_presence_enabled"`

          default: artifact_presence_enabled

        - `current_value: optional boolean or null`

          Setting value immediately after this change

        - `previous_value: optional boolean or null`

          Setting value immediately before this change

      - `ClaudeAISkillSharingEnabled object`

        The Claude.ai skill sharing setting was changed for the organization.

        - `type: optional "claude_ai_skill_sharing_enabled"`

          default: claude_ai_skill_sharing_enabled

        - `current_value: optional boolean or null`

          Setting value immediately after this change

        - `previous_value: optional boolean or null`

          Setting value immediately before this change

      - `ClaudeAISkillSharingOrgEnabled object`

        The Claude.ai organization-wide skill sharing setting was changed for the organization.

        - `type: optional "claude_ai_skill_sharing_org_enabled"`

          default: claude_ai_skill_sharing_org_enabled

        - `current_value: optional boolean or null`

          Setting value immediately after this change

        - `previous_value: optional boolean or null`

          Setting value immediately before this change

      - `ClaudeAISkillSharingGroupEnabled object`

        The Claude.ai group-based skill sharing setting was changed for the organization.

        - `type: optional "claude_ai_skill_sharing_group_enabled"`

          default: claude_ai_skill_sharing_group_enabled

        - `current_value: optional boolean or null`

          Setting value immediately after this change

        - `previous_value: optional boolean or null`

          Setting value immediately before this change

      - `ClaudeAISkillPublishPolicy object`

        The Claude.ai skill publish policy was changed for the organization.

        - `type: optional "claude_ai_skill_publish_policy"`

          default: claude_ai_skill_publish_policy

        - `current_value: optional "off" or "open" or "review" or "unspecified" or null`

          Setting value immediately after this change

          - `"off"`

          - `"open"`

          - `"review"`

          - `"unspecified"`

        - `previous_value: optional "off" or "open" or "review" or "unspecified" or null`

          Setting value immediately before this change

          - `"off"`

          - `"open"`

          - `"review"`

          - `"unspecified"`

      - `ClaudeCodeRemoteControlEnabled object`

        The Claude Code remote control setting was changed for the organization.

        - `type: optional "claude_code_remote_control_enabled"`

          default: claude_code_remote_control_enabled

        - `current_value: optional boolean or null`

          Setting value immediately after this change

        - `previous_value: optional boolean or null`

          Setting value immediately before this change

      - `ClaudeCodeRemoteControlDefaultEnabled object`

        The Claude Code remote control auto-enable default was changed for the organization.

        - `type: optional "claude_code_remote_control_default_enabled"`

          default: claude_code_remote_control_default_enabled

        - `current_value: optional boolean or null`

          Setting value immediately after this change

        - `previous_value: optional boolean or null`

          Setting value immediately before this change

      - `ClaudeCodeRoutinesEnabled object`

        The Claude Code routines setting was changed for the organization.

        - `type: optional "claude_code_routines_enabled"`

          default: claude_code_routines_enabled

        - `current_value: optional boolean or null`

          Setting value immediately after this change

        - `previous_value: optional boolean or null`

          Setting value immediately before this change

      - `ClaudeCodeWorkflowsEnabled object`

        The Claude Code Workflows setting was changed for the organization.

        - `type: optional "claude_code_workflows_enabled"`

          default: claude_code_workflows_enabled

        - `current_value: optional boolean or null`

          Setting value immediately after this change

        - `previous_value: optional boolean or null`

          Setting value immediately before this change

      - `FrontierServicesDataUseEnabled object`

        The frontier services data use setting was changed for the organization.

        - `type: optional "frontier_services_data_use_enabled"`

          default: frontier_services_data_use_enabled

        - `current_value: optional boolean or null`

          Setting value immediately after this change

        - `previous_value: optional boolean or null`

          Setting value immediately before this change

      - `LtiCourseProjectsEnabled object`

        The LTI course projects setting was changed for the organization.

        - `type: optional "lti_course_projects_enabled"`

          default: lti_course_projects_enabled

        - `current_value: optional boolean or null`

          Setting value immediately after this change

        - `previous_value: optional boolean or null`

          Setting value immediately before this change

      - `ClaudeAISkillCreationEnabled object`

        The Claude.ai skill creation setting was changed for the organization.

        - `type: optional "claude_ai_skill_creation_enabled"`

          default: claude_ai_skill_creation_enabled

        - `current_value: optional boolean or null`

          Setting value immediately after this change

        - `previous_value: optional boolean or null`

          Setting value immediately before this change

      - `ClaudeCodeGitHubAnalyticsEnabled object`

        The Claude Code GitHub analytics setting was changed for the organization.

        - `type: optional "claude_code_github_analytics_enabled"`

          default: claude_code_github_analytics_enabled

        - `current_value: optional boolean or null`

          Setting value immediately after this change

        - `previous_value: optional boolean or null`

          Setting value immediately before this change

      - `ClaudeCodeHideManagedEnvironments object`

        The Claude Code "hide managed environments" setting was changed for the organization.

        - `type: optional "claude_code_hide_managed_environments"`

          default: claude_code_hide_managed_environments

        - `current_value: optional boolean or null`

          Setting value immediately after this change

        - `previous_value: optional boolean or null`

          Setting value immediately before this change

      - `ClaudeCodeAllowSessionPoolMoves object`

        The Claude Code "allow session pool moves" setting was changed for the organization.

        - `type: optional "claude_code_allow_session_pool_moves"`

          default: claude_code_allow_session_pool_moves

        - `current_value: optional boolean or null`

          Setting value immediately after this change

        - `previous_value: optional boolean or null`

          Setting value immediately before this change

      - `ClaudeCodeDisableAnthropicCompute object`

        The Claude Code "disable Anthropic compute" setting was changed for the organization.

        - `type: optional "claude_code_disable_anthropic_compute"`

          default: claude_code_disable_anthropic_compute

        - `current_value: optional boolean or null`

          Setting value immediately after this change

        - `previous_value: optional boolean or null`

          Setting value immediately before this change

      - `ClaudeCodeMetricsLoggingEnabled object`

        The Claude Code metrics logging setting was changed for the organization.

        - `type: optional "claude_code_metrics_logging_enabled"`

          default: claude_code_metrics_logging_enabled

        - `current_value: optional boolean or null`

          Setting value immediately after this change

        - `previous_value: optional boolean or null`

          Setting value immediately before this change

      - `ClaudeCodeFastModeEnabled object`

        The Claude Code fast mode setting was changed for the organization.

        - `type: optional "claude_code_fast_mode_enabled"`

          default: claude_code_fast_mode_enabled

        - `current_value: optional boolean or null`

          Setting value immediately after this change

        - `previous_value: optional boolean or null`

          Setting value immediately before this change

      - `ClaudeCodeTrustedDevicesRequired object`

        The Claude Code trusted devices setting was changed for the organization.

        - `type: optional "claude_code_trusted_devices_required"`

          default: claude_code_trusted_devices_required

        - `current_value: optional boolean or null`

          Setting value immediately after this change

        - `previous_value: optional boolean or null`

          Setting value immediately before this change

      - `CoworkTrustedDevicesRequired object`

        The Cowork trusted devices enforcement setting was changed for the organization.

        - `type: optional "cowork_trusted_devices_required"`

          default: cowork_trusted_devices_required

        - `current_value: optional boolean or null`

          Setting value immediately after this change

        - `previous_value: optional boolean or null`

          Setting value immediately before this change

      - `InlineVisualizationsEnabled object`

        The inline visualizations setting was changed for the organization.

        - `type: optional "inline_visualizations_enabled"`

          default: inline_visualizations_enabled

        - `current_value: optional boolean or null`

          Setting value immediately after this change

        - `previous_value: optional boolean or null`

          Setting value immediately before this change

      - `OrganizationBannerSettings object`

        The organization banner setting was changed.

        - `type: optional "organization_banner_settings"`

          default: organization_banner_settings

        - `current_value: optional map[unknown] or null`

          Setting value immediately after this change

        - `previous_value: optional map[unknown] or null`

          Setting value immediately before this change

      - `ClaudeInSlackSettings object`

        The Claude in Slack setting was changed for the organization.

        - `type: optional "claude_in_slack_settings"`

          default: claude_in_slack_settings

        - `current_value: optional map[unknown] or null`

          Setting value immediately after this change

        - `previous_value: optional map[unknown] or null`

          Setting value immediately before this change

      - `ClaudeCodeDefaultWorkerEnvironmentID object`

        The Claude Code default worker environment setting was changed for the organization.

        - `type: optional "claude_code_default_worker_environment_id"`

          default: claude_code_default_worker_environment_id

        - `current_value: optional string or null`

          Setting value immediately after this change

        - `previous_value: optional string or null`

          Setting value immediately before this change

      - `ClaudeCodeDefaultWorkerPoolID object`

        The Claude Code default worker pool setting was changed for the organization.

        - `type: optional "claude_code_default_worker_pool_id"`

          default: claude_code_default_worker_pool_id

        - `current_value: optional string or null`

          Setting value immediately after this change

        - `previous_value: optional string or null`

          Setting value immediately before this change

      - `ManagedAgentsEnabled object`

        The managed agents setting was changed for the organization.

        - `type: optional "managed_agents_enabled"`

          default: managed_agents_enabled

        - `current_value: optional boolean or null`

          Setting value immediately after this change

        - `previous_value: optional boolean or null`

          Setting value immediately before this change

      - `ClaudeScienceFeaturedConnectorsDefaultChanged object`

        The organization-wide default for featured connectors in the standalone Claude Science desktop app was changed.

        - `type: optional "claude_science_featured_connectors_default_changed"`

          default: claude_science_featured_connectors_default_changed

        - `current_value: optional boolean or null`

          Setting value immediately after this change: whether featured connectors not set individually are on for members. Null means no organization-wide default is set (this change removed it), so the plan default applies.

        - `previous_value: optional boolean or null`

          Setting value immediately before this change: whether featured connectors not set individually were on for members. Null means no organization-wide default was set, so the plan default applied.

      - `ClaudeScienceFeaturedConnectorsEnabledListChanged object`

        The list of featured connectors individually turned on for members in the standalone Claude Science desktop app was changed for the organization.

        - `type: optional "claude_science_featured_connectors_enabled_list_changed"`

          default: claude_science_featured_connectors_enabled_list_changed

        - `current_value: optional array of string or null`

          Setting value immediately after this change: the IDs of the featured connectors individually turned on. Null or an empty list means none.

        - `previous_value: optional array of string or null`

          Setting value immediately before this change: the IDs of the featured connectors individually turned on. Null or an empty list means none.

      - `ClaudeScienceFeaturedConnectorsDisabledListChanged object`

        The list of featured connectors individually turned off for members in the standalone Claude Science desktop app was changed for the organization.

        - `type: optional "claude_science_featured_connectors_disabled_list_changed"`

          default: claude_science_featured_connectors_disabled_list_changed

        - `current_value: optional array of string or null`

          Setting value immediately after this change: the IDs of the featured connectors individually turned off. Null or an empty list means none.

        - `previous_value: optional array of string or null`

          Setting value immediately before this change: the IDs of the featured connectors individually turned off. Null or an empty list means none.
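
        The three featured connector settings combine: a connector set individually follows its list, any other connector follows the organization-wide default, and the plan default applies when that default is null. A minimal sketch follows. `ConnectorSettings`, `isConnectorOn`, and `planDefault` are hypothetical names.

        ```typescript
        // Hypothetical snapshot of the three settings' current values.
        interface ConnectorSettings {
          orgDefault: boolean | null;
          enabledIds: string[] | null;
          disabledIds: string[] | null;
        }

        // Hypothetical helper. `planDefault` is supplied by the caller.
        function isConnectorOn(
          id: string,
          settings: ConnectorSettings,
          planDefault: boolean,
        ): boolean {
          // Set individually: follow the list the ID is on.
          if ((settings.disabledIds ?? []).includes(id)) {
            return false;
          }
          if ((settings.enabledIds ?? []).includes(id)) {
            return true;
          }
          // Not set individually: organization default, else plan default.
          return settings.orgDefault ?? planDefault;
        }
        ```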

      - `ClaudeScienceFeaturedSkillsDefaultChanged object`

        The organization-wide default for featured skills in the standalone Claude Science desktop app was changed.

        - `type: optional "claude_science_featured_skills_default_changed"`

          default: claude_science_featured_skills_default_changed

        - `current_value: optional boolean or null`

          Setting value immediately after this change: whether featured skills not set individually are on for members. Null means no organization-wide default is set (this change removed it), so the plan default applies.

        - `previous_value: optional boolean or null`

          Setting value immediately before this change: whether featured skills not set individually were on for members. Null means no organization-wide default was set, so the plan default applied.

      - `ClaudeScienceFeaturedSkillsEnabledListChanged object`

        The list of featured skills individually turned on for members in the standalone Claude Science desktop app was changed for the organization.

        - `type: optional "claude_science_featured_skills_enabled_list_changed"`

          default: claude_science_featured_skills_enabled_list_changed

        - `current_value: optional array of string or null`

          Setting value immediately after this change: the IDs of the featured skills individually turned on. Null or an empty list means none.

        - `previous_value: optional array of string or null`

          Setting value immediately before this change: the IDs of the featured skills individually turned on. Null or an empty list means none.

      - `ClaudeScienceFeaturedSkillsDisabledListChanged object`

        The list of featured skills individually turned off for members in the standalone Claude Science desktop app was changed for the organization.

        - `type: optional "claude_science_featured_skills_disabled_list_changed"`

          default: claude_science_featured_skills_disabled_list_changed

        - `current_value: optional array of string or null`

          Setting value immediately after this change: the IDs of the featured skills individually turned off. Null or an empty list means none.

        - `previous_value: optional array of string or null`

          Setting value immediately before this change: the IDs of the featured skills individually turned off. Null or an empty list means none.
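
        The default, enabled-list, and disabled-list entries together describe whether a given featured skill is on. The sketch below combines the latest `current_value` of each. The names `FeaturedSkillSettings`, `isSkillOn`, and `planDefault` are hypothetical.

        ```typescript
        // Hypothetical container for the latest current_value of each featured-skills entry.
        interface FeaturedSkillSettings {
          orgDefault: boolean | null; // claude_science_featured_skills_default_changed
          enabledIds: string[] | null; // claude_science_featured_skills_enabled_list_changed
          disabledIds: string[] | null; // claude_science_featured_skills_disabled_list_changed
        }

        // planDefault is supplied by the caller; these entries do not report it.
        function isSkillOn(id: string, s: FeaturedSkillSettings, planDefault: boolean): boolean {
          // Set individually: follow the list the ID is on.
          if ((s.disabledIds ?? []).indexOf(id) !== -1) return false;
          if ((s.enabledIds ?? []).indexOf(id) !== -1) return true;
          // Not set individually: use the organization default, else the plan default.
          return s.orgDefault ?? planDefault;
        }

        // Made-up skill IDs.
        const skills: FeaturedSkillSettings = { orgDefault: null, enabledIds: ["skill-a"], disabledIds: null };
        const skillAOn = isSkillOn("skill-a", skills, false); // true
        const skillBOn = isSkillOn("skill-b", skills, false); // false
        ```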

      - `FilesAPIEnabled object`

        The Files API was turned on or off for the organization.

        - `type: optional "files_api_enabled"`

          default: files_api_enabled

        - `current_value: optional boolean or null`

          Setting value immediately after this change.

        - `previous_value: optional boolean or null`

          Setting value immediately before this change.

      - `SkillsAPIEnabled object`

        The Skills API was turned on or off for the organization.

        - `type: optional "skills_api_enabled"`

          default: skills_api_enabled

        - `current_value: optional boolean or null`

          Setting value immediately after this change.

        - `previous_value: optional boolean or null`

          Setting value immediately before this change.

      - `PasswordManagerIntegrationEnabled object`

        The password manager integration setting was changed for the organization.

        - `type: optional "password_manager_integration_enabled"`

          default: password_manager_integration_enabled

        - `current_value: optional boolean or null`

          Setting value immediately after this change.

        - `previous_value: optional boolean or null`

          Setting value immediately before this change.

      - `APIKeyCreationEnabled object`

        The setting that allows members to create new API keys was changed for the organization.

        - `type: optional "api_key_creation_enabled"`

          default: api_key_creation_enabled

        - `current_value: optional boolean or null`

          Setting value immediately after this change.

        - `previous_value: optional boolean or null`

          Setting value immediately before this change.

      - `KeylessSignInEnabled object`

        The setting that allows members to use the API without an API key, by signing in to an app, was changed for the organization.

        - `type: optional "keyless_sign_in_enabled"`

          default: keyless_sign_in_enabled

        - `current_value: optional boolean or null`

          Setting value immediately after this change.

        - `previous_value: optional boolean or null`

          Setting value immediately before this change. Null means the setting had not been set for the organization, so it was on.

      - `ClaudeAcademyInferenceEnabled object`

        The setting that lets members use Claude in Claude Academy was changed for the organization.

        - `type: optional "claude_academy_inference_enabled"`

          default: claude_academy_inference_enabled

        - `current_value: optional boolean or null`

          Setting value immediately after this change.

        - `previous_value: optional boolean or null`

          Setting value immediately before this change.

      - `ClaudeScienceLocalWorkImportEnabled object`

        The Claude Science local work import setting was changed for the organization. It lets members access projects, sessions, and artifacts previously saved on their computer under other sign-ins and add them to their account in the organization.

        - `type: optional "claude_science_local_work_import_enabled"`

          default: claude_science_local_work_import_enabled

        - `current_value: optional boolean or null`

          Setting value immediately after this change.

        - `previous_value: optional boolean or null`

          Setting value immediately before this change.

      - `ClaudeAIProjectSharingEnabled object`

        The Claude.ai project sharing setting (whether members can share projects with new recipients: people, groups, or the whole organization) was changed for the organization.

        - `type: optional "claude_ai_project_sharing_enabled"`

          default: claude_ai_project_sharing_enabled

        - `current_value: optional boolean or null`

          Setting value immediately after this change.

        - `previous_value: optional boolean or null`

          Setting value immediately before this change.

      - `EmailUpdatesFromAnthropicEnabled object`

        The "Email updates from Anthropic" setting was changed for the organization.

        - `type: optional "email_updates_from_anthropic_enabled"`

          default: email_updates_from_anthropic_enabled

        - `current_value: optional boolean or null`

          Setting value immediately after this change.

        - `previous_value: optional boolean or null`

          Setting value immediately before this change. Null means the setting had not been set for the organization, so the default (on) applied.

      - `ClaudeSecurityOverlappingProjectsEnabled object`

        The Claude Security "Overlapping projects" setting (whether more than one project may cover the same code) was changed for the organization.

        - `type: optional "claude_security_overlapping_projects_enabled"`

          default: claude_security_overlapping_projects_enabled

        - `current_value: optional boolean or null`

          Setting value immediately after this change. Null means the setting is not set for the organization, so the default (off) applies.

        - `previous_value: optional boolean or null`

          Setting value immediately before this change. Null means the setting had not been set for the organization, so the default (off) applied.
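
        A null `previous_value` means on for some settings and off for others, so it should not be coerced to false. One way to handle this is a lookup of the defaults this reference states outright, sketched below. The helper `effectivePrevious` and the table name are hypothetical.

        ```typescript
        // type is optional on each entry.
        interface BooleanChange {
          type?: string;
          previous_value?: boolean | null;
        }

        // What a null previous_value stands for, for settings with a stated fixed default.
        const NULL_DEFAULTS: { [type: string]: boolean | undefined } = {
          keyless_sign_in_enabled: true,
          email_updates_from_anthropic_enabled: true,
          claude_ai_chat_org_sharing_enabled: true,
          claude_security_overlapping_projects_enabled: false,
          artifact_parent_organization_invites_enabled: false,
        };

        // Hypothetical helper: undefined means the entry alone does not determine the value,
        // for example when a plan default applied.
        function effectivePrevious(change: BooleanChange): boolean | undefined {
          return change.previous_value ?? (change.type ? NULL_DEFAULTS[change.type] : undefined);
        }

        const keylessWasOn = effectivePrevious({ type: "keyless_sign_in_enabled", previous_value: null }); // true
        const slidesWasOn = effectivePrevious({ type: "artifact_type_slides_enabled", previous_value: null }); // undefined
        ```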

      - `ArtifactTypeSlidesEnabled object`

        The setting that lets members create Slides, one of Anthropic's built-in Artifact types, was changed for the organization.

        - `type: optional "artifact_type_slides_enabled"`

          default: artifact_type_slides_enabled

        - `current_value: optional boolean or null`

          Setting value immediately after this change.

        - `previous_value: optional boolean or null`

          Setting value immediately before this change. Null means the setting had not been set for the organization, so the plan default applied.

      - `ArtifactTypeDesignEnabled object`

        The setting that lets members create artifacts of the Design type, one of Anthropic's built-in Artifact types, was changed for the organization. It is separate from the Claude Design setting.

        - `type: optional "artifact_type_design_enabled"`

          default: artifact_type_design_enabled

        - `current_value: optional boolean or null`

          Setting value immediately after this change.

        - `previous_value: optional boolean or null`

          Setting value immediately before this change. Null means the setting had not been set for the organization, so the plan default applied.

      - `ArtifactTypeDesignSystemsEnabled object`

        The setting that lets members create Design systems, one of Anthropic's built-in Artifact types, was changed for the organization.

        - `type: optional "artifact_type_design_systems_enabled"`

          default: artifact_type_design_systems_enabled

        - `current_value: optional boolean or null`

          Setting value immediately after this change.

        - `previous_value: optional boolean or null`

          Setting value immediately before this change. Null means the setting had not been set for the organization, so the plan default applied.

      - `ArtifactTypeDocsEnabled object`

        The setting that lets members create Claude Docs, one of Anthropic's built-in Artifact types, was changed for the organization.

        - `type: optional "artifact_type_docs_enabled"`

          default: artifact_type_docs_enabled

        - `current_value: optional boolean or null`

          Setting value immediately after this change.

        - `previous_value: optional boolean or null`

          Setting value immediately before this change. Null means the setting had not been set for the organization, so the plan default applied.

      - `ClaudeSecurityCreateProjectsEnabled object`

        The Claude Security "Create projects" setting (whether members may create Claude Security projects) was changed for the organization.

        - `type: optional "claude_security_create_projects_enabled"`

          default: claude_security_create_projects_enabled

        - `current_value: optional boolean or null`

          Setting value immediately after this change. Null means the setting is not set, so its default applies.

        - `previous_value: optional boolean or null`

          Setting value immediately before this change. Null means the setting was not set, so its default applied.

      - `ClaudeSecurityViewAllProjectsEnabled object`

        The Claude Security "View all projects" setting (whether members may open every project in their workspace, including archived projects and projects not shared with them) was changed for the organization.

        - `type: optional "claude_security_view_all_projects_enabled"`

          default: claude_security_view_all_projects_enabled

        - `current_value: optional boolean or null`

          Setting value immediately after this change. Null means the setting is not set, so its default applies.

        - `previous_value: optional boolean or null`

          Setting value immediately before this change. Null means the setting was not set, so its default applied.

      - `ClaudeSecurityTriageAllProjectsEnabled object`

        The Claude Security "Triage all projects" setting (whether members who have "View all projects" may also triage findings in every project in their workspace, except archived projects) was changed for the organization.

        - `type: optional "claude_security_triage_all_projects_enabled"`

          default: claude_security_triage_all_projects_enabled

        - `current_value: optional boolean or null`

          Setting value immediately after this change. Null means the setting is not set, so its default applies.

        - `previous_value: optional boolean or null`

          Setting value immediately before this change. Null means the setting was not set, so its default applied.

      - `ArtifactTypeMotionEnabled object`

        The setting that lets members create artifacts of the Motion type, one of Anthropic's built-in Artifact types, was changed for the organization.

        - `type: optional "artifact_type_motion_enabled"`

          default: artifact_type_motion_enabled

        - `current_value: optional boolean or null`

          Setting value immediately after this change.

        - `previous_value: optional boolean or null`

          Setting value immediately before this change. Null means the setting had not been set for the organization, so the plan default applied.

      - `ClaudeAIChatOrgSharingEnabled object`

        The Claude.ai setting that lets members share a chat with everyone in the organization was changed for the organization.

        - `type: optional "claude_ai_chat_org_sharing_enabled"`

          default: claude_ai_chat_org_sharing_enabled

        - `current_value: optional boolean or null`

          Setting value immediately after this change.

        - `previous_value: optional boolean or null`

          Setting value immediately before this change. Null means the setting had not been set for the organization, so the default (on) applied.

      - `ArtifactTypeDashboardsEnabled object`

        The setting that lets members create Dashboards, one of Anthropic's built-in Artifact types, was changed for the organization.

        - `type: optional "artifact_type_dashboards_enabled"`

          default: artifact_type_dashboards_enabled

        - `current_value: optional boolean or null`

          Setting value immediately after this change.

        - `previous_value: optional boolean or null`

          Setting value immediately before this change. Null means the setting had not been set for the organization, so the plan default applied.

      - `BuiltInBrowserDataImportEnabled object`

        The setting that lets members import cookies and site data from other browsers into the Claude desktop app's built-in browser was changed for the organization.

        - `type: optional "built_in_browser_data_import_enabled"`

          default: built_in_browser_data_import_enabled

        - `current_value: optional boolean or null`

          Setting value immediately after this change.

        - `previous_value: optional boolean or null`

          Setting value immediately before this change. Null means the setting was not set, so its default applied.

      - `ArtifactParentOrganizationInvitesEnabled object`

        The setting that allows email invitations to an artifact for people in other organizations under the same parent organization was changed for the organization.

        - `type: optional "artifact_parent_organization_invites_enabled"`

          default: artifact_parent_organization_invites_enabled

        - `current_value: optional boolean or null`

          Setting value immediately after this change.

        - `previous_value: optional boolean or null`

          Setting value immediately before this change. Null means the setting had not been set for the organization, so it was off.

      - `ClaudeScienceAutoModeEnabled object`

        The setting that lets members use auto mode in the standalone Claude Science desktop app was changed for the organization. In auto mode, Claude approves its own actions instead of asking the member to approve each one.

        - `type: optional "claude_science_auto_mode_enabled"`

          default: claude_science_auto_mode_enabled

        - `current_value: optional boolean or null`

          Setting value immediately after this change.

        - `previous_value: optional boolean or null`

          Setting value immediately before this change.

      - `ConnectorRequestsOptedIn object`

        The organization's opt-in to connector requests, which lets members ask the organization's owners to add a connector, was changed. The "Let members request connectors" switch sets the opt-in the first time it is turned on. After that, turning the switch off or back on is recorded as a `disabled_admin_request_types` change: `enable_connector` joins the list when the switch is turned off and leaves it when the switch is turned back on.

        - `type: optional "connector_requests_opted_in"`

          default: connector_requests_opted_in

        - `current_value: optional boolean or null`

          Setting value immediately after this change.

        - `previous_value: optional boolean or null`

          Setting value immediately before this change. Null means the organization had never opted in or out.
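
        Because the switch is spread across two entry types, reconstructing its state takes both values. A minimal sketch, where the `disabled_admin_request_types` value is an array of strings or null. The helper `isConnectorRequestSwitchOn` is hypothetical.

        ```typescript
        // Hypothetical helper for the "Let members request connectors" switch.
        // optedIn: latest connector_requests_opted_in value.
        // disabledTypes: latest disabled_admin_request_types value (string[] or null).
        function isConnectorRequestSwitchOn(optedIn: boolean | null, disabledTypes: string[] | null): boolean {
          // The switch sets this value the first time it is turned on; null means never opted in or out.
          if (optedIn !== true) return false;
          // After the first opt-in, "off" shows up as enable_connector on the disabled list.
          return (disabledTypes ?? []).indexOf("enable_connector") === -1;
        }

        const afterFirstOn = isConnectorRequestSwitchOn(true, []); // true
        const afterTurnedOff = isConnectorRequestSwitchOn(true, ["enable_connector"]); // false
        ```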

      - `ProductFeedbackEnabled object`

        The setting that lets members share product feedback with Anthropic was changed for the organization.

        - `type: optional "product_feedback_enabled"`

          default: product_feedback_enabled

        - `current_value: optional boolean or null`

          Setting value immediately after this change.

        - `previous_value: optional boolean or null`

          Setting value immediately before this change. Null means the setting had not been set for the organization.

      - `ClaudeSecurityManageAllProjectsEnabled object`

        The Claude Security "Manage all projects" setting (whether members who have "Triage all projects" may also manage every project in their workspace, including archived projects and projects not shared with them, and change any project's owner) was changed for the organization.

        - `type: optional "claude_security_manage_all_projects_enabled"`

          default: claude_security_manage_all_projects_enabled

        - `current_value: optional boolean or null`

          Setting value immediately after this change. Null means the setting is not set, so its default applies.

        - `previous_value: optional boolean or null`

          Setting value immediately before this change. Null means the setting was not set, so its default applied.
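
        The "View", "Triage", and "Manage all projects" settings build on one another. The sketch below shows one reading of that chain. The names `AllProjectsSettings` and `allProjectsAccess` are hypothetical; it assumes null values were already resolved to their defaults and that having "Triage all projects" requires "View all projects" as well.

        ```typescript
        // Assumption: null values have already been replaced with each setting's default.
        interface AllProjectsSettings {
          viewAll: boolean; // claude_security_view_all_projects_enabled
          triageAll: boolean; // claude_security_triage_all_projects_enabled
          manageAll: boolean; // claude_security_manage_all_projects_enabled
        }

        // Hypothetical helper: access granted by these three settings alone, for one project.
        function allProjectsAccess(s: AllProjectsSettings, archived: boolean) {
          // Assumption: triage counts only together with view.
          const hasTriage = s.viewAll && s.triageAll;
          return {
            view: s.viewAll, // includes archived projects
            triage: hasTriage && !archived, // excludes archived projects
            manage: hasTriage && s.manageAll, // includes archived projects
          };
        }

        const archivedAccess = allProjectsAccess({ viewAll: true, triageAll: true, manageAll: true }, true);
        // archivedAccess is { view: true, triage: false, manage: true }
        ```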

      - `ArtifactOrganizationWideSharingEnabled object`

        The artifact organization-wide sharing setting was changed for the organization.

        - `type: optional "artifact_organization_wide_sharing_enabled"`

          default: artifact_organization_wide_sharing_enabled

        - `current_value: optional boolean or null`

          Setting value immediately after this change.

        - `previous_value: optional boolean or null`

          Setting value immediately before this change. Null means the setting had not been set for the organization, so the plan default applied.

      - `ArtifactOutsideOrganizationInvitesEnabled object`

        The setting that allows email invitations to an artifact for people outside the organization was changed for the organization.

        - `type: optional "artifact_outside_organization_invites_enabled"`

          default: artifact_outside_organization_invites_enabled

        - `current_value: optional boolean or null`

          Setting value immediately after this change.

        - `previous_value: optional boolean or null`

          Setting value immediately before this change. Null means the setting had not been set for the organization, so the plan default applied.

      - `ClaudeDuetProactiveUsageCreditsEnabled object`

        The setting that lets Claude Duet's scheduled morning briefs and check-ins use usage credits when a member is at a usage limit was changed.

        - `type: optional "claude_duet_proactive_usage_credits_enabled"`

          default: claude_duet_proactive_usage_credits_enabled

        - `current_value: optional boolean or null`

          Setting value immediately after this change.

        - `previous_value: optional boolean or null`

          Setting value immediately before this change. Null means the setting had not been set for the organization, so the organization's default applied.

      - `ArtifactPublicBrowsingEnabled object`

        The setting that lets members browse public artifacts and their creators in Explore was changed for the organization.

        - `type: optional "artifact_public_browsing_enabled"`

          default: artifact_public_browsing_enabled

        - `current_value: optional boolean or null`

          Setting value immediately after this change.

        - `previous_value: optional boolean or null`

          Setting value immediately before this change. Null means the setting had not been set for the organization, so the plan default applied.

      - `ArtifactSharedBrowsingEnabled object`

        The setting that lets members browse a list of the artifacts shared across the organization was changed for the organization.

        - `type: optional "artifact_shared_browsing_enabled"`

          default: artifact_shared_browsing_enabled

        - `current_value: optional boolean or null`

          Setting value immediately after this change.

        - `previous_value: optional boolean or null`

          Setting value immediately before this change. Null means the setting had not been set for the organization, so the plan default applied.

      - `ArtifactListedByDefaultEnabled object`

        The setting that controls whether artifacts shared across the organization are listed by default was changed for the organization.

        - `type: optional "artifact_listed_by_default_enabled"`

          default: artifact_listed_by_default_enabled

        - `current_value: optional boolean or null`

          Setting value immediately after this change.

        - `previous_value: optional boolean or null`

          Setting value immediately before this change. Null means the setting had not been set for the organization, so the plan default applied.

      - `ArtifactBadgesEnabled object`

        The Achievements setting, which lets members see achievements and rankings for the artifacts shared across the organization, was changed for the organization.

        - `type: optional "artifact_badges_enabled"`

          default: artifact_badges_enabled

        - `current_value: optional boolean or null`

          Setting value immediately after this change.

        - `previous_value: optional boolean or null`

          Setting value immediately before this change. Null means the setting had not been set for the organization, so the plan default applied.

      - `ArtifactListedByDefaultSince object`

        The time from which artifacts shared across the organization are listed by default was changed for the organization.

        - `type: optional "artifact_listed_by_default_since"`

          default: artifact_listed_by_default_since

        - `current_value: optional string or null`

          The cutoff time in effect immediately after this change. Artifacts created before it are not listed by default; a value of `1970-01-01T00:00:00Z` covers all artifacts.

          format: date-time

        - `previous_value: optional string or null`

          The cutoff time in effect immediately before this change. Null means none had been set.

          format: date-time
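
        The value acts as a cutoff on an artifact's creation time. A minimal sketch of that comparison follows. The helper `passesListingCutoff` and the timestamps are hypothetical.

        ```typescript
        // Hypothetical helper: both arguments are date-time strings.
        function passesListingCutoff(createdAt: string, since: string): boolean {
          // Compare instants, not strings, so differing UTC offsets are handled.
          // Artifacts created before the cutoff are not listed by default.
          return !(Date.parse(createdAt) < Date.parse(since));
        }

        const olderArtifact = passesListingCutoff("2025-01-01T00:00:00Z", "2025-06-01T00:00:00Z"); // false
        const epochCutoff = passesListingCutoff("2025-01-01T00:00:00Z", "1970-01-01T00:00:00Z"); // true
        ```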

      - `ArtifactPersonalizedRecommendationsEnabled object`

        The setting that gives each member personalized recommendations of artifacts shared across the organization was changed for the organization.

        - `type: optional "artifact_personalized_recommendations_enabled"`

          default: artifact_personalized_recommendations_enabled

        - `current_value: optional boolean or null`

          Setting value immediately after this change.

        - `previous_value: optional boolean or null`

          Setting value immediately before this change. Null means the setting had not been set for the organization, so the plan default applied.

      - `ClaudeDesktopAutoUpdatesDisabled object`

        The Claude Desktop "Auto-updates" setting (whether the app downloads and installs new versions on its own) was changed for the organization.

        - `type: optional "claude_desktop_auto_updates_disabled"`

          default: claude_desktop_auto_updates_disabled

        - `current_value: optional boolean or null`

          Setting value immediately after this change: true means "Auto-updates" is off; false or null means it is on.

        - `previous_value: optional boolean or null`

          Setting value immediately before this change: true means "Auto-updates" was off; false or null means it was on.
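
        The stored value is the inverse of the switch label: true means the switch is off. A small sketch that reports the change in terms of the switch. The helper names are hypothetical.

        ```typescript
        // Value fields on an inverted entry such as claude_desktop_auto_updates_disabled.
        interface InvertedChange {
          current_value?: boolean | null;
          previous_value?: boolean | null;
        }

        // Only true means off. False and null mean on; an absent field is reported as unknown.
        function switchState(value: boolean | null | undefined): "on" | "off" | "unknown" {
          if (value === undefined) {
            return "unknown";
          }
          return value === true ? "off" : "on";
        }

        // Hypothetical helper: describes the change using the setting's label.
        function describeInverted(label: string, change: InvertedChange): string {
          return `${label}: ${switchState(change.previous_value)} -> ${switchState(change.current_value)}`;
        }

        const updatesLine = describeInverted("Auto-updates", { previous_value: null, current_value: true });
        // updatesLine is "Auto-updates: on -> off"
        ```

        The same reading fits `claude_desktop_local_mcp_servers_disabled` and `claude_desktop_workspace_folders_disabled`.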

      - `ClaudeDesktopLocalMcpServersDisabled object`

        The Claude Desktop "Allow local MCP servers" setting (whether members may add MCP servers that run on their computer) was changed for the organization.

        - `type: optional "claude_desktop_local_mcp_servers_disabled"`

          default: claude_desktop_local_mcp_servers_disabled

        - `current_value: optional boolean or null`

          Setting value immediately after this change: true means "Allow local MCP servers" is off; false or null means it is on.

        - `previous_value: optional boolean or null`

          Setting value immediately before this change: true means "Allow local MCP servers" was off; false or null means it was on.

      - `ClaudeDesktopExtensionsBlocked object`

        The Claude Desktop option "Block all desktop extensions" (which blocks every desktop extension, even those on the organization's desktop extension allowlist) was chosen or cleared for the organization.

        - `type: optional "claude_desktop_extensions_blocked"`

          default: claude_desktop_extensions_blocked

        - `current_value: optional boolean or null`

          Setting value immediately after this change: true means "Block all desktop extensions" is chosen; false or null means it is not.

        - `previous_value: optional boolean or null`

          Setting value immediately before this change: true means "Block all desktop extensions" was chosen; false or null means it was not.

      - `ClaudeDesktopExtensionDirectoryHidden object`

        The setting that hides the extension directory in members' Claude Desktop apps was changed for the organization, either by the "Block all desktop extensions" option, which also hides the directory, or by the "Show extension directory" switch.

        - `type: optional "claude_desktop_extension_directory_hidden"`

          default: claude_desktop_extension_directory_hidden

        - `current_value: optional boolean or null`

          Setting value immediately after this change: true means this setting hides the extension directory; false or null means it does not.

        - `previous_value: optional boolean or null`

          Setting value immediately before this change: true means this setting hid the extension directory; false or null means it did not.

      - `ClaudeDesktopWorkspaceFoldersDisabled object`

        The Claude Desktop "Allow workspace folders" setting (whether members may open folders on their computer in the app) was changed for the organization.

        - `type: optional "claude_desktop_workspace_folders_disabled"`

          default: claude_desktop_workspace_folders_disabled

        - `current_value: optional boolean or null`

          Setting value immediately after this change: true means "Allow workspace folders" is off; false or null means it is on.

        - `previous_value: optional boolean or null`

          Setting value immediately before this change: true means "Allow workspace folders" was off; false or null means it was on.

      - `ClaudeDesktopWorkspaceFoldersLimited object`

        The Claude Desktop choice between "Allow all folders" and "Allow only the folders on the list", under "Allow workspace folders", was changed for the organization.

        - `type: optional "claude_desktop_workspace_folders_limited"`

          default: claude_desktop_workspace_folders_limited

        - `current_value: optional boolean or null`

          Setting value immediately after this change: true means "Allow only the folders on the list" is chosen; false or null means "Allow all folders" is. Neither applies while "Allow workspace folders" is off.

        - `previous_value: optional boolean or null`

          Setting value immediately before this change: true means "Allow only the folders on the list" was chosen; false or null means "Allow all folders" was. Neither applied while "Allow workspace folders" was off.
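
        This choice matters only while workspace folders are allowed, so the effective mode depends on two entries. A minimal sketch that combines their latest values; the helper `workspaceFolderMode` and its return labels are hypothetical.

        ```typescript
        // Hypothetical labels for the three effective states.
        type FolderMode = "folders_off" | "listed_folders_only" | "all_folders";

        // disabled: latest claude_desktop_workspace_folders_disabled value.
        // limited: latest claude_desktop_workspace_folders_limited value.
        function workspaceFolderMode(disabled: boolean | null, limited: boolean | null): FolderMode {
          // Neither choice applies while "Allow workspace folders" is off.
          if (disabled === true) return "folders_off";
          // False or null means "Allow all folders".
          return limited === true ? "listed_folders_only" : "all_folders";
        }

        const folderMode = workspaceFolderMode(true, true); // "folders_off"
        ```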

      - `ClaudeDesktopAllowedFoldersChanged object`

        The Claude Desktop folder lists for "Allow only the folders on the list" were changed for the organization. The folder counts can stay the same, for example when one folder replaces another or a folder is made read-only.

        - `type: optional "claude_desktop_allowed_folders_changed"`

          default: claude_desktop_allowed_folders_changed

        - `current_value: optional object or null`

          The lists immediately after this change. Always set.

          - `mac_and_linux_all_folders: optional boolean or null`

            True means "All folders" is chosen for Mac and Linux, so that list limits nothing; false means the list applies. Always set.

          - `mac_and_linux_folder_count: optional number or null`

            Number of folders on the Mac and Linux list; 0 means "No folders" is chosen. Null or absent exactly when `mac_and_linux_all_folders` is true.

          - `windows_all_folders: optional boolean or null`

            True means "All folders" is chosen for Windows, so that list limits nothing; false means the list applies. Always set.

          - `windows_folder_count: optional number or null`

            Number of folders on the Windows list; 0 means "No folders" is chosen. Null or absent exactly when `windows_all_folders` is true.

        - `previous_value: optional object or null`

          The lists immediately before this change. Null if no lists were saved before, if the earlier lists could not be read, or if another save of the lists happened at the same time. In the last two cases, the entry may record no real change.

          - `mac_and_linux_all_folders: optional boolean or null`

            True means "All folders" was chosen for Mac and Linux, so that list limited nothing; false means the list applied. Always set.

          - `mac_and_linux_folder_count: optional number or null`

            Number of folders on the Mac and Linux list; 0 means "No folders" was chosen. Null or absent exactly when `mac_and_linux_all_folders` is true.

          - `windows_all_folders: optional boolean or null`

            True means "All folders" was chosen for Windows, so that list limited nothing; false means the list applied. Always set.

          - `windows_folder_count: optional number or null`

            Number of folders on the Windows list; 0 means "No folders" was chosen. Null or absent exactly when `windows_all_folders` is true.
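
        Each platform is described by a flag and a count, and a count of 0 is not the same as a missing count. The sketch below summarizes one value object under those rules. The helper names and output strings are hypothetical, and throwing on a missing count is a design choice rather than API behavior.

        ```typescript
        interface FolderLists {
          mac_and_linux_all_folders?: boolean | null;
          mac_and_linux_folder_count?: number | null;
          windows_all_folders?: boolean | null;
          windows_folder_count?: number | null;
        }

        // Hypothetical helper: summarizes one platform's flag and count.
        function describePlatform(all?: boolean | null, count?: number | null): string {
          if (all === true) return "All folders";
          // The count is null or absent only when "All folders" is chosen.
          if (count === null || count === undefined) throw new Error("missing folder count");
          return count === 0 ? "No folders" : `${count} on the list`;
        }

        function describeLists(lists: FolderLists): { macAndLinux: string; windows: string } {
          return {
            macAndLinux: describePlatform(lists.mac_and_linux_all_folders, lists.mac_and_linux_folder_count),
            windows: describePlatform(lists.windows_all_folders, lists.windows_folder_count),
          };
        }

        const folderSummary = describeLists({
          mac_and_linux_all_folders: true,
          windows_all_folders: false,
          windows_folder_count: 0,
        });
        // folderSummary is { macAndLinux: "All folders", windows: "No folders" }
        ```

        Check `previous_value` for null before passing it in, since null there has several possible causes.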

      - `ClaudeDesktopOrganizationRequired object`

        The "Require this organization in Claude Desktop" setting (whether members who also belong to another organization must switch to this one in Claude Desktop) was changed for the organization.

        - `type: optional "claude_desktop_organization_required"`

          default: claude_desktop_organization_required

        - `current_value: optional boolean or null`

          Setting value immediately after this change. Null means the setting is no longer set for the organization, so it is off.

        - `previous_value: optional boolean or null`

          Setting value immediately before this change. Null means the setting had not been set for the organization, so it was off.

      - `ClaudeComputerUseEnabled object`

        The "Computer use" setting (whether members whose role allows it may let Claude see the screen and use the mouse and keyboard of their own computer) was changed for the organization.

        - `type: optional "claude_computer_use_enabled"`

          default: claude_computer_use_enabled

        - `current_value: optional boolean or null`

          Setting value immediately after this change. Always set.

        - `previous_value: optional boolean or null`

          Setting value immediately before this change. Null means the setting had not been set for the organization, so the plan default applied.

      - `ClaudeComputerUseDeniedAppsChanged object`

        The organization's list of denied apps for computer use was changed. While this list is in use, Claude cannot ask to use the listed apps on members' computers. The entry gives only the number of app IDs (one app can have several), never the IDs themselves or what was added or removed, so the number can stay the same across a change.

        - `type: optional "claude_computer_use_denied_apps_changed"`

          default: claude_computer_use_denied_apps_changed

        - `current_value: optional number or null`

          Number of app IDs on the list immediately after this change. 0 means the list was cleared. Always set.

        - `previous_value: optional number or null`

          Number of app IDs on the list immediately before this change. 0 means the organization had no list. Null means the stored list could not be read.

      - `ClaudeComputerUseAllowedAppsChanged object`

        The organization's list of allowed apps for computer use was changed. While this list is in use, the listed apps are the only ones on members' computers that Claude can ask to use. The entry gives only the number of app IDs (one app can have several), never the IDs or what was added or removed, so the number can stay the same even though the list changed.

        - `type: optional "claude_computer_use_allowed_apps_changed"`

          default: claude_computer_use_allowed_apps_changed

        - `current_value: optional number or null`

          Number of app IDs on the list immediately after this change. 0 means the list allows no app. Always set.

        - `previous_value: optional number or null`

          Number of app IDs on the list immediately before this change. Null means no list had been saved, or the stored list could not be read.

      - `ClaudeComputerUseAppListMode object`

        The choice of which app list (allowed apps or denied apps) applies to computer use was changed for the organization. Changing the choice keeps both lists.

        - `type: optional "claude_computer_use_app_list_mode"`

          default: claude_computer_use_app_list_mode

        - `current_value: optional "allowed_apps" or "denied_apps" or "unspecified" or null`

          The saved choice immediately after this change. Always set.

          - `"allowed_apps"`

          - `"denied_apps"`

          - `"unspecified"`

        - `previous_value: optional "allowed_apps" or "denied_apps" or "unspecified" or null`

          The saved choice immediately before this change. Null means no choice had been saved, or it could not be read.

          - `"allowed_apps"`

          - `"denied_apps"`

          - `"unspecified"`

      - `ComputerAccessEnabled object`

        The "Computer access" setting (whether members whose role allows it may let Claude reach the files, apps, and browser on their own computer from scheduled tasks, Claude on the web, or Claude for iOS and Android) was changed for the organization.

        - `type: optional "computer_access_enabled"`

          default: computer_access_enabled

        - `current_value: optional boolean or null`

          Setting value immediately after this change. Null means the saved value was cleared, so the organization's default applies again.

        - `previous_value: optional boolean or null`

          Setting value immediately before this change. Null means the setting had no saved value, so the organization's default applied.

      - `AskYourOrgEnabled object`

        The "Ask your org" setting, which lets members search across the organization's connected sources, was changed for the organization.

        - `type: optional "ask_your_org_enabled"`

          default: ask_your_org_enabled

        - `current_value: optional boolean or null`

          Setting value immediately after this change.

        - `previous_value: optional boolean or null`

          Setting value immediately before this change. Null means the setting had not been set for the organization.

      - `ManagedMobileAppsEnabled object`

        The organization's "Mobile app restriction" setting was changed to allow or block Claude for Intune.

        - `type: optional "managed_mobile_apps_enabled"`

          default: managed_mobile_apps_enabled

        - `current_value: optional boolean or null`

          Setting value immediately after this change. False means the setting blocks Claude for Intune (option "Block all mobile apps"). True or null means it does not (options "No restriction" and "Block unmanaged apps").

        - `previous_value: optional boolean or null`

          Setting value immediately before this change. Null means the value had never been saved, which has the same effect as true.

      - `PublicMobileAppsEnabled object`

        The organization's "Mobile app restriction" setting was changed to allow or block Claude's mobile apps other than Claude for Intune, such as Claude for iOS and Claude for Android.

        - `type: optional "public_mobile_apps_enabled"`

          default: public_mobile_apps_enabled

        - `current_value: optional boolean or null`

          Setting value immediately after this change. False means the setting blocks Claude's mobile apps other than Claude for Intune, such as Claude for iOS and Claude for Android (options "Block unmanaged apps" and "Block all mobile apps"). True or null means it does not (option "No restriction").

        - `previous_value: optional boolean or null`

          Setting value immediately before this change. Null means the value had never been saved, which has the same effect as true.

      - `ClaudeForAppleWatchEnabled object`

        The setting that turns Claude for Apple Watch on or off for the organization was changed.

        - `type: optional "claude_for_apple_watch_enabled"`

          default: claude_for_apple_watch_enabled

        - `current_value: optional boolean or null`

          Setting value immediately after this change.

        - `previous_value: optional boolean or null`

          Setting value immediately before this change. Null means the setting had not been set for the organization, so the plan default applied.

      - `ArtifactTypeWhiteboardEnabled object`

        The setting that lets members create Whiteboards, one of Anthropic's built-in Artifact types, was changed for the organization.

        - `type: optional "artifact_type_whiteboard_enabled"`

          default: artifact_type_whiteboard_enabled

        - `current_value: optional boolean or null`

          Setting value immediately after this change.

        - `previous_value: optional boolean or null`

          Setting value immediately before this change. Null means the setting had not been set for the organization, so the plan default applied.

      - `ArtifactTypeSheetsEnabled object`

        The setting that lets members create Sheets, one of Anthropic's built-in Artifact types, was changed for the organization.

        - `type: optional "artifact_type_sheets_enabled"`

          default: artifact_type_sheets_enabled

        - `current_value: optional boolean or null`

          Setting value immediately after this change.

        - `previous_value: optional boolean or null`

          Setting value immediately before this change. Null means the setting had not been set for the organization, so the plan default applied.

      - `ClaudeDataLiveSharingEnabled object`

        The Claude Data live sharing setting, which lets a member show results from the member's own connection to an artifact's viewers, was changed for the organization.

        - `type: optional "claude_data_live_sharing_enabled"`

          default: claude_data_live_sharing_enabled

        - `current_value: optional boolean or null`

          Setting value immediately after this change.

        - `previous_value: optional boolean or null`

          Setting value immediately before this change. Null means the setting had not been set for the organization, so its default applied.

      - `ClaudeDataCertifiedQueriesEnabled object`

        The Claude Data certified queries setting, which lets members mark queries as trusted for Claude to reuse, was changed for the organization.

        - `type: optional "claude_data_certified_queries_enabled"`

          default: claude_data_certified_queries_enabled

        - `current_value: optional boolean or null`

          Setting value immediately after this change.

        - `previous_value: optional boolean or null`

          Setting value immediately before this change. Null means the setting had not been set for the organization, so its default applied.

      - `ClaudeDataCertifiedQueriesPluginID object`

        The plugin that holds the organization's Claude Data certified queries was chosen, changed or cleared.

        - `type: optional "claude_data_certified_queries_plugin_id"`

          default: claude_data_certified_queries_plugin_id

        - `current_value: optional string or null`

          Tagged ID of the plugin chosen immediately after this change. Null means the choice was cleared.

        - `previous_value: optional string or null`

          Tagged ID of the plugin chosen immediately before this change. Null means no plugin had been chosen, or its ID had not been recorded.

      - `OrganizationInstructions object`

        The organization instructions (standing instructions for Claude that apply to every member) were added, edited or cleared. This entry shows only whether instructions were saved, never their text.

        - `type: optional "organization_instructions"`

          default: organization_instructions

        - `current_value: optional boolean or null`

          True if the organization has instructions saved immediately after this change. Read it together with `previous_value`: false then true means that instructions were added, true then true means that their text was edited, and true then false means that they were cleared.

        - `previous_value: optional boolean or null`

          True if the organization had instructions saved immediately before this change.

      - `ConnectorFileUploadsEnabled object`

        The setting that lets members send files to connectors was changed for the organization.

        - `type: optional "connector_file_uploads_enabled"`

          default: connector_file_uploads_enabled

        - `current_value: optional boolean or null`

          Setting value immediately after this change.

        - `previous_value: optional boolean or null`

          Setting value immediately before this change. Null means the setting had not been set for the organization, so the plan default applied.

      - `ConnectorFileDownloadsEnabled object`

        The setting that lets members get files from connectors was changed for the organization.

        - `type: optional "connector_file_downloads_enabled"`

          default: connector_file_downloads_enabled

        - `current_value: optional boolean or null`

          Setting value immediately after this change.

        - `previous_value: optional boolean or null`

          Setting value immediately before this change. Null means the setting had not been set for the organization, so the plan default applied.

      - `SkillsOverMcpEnabled object`

        The Skills over MCP setting, which lets members use the skills that connectors serve, was changed for the organization.

        - `type: optional "skills_over_mcp_enabled"`

          default: skills_over_mcp_enabled

        - `current_value: optional boolean or null`

          Setting value immediately after this change.

        - `previous_value: optional boolean or null`

          Setting value immediately before this change. Null means the setting had not been set for the organization, so the default applied.

      - `ArtifactInstallAsAppEnabled object`

        The setting that lets members install artifacts as apps in Claude Desktop was changed for the organization.

        - `type: optional "artifact_install_as_app_enabled"`

          default: artifact_install_as_app_enabled

        - `current_value: optional boolean or null`

          Setting value immediately after this change.

        - `previous_value: optional boolean or null`

          Setting value immediately before this change. Null means the setting had not been set for the organization, so the plan default applied.

      - `ArtifactAppPermissionsEnabled object`

        The setting that lets installed artifact apps ask members for desktop features, such as notifications and keyboard shortcuts, was changed for the organization.

        - `type: optional "artifact_app_permissions_enabled"`

          default: artifact_app_permissions_enabled

        - `current_value: optional boolean or null`

          Setting value immediately after this change.

        - `previous_value: optional boolean or null`

          Setting value immediately before this change. Null means the setting had not been set for the organization, so the plan default applied.

      - `ArtifactAppFullAccessEnabled object`

        The setting that lets installed artifact apps ask members for full access to their computer was changed for the organization.

        - `type: optional "artifact_app_full_access_enabled"`

          default: artifact_app_full_access_enabled

        - `current_value: optional boolean or null`

          Setting value immediately after this change.

        - `previous_value: optional boolean or null`

          Setting value immediately before this change. Null means the setting had not been set for the organization, so the plan default applied.

      - `CoworkLiveArtifactsEnabled object`

        The "Live Artifacts in Cowork" setting (whether members may use and share the pages Cowork saves on their computer) was changed for the organization.

        - `type: optional "cowork_live_artifacts_enabled"`

          default: cowork_live_artifacts_enabled

        - `current_value: optional boolean or null`

          Setting value immediately after this change.

        - `previous_value: optional boolean or null`

          Setting value immediately before this change. Null means the setting had not been set for the organization.

      - `CoworkAutoModeByDefaultEnabled object`

        The "Start new tasks in 'Automatically approve' mode" setting was changed for the organization. While it is off, new tasks don't start in that mode by default. While it is on or not set, Anthropic's default applies.

        - `type: optional "cowork_auto_mode_by_default_enabled"`

          default: cowork_auto_mode_by_default_enabled

        - `current_value: optional boolean or null`

          Setting value immediately after this change.

        - `previous_value: optional boolean or null`

          Setting value immediately before this change. Null means the setting had not been set for the organization.

      - `CoordinatedProjectsEnabled object`

        The "Project coordinator" setting (whether members may work in projects that Claude coordinates, that is, projects whose `is_coordinated` is true) was changed for the organization.

        - `type: optional "coordinated_projects_enabled"`

          default: coordinated_projects_enabled

        - `current_value: optional boolean or null`

          Setting value immediately after this change.

        - `previous_value: optional boolean or null`

          Setting value immediately before this change. Null means the setting had not been set for the organization, so the plan default applied.

      - `ClaudeScienceLocalExecutionEnabled object`

        The setting that lets members have Claude Science run code on their own computer, in the Claude desktop app's virtual machine, was changed for the organization.

        - `type: optional "claude_science_local_execution_enabled"`

          default: claude_science_local_execution_enabled

        - `current_value: optional boolean or null`

          Setting value immediately after this change.

        - `previous_value: optional boolean or null`

          Setting value immediately before this change.

      - `ClaudeScienceCloudExecutionDisabled object`

        The setting that keeps Claude Science from running code in Anthropic-hosted cloud environments was changed for the organization.

        - `type: optional "claude_science_cloud_execution_disabled"`

          default: claude_science_cloud_execution_disabled

        - `current_value: optional boolean or null`

          Setting value immediately after this change.

        - `previous_value: optional boolean or null`

          Setting value immediately before this change. Null means the setting had not been set for the organization, so it did not restrict Claude Science.

      - `ClaudeScienceAutoReviewEnabled object`

        The setting that lets members turn on Claude Science auto-review was changed for the organization.

        - `type: optional "claude_science_auto_review_enabled"`

          default: claude_science_auto_review_enabled

        - `current_value: optional boolean or null`

          Setting value immediately after this change.

        - `previous_value: optional boolean or null`

          Setting value immediately before this change. Null means the setting had not been set for the organization, so the default applied.

      - `ClaudeScienceSavedWorkImportEnabled object`

        The setting that lets members add to Claude the Claude Science app work saved on their computer was changed for the organization.

        - `type: optional "claude_science_saved_work_import_enabled"`

          default: claude_science_saved_work_import_enabled

        - `current_value: optional boolean or null`

          Setting value immediately after this change.

        - `previous_value: optional boolean or null`

          Setting value immediately before this change.

      - `PluginListedWebRequestsEnabled object`

        The "Allow plugin-listed web requests" setting, which lets plugins make the web requests they list, was changed for the organization.

        - `type: optional "plugin_listed_web_requests_enabled"`

          default: plugin_listed_web_requests_enabled

        - `current_value: optional boolean or null`

          Setting value immediately after this change.

        - `previous_value: optional boolean or null`

          Setting value immediately before this change. Null means the setting had not been set for the organization, so the default (off) applied.

      - `MemberChatAPIKeysEnabled object`

        The setting that lets members save their own API keys for the sites that plugins use in their chats was changed for the organization.

        - `type: optional "member_chat_api_keys_enabled"`

          default: member_chat_api_keys_enabled

        - `current_value: optional boolean or null`

          Setting value immediately after this change.

        - `previous_value: optional boolean or null`

          Setting value immediately before this change. Null means the setting had not been set for the organization, so the organization's default applied.

      - `ClaudeCodePersonalEnvironmentsDisabled object`

        The Claude Code setting that stops members from creating personal Anthropic-hosted environments was changed for the organization.

        - `type: optional "claude_code_personal_environments_disabled"`

          default: claude_code_personal_environments_disabled

        - `current_value: optional boolean or null`

          Setting value immediately after this change.

        - `previous_value: optional boolean or null`

          Setting value immediately before this change.

      - `ClaudeCodeSelfHostedEnvironmentsEnabled object`

        The Claude Code self-hosted environments setting was changed for the organization.

        - `type: optional "claude_code_self_hosted_environments_enabled"`

          default: claude_code_self_hosted_environments_enabled

        - `current_value: optional boolean or null`

          Setting value immediately after this change.

        - `previous_value: optional boolean or null`

          Setting value immediately before this change. Null or absent means the setting had not been set for the organization, so the default (off) applied.

      - `ClaudeCodeMcpEventsEnabled object`

        The setting that lets members have Claude Code watch MCP servers for events and act on them was changed for the organization.

        - `type: optional "claude_code_mcp_events_enabled"`

          default: claude_code_mcp_events_enabled

        - `current_value: optional boolean or null`

          Setting value immediately after this change.

        - `previous_value: optional boolean or null`

          Setting value immediately before this change. Null means the setting had not been set for the organization, so the default applied.

      - `ClaudeCodeDesktopMobileSimulatorsEnabled object`

        The setting that lets members, and Claude on their behalf, use mobile simulators in Claude Code Desktop was changed for the organization.

        - `type: optional "claude_code_desktop_mobile_simulators_enabled"`

          default: claude_code_desktop_mobile_simulators_enabled

        - `current_value: optional boolean or null`

          Setting value immediately after this change.

        - `previous_value: optional boolean or null`

          Setting value immediately before this change. Null means the setting had no saved value, so the organization's default applied.

      - `ArtifactConnectorsEnabled object`

        The setting that lets artifacts use connectors was changed for the organization.

        - `type: optional "artifact_connectors_enabled"`

          default: artifact_connectors_enabled

        - `current_value: optional boolean or null`

          Setting value immediately after this change.

        - `previous_value: optional boolean or null`

          Setting value immediately before this change. Null means the setting had not been set for the organization, so its default applied.

      - `ThirdPartyInteractiveContentEnabled object`

        The setting that lets Claude display maps, images and other visual content from third-party services was changed for the organization.

        - `type: optional "third_party_interactive_content_enabled"`

          default: third_party_interactive_content_enabled

        - `current_value: optional boolean or null`

          Setting value immediately after this change.

        - `previous_value: optional boolean or null`

          Setting value immediately before this change. Null means the setting had not been set for the organization, so its default applied.

      - `ClaudeMeetingsEnabled object`

        The Claude Meetings setting, which lets members add Claude to their meetings, was changed for the organization.

        - `type: optional "claude_meetings_enabled"`

          default: claude_meetings_enabled

        - `current_value: optional boolean or null`

          Setting value immediately after this change.

        - `previous_value: optional boolean or null`

          Setting value immediately before this change. Null means the setting had not been set for the organization, so its default applied.

      - `ClaudeMeetingsExternalGuestsEnabled object`

        The setting that lets Claude join meetings that include people from outside the organization was changed for the organization.

        - `type: optional "claude_meetings_external_guests_enabled"`

          default: claude_meetings_external_guests_enabled

        - `current_value: optional boolean or null`

          Setting value immediately after this change.

        - `previous_value: optional boolean or null`

          Setting value immediately before this change. Null means the setting had not been set for the organization, so its default applied.

      - `ClaudeMeetingsMemberConnectorsEnabled object`

        The setting that lets Claude use a member's connectors when that member asks during a meeting was changed for the organization.

        - `type: optional "claude_meetings_member_connectors_enabled"`

          default: claude_meetings_member_connectors_enabled

        - `current_value: optional boolean or null`

          Setting value immediately after this change.

        - `previous_value: optional boolean or null`

          Setting value immediately before this change. Null means the setting had not been set for the organization, so its default applied.

      - `CodeExecutionEnabled object`

        The code execution setting, which lets Claude run code and create files, was changed for the organization.

        - `type: optional "code_execution_enabled"`

          default: code_execution_enabled

        - `current_value: optional boolean or null`

          Setting value immediately after this change.

        - `previous_value: optional boolean or null`

          Setting value immediately before this change. Null means the setting had not been set for the organization.

      - `VoiceModeEnabled object`

        The setting that allows voice mode (spoken conversations with Claude) was changed for the organization.

        - `type: optional "voice_mode_enabled"`

          default: voice_mode_enabled

        - `current_value: optional boolean or null`

          Setting value immediately after this change.

        - `previous_value: optional boolean or null`

          Setting value immediately before this change. Null means the setting had not been set for the organization, so its default applied.

      - `ClaudeMeetingsVoiceRequestsEnabled object`

        The setting that lets members make spoken requests to Claude in meetings for things that need their connectors was changed for the organization.

        - `type: optional "claude_meetings_voice_requests_enabled"`

          default: claude_meetings_voice_requests_enabled

        - `current_value: optional boolean or null`

          Setting value immediately after this change.

        - `previous_value: optional boolean or null`

          Setting value immediately before this change. Null means the setting had not been set for the organization, so the plan default applied.

      - `ClaudeMeetingsTrustedGuestsEnabled object`

        The setting that allows trusted guests (people from outside the organization whom a member trusts) was changed.

        - `type: optional "claude_meetings_trusted_guests_enabled"`

          default: claude_meetings_trusted_guests_enabled

        - `current_value: optional boolean or null`

          Setting value immediately after this change.

        - `previous_value: optional boolean or null`

          Setting value immediately before this change. Null means the setting had not been set for the organization, so the plan default applied.

      - `ClaudeMeetingsReplyLimitMembers object`

        The limit on how replies from members' connectors are posted in meetings with only members and trusted guests was changed.

        - `type: optional "claude_meetings_reply_limit_members"`

          default: claude_meetings_reply_limit_members

        - `current_value: optional "members_choose" or "never_post" or "require_review" or "unspecified" or null`

          Setting value immediately after this change.

          - `"members_choose"`

          - `"never_post"`

          - `"require_review"`

          - `"unspecified"`

        - `previous_value: optional "members_choose" or "never_post" or "require_review" or "unspecified" or null`

          Setting value immediately before this change. Null means the setting had not been set for the organization, so members chose.

          - `"members_choose"`

          - `"never_post"`

          - `"require_review"`

          - `"unspecified"`

      - `ClaudeMeetingsReplyLimitGuests object`

        The limit on how replies from members' connectors are posted in meetings with other external guests was changed.

        - `type: optional "claude_meetings_reply_limit_guests"`

          default: claude_meetings_reply_limit_guests

        - `current_value: optional "members_choose" or "never_post" or "require_review" or "unspecified" or null`

          Setting value immediately after this change.

          - `"members_choose"`

          - `"never_post"`

          - `"require_review"`

          - `"unspecified"`

        - `previous_value: optional "members_choose" or "never_post" or "require_review" or "unspecified" or null`

          Setting value immediately before this change. Null means the setting had not been set for the organization, so the default applied.

          - `"members_choose"`

          - `"never_post"`

          - `"require_review"`

          - `"unspecified"`

      - `ArtifactMotionRecordEnabled object`

        The setting that lets members record their screen, camera and microphone and add the recording to a Motion piece was changed for the organization.

        - `type: optional "artifact_motion_record_enabled"`

          default: artifact_motion_record_enabled

        - `current_value: optional boolean or null`

          Setting value immediately after this change.

        - `previous_value: optional boolean or null`

          Setting value immediately before this change. Null means the setting had not been set for the organization, so the plan default applied.

      - `ClaudeMeetingsGuestCallLimit object`

        The limit on what Claude may do in meetings with other external guests was changed. The levels are: answer (`answers`), answer once a member approves (`asks_first`), or only transcribe (`only_transcribes`).

        - `type: optional "claude_meetings_guest_call_limit"`

          default: claude_meetings_guest_call_limit

        - `current_value: optional "answers" or "asks_first" or "only_transcribes" or "unspecified" or null`

          Setting value immediately after this change.

          - `"answers"`

          - `"asks_first"`

          - `"only_transcribes"`

          - `"unspecified"`

        - `previous_value: optional "answers" or "asks_first" or "only_transcribes" or "unspecified" or null`

          Setting value immediately before this change. Null means the setting had not been set for the organization, so the default applied.

          - `"answers"`

          - `"asks_first"`

          - `"only_transcribes"`

          - `"unspecified"`

      - `ClaudeMeetingsAutoJoinDefaultEnabled object`

        The setting that controls whether Auto-join in Claude Meetings is preselected and offered to members who have not yet made a choice was changed for the organization.

        - `type: optional "claude_meetings_auto_join_default_enabled"`

          default: claude_meetings_auto_join_default_enabled

        - `current_value: optional boolean or null`

          Setting value immediately after this change.

        - `previous_value: optional boolean or null`

          Setting value immediately before this change. Null means the setting had not been set for the organization, so it was on.

      - `ClaudeInXcodeEnabled object`

        The setting that lets members use Claude in Xcode was changed for the organization.

        - `type: optional "claude_in_xcode_enabled"`

          default: claude_in_xcode_enabled

        - `current_value: optional boolean or null`

          Setting value immediately after this change.

        - `previous_value: optional boolean or null`

          Setting value immediately before this change. Null means the setting had not been set for the organization, so the default applied.
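
      A null `previous_value` does not mean the same thing for every setting: some entries above state the effective value, while most defer to a plan or organization default that the entry does not report. The following is a minimal sketch of one way to resolve it. The names `BooleanSettingChange` and `effectivePreviousValue` are hypothetical, the cases cover only some of the entries that state their default, and an absent value is treated like null only for `claude_code_self_hosted_environments_enabled`, where that is documented.

      ```typescript
      // Hypothetical type: models only the fields this sketch reads.
      interface BooleanSettingChange {
        type?: string;
        current_value?: boolean | null;
        previous_value?: boolean | null;
      }

      // Hypothetical helper: the value in effect before the change, or "unknown".
      function effectivePreviousValue(change: BooleanSettingChange): boolean | "unknown" {
        // A saved value needs no interpretation.
        if (typeof change.previous_value === "boolean") {
          return change.previous_value;
        }
        // An absent value is treated the same as null only where that is documented.
        if (
          change.previous_value === undefined &&
          change.type !== "claude_code_self_hosted_environments_enabled"
        ) {
          return "unknown";
        }
        switch (change.type) {
          // Documented as off (or not restricting) when unset.
          case "claude_desktop_organization_required":
          case "claude_science_cloud_execution_disabled":
          case "plugin_listed_web_requests_enabled":
          case "claude_code_self_hosted_environments_enabled":
            return false;
          // Documented as on (or equivalent to true) when unset.
          case "managed_mobile_apps_enabled":
          case "public_mobile_apps_enabled":
          case "claude_meetings_auto_join_default_enabled":
            return true;
          // Not covered by this sketch, so do not guess.
          default:
            return "unknown";
        }
      }

      console.log(
        effectivePreviousValue({ type: "voice_mode_enabled", previous_value: null, current_value: true }),
      ); // prints "unknown"
      ```

      Returning `"unknown"` instead of `false` keeps an audit report from claiming that a setting was off when a default may have turned it on.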

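      The "Mobile app restriction" setting is reported through two entries, `ManagedMobileAppsEnabled` and `PublicMobileAppsEnabled`. The following is a minimal sketch of recovering the selected option from both values, assuming you track the latest `current_value` of each entry yourself. The function name `mobileAppRestriction` is hypothetical, and `"unknown"` is an assumed label for the one combination that matches no documented option.

      ```typescript
      type MobileAppRestriction =
        | "No restriction"
        | "Block unmanaged apps"
        | "Block all mobile apps"
        | "unknown"; // Assumed label for an undocumented combination.

      // Hypothetical helper. Arguments are the latest current_value of
      // managed_mobile_apps_enabled and public_mobile_apps_enabled.
      function mobileAppRestriction(
        managedEnabled: boolean | null,
        publicEnabled: boolean | null,
      ): MobileAppRestriction {
        // Only an explicit false blocks; true and null both allow.
        const managedBlocked = managedEnabled === false;
        const publicBlocked = publicEnabled === false;

        if (managedBlocked && publicBlocked) return "Block all mobile apps";
        if (publicBlocked) return "Block unmanaged apps";
        // Claude for Intune blocked while other apps are allowed matches no option.
        if (managedBlocked) return "unknown";
        return "No restriction";
      }

      console.log(mobileAppRestriction(null, false)); // prints "Block unmanaged apps"
      ```

      The strict `=== false` comparison matters: a falsy check such as `!managedEnabled` would treat null as blocked.
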
    - `id: optional string`

      Unique identifier for the activity, e.g. "activity_abcd1234".

    - `attestations: optional array of object`

      Legal attestations given with this change, such as "safe_for_phi"; empty when the request carried none.

      - `type: string`

        Attestation type, such as "safe_for_phi" (acceptance of the HIPAA notice shown for the change).

      - `content_hash: string`

        Digest of the legal text that was accepted, identifying its version, as the actor's client reported it (not verified against a known document).

    - `created_at: optional string`

      When this activity occurred.

      format: date-time

    - `organization_id: optional string or null`

      ID of the organization this activity is associated with.

    - `organization_uuid: optional string or null`

      Organization UUID where the activity occurred. Null when the activity is not tied to an organization (for example, login and logout events or calls to the Compliance API).
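
    Because `content_hash` is recorded as the client reported it, matching it to a version of the legal text is left to the reader of the feed. The following is a minimal sketch of such a check for `safe_for_phi` attestations. The names `checkPhiAttestation` and `knownHashes` are hypothetical, the sample hash is a placeholder, and the sketch assumes you keep your own list of digests in the same format the API returns.

    ```typescript
    interface Attestation {
      type: string;
      content_hash: string;
    }

    // Hypothetical type: models only the field this sketch reads.
    interface AttestedActivity {
      attestations?: Attestation[];
    }

    // Hypothetical helper. Assumption: knownHashes is a list you maintain,
    // in the same format as the content_hash values the API returns.
    function checkPhiAttestation(
      activity: AttestedActivity,
      knownHashes: string[],
    ): "missing" | "recognized" | "unrecognized" {
      // The field is optional and may be empty.
      const phi = (activity.attestations ?? []).filter((a) => a.type === "safe_for_phi");
      if (phi.length === 0) return "missing";
      // Recognized if at least one reported digest is on the list.
      const matched = phi.some((a) => knownHashes.indexOf(a.content_hash) !== -1);
      return matched ? "recognized" : "unrecognized";
    }

    // "placeholder-hash" is not a real digest.
    const sampleActivity: AttestedActivity = {
      attestations: [{ type: "safe_for_phi", content_hash: "placeholder-hash" }],
    };
    console.log(checkPhiAttestation(sampleActivity, ["placeholder-hash"])); // prints "recognized"
    ```

    A match shows only that the reported digest equals one you already hold; the value itself still comes from the actor's client.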

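    Some setting entries above report only a summary of hidden content: `OrganizationInstructions` reports whether text was saved, and the computer use app list entries report a count of app IDs. The following is a minimal sketch of turning those value pairs into readable descriptions. Both function names and the returned wording are hypothetical, and `"unknown"` is an assumed label for pairs the reference does not define.

    ```typescript
    // Hypothetical helper for organization_instructions entries.
    function classifyInstructionsChange(
      previous: boolean | null,
      current: boolean | null,
    ): "added" | "edited" | "cleared" | "unknown" {
      if (previous === false && current === true) return "added";
      if (previous === true && current === true) return "edited";
      if (previous === true && current === false) return "cleared";
      return "unknown"; // Assumption: any other pair is left uninterpreted.
    }

    // Hypothetical helper for the denied and allowed app list entries.
    // current is documented as always set; previous may be null.
    function describeAppListChange(
      list: "denied" | "allowed",
      previous: number | null,
      current: number,
    ): string {
      // Zero has a different documented meaning for each list.
      if (current === 0) {
        return list === "denied" ? "list cleared" : "list allows no app";
      }
      if (previous === null) return `now ${current} app IDs, previous count not available`;
      // An equal count still records a change; the IDs are never reported.
      if (previous === current) return `changed, still ${current} app IDs`;
      return `from ${previous} to ${current} app IDs`;
    }

    console.log(classifyInstructionsChange(true, true)); // prints "edited"
    console.log(describeAppListChange("denied", 4, 4)); // prints "changed, still 4 app IDs"
    ```

    In both cases equal values before and after still describe a real change, so filtering out entries where `previous_value` equals `current_value` would drop them.
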
  - `OwnedProjectsAccessRestored object`

    Access to owned projects was restored.

    - `type: optional "owned_projects_access_restored"`

      default: owned_projects_access_restored

    - `actor: APIActor or UserActor or UnauthenticatedUserActor or 9 more`

      - `APIActor object`

        - `type: optional "api_actor"`

          default: api_actor

        - `api_key_id: string`

        - `ip_address: string`

        - `user_agent: string`

      - `UserActor object`

        - `type: optional "user_actor"`

          default: user_actor

        - `email_address: string`

          format: email

        - `ip_address: string`

        - `user_agent: string`

        - `user_id: string`

      - `UnauthenticatedUserActor object`

        - `type: optional "unauthenticated_user_actor"`

          default: unauthenticated_user_actor

        - `ip_address: string`

        - `user_agent: string`

        - `unauthenticated_email_address: optional string or null`

          format: email

      - `AnthropicActor object`

        - `type: optional "anthropic_actor"`

          default: anthropic_actor

        - `email_address: optional string or null`

          format: email

      - `SystemActor object`

        Automated background processing performed by Anthropic systems, acting
        without a user or customer credential.

        - `type: optional "system_actor"`

          default: system_actor

        - `service: optional string or null`

          Name of the automated process that performed the action, when known.

      - `AgentActor object`

        An agent acting under its own identity rather than a user's.

        - `type: optional "agent_actor"`

          default: agent_actor

        - `agent_id: string`

          The agent's ID, such as "cagt_01HX...".

      - `AdminAPIKeyActor object`

        - `type: optional "admin_api_key_actor"`

          default: admin_api_key_actor

        - `admin_api_key_id: string`

        - `ip_address: string`

        - `user_agent: string`

      - `ServiceAccountActor object`

        - `type: optional "service_account_actor"`

          default: service_account_actor

        - `ip_address: string`

        - `service_account_id: string`

        - `user_agent: string`

      - `ScimDirectorySyncActor object`

        - `type: optional "scim_directory_sync_actor"`

          default: scim_directory_sync_actor

        - `directory_id: string`

        - `workos_event_id: string`

        - `idp_connection_type: optional string or null`

      - `FederatedIdentityActor object`

        A federated external workload authenticated via a verified OIDC token.

        Carries the verified issuer, subject, and audience claims from the
        presented JWT.

        - `type: optional "federated_identity_actor"`

          default: federated_identity_actor

        - `issuer: string`

        - `subject: string`

        - `audience: optional array of string`

        - `ip_address: optional string or null`

        - `user_agent: optional string or null`

      - `FederatedActor object`

        An external identity asserted by a trusted provider — a cloud-provider
        gateway or a customer-registered federation issuer — acting without an
        Anthropic-provisioned account or service account.

        - `type: optional "federated_actor"`

          default: federated_actor

        - `provider: Aws or Azure or Gcp or Oidc`

          - `Aws object`

            Asserting party: the AWS account the organization is bound to.

            - `type: optional "aws"`

              default: aws

            - `account_id: string`

            - `signed_principal: string`

              The AWS-signed ARN of the IAM principal that requested the token.

          - `Azure object`

            Asserting party: the Azure subscription the organization is bound to.

            - `type: optional "azure"`

              default: azure

            - `subscription_id: string`

          - `Gcp object`

            Asserting party: the GCP project the organization is bound to.

            - `type: optional "gcp"`

              default: gcp

            - `project_number: string`

          - `Oidc object`

            Asserting party: a customer-registered OIDC federation issuer.

            - `type: optional "oidc"`

              default: oidc

            - `issuer: optional string or null`

              The federation issuer's URL. Null when the presented credential failed verification.

        - `ip_address: optional string or null`

        - `subject: optional string or null`

          The provider's verified identifier for the caller; its form depends on the provider.

        - `user_agent: optional string or null`

      - `AttestedDeviceActor object`

        An attested mobile device authenticated via Apple App Attest.

        - `type: optional "attested_device_actor"`

          default: attested_device_actor

        - `external_client_id: string`

        - `kid_hash: string`

        - `ip_address: optional string or null`

        - `user_agent: optional string or null`

    - `id: optional string`

      Unique identifier for the activity, e.g. "activity_abcd1234".

    - `created_at: optional string`

      When this activity occurred.

      format: date-time

    - `organization_id: optional string or null`

      ID of the organization this activity is associated with.

    - `organization_uuid: optional string or null`

      UUID of the organization where the activity occurred. Null when the activity is not tied to an organization (for example, login and logout events or calls to the Compliance API).

    - `user_id: optional string or null`

      Tagged ID of the member whose access to their owned projects was restored, when known.
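
    The `actor` field is a union whose variants carry different identifiers, so `type` works as a discriminator. Below is a minimal sketch that reduces each variant to a display label. It models only the fields it reads, falls back to `"unknown"` when `type` is missing (the schema marks it optional), and uses hypothetical helpers (`providerLabel`, `actorLabel`) with an illustrative label format.

    ```typescript
    // The schema marks `type` optional; values without it reach the default cases.
    type FederationProvider =
      | { type: "aws"; account_id: string }
      | { type: "azure"; subscription_id: string }
      | { type: "gcp"; project_number: string }
      | { type: "oidc"; issuer?: string | null };

    type Actor =
      | { type: "api_actor"; api_key_id: string }
      | { type: "user_actor"; email_address: string }
      | { type: "unauthenticated_user_actor"; ip_address: string; unauthenticated_email_address?: string | null }
      | { type: "anthropic_actor"; email_address?: string | null }
      | { type: "system_actor"; service?: string | null }
      | { type: "agent_actor"; agent_id: string }
      | { type: "admin_api_key_actor"; admin_api_key_id: string }
      | { type: "service_account_actor"; service_account_id: string }
      | { type: "scim_directory_sync_actor"; directory_id: string }
      | { type: "federated_identity_actor"; issuer: string; subject: string }
      | { type: "federated_actor"; provider: FederationProvider }
      | { type: "attested_device_actor"; external_client_id: string };

    // Hypothetical helper: names the party that asserted a federated identity.
    function providerLabel(provider: FederationProvider): string {
      switch (provider.type) {
        case "aws":
          return `aws:${provider.account_id}`;
        case "azure":
          return `azure:${provider.subscription_id}`;
        case "gcp":
          return `gcp:${provider.project_number}`;
        case "oidc":
          // A null issuer means the presented credential failed verification.
          return `oidc:${provider.issuer ?? "unverified"}`;
        default:
          return "unknown";
      }
    }

    // Hypothetical helper: picks one identifier per actor variant.
    function actorLabel(actor: Actor): string {
      switch (actor.type) {
        case "api_actor":
          return `api_key:${actor.api_key_id}`;
        case "user_actor":
          return `user:${actor.email_address}`;
        case "unauthenticated_user_actor":
          // The email address may be missing, so fall back to the IP address.
          return `unauthenticated:${actor.unauthenticated_email_address ?? actor.ip_address}`;
        case "anthropic_actor":
          return `anthropic:${actor.email_address ?? "unknown"}`;
        case "system_actor":
          return `system:${actor.service ?? "unknown"}`;
        case "agent_actor":
          return `agent:${actor.agent_id}`;
        case "admin_api_key_actor":
          return `admin_api_key:${actor.admin_api_key_id}`;
        case "service_account_actor":
          return `service_account:${actor.service_account_id}`;
        case "scim_directory_sync_actor":
          return `scim:${actor.directory_id}`;
        case "federated_identity_actor":
          return `federated_identity:${actor.issuer}#${actor.subject}`;
        case "federated_actor":
          return `federated:${providerLabel(actor.provider)}`;
        case "attested_device_actor":
          return `device:${actor.external_client_id}`;
        default:
          // Tolerate actor types this sketch does not model.
          return "unknown";
      }
    }
    ```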

  - `ParentOrganizationCentralizedManagementEnrolled object`

    A parent organization was enrolled in centralized management.

    - `type: optional "parent_organization_centralized_management_enrolled"`

      default: parent_organization_centralized_management_enrolled

    - `actor: APIActor or UserActor or UnauthenticatedUserActor or 9 more`

      - `APIActor object`

        - `type: optional "api_actor"`

          default: api_actor

        - `api_key_id: string`

        - `ip_address: string`

        - `user_agent: string`

      - `UserActor object`

        - `type: optional "user_actor"`

          default: user_actor

        - `email_address: string`

          format: email

        - `ip_address: string`

        - `user_agent: string`

        - `user_id: string`

      - `UnauthenticatedUserActor object`

        - `type: optional "unauthenticated_user_actor"`

          default: unauthenticated_user_actor

        - `ip_address: string`

        - `user_agent: string`

        - `unauthenticated_email_address: optional string or null`

          format: email

      - `AnthropicActor object`

        - `type: optional "anthropic_actor"`

          default: anthropic_actor

        - `email_address: optional string or null`

          format: email

      - `SystemActor object`

        Automated background processing performed by Anthropic systems, acting
        without a user or customer credential.

        - `type: optional "system_actor"`

          default: system_actor

        - `service: optional string or null`

          Name of the automated process that performed the action, when known.

      - `AgentActor object`

        An agent acting under its own identity rather than a user's.

        - `type: optional "agent_actor"`

          default: agent_actor

        - `agent_id: string`

          The agent's ID, such as "cagt_01HX...".

      - `AdminAPIKeyActor object`

        - `type: optional "admin_api_key_actor"`

          default: admin_api_key_actor

        - `admin_api_key_id: string`

        - `ip_address: string`

        - `user_agent: string`

      - `ServiceAccountActor object`

        - `type: optional "service_account_actor"`

          default: service_account_actor

        - `ip_address: string`

        - `service_account_id: string`

        - `user_agent: string`

      - `ScimDirectorySyncActor object`

        - `type: optional "scim_directory_sync_actor"`

          default: scim_directory_sync_actor

        - `directory_id: string`

        - `workos_event_id: string`

        - `idp_connection_type: optional string or null`

      - `FederatedIdentityActor object`

        A federated external workload authenticated via a verified OIDC token.

        Carries the verified issuer, subject, and audience claims from the
        presented JWT.

        - `type: optional "federated_identity_actor"`

          default: federated_identity_actor

        - `issuer: string`

        - `subject: string`

        - `audience: optional array of string`

        - `ip_address: optional string or null`

        - `user_agent: optional string or null`

      - `FederatedActor object`

        An external identity asserted by a trusted provider — a cloud-provider
        gateway or a customer-registered federation issuer — acting without an
        Anthropic-provisioned account or service account.

        - `type: optional "federated_actor"`

          default: federated_actor

        - `provider: Aws or Azure or Gcp or Oidc`

          - `Aws object`

            Asserting party: the AWS account the organization is bound to.

            - `type: optional "aws"`

              default: aws

            - `account_id: string`

            - `signed_principal: string`

              The AWS-signed ARN of the IAM principal that requested the token.

          - `Azure object`

            Asserting party: the Azure subscription the organization is bound to.

            - `type: optional "azure"`

              default: azure

            - `subscription_id: string`

          - `Gcp object`

            Asserting party: the GCP project the organization is bound to.

            - `type: optional "gcp"`

              default: gcp

            - `project_number: string`

          - `Oidc object`

            Asserting party: a customer-registered OIDC federation issuer.

            - `type: optional "oidc"`

              default: oidc

            - `issuer: optional string or null`

              The federation issuer's URL. Null when the presented credential failed verification.

        - `ip_address: optional string or null`

        - `subject: optional string or null`

          The provider's verified identifier for the caller; its form depends on the provider.

        - `user_agent: optional string or null`

      - `AttestedDeviceActor object`

        An attested mobile device authenticated via Apple App Attest.

        - `type: optional "attested_device_actor"`

          default: attested_device_actor

        - `external_client_id: string`

        - `kid_hash: string`

        - `ip_address: optional string or null`

        - `user_agent: optional string or null`

    - `parent_organization_id: string`

      The parent organization that was enrolled in centralized management.

    - `id: optional string`

      Unique identifier for the activity, e.g. "activity_abcd1234".

    - `created_at: optional string`

      When this activity occurred.

      format: date-time

    - `members: optional array of object`

      The members granted parent-organization roles at enrollment.

      - `role: "admin" or "owner" or "unspecified"`

        The parent-organization role held.

        - `"admin"`

        - `"owner"`

        - `"unspecified"`

      - `user_id: string`

        Tagged ID of the member's account.

    - `organization_id: optional string or null`

      ID of the organization this activity is associated with.

    - `organization_uuid: optional string or null`

      UUID of the organization where the activity occurred. Null when the activity is not tied to an organization (for example, login and logout events or calls to the Compliance API).
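
    For an access review, the `members` array can be grouped by the role granted at enrollment. This is a minimal sketch with a hypothetical `membersByRole` helper, assuming an omitted `members` field can be treated as an empty list.

    ```typescript
    type ParentRole = "admin" | "owner" | "unspecified";

    interface EnrolledActivity {
      parent_organization_id: string;
      members?: { role: ParentRole; user_id: string }[];
    }

    // Hypothetical helper: maps each role to the user IDs granted that role.
    function membersByRole(activity: EnrolledActivity): Record<ParentRole, string[]> {
      const grouped: Record<ParentRole, string[]> = {
        admin: [],
        owner: [],
        unspecified: [],
      };
      // Assumption: an omitted `members` field means no roles were listed.
      for (const member of activity.members ?? []) {
        grouped[member.role].push(member.user_id);
      }
      return grouped;
    }
    ```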

  - `ParentOrganizationCentralizedManagementOrganizationUpdated object`

    An organization's approval of its parent organization's Centralized Management setup changed, or its administrators were reminded to approve.

    - `type: optional "parent_organization_centralized_management_organization_updated"`

      default: parent_organization_centralized_management_organization_updated

    - `action: "approval_withdrawn" or "approved" or "force_included" or 3 more`

      How the organization's approval changed.

      - `"approval_withdrawn"`

      - `"approved"`

      - `"force_included"`

      - `"joined"`

      - `"reminder_sent"`

      - `"unspecified"`

    - `actor: APIActor or UserActor or UnauthenticatedUserActor or 9 more`

      - `APIActor object`

        - `type: optional "api_actor"`

          default: api_actor

        - `api_key_id: string`

        - `ip_address: string`

        - `user_agent: string`

      - `UserActor object`

        - `type: optional "user_actor"`

          default: user_actor

        - `email_address: string`

          format: email

        - `ip_address: string`

        - `user_agent: string`

        - `user_id: string`

      - `UnauthenticatedUserActor object`

        - `type: optional "unauthenticated_user_actor"`

          default: unauthenticated_user_actor

        - `ip_address: string`

        - `user_agent: string`

        - `unauthenticated_email_address: optional string or null`

          format: email

      - `AnthropicActor object`

        - `type: optional "anthropic_actor"`

          default: anthropic_actor

        - `email_address: optional string or null`

          format: email

      - `SystemActor object`

        Automated background processing performed by Anthropic systems, acting
        without a user or customer credential.

        - `type: optional "system_actor"`

          default: system_actor

        - `service: optional string or null`

          Name of the automated process that performed the action, when known.

      - `AgentActor object`

        An agent acting under its own identity rather than a user's.

        - `type: optional "agent_actor"`

          default: agent_actor

        - `agent_id: string`

          The agent's ID, such as "cagt_01HX...".

      - `AdminAPIKeyActor object`

        - `type: optional "admin_api_key_actor"`

          default: admin_api_key_actor

        - `admin_api_key_id: string`

        - `ip_address: string`

        - `user_agent: string`

      - `ServiceAccountActor object`

        - `type: optional "service_account_actor"`

          default: service_account_actor

        - `ip_address: string`

        - `service_account_id: string`

        - `user_agent: string`

      - `ScimDirectorySyncActor object`

        - `type: optional "scim_directory_sync_actor"`

          default: scim_directory_sync_actor

        - `directory_id: string`

        - `workos_event_id: string`

        - `idp_connection_type: optional string or null`

      - `FederatedIdentityActor object`

        A federated external workload authenticated via a verified OIDC token.

        Carries the verified issuer, subject, and audience claims from the
        presented JWT.

        - `type: optional "federated_identity_actor"`

          default: federated_identity_actor

        - `issuer: string`

        - `subject: string`

        - `audience: optional array of string`

        - `ip_address: optional string or null`

        - `user_agent: optional string or null`

      - `FederatedActor object`

        An external identity asserted by a trusted provider — a cloud-provider
        gateway or a customer-registered federation issuer — acting without an
        Anthropic-provisioned account or service account.

        - `type: optional "federated_actor"`

          default: federated_actor

        - `provider: Aws or Azure or Gcp or Oidc`

          - `Aws object`

            Asserting party: the AWS account the organization is bound to.

            - `type: optional "aws"`

              default: aws

            - `account_id: string`

            - `signed_principal: string`

              The AWS-signed ARN of the IAM principal that requested the token.

          - `Azure object`

            Asserting party: the Azure subscription the organization is bound to.

            - `type: optional "azure"`

              default: azure

            - `subscription_id: string`

          - `Gcp object`

            Asserting party: the GCP project the organization is bound to.

            - `type: optional "gcp"`

              default: gcp

            - `project_number: string`

          - `Oidc object`

            Asserting party: a customer-registered OIDC federation issuer.

            - `type: optional "oidc"`

              default: oidc

            - `issuer: optional string or null`

              The federation issuer's URL. Null when the presented credential failed verification.

        - `ip_address: optional string or null`

        - `subject: optional string or null`

          The provider's verified identifier for the caller; its form depends on the provider.

        - `user_agent: optional string or null`

      - `AttestedDeviceActor object`

        An attested mobile device authenticated via Apple App Attest.

        - `type: optional "attested_device_actor"`

          default: attested_device_actor

        - `external_client_id: string`

        - `kid_hash: string`

        - `ip_address: optional string or null`

        - `user_agent: optional string or null`

    - `parent_organization_id: string`

      The parent organization running the setup, e.g. "parent_org_01HX...".

    - `id: optional string`

      Unique identifier for the activity, e.g. "activity_abcd1234".

    - `created_at: optional string`

      When this activity occurred.

      format: date-time

    - `organization_id: optional string or null`

      ID of the organization this activity is associated with.

    - `organization_uuid: optional string or null`

      UUID of the organization where the activity occurred. Null when the activity is not tied to an organization (for example, login and logout events or calls to the Compliance API).

    - `set_changed_at: optional string or null`

      Timestamp identifying the version of the proposed administrators that the approval, withdrawal, or inclusion applied to. Absent for reminders.

      format: date-time

    - `target_organization_uuid: optional string or null`

      The UUID of the organization whose approval changed. Not set on events recorded before this field existed.

    - `target_organization_id: string`

      **Deprecated**

      The organization whose approval changed, e.g. "org_01HX...". Deprecated: use `target_organization_uuid` instead.
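
    Older events lack `target_organization_uuid`, so a consumer reading the full history may still need the deprecated field. One way to handle both is sketched here; the `resolveTarget` helper and its `kind` labels are hypothetical.

    ```typescript
    interface OrganizationUpdatedActivity {
      target_organization_uuid?: string | null;
      /** Deprecated: prefer target_organization_uuid. */
      target_organization_id: string;
    }

    // Hypothetical result type that records which field supplied the value.
    interface TargetRef {
      kind: "uuid" | "legacy_id";
      value: string;
    }

    // Hypothetical helper: uses the UUID when set, else the deprecated ID.
    function resolveTarget(activity: OrganizationUpdatedActivity): TargetRef {
      if (activity.target_organization_uuid != null) {
        return { kind: "uuid", value: activity.target_organization_uuid };
      }
      return { kind: "legacy_id", value: activity.target_organization_id };
    }
    ```

    Keeping `kind` next to the value avoids comparing a UUID with an `org_` ID, since the two formats would not match as strings even for the same organization.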

  - `ParentOrganizationCentralizedManagementSetupUpdated object`

    The Centralized Management setup of a parent organization changed: it was started or abandoned, its proposed administrators changed, its remaining organizations were force-approved, or it completed.

    - `type: optional "parent_organization_centralized_management_setup_updated"`

      default: parent_organization_centralized_management_setup_updated

    - `action: "abandoned" or "child_joined" or "completed" or 7 more`

      How the setup changed.

      - `"abandoned"`

      - `"child_joined"`

      - `"completed"`

      - `"force_approved"`

      - `"nominee_added"`

      - `"nominee_removed"`

      - `"nominee_role_changed"`

      - `"restarted"`

      - `"started"`

      - `"unspecified"`

    - `actor: APIActor or UserActor or UnauthenticatedUserActor or 9 more`

      - `APIActor object`

        - `type: optional "api_actor"`

          default: api_actor

        - `api_key_id: string`

        - `ip_address: string`

        - `user_agent: string`

      - `UserActor object`

        - `type: optional "user_actor"`

          default: user_actor

        - `email_address: string`

          format: email

        - `ip_address: string`

        - `user_agent: string`

        - `user_id: string`

      - `UnauthenticatedUserActor object`

        - `type: optional "unauthenticated_user_actor"`

          default: unauthenticated_user_actor

        - `ip_address: string`

        - `user_agent: string`

        - `unauthenticated_email_address: optional string or null`

          format: email

      - `AnthropicActor object`

        - `type: optional "anthropic_actor"`

          default: anthropic_actor

        - `email_address: optional string or null`

          format: email

      - `SystemActor object`

        Automated background processing performed by Anthropic systems, acting
        without a user or customer credential.

        - `type: optional "system_actor"`

          default: system_actor

        - `service: optional string or null`

          Name of the automated process that performed the action, when known.

      - `AgentActor object`

        An agent acting under its own identity rather than a user's.

        - `type: optional "agent_actor"`

          default: agent_actor

        - `agent_id: string`

          The agent's ID, such as "cagt_01HX...".

      - `AdminAPIKeyActor object`

        - `type: optional "admin_api_key_actor"`

          default: admin_api_key_actor

        - `admin_api_key_id: string`

        - `ip_address: string`

        - `user_agent: string`

      - `ServiceAccountActor object`

        - `type: optional "service_account_actor"`

          default: service_account_actor

        - `ip_address: string`

        - `service_account_id: string`

        - `user_agent: string`

      - `ScimDirectorySyncActor object`

        - `type: optional "scim_directory_sync_actor"`

          default: scim_directory_sync_actor

        - `directory_id: string`

        - `workos_event_id: string`

        - `idp_connection_type: optional string or null`

      - `FederatedIdentityActor object`

        A federated external workload authenticated via a verified OIDC token.

        Carries the verified issuer, subject, and audience claims from the
        presented JWT.

        - `type: optional "federated_identity_actor"`

          default: federated_identity_actor

        - `issuer: string`

        - `subject: string`

        - `audience: optional array of string`

        - `ip_address: optional string or null`

        - `user_agent: optional string or null`

      - `FederatedActor object`

        An external identity asserted by a trusted provider — a cloud-provider
        gateway or a customer-registered federation issuer — acting without an
        Anthropic-provisioned account or service account.

        - `type: optional "federated_actor"`

          default: federated_actor

        - `provider: Aws or Azure or Gcp or Oidc`

          - `Aws object`

            Asserting party: the AWS account the organization is bound to.

            - `type: optional "aws"`

              default: aws

            - `account_id: string`

            - `signed_principal: string`

              The AWS-signed ARN of the IAM principal that requested the token.

          - `Azure object`

            Asserting party: the Azure subscription the organization is bound to.

            - `type: optional "azure"`

              default: azure

            - `subscription_id: string`

          - `Gcp object`

            Asserting party: the GCP project the organization is bound to.

            - `type: optional "gcp"`

              default: gcp

            - `project_number: string`

          - `Oidc object`

            Asserting party: a customer-registered OIDC federation issuer.

            - `type: optional "oidc"`

              default: oidc

            - `issuer: optional string or null`

              The federation issuer's URL. Null when the presented credential failed verification.

        - `ip_address: optional string or null`

        - `subject: optional string or null`

          The provider's verified identifier for the caller; its form depends on the provider.

        - `user_agent: optional string or null`

      - `AttestedDeviceActor object`

        An attested mobile device authenticated via Apple App Attest.

        - `type: optional "attested_device_actor"`

          default: attested_device_actor

        - `external_client_id: string`

        - `kid_hash: string`

        - `ip_address: optional string or null`

        - `user_agent: optional string or null`

    - `parent_organization_id: string`

      The parent organization whose setup changed, e.g. "parent_org_01HX...".

    - `id: optional string`

      Unique identifier for the activity, e.g. "activity_abcd1234".

    - `created_at: optional string`

      When this activity occurred.

      format: date-time

    - `nominated_via_organization_uuid: optional string or null`

      The UUID of the organization the administrator was proposed through (`nominee_added`). Not set on events recorded before this field existed.

    - `nominee_account_id: optional string or null`

      ID of the administrator who was added to or removed from the proposed administrators, or whose role changed (`nominee_added`, `nominee_removed`, `nominee_role_changed`), e.g. "user_01HX...".

    - `nominee_role: optional "admin" or "owner" or "unspecified" or null`

      The role the administrator is proposed for (`nominee_added`, `nominee_role_changed`).

      - `"admin"`

      - `"owner"`

      - `"unspecified"`

    - `organization_id: optional string or null`

      ID of the organization this activity is associated with.

    - `organization_uuid: optional string or null`

      UUID of the organization where the activity occurred. Null when the activity is not tied to an organization (for example, login and logout events or calls to the Compliance API).

    - `set_changed_at: optional string or null`

      When the proposed administrators last changed, as of this event. Events that share this value belong to the same version of the proposed administrators.

      format: date-time

    - `nominated_via_organization_id: optional string or null`

      **Deprecated**

      The organization the administrator was proposed through (`nominee_added`), e.g. "org_01HX...". Deprecated: use `nominated_via_organization_uuid` instead.
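
    Since `set_changed_at` acts as a version key, events can be bucketed by it to see which ones refer to the same set of proposed administrators. A minimal sketch follows, assuming all events come from one parent organization; `groupByVersion` is a hypothetical helper.

    ```typescript
    interface VersionedActivity {
      action: string;
      set_changed_at?: string | null;
    }

    // Hypothetical helper: buckets events by their set_changed_at value.
    // Assumption: all events belong to the same parent organization.
    function groupByVersion<T extends VersionedActivity>(activities: T[]): Map<string, T[]> {
      const versions = new Map<string, T[]>();
      for (const activity of activities) {
        const key = activity.set_changed_at;
        // Events without a version cannot be assigned to a bucket.
        if (key == null) continue;
        const bucket = versions.get(key);
        if (bucket) {
          bucket.push(activity);
        } else {
          versions.set(key, [activity]);
        }
      }
      return versions;
    }
    ```

    The sketch compares raw strings rather than parsed dates because a JavaScript `Date` keeps only millisecond precision and could merge distinct versions.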

  - `ParentOrganizationCentralizedManagementUnenrolled object`

    A parent organization was unenrolled from centralized management.

    - `type: optional "parent_organization_centralized_management_unenrolled"`

      default: parent_organization_centralized_management_unenrolled

    - `actor: APIActor or UserActor or UnauthenticatedUserActor or 9 more`

      - `APIActor object`

        - `type: optional "api_actor"`

          default: api_actor

        - `api_key_id: string`

        - `ip_address: string`

        - `user_agent: string`

      - `UserActor object`

        - `type: optional "user_actor"`

          default: user_actor

        - `email_address: string`

          format: email

        - `ip_address: string`

        - `user_agent: string`

        - `user_id: string`

      - `UnauthenticatedUserActor object`

        - `type: optional "unauthenticated_user_actor"`

          default: unauthenticated_user_actor

        - `ip_address: string`

        - `user_agent: string`

        - `unauthenticated_email_address: optional string or null`

          format: email

      - `AnthropicActor object`

        - `type: optional "anthropic_actor"`

          default: anthropic_actor

        - `email_address: optional string or null`

          format: email

      - `SystemActor object`

        Automated background processing performed by Anthropic systems, acting
        without a user or customer credential.

        - `type: optional "system_actor"`

          default: system_actor

        - `service: optional string or null`

          Name of the automated process that performed the action, when known.

      - `AgentActor object`

        An agent acting under its own identity rather than a user's.

        - `type: optional "agent_actor"`

          default: agent_actor

        - `agent_id: string`

          The agent's ID, such as "cagt_01HX...".

      - `AdminAPIKeyActor object`

        - `type: optional "admin_api_key_actor"`

          default: admin_api_key_actor

        - `admin_api_key_id: string`

        - `ip_address: string`

        - `user_agent: string`

      - `ServiceAccountActor object`

        - `type: optional "service_account_actor"`

          default: service_account_actor

        - `ip_address: string`

        - `service_account_id: string`

        - `user_agent: string`

      - `ScimDirectorySyncActor object`

        - `type: optional "scim_directory_sync_actor"`

          default: scim_directory_sync_actor

        - `directory_id: string`

        - `workos_event_id: string`

        - `idp_connection_type: optional string or null`

      - `FederatedIdentityActor object`

        A federated external workload authenticated via a verified OIDC token.

        Carries the verified issuer, subject, and audience claims from the
        presented JWT.

        - `type: optional "federated_identity_actor"`

          default: federated_identity_actor

        - `issuer: string`

        - `subject: string`

        - `audience: optional array of string`

        - `ip_address: optional string or null`

        - `user_agent: optional string or null`

      - `FederatedActor object`

        An external identity asserted by a trusted provider — a cloud-provider
        gateway or a customer-registered federation issuer — acting without an
        Anthropic-provisioned account or service account.

        - `type: optional "federated_actor"`

          default: federated_actor

        - `provider: Aws or Azure or Gcp or Oidc`

          - `Aws object`

            Asserting party: the AWS account the organization is bound to.

            - `type: optional "aws"`

              default: aws

            - `account_id: string`

            - `signed_principal: string`

              The AWS-signed ARN of the IAM principal that requested the token.

          - `Azure object`

            Asserting party: the Azure subscription the organization is bound to.

            - `type: optional "azure"`

              default: azure

            - `subscription_id: string`

          - `Gcp object`

            Asserting party: the GCP project the organization is bound to.

            - `type: optional "gcp"`

              default: gcp

            - `project_number: string`

          - `Oidc object`

            Asserting party: a customer-registered OIDC federation issuer.

            - `type: optional "oidc"`

              default: oidc

            - `issuer: optional string or null`

              The federation issuer's URL. Null when the presented credential failed verification.

        - `ip_address: optional string or null`

        - `subject: optional string or null`

          The provider's verified identifier for the caller; its form depends on the provider.

        - `user_agent: optional string or null`

      - `AttestedDeviceActor object`

        An attested mobile device authenticated via Apple App Attest.

        - `type: optional "attested_device_actor"`

          default: attested_device_actor

        - `external_client_id: string`

        - `kid_hash: string`

        - `ip_address: optional string or null`

        - `user_agent: optional string or null`

    - `parent_organization_id: string`

      The parent organization that was unenrolled from centralized management.

    - `id: optional string`

      Unique identifier for the activity, e.g. "activity_abcd1234".

    - `created_at: optional string`

      When this activity occurred.

      format: date-time

    - `members: optional array of object`

      The members whose parent-organization roles were revoked at unenrollment.

      - `role: "admin" or "owner" or "unspecified"`

        The parent-organization role held.

        - `"admin"`

        - `"owner"`

        - `"unspecified"`

      - `user_id: string`

        Tagged ID of the member's account.

    - `organization_id: optional string or null`

      Organization ID this activity is associated with

    - `organization_uuid: optional string or null`

      Organization UUID where the activity occurred. Null when the activity is not tied to an organization (for example, login and logout events or calls to the Compliance API).
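
    To review which roles an unenrollment revoked, a client could group `members` by `role`. This is a minimal sketch: `UnenrollmentActivity` and `revokedByRole` are hypothetical names, the IDs are placeholders, and treating a missing `members` array as empty is an assumption.

    ```typescript
    type ParentRole = "admin" | "owner" | "unspecified";

    // Hypothetical type covering only the fields this sketch reads.
    interface UnenrollmentActivity {
      parent_organization_id: string;
      members?: { role: ParentRole; user_id: string }[];
    }

    // Hypothetical helper: maps each role to the user IDs that lost it.
    function revokedByRole(activity: UnenrollmentActivity): Record<ParentRole, string[]> {
      const grouped: Record<ParentRole, string[]> = { admin: [], owner: [], unspecified: [] };
      // Assumption: an absent `members` array is handled like an empty one.
      for (const member of activity.members ?? []) {
        grouped[member.role].push(member.user_id);
      }
      return grouped;
    }

    // Placeholder IDs for illustration.
    const revoked = revokedByRole({
      parent_organization_id: "parent_org_example",
      members: [
        { role: "owner", user_id: "user_a" },
        { role: "admin", user_id: "user_b" },
        { role: "admin", user_id: "user_c" },
      ],
    });
    console.log(revoked.admin.join(", ")); // user_b, user_c
    ```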

  - `ParentOrganizationChildAttached object`

    An organization was attached to a parent organization.

    - `type: optional "parent_organization_child_attached"`

      default: parent_organization_child_attached

    - `actor: APIActor or UserActor or UnauthenticatedUserActor or 9 more`

      - `APIActor object`

        - `type: optional "api_actor"`

          default: api_actor

        - `api_key_id: string`

        - `ip_address: string`

        - `user_agent: string`

      - `UserActor object`

        - `type: optional "user_actor"`

          default: user_actor

        - `email_address: string`

          format: email

        - `ip_address: string`

        - `user_agent: string`

        - `user_id: string`

      - `UnauthenticatedUserActor object`

        - `type: optional "unauthenticated_user_actor"`

          default: unauthenticated_user_actor

        - `ip_address: string`

        - `user_agent: string`

        - `unauthenticated_email_address: optional string or null`

          format: email

      - `AnthropicActor object`

        - `type: optional "anthropic_actor"`

          default: anthropic_actor

        - `email_address: optional string or null`

          format: email

      - `SystemActor object`

        Automated background processing performed by Anthropic systems, acting
        without a user or customer credential.

        - `type: optional "system_actor"`

          default: system_actor

        - `service: optional string or null`

          Name of the automated process that performed the action, when known.

      - `AgentActor object`

        An agent acting under its own identity rather than a user's.

        - `type: optional "agent_actor"`

          default: agent_actor

        - `agent_id: string`

          The agent's ID, such as "cagt_01HX...".

      - `AdminAPIKeyActor object`

        - `type: optional "admin_api_key_actor"`

          default: admin_api_key_actor

        - `admin_api_key_id: string`

        - `ip_address: string`

        - `user_agent: string`

      - `ServiceAccountActor object`

        - `type: optional "service_account_actor"`

          default: service_account_actor

        - `ip_address: string`

        - `service_account_id: string`

        - `user_agent: string`

      - `ScimDirectorySyncActor object`

        - `type: optional "scim_directory_sync_actor"`

          default: scim_directory_sync_actor

        - `directory_id: string`

        - `workos_event_id: string`

        - `idp_connection_type: optional string or null`

      - `FederatedIdentityActor object`

        A federated external workload authenticated via a verified OIDC token.

        Carries the verified issuer, subject, and audience claims from the
        presented JWT.

        - `type: optional "federated_identity_actor"`

          default: federated_identity_actor

        - `issuer: string`

        - `subject: string`

        - `audience: optional array of string`

        - `ip_address: optional string or null`

        - `user_agent: optional string or null`

      - `FederatedActor object`

        An external identity asserted by a trusted provider — a cloud-provider
        gateway or a customer-registered federation issuer — acting without an
        Anthropic-provisioned account or service account.

        - `type: optional "federated_actor"`

          default: federated_actor

        - `provider: Aws or Azure or Gcp or Oidc`

          - `Aws object`

            Asserting party: the AWS account the organization is bound to.

            - `type: optional "aws"`

              default: aws

            - `account_id: string`

            - `signed_principal: string`

              The AWS-signed ARN of the IAM principal that requested the token.

          - `Azure object`

            Asserting party: the Azure subscription the organization is bound to.

            - `type: optional "azure"`

              default: azure

            - `subscription_id: string`

          - `Gcp object`

            Asserting party: the GCP project the organization is bound to.

            - `type: optional "gcp"`

              default: gcp

            - `project_number: string`

          - `Oidc object`

            Asserting party: a customer-registered OIDC federation issuer.

            - `type: optional "oidc"`

              default: oidc

            - `issuer: optional string or null`

              The federation issuer's URL. Null when the presented credential failed verification.

        - `ip_address: optional string or null`

        - `subject: optional string or null`

          The provider's verified identifier for the caller; its form depends on the provider.

        - `user_agent: optional string or null`

      - `AttestedDeviceActor object`

        An attested mobile device authenticated via Apple App Attest.

        - `type: optional "attested_device_actor"`

          default: attested_device_actor

        - `external_client_id: string`

        - `kid_hash: string`

        - `ip_address: optional string or null`

        - `user_agent: optional string or null`

    - `attached_organization_uuid: string`

      The UUID of the organization that was attached.

    - `parent_organization_id: string`

      The parent organization that the organization joined, e.g. "parent_org_01HX...".

    - `id: optional string`

      Unique identifier for the activity, e.g. "activity_abcd1234".

    - `created_at: optional string`

      When this activity occurred.

      format: date-time

    - `organization_id: optional string or null`

      ID of the organization this activity is associated with.

    - `organization_uuid: optional string or null`

      Organization UUID where the activity occurred. Null when the activity is not tied to an organization (for example, login and logout events or calls to the Compliance API).
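
    Both `actor` and a federated actor's `provider` are unions distinguished by `type`, so a client could switch on that field to label who attached the organization. The sketch below covers four of the actor variants and falls back to a generic label when `type` is missing, because the schema marks it optional. The type names, helper functions, and sample values are hypothetical.

    ```typescript
    // `type` is optional in the schema, so each switch has a default case.
    type Provider =
      | { type?: "aws"; account_id: string; signed_principal: string }
      | { type?: "azure"; subscription_id: string }
      | { type?: "gcp"; project_number: string }
      | { type?: "oidc"; issuer?: string | null };

    // Hypothetical subset of the actor union, with only the fields read here.
    type Actor =
      | { type?: "user_actor"; email_address: string }
      | { type?: "admin_api_key_actor"; admin_api_key_id: string }
      | { type?: "system_actor"; service?: string | null }
      | { type?: "federated_actor"; provider: Provider };

    interface ChildAttached {
      actor: Actor;
      attached_organization_uuid: string;
      parent_organization_id: string;
    }

    function describeProvider(provider: Provider): string {
      switch (provider.type) {
        case "aws":
          return `aws:${provider.account_id}`;
        case "azure":
          return `azure:${provider.subscription_id}`;
        case "gcp":
          return `gcp:${provider.project_number}`;
        case "oidc":
          // `issuer` is null when the credential failed verification.
          return `oidc:${provider.issuer ?? "unverified"}`;
        default:
          return "unknown provider";
      }
    }

    function describeActor(actor: Actor): string {
      switch (actor.type) {
        case "user_actor":
          return actor.email_address;
        case "admin_api_key_actor":
          return `admin key ${actor.admin_api_key_id}`;
        case "system_actor":
          return `system (${actor.service ?? "unknown service"})`;
        case "federated_actor":
          return describeProvider(actor.provider);
        default:
          return "unknown actor";
      }
    }

    function describeAttach(a: ChildAttached): string {
      const who = describeActor(a.actor);
      return `${a.attached_organization_uuid} joined ${a.parent_organization_id} by ${who}`;
    }

    // Placeholder values for illustration.
    const attachSummary = describeAttach({
      actor: { type: "user_actor", email_address: "admin@example.com" },
      attached_organization_uuid: "uuid_example",
      parent_organization_id: "parent_org_example",
    });
    console.log(attachSummary); // uuid_example joined parent_org_example by admin@example.com
    ```

    A production client would also need cases for the remaining actor types.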

  - `ParentOrganizationChildDetached object`

    An organization was detached from its parent organization.

    - `type: optional "parent_organization_child_detached"`

      default: parent_organization_child_detached

    - `actor: APIActor or UserActor or UnauthenticatedUserActor or 9 more`

      - `APIActor object`

        - `type: optional "api_actor"`

          default: api_actor

        - `api_key_id: string`

        - `ip_address: string`

        - `user_agent: string`

      - `UserActor object`

        - `type: optional "user_actor"`

          default: user_actor

        - `email_address: string`

          format: email

        - `ip_address: string`

        - `user_agent: string`

        - `user_id: string`

      - `UnauthenticatedUserActor object`

        - `type: optional "unauthenticated_user_actor"`

          default: unauthenticated_user_actor

        - `ip_address: string`

        - `user_agent: string`

        - `unauthenticated_email_address: optional string or null`

          format: email

      - `AnthropicActor object`

        - `type: optional "anthropic_actor"`

          default: anthropic_actor

        - `email_address: optional string or null`

          format: email

      - `SystemActor object`

        Automated background processing performed by Anthropic systems, acting
        without a user or customer credential.

        - `type: optional "system_actor"`

          default: system_actor

        - `service: optional string or null`

          Name of the automated process that performed the action, when known.

      - `AgentActor object`

        An agent acting under its own identity rather than a user's.

        - `type: optional "agent_actor"`

          default: agent_actor

        - `agent_id: string`

          The agent's ID, such as "cagt_01HX...".

      - `AdminAPIKeyActor object`

        - `type: optional "admin_api_key_actor"`

          default: admin_api_key_actor

        - `admin_api_key_id: string`

        - `ip_address: string`

        - `user_agent: string`

      - `ServiceAccountActor object`

        - `type: optional "service_account_actor"`

          default: service_account_actor

        - `ip_address: string`

        - `service_account_id: string`

        - `user_agent: string`

      - `ScimDirectorySyncActor object`

        - `type: optional "scim_directory_sync_actor"`

          default: scim_directory_sync_actor

        - `directory_id: string`

        - `workos_event_id: string`

        - `idp_connection_type: optional string or null`

      - `FederatedIdentityActor object`

        A federated external workload authenticated via a verified OIDC token.

        Carries the verified issuer, subject, and audience claims from the
        presented JWT.

        - `type: optional "federated_identity_actor"`

          default: federated_identity_actor

        - `issuer: string`

        - `subject: string`

        - `audience: optional array of string`

        - `ip_address: optional string or null`

        - `user_agent: optional string or null`

      - `FederatedActor object`

        An external identity asserted by a trusted provider — a cloud-provider
        gateway or a customer-registered federation issuer — acting without an
        Anthropic-provisioned account or service account.

        - `type: optional "federated_actor"`

          default: federated_actor

        - `provider: Aws or Azure or Gcp or Oidc`

          - `Aws object`

            Asserting party: the AWS account the organization is bound to.

            - `type: optional "aws"`

              default: aws

            - `account_id: string`

            - `signed_principal: string`

              The AWS-signed ARN of the IAM principal that requested the token.

          - `Azure object`

            Asserting party: the Azure subscription the organization is bound to.

            - `type: optional "azure"`

              default: azure

            - `subscription_id: string`

          - `Gcp object`

            Asserting party: the GCP project the organization is bound to.

            - `type: optional "gcp"`

              default: gcp

            - `project_number: string`

          - `Oidc object`

            Asserting party: a customer-registered OIDC federation issuer.

            - `type: optional "oidc"`

              default: oidc

            - `issuer: optional string or null`

              The federation issuer's URL. Null when the presented credential failed verification.

        - `ip_address: optional string or null`

        - `subject: optional string or null`

          The provider's verified identifier for the caller; its form depends on the provider.

        - `user_agent: optional string or null`

      - `AttestedDeviceActor object`

        An attested mobile device authenticated via Apple App Attest.

        - `type: optional "attested_device_actor"`

          default: attested_device_actor

        - `external_client_id: string`

        - `kid_hash: string`

        - `ip_address: optional string or null`

        - `user_agent: optional string or null`

    - `parent_organization_id: string`

      The parent organization that the organization left, e.g. "parent_org_01HX...".

    - `id: optional string`

      Unique identifier for the activity, e.g. "activity_abcd1234".

    - `created_at: optional string`

      When this activity occurred.

      format: date-time

    - `detached_organization_uuid: optional string or null`

      The UUID of the organization that was detached. Not set on events recorded before this field existed.

    - `organization_id: optional string or null`

      ID of the organization this activity is associated with.

    - `organization_uuid: optional string or null`

      Organization UUID where the activity occurred. Null when the activity is not tied to an organization (for example, login and logout events or calls to the Compliance API).

    - `detached_organization_id: string`

      **Deprecated**

      The organization that was detached, e.g. "org_01HX...". Use `detached_organization_uuid` instead.
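
    Older events lack `detached_organization_uuid`, so one reasonable approach is to prefer it and fall back to the deprecated `detached_organization_id`. In this minimal sketch, `ChildDetached`, `OrgRef`, `detachedOrg`, and the sample values are hypothetical.

    ```typescript
    // Hypothetical type covering only the two identifier fields.
    interface ChildDetached {
      detached_organization_uuid?: string | null;
      detached_organization_id: string; // deprecated
    }

    // Hypothetical result type that records which identifier was used.
    type OrgRef = { kind: "uuid" | "id"; value: string };

    function detachedOrg(activity: ChildDetached): OrgRef {
      if (activity.detached_organization_uuid) {
        return { kind: "uuid", value: activity.detached_organization_uuid };
      }
      // Events recorded before the UUID field existed only carry the deprecated ID.
      return { kind: "id", value: activity.detached_organization_id };
    }

    // Placeholder values for illustration.
    const newer = detachedOrg({
      detached_organization_uuid: "uuid_example",
      detached_organization_id: "org_example",
    });
    const older = detachedOrg({ detached_organization_id: "org_example" });
    console.log(newer.kind, older.kind); // uuid id
    ```

    Returning the `kind` alongside the value keeps callers from comparing a UUID against an `org_` ID.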

  - `ParentOrganizationMemberRemoved object`

    A parent-organization admin role was removed from a user.

    - `type: optional "parent_organization_member_removed"`

      default: parent_organization_member_removed

    - `actor: APIActor or UserActor or UnauthenticatedUserActor or 9 more`

      - `APIActor object`

        - `type: optional "api_actor"`

          default: api_actor

        - `api_key_id: string`

        - `ip_address: string`

        - `user_agent: string`

      - `UserActor object`

        - `type: optional "user_actor"`

          default: user_actor

        - `email_address: string`

          format: email

        - `ip_address: string`

        - `user_agent: string`

        - `user_id: string`

      - `UnauthenticatedUserActor object`

        - `type: optional "unauthenticated_user_actor"`

          default: unauthenticated_user_actor

        - `ip_address: string`

        - `user_agent: string`

        - `unauthenticated_email_address: optional string or null`

          format: email

      - `AnthropicActor object`

        - `type: optional "anthropic_actor"`

          default: anthropic_actor

        - `email_address: optional string or null`

          format: email

      - `SystemActor object`

        Automated background processing performed by Anthropic systems, acting
        without a user or customer credential.

        - `type: optional "system_actor"`

          default: system_actor

        - `service: optional string or null`

          Name of the automated process that performed the action, when known.

      - `AgentActor object`

        An agent acting under its own identity rather than a user's.

        - `type: optional "agent_actor"`

          default: agent_actor

        - `agent_id: string`

          The agent's ID, such as "cagt_01HX...".

      - `AdminAPIKeyActor object`

        - `type: optional "admin_api_key_actor"`

          default: admin_api_key_actor

        - `admin_api_key_id: string`

        - `ip_address: string`

        - `user_agent: string`

      - `ServiceAccountActor object`

        - `type: optional "service_account_actor"`

          default: service_account_actor

        - `ip_address: string`

        - `service_account_id: string`

        - `user_agent: string`

      - `ScimDirectorySyncActor object`

        - `type: optional "scim_directory_sync_actor"`

          default: scim_directory_sync_actor

        - `directory_id: string`

        - `workos_event_id: string`

        - `idp_connection_type: optional string or null`

      - `FederatedIdentityActor object`

        A federated external workload authenticated via a verified OIDC token.

        Carries the verified issuer, subject, and audience claims from the
        presented JWT.

        - `type: optional "federated_identity_actor"`

          default: federated_identity_actor

        - `issuer: string`

        - `subject: string`

        - `audience: optional array of string`

        - `ip_address: optional string or null`

        - `user_agent: optional string or null`

      - `FederatedActor object`

        An external identity asserted by a trusted provider — a cloud-provider
        gateway or a customer-registered federation issuer — acting without an
        Anthropic-provisioned account or service account.

        - `type: optional "federated_actor"`

          default: federated_actor

        - `provider: Aws or Azure or Gcp or Oidc`

          - `Aws object`

            Asserting party: the AWS account the organization is bound to.

            - `type: optional "aws"`

              default: aws

            - `account_id: string`

            - `signed_principal: string`

              The AWS-signed ARN of the IAM principal that requested the token.

          - `Azure object`

            Asserting party: the Azure subscription the organization is bound to.

            - `type: optional "azure"`

              default: azure

            - `subscription_id: string`

          - `Gcp object`

            Asserting party: the GCP project the organization is bound to.

            - `type: optional "gcp"`

              default: gcp

            - `project_number: string`

          - `Oidc object`

            Asserting party: a customer-registered OIDC federation issuer.

            - `type: optional "oidc"`

              default: oidc

            - `issuer: optional string or null`

              The federation issuer's URL. Null when the presented credential failed verification.

        - `ip_address: optional string or null`

        - `subject: optional string or null`

          The provider's verified identifier for the caller; its form depends on the provider.

        - `user_agent: optional string or null`

      - `AttestedDeviceActor object`

        An attested mobile device authenticated via Apple App Attest.

        - `type: optional "attested_device_actor"`

          default: attested_device_actor

        - `external_client_id: string`

        - `kid_hash: string`

        - `ip_address: optional string or null`

        - `user_agent: optional string or null`

    - `parent_organization_id: string`

      The parent organization whose admin roster was changed.

    - `role: string`

      The role the user held on the parent organization at the time of removal.

    - `user_id: string`

      The user whose parent-organization admin role was removed.

    - `id: optional string`

      Unique identifier for the activity, e.g. "activity_abcd1234".

    - `created_at: optional string`

      When this activity occurred.

      format: date-time

    - `organization_id: optional string or null`

      ID of the organization this activity is associated with.

    - `organization_uuid: optional string or null`

      Organization UUID where the activity occurred. Null when the activity is not tied to an organization (for example, login and logout events or calls to the Compliance API).
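
    A page of `data` can mix activity types, so a type guard is one way to pick out role removals. This sketch assumes `type` is set on each activity and does not validate the other fields; `BaseActivity`, `MemberRemoved`, `isMemberRemoved`, and the sample values (including the `role` string) are hypothetical.

    ```typescript
    // Hypothetical loose shape for any activity in `data`.
    interface BaseActivity {
      type?: string;
      [field: string]: unknown;
    }

    interface MemberRemoved extends BaseActivity {
      type: "parent_organization_member_removed";
      parent_organization_id: string;
      role: string; // role held at the time of removal
      user_id: string;
    }

    // Assumption: matching `type` implies the required fields are present.
    function isMemberRemoved(activity: BaseActivity): activity is MemberRemoved {
      return activity.type === "parent_organization_member_removed";
    }

    // Placeholder page contents for illustration.
    const pageData: BaseActivity[] = [
      { type: "payment_method_removed" },
      {
        type: "parent_organization_member_removed",
        parent_organization_id: "parent_org_example",
        role: "admin",
        user_id: "user_a",
      },
    ];

    const removals = pageData
      .filter(isMemberRemoved)
      .map((a) => `${a.user_id} lost ${a.role} on ${a.parent_organization_id}`);
    console.log(removals[0]); // user_a lost admin on parent_org_example
    ```

    Filtering with `activity_types[]` on the request avoids fetching unrelated activities in the first place.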

  - `ParentOrganizationMemberUpdated object`

    A parent-organization admin role was granted or changed for a user.

    - `type: optional "parent_organization_member_updated"`

      default: parent_organization_member_updated

    - `action: "added" or "role_changed" or "unspecified"`

      Whether the user was newly granted the role or had an existing role changed.

      - `"added"`

      - `"role_changed"`

      - `"unspecified"`

    - `actor: APIActor or UserActor or UnauthenticatedUserActor or 9 more`

      - `APIActor object`

        - `type: optional "api_actor"`

          default: api_actor

        - `api_key_id: string`

        - `ip_address: string`

        - `user_agent: string`

      - `UserActor object`

        - `type: optional "user_actor"`

          default: user_actor

        - `email_address: string`

          format: email

        - `ip_address: string`

        - `user_agent: string`

        - `user_id: string`

      - `UnauthenticatedUserActor object`

        - `type: optional "unauthenticated_user_actor"`

          default: unauthenticated_user_actor

        - `ip_address: string`

        - `user_agent: string`

        - `unauthenticated_email_address: optional string or null`

          format: email

      - `AnthropicActor object`

        - `type: optional "anthropic_actor"`

          default: anthropic_actor

        - `email_address: optional string or null`

          format: email

      - `SystemActor object`

        Automated background processing performed by Anthropic systems, acting
        without a user or customer credential.

        - `type: optional "system_actor"`

          default: system_actor

        - `service: optional string or null`

          Name of the automated process that performed the action, when known.

      - `AgentActor object`

        An agent acting under its own identity rather than a user's.

        - `type: optional "agent_actor"`

          default: agent_actor

        - `agent_id: string`

          The agent's ID, such as "cagt_01HX...".

      - `AdminAPIKeyActor object`

        - `type: optional "admin_api_key_actor"`

          default: admin_api_key_actor

        - `admin_api_key_id: string`

        - `ip_address: string`

        - `user_agent: string`

      - `ServiceAccountActor object`

        - `type: optional "service_account_actor"`

          default: service_account_actor

        - `ip_address: string`

        - `service_account_id: string`

        - `user_agent: string`

      - `ScimDirectorySyncActor object`

        - `type: optional "scim_directory_sync_actor"`

          default: scim_directory_sync_actor

        - `directory_id: string`

        - `workos_event_id: string`

        - `idp_connection_type: optional string or null`

      - `FederatedIdentityActor object`

        A federated external workload authenticated via a verified OIDC token.

        Carries the verified issuer, subject, and audience claims from the
        presented JWT.

        - `type: optional "federated_identity_actor"`

          default: federated_identity_actor

        - `issuer: string`

        - `subject: string`

        - `audience: optional array of string`

        - `ip_address: optional string or null`

        - `user_agent: optional string or null`

      - `FederatedActor object`

        An external identity asserted by a trusted provider — a cloud-provider
        gateway or a customer-registered federation issuer — acting without an
        Anthropic-provisioned account or service account.

        - `type: optional "federated_actor"`

          default: federated_actor

        - `provider: Aws or Azure or Gcp or Oidc`

          - `Aws object`

            Asserting party: the AWS account the organization is bound to.

            - `type: optional "aws"`

              default: aws

            - `account_id: string`

            - `signed_principal: string`

              The AWS-signed ARN of the IAM principal that requested the token.

          - `Azure object`

            Asserting party: the Azure subscription the organization is bound to.

            - `type: optional "azure"`

              default: azure

            - `subscription_id: string`

          - `Gcp object`

            Asserting party: the GCP project the organization is bound to.

            - `type: optional "gcp"`

              default: gcp

            - `project_number: string`

          - `Oidc object`

            Asserting party: a customer-registered OIDC federation issuer.

            - `type: optional "oidc"`

              default: oidc

            - `issuer: optional string or null`

              The federation issuer's URL. Null when the presented credential failed verification.

        - `ip_address: optional string or null`

        - `subject: optional string or null`

          The provider's verified identifier for the caller; its form depends on the provider.

        - `user_agent: optional string or null`

      - `AttestedDeviceActor object`

        An attested mobile device authenticated via Apple App Attest.

        - `type: optional "attested_device_actor"`

          default: attested_device_actor

        - `external_client_id: string`

        - `kid_hash: string`

        - `ip_address: optional string or null`

        - `user_agent: optional string or null`

    - `parent_organization_id: string`

      The parent organization whose admin roster was changed.

    - `role: string`

      The role the user now holds on the parent organization.

    - `user_id: string`

      The user whose parent-organization admin role was set.

    - `id: optional string`

      Unique identifier for the activity, e.g. "activity_abcd1234".

    - `created_at: optional string`

      When this activity occurred.

      format: date-time

    - `organization_id: optional string or null`

      ID of the organization this activity is associated with.

    - `organization_uuid: optional string or null`

      Organization UUID where the activity occurred. Null when the activity is not tied to an organization (for example, login and logout events or calls to the Compliance API).
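
    Because `role` is the role the user holds after the change, replaying updates and removals in time order could approximate one parent organization's admin roster. A minimal sketch, assuming every event belongs to the same parent organization; `RosterEvent`, `replayRoster`, and the sample values are hypothetical.

    ```typescript
    // The schema marks `type` and `created_at` optional.
    interface RosterEvent {
      type?: "parent_organization_member_updated" | "parent_organization_member_removed";
      user_id: string;
      role: string;
      created_at?: string;
    }

    // Hypothetical helper: returns user_id -> latest role seen in the events.
    function replayRoster(events: RosterEvent[]): Map<string, string> {
      const roster = new Map<string, string>();
      // Skip events missing either field, then sort oldest-first so later events overwrite earlier ones.
      const ordered = events
        .filter((e) => e.type !== undefined && e.created_at !== undefined)
        .sort((a, b) => Date.parse(a.created_at!) - Date.parse(b.created_at!));
      for (const e of ordered) {
        if (e.type === "parent_organization_member_removed") {
          roster.delete(e.user_id);
        } else {
          roster.set(e.user_id, e.role);
        }
      }
      return roster;
    }

    // Placeholder events, deliberately out of order.
    const roster = replayRoster([
      { type: "parent_organization_member_updated", user_id: "user_a", role: "owner", created_at: "2025-01-03T00:00:00Z" },
      { type: "parent_organization_member_removed", user_id: "user_b", role: "admin", created_at: "2025-01-02T00:00:00Z" },
      { type: "parent_organization_member_updated", user_id: "user_a", role: "admin", created_at: "2025-01-01T00:00:00Z" },
      { type: "parent_organization_member_updated", user_id: "user_b", role: "admin", created_at: "2025-01-01T00:00:00Z" },
    ]);
    console.log(roster.get("user_a"), roster.has("user_b")); // owner false
    ```

    The result reflects only the events passed in, so roles granted earlier are not accounted for.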

  - `ParentOrganizationSettingsUpdated object`

    Parent organization settings were updated.

    - `type: optional "parent_organization_settings_updated"`

      default: parent_organization_settings_updated

    - `actor: APIActor or UserActor or UnauthenticatedUserActor or 9 more`

      - `APIActor object`

        - `type: optional "api_actor"`

          default: api_actor

        - `api_key_id: string`

        - `ip_address: string`

        - `user_agent: string`

      - `UserActor object`

        - `type: optional "user_actor"`

          default: user_actor

        - `email_address: string`

          format: email

        - `ip_address: string`

        - `user_agent: string`

        - `user_id: string`

      - `UnauthenticatedUserActor object`

        - `type: optional "unauthenticated_user_actor"`

          default: unauthenticated_user_actor

        - `ip_address: string`

        - `user_agent: string`

        - `unauthenticated_email_address: optional string or null`

          format: email

      - `AnthropicActor object`

        - `type: optional "anthropic_actor"`

          default: anthropic_actor

        - `email_address: optional string or null`

          format: email

      - `SystemActor object`

        Automated background processing performed by Anthropic systems, acting
        without a user or customer credential.

        - `type: optional "system_actor"`

          default: system_actor

        - `service: optional string or null`

          Name of the automated process that performed the action, when known.

      - `AgentActor object`

        An agent acting under its own identity rather than a user's.

        - `type: optional "agent_actor"`

          default: agent_actor

        - `agent_id: string`

          The agent's ID, such as "cagt_01HX...".

      - `AdminAPIKeyActor object`

        - `type: optional "admin_api_key_actor"`

          default: admin_api_key_actor

        - `admin_api_key_id: string`

        - `ip_address: string`

        - `user_agent: string`

      - `ServiceAccountActor object`

        - `type: optional "service_account_actor"`

          default: service_account_actor

        - `ip_address: string`

        - `service_account_id: string`

        - `user_agent: string`

      - `ScimDirectorySyncActor object`

        - `type: optional "scim_directory_sync_actor"`

          default: scim_directory_sync_actor

        - `directory_id: string`

        - `workos_event_id: string`

        - `idp_connection_type: optional string or null`

      - `FederatedIdentityActor object`

        A federated external workload authenticated via a verified OIDC token.

        Carries the verified issuer, subject, and audience claims from the
        presented JWT.

        - `type: optional "federated_identity_actor"`

          default: federated_identity_actor

        - `issuer: string`

        - `subject: string`

        - `audience: optional array of string`

        - `ip_address: optional string or null`

        - `user_agent: optional string or null`

      - `FederatedActor object`

        An external identity asserted by a trusted provider — a cloud-provider
        gateway or a customer-registered federation issuer — acting without an
        Anthropic-provisioned account or service account.

        - `type: optional "federated_actor"`

          default: federated_actor

        - `provider: Aws or Azure or Gcp or Oidc`

          - `Aws object`

            Asserting party: the AWS account the organization is bound to.

            - `type: optional "aws"`

              default: aws

            - `account_id: string`

            - `signed_principal: string`

              The AWS-signed ARN of the IAM principal that requested the token.

          - `Azure object`

            Asserting party: the Azure subscription the organization is bound to.

            - `type: optional "azure"`

              default: azure

            - `subscription_id: string`

          - `Gcp object`

            Asserting party: the GCP project the organization is bound to.

            - `type: optional "gcp"`

              default: gcp

            - `project_number: string`

          - `Oidc object`

            Asserting party: a customer-registered OIDC federation issuer.

            - `type: optional "oidc"`

              default: oidc

            - `issuer: optional string or null`

              The federation issuer's URL. Null when the presented credential failed verification.

        - `ip_address: optional string or null`

        - `subject: optional string or null`

          The provider's verified identifier for the caller; its form depends on the provider.

        - `user_agent: optional string or null`

      - `AttestedDeviceActor object`

        An attested mobile device authenticated via Apple App Attest.

        - `type: optional "attested_device_actor"`

          default: attested_device_actor

        - `external_client_id: string`

        - `kid_hash: string`

        - `ip_address: optional string or null`

        - `user_agent: optional string or null`

    - `parent_organization_id: string`

      The parent organization whose settings were updated.

    - `updates: array of Name or ClaudeForIntuneBrowserSSOEnabled or MicrosoftLoginDomains or ComplianceKeysDisabled`

      The setting changes applied in this update.

      - `Name object`

        The parent organization name setting was changed.

        - `type: optional "name"`

          default: name

        - `current_value: string`

          Setting value immediately after this change.

        - `previous_value: string`

          Setting value immediately before this change.

      - `ClaudeForIntuneBrowserSSOEnabled object`

        The parent organization setting that turns on Claude for Intune browser single sign-on across all of its organizations was changed.

        - `type: optional "claude_for_intune_browser_sso_enabled"`

          default: claude_for_intune_browser_sso_enabled

        - `current_value: optional boolean or null`

          Whether the setting was on immediately after this change.

        - `previous_value: optional boolean or null`

          Whether the setting was on immediately before this change.

      - `MicrosoftLoginDomains object`

        The parent organization's list of verified email domains with Microsoft sign-in enabled was changed.

        - `type: optional "microsoft_login_domains"`

          default: microsoft_login_domains

        - `current_value: optional array of string`

          The domains immediately after this change.

        - `previous_value: optional array of string`

          The domains immediately before this change.

      - `ComplianceKeysDisabled object`

        The parent organization setting that stops its owners and admins from creating API keys with compliance access was changed. Existing keys and the keys of its organizations aren't affected.

        - `type: optional "compliance_keys_disabled"`

          default: compliance_keys_disabled

        - `current_value: optional boolean or null`

          Whether the setting was on immediately after this change.

        - `previous_value: optional boolean or null`

          Whether the setting was on immediately before this change.

    - `id: optional string`

      Unique identifier for the activity, e.g. "activity_abcd1234".

    - `created_at: optional string`

      When this activity occurred.

      format: date-time

    - `organization_id: optional string or null`

      ID of the organization this activity is associated with.

    - `organization_uuid: optional string or null`

      Organization UUID where the activity occurred. Null when the activity is not tied to an organization (for example, login and logout events or calls to the Compliance API).
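
    Each setting change pairs a `previous_value` with a `current_value`, and its `type` determines their shape. The following is a minimal sketch of summarizing four of these changes. It assumes `type` is present (the schema marks it optional); `SettingChange`, `onOff`, and `describeChange` are hypothetical names.

    ```typescript
    // Hypothetical type; assumes `type` is always present.
    type SettingChange =
      | { type: "name"; previous_value: string; current_value: string }
      | {
          type: "claude_for_intune_browser_sso_enabled" | "compliance_keys_disabled";
          previous_value?: boolean | null;
          current_value?: boolean | null;
        }
      | {
          type: "microsoft_login_domains";
          previous_value?: string[];
          current_value?: string[];
        };

    // Hypothetical helper: null or missing values are reported as "unknown".
    function onOff(value: boolean | null | undefined): string {
      if (value === null || value === undefined) return "unknown";
      return value ? "on" : "off";
    }

    // Hypothetical helper: renders one setting change as a single line.
    function describeChange(change: SettingChange): string {
      switch (change.type) {
        case "name":
          return `name: ${change.previous_value} -> ${change.current_value}`;
        case "claude_for_intune_browser_sso_enabled":
        case "compliance_keys_disabled":
          return `${change.type}: ${onOff(change.previous_value)} -> ${onOff(change.current_value)}`;
        case "microsoft_login_domains": {
          // Assumption: a missing list is treated as empty.
          const before = change.previous_value ?? [];
          const after = change.current_value ?? [];
          const added = after.filter((domain) => !before.includes(domain));
          const removed = before.filter((domain) => !after.includes(domain));
          return `${change.type}: added [${added.join(", ")}], removed [${removed.join(", ")}]`;
        }
      }
    }
    ```

    Keeping `unknown` separate from `off` avoids reporting a `null` value as if the setting had been disabled.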

  - `PaymentMethodRemoved object`

    A saved payment method was removed from the organization.

    - `type: optional "payment_method_removed"`

      default: payment_method_removed

    - `actor: APIActor or UserActor or UnauthenticatedUserActor or 9 more`

      - `APIActor object`

        - `type: optional "api_actor"`

          default: api_actor

        - `api_key_id: string`

        - `ip_address: string`

        - `user_agent: string`

      - `UserActor object`

        - `type: optional "user_actor"`

          default: user_actor

        - `email_address: string`

          format: email

        - `ip_address: string`

        - `user_agent: string`

        - `user_id: string`

      - `UnauthenticatedUserActor object`

        - `type: optional "unauthenticated_user_actor"`

          default: unauthenticated_user_actor

        - `ip_address: string`

        - `user_agent: string`

        - `unauthenticated_email_address: optional string or null`

          format: email

      - `AnthropicActor object`

        - `type: optional "anthropic_actor"`

          default: anthropic_actor

        - `email_address: optional string or null`

          format: email

      - `SystemActor object`

        Automated background processing performed by Anthropic systems, acting
        without a user or customer credential.

        - `type: optional "system_actor"`

          default: system_actor

        - `service: optional string or null`

          Name of the automated process that performed the action, when known.

      - `AgentActor object`

        An agent acting under its own identity rather than a user's.

        - `type: optional "agent_actor"`

          default: agent_actor

        - `agent_id: string`

          The agent's ID, such as "cagt_01HX...".

      - `AdminAPIKeyActor object`

        - `type: optional "admin_api_key_actor"`

          default: admin_api_key_actor

        - `admin_api_key_id: string`

        - `ip_address: string`

        - `user_agent: string`

      - `ServiceAccountActor object`

        - `type: optional "service_account_actor"`

          default: service_account_actor

        - `ip_address: string`

        - `service_account_id: string`

        - `user_agent: string`

      - `ScimDirectorySyncActor object`

        - `type: optional "scim_directory_sync_actor"`

          default: scim_directory_sync_actor

        - `directory_id: string`

        - `workos_event_id: string`

        - `idp_connection_type: optional string or null`

      - `FederatedIdentityActor object`

        A federated external workload authenticated via a verified OIDC token.

        Carries the verified issuer, subject, and audience claims from the
        presented JWT.

        - `type: optional "federated_identity_actor"`

          default: federated_identity_actor

        - `issuer: string`

        - `subject: string`

        - `audience: optional array of string`

        - `ip_address: optional string or null`

        - `user_agent: optional string or null`

      - `FederatedActor object`

        An external identity asserted by a trusted provider — a cloud-provider
        gateway or a customer-registered federation issuer — acting without an
        Anthropic-provisioned account or service account.

        - `type: optional "federated_actor"`

          default: federated_actor

        - `provider: Aws or Azure or Gcp or Oidc`

          - `Aws object`

            Asserting party: the AWS account the organization is bound to.

            - `type: optional "aws"`

              default: aws

            - `account_id: string`

            - `signed_principal: string`

              The AWS-signed ARN of the IAM principal that requested the token.

          - `Azure object`

            Asserting party: the Azure subscription the organization is bound to.

            - `type: optional "azure"`

              default: azure

            - `subscription_id: string`

          - `Gcp object`

            Asserting party: the GCP project the organization is bound to.

            - `type: optional "gcp"`

              default: gcp

            - `project_number: string`

          - `Oidc object`

            Asserting party: a customer-registered OIDC federation issuer.

            - `type: optional "oidc"`

              default: oidc

            - `issuer: optional string or null`

              The federation issuer's URL. Null when the presented credential failed verification.

        - `ip_address: optional string or null`

        - `subject: optional string or null`

          The provider's verified identifier for the caller; its form depends on the provider.

        - `user_agent: optional string or null`

      - `AttestedDeviceActor object`

        An attested mobile device authenticated via Apple App Attest.

        - `type: optional "attested_device_actor"`

          default: attested_device_actor

        - `external_client_id: string`

        - `kid_hash: string`

        - `ip_address: optional string or null`

        - `user_agent: optional string or null`

    - `id: optional string`

      Unique identifier for the activity, e.g. `activity_abcd1234`.

    - `created_at: optional string`

      When this activity occurred.

      format: date-time

    - `organization_id: optional string or null`

      ID of the organization this activity is associated with.

    - `organization_uuid: optional string or null`

      Organization UUID where the activity occurred. Null when the activity is not tied to an organization (for example, login and logout events or calls to the Compliance API).
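
    Each `actor` variant identifies the caller through a different field. One way to reduce them to a single label for an audit log is sketched here, assuming `type` is present on every actor. `Actor` and `actorLabel` are hypothetical names, `Actor` lists only the fields it reads, and the choice of identifying field per variant is an assumption.

    ```typescript
    // Hypothetical subset of the actor schema; assumes `type` is always present.
    type Actor =
      | { type: "api_actor"; api_key_id: string }
      | { type: "user_actor"; user_id: string }
      | { type: "unauthenticated_user_actor"; unauthenticated_email_address?: string | null }
      | { type: "anthropic_actor"; email_address?: string | null }
      | { type: "system_actor"; service?: string | null }
      | { type: "agent_actor"; agent_id: string }
      | { type: "admin_api_key_actor"; admin_api_key_id: string }
      | { type: "service_account_actor"; service_account_id: string }
      | { type: "scim_directory_sync_actor"; directory_id: string }
      | { type: "federated_identity_actor"; subject: string }
      | { type: "federated_actor"; subject?: string | null }
      | { type: "attested_device_actor"; external_client_id: string };

    // Hypothetical helper: returns "<type>:<identifier>".
    // The identifying field chosen for each variant is an assumption.
    function actorLabel(actor: Actor): string {
      let id: string | null | undefined;
      switch (actor.type) {
        case "api_actor": id = actor.api_key_id; break;
        case "user_actor": id = actor.user_id; break;
        case "unauthenticated_user_actor": id = actor.unauthenticated_email_address; break;
        case "anthropic_actor": id = actor.email_address; break;
        case "system_actor": id = actor.service; break;
        case "agent_actor": id = actor.agent_id; break;
        case "admin_api_key_actor": id = actor.admin_api_key_id; break;
        case "service_account_actor": id = actor.service_account_id; break;
        case "scim_directory_sync_actor": id = actor.directory_id; break;
        case "federated_identity_actor":
        case "federated_actor": id = actor.subject; break;
        case "attested_device_actor": id = actor.external_client_id; break;
      }
      // Optional identifiers may be null or missing.
      return `${actor.type}:${id ?? "unknown"}`;
    }
    ```

    Prefixing the label with `type` keeps identifiers from different variants from colliding.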

  - `PaymentMethodUpdated object`

    The organization's default payment method was updated.

    - `type: optional "payment_method_updated"`

      default: payment_method_updated

    - `actor: APIActor or UserActor or UnauthenticatedUserActor or 9 more`

      - `APIActor object`

        - `type: optional "api_actor"`

          default: api_actor

        - `api_key_id: string`

        - `ip_address: string`

        - `user_agent: string`

      - `UserActor object`

        - `type: optional "user_actor"`

          default: user_actor

        - `email_address: string`

          format: email

        - `ip_address: string`

        - `user_agent: string`

        - `user_id: string`

      - `UnauthenticatedUserActor object`

        - `type: optional "unauthenticated_user_actor"`

          default: unauthenticated_user_actor

        - `ip_address: string`

        - `user_agent: string`

        - `unauthenticated_email_address: optional string or null`

          format: email

      - `AnthropicActor object`

        - `type: optional "anthropic_actor"`

          default: anthropic_actor

        - `email_address: optional string or null`

          format: email

      - `SystemActor object`

        Automated background processing performed by Anthropic systems, acting
        without a user or customer credential.

        - `type: optional "system_actor"`

          default: system_actor

        - `service: optional string or null`

          Name of the automated process that performed the action, when known.

      - `AgentActor object`

        An agent acting under its own identity rather than a user's.

        - `type: optional "agent_actor"`

          default: agent_actor

        - `agent_id: string`

          The agent's ID, such as "cagt_01HX...".

      - `AdminAPIKeyActor object`

        - `type: optional "admin_api_key_actor"`

          default: admin_api_key_actor

        - `admin_api_key_id: string`

        - `ip_address: string`

        - `user_agent: string`

      - `ServiceAccountActor object`

        - `type: optional "service_account_actor"`

          default: service_account_actor

        - `ip_address: string`

        - `service_account_id: string`

        - `user_agent: string`

      - `ScimDirectorySyncActor object`

        - `type: optional "scim_directory_sync_actor"`

          default: scim_directory_sync_actor

        - `directory_id: string`

        - `workos_event_id: string`

        - `idp_connection_type: optional string or null`

      - `FederatedIdentityActor object`

        A federated external workload authenticated via a verified OIDC token.

        Carries the verified issuer, subject, and audience claims from the
        presented JWT.

        - `type: optional "federated_identity_actor"`

          default: federated_identity_actor

        - `issuer: string`

        - `subject: string`

        - `audience: optional array of string`

        - `ip_address: optional string or null`

        - `user_agent: optional string or null`

      - `FederatedActor object`

        An external identity asserted by a trusted provider — a cloud-provider
        gateway or a customer-registered federation issuer — acting without an
        Anthropic-provisioned account or service account.

        - `type: optional "federated_actor"`

          default: federated_actor

        - `provider: Aws or Azure or Gcp or Oidc`

          - `Aws object`

            Asserting party: the AWS account the organization is bound to.

            - `type: optional "aws"`

              default: aws

            - `account_id: string`

            - `signed_principal: string`

              The AWS-signed ARN of the IAM principal that requested the token.

          - `Azure object`

            Asserting party: the Azure subscription the organization is bound to.

            - `type: optional "azure"`

              default: azure

            - `subscription_id: string`

          - `Gcp object`

            Asserting party: the GCP project the organization is bound to.

            - `type: optional "gcp"`

              default: gcp

            - `project_number: string`

          - `Oidc object`

            Asserting party: a customer-registered OIDC federation issuer.

            - `type: optional "oidc"`

              default: oidc

            - `issuer: optional string or null`

              The federation issuer's URL. Null when the presented credential failed verification.

        - `ip_address: optional string or null`

        - `subject: optional string or null`

          The provider's verified identifier for the caller; its form depends on the provider.

        - `user_agent: optional string or null`

      - `AttestedDeviceActor object`

        An attested mobile device authenticated via Apple App Attest.

        - `type: optional "attested_device_actor"`

          default: attested_device_actor

        - `external_client_id: string`

        - `kid_hash: string`

        - `ip_address: optional string or null`

        - `user_agent: optional string or null`

    - `id: optional string`

      Unique identifier for the activity, e.g. `activity_abcd1234`.

    - `created_at: optional string`

      When this activity occurred.

      format: date-time

    - `organization_id: optional string or null`

      ID of the organization this activity is associated with.

    - `organization_uuid: optional string or null`

      Organization UUID where the activity occurred. Null when the activity is not tied to an organization (for example, login and logout events or calls to the Compliance API).
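
    When the actor is a `FederatedActor`, `provider` names the asserting party. A minimal sketch of reading it follows, with a fallback for a missing `type`, which the schema marks optional; `Provider` and `assertingParty` are hypothetical names.

    ```typescript
    // Hypothetical type for `provider`; `type` is optional in the schema.
    type Provider =
      | { type?: "aws"; account_id: string; signed_principal: string }
      | { type?: "azure"; subscription_id: string }
      | { type?: "gcp"; project_number: string }
      | { type?: "oidc"; issuer?: string | null };

    // Hypothetical helper: describes who asserted the external identity.
    function assertingParty(provider: Provider): string {
      switch (provider.type) {
        case "aws":
          return `AWS account ${provider.account_id} (${provider.signed_principal})`;
        case "azure":
          return `Azure subscription ${provider.subscription_id}`;
        case "gcp":
          return `GCP project ${provider.project_number}`;
        case "oidc":
          // A null issuer means the presented credential failed verification.
          if (provider.issuer === null) return "OIDC issuer (verification failed)";
          // This helper reports a missing issuer as unknown.
          return `OIDC issuer ${provider.issuer ?? "unknown"}`;
        default:
          return "unknown provider";
      }
    }
    ```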

  - `PendingShareCreated object`

    A pending share of a project or skill was created for an email address that is not yet an organization member.

    - `type: optional "pending_share_created"`

      default: pending_share_created

    - `actor: APIActor or UserActor or UnauthenticatedUserActor or 9 more`

      - `APIActor object`

        - `type: optional "api_actor"`

          default: api_actor

        - `api_key_id: string`

        - `ip_address: string`

        - `user_agent: string`

      - `UserActor object`

        - `type: optional "user_actor"`

          default: user_actor

        - `email_address: string`

          format: email

        - `ip_address: string`

        - `user_agent: string`

        - `user_id: string`

      - `UnauthenticatedUserActor object`

        - `type: optional "unauthenticated_user_actor"`

          default: unauthenticated_user_actor

        - `ip_address: string`

        - `user_agent: string`

        - `unauthenticated_email_address: optional string or null`

          format: email

      - `AnthropicActor object`

        - `type: optional "anthropic_actor"`

          default: anthropic_actor

        - `email_address: optional string or null`

          format: email

      - `SystemActor object`

        Automated background processing performed by Anthropic systems, acting
        without a user or customer credential.

        - `type: optional "system_actor"`

          default: system_actor

        - `service: optional string or null`

          Name of the automated process that performed the action, when known.

      - `AgentActor object`

        An agent acting under its own identity rather than a user's.

        - `type: optional "agent_actor"`

          default: agent_actor

        - `agent_id: string`

          The agent's ID, such as "cagt_01HX...".

      - `AdminAPIKeyActor object`

        - `type: optional "admin_api_key_actor"`

          default: admin_api_key_actor

        - `admin_api_key_id: string`

        - `ip_address: string`

        - `user_agent: string`

      - `ServiceAccountActor object`

        - `type: optional "service_account_actor"`

          default: service_account_actor

        - `ip_address: string`

        - `service_account_id: string`

        - `user_agent: string`

      - `ScimDirectorySyncActor object`

        - `type: optional "scim_directory_sync_actor"`

          default: scim_directory_sync_actor

        - `directory_id: string`

        - `workos_event_id: string`

        - `idp_connection_type: optional string or null`

      - `FederatedIdentityActor object`

        A federated external workload authenticated via a verified OIDC token.

        Carries the verified issuer, subject, and audience claims from the
        presented JWT.

        - `type: optional "federated_identity_actor"`

          default: federated_identity_actor

        - `issuer: string`

        - `subject: string`

        - `audience: optional array of string`

        - `ip_address: optional string or null`

        - `user_agent: optional string or null`

      - `FederatedActor object`

        An external identity asserted by a trusted provider — a cloud-provider
        gateway or a customer-registered federation issuer — acting without an
        Anthropic-provisioned account or service account.

        - `type: optional "federated_actor"`

          default: federated_actor

        - `provider: Aws or Azure or Gcp or Oidc`

          - `Aws object`

            Asserting party: the AWS account the organization is bound to.

            - `type: optional "aws"`

              default: aws

            - `account_id: string`

            - `signed_principal: string`

              The AWS-signed ARN of the IAM principal that requested the token.

          - `Azure object`

            Asserting party: the Azure subscription the organization is bound to.

            - `type: optional "azure"`

              default: azure

            - `subscription_id: string`

          - `Gcp object`

            Asserting party: the GCP project the organization is bound to.

            - `type: optional "gcp"`

              default: gcp

            - `project_number: string`

          - `Oidc object`

            Asserting party: a customer-registered OIDC federation issuer.

            - `type: optional "oidc"`

              default: oidc

            - `issuer: optional string or null`

              The federation issuer's URL. Null when the presented credential failed verification.

        - `ip_address: optional string or null`

        - `subject: optional string or null`

          The provider's verified identifier for the caller; its form depends on the provider.

        - `user_agent: optional string or null`

      - `AttestedDeviceActor object`

        An attested mobile device authenticated via Apple App Attest.

        - `type: optional "attested_device_actor"`

          default: attested_device_actor

        - `external_client_id: string`

        - `kid_hash: string`

        - `ip_address: optional string or null`

        - `user_agent: optional string or null`

    - `invitee_email: string`

      Email address the share was created for.

    - `resource_id: string`

      Tagged ID of the resource being shared.

    - `resource_type: string`

      The type of resource being shared.

    - `role: string`

      The role that will be granted when the invitee joins the organization.

    - `id: optional string`

      Unique identifier for the activity, e.g. `activity_abcd1234`.

    - `created_at: optional string`

      When this activity occurred.

      format: date-time

    - `organization_id: optional string or null`

      ID of the organization this activity is associated with.

    - `organization_uuid: optional string or null`

      Organization UUID where the activity occurred. Null when the activity is not tied to an organization (for example, login and logout events or calls to the Compliance API).
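
    The feed mixes many activity types, so a client might check an entry's shape before reading its fields. This sketch tests for the required `PendingShareCreated` fields listed above. It assumes `type` is present and does not validate the contents of `actor`; `isPendingShareCreated` is a hypothetical name.

    ```typescript
    // Fields follow the schema above; `actor` is left unvalidated (assumption).
    interface PendingShareCreated {
      type: "pending_share_created";
      actor: object;
      invitee_email: string;
      resource_id: string;
      resource_type: string;
      role: string;
      id?: string;
      created_at?: string;
      organization_id?: string | null;
      organization_uuid?: string | null;
    }

    // Hypothetical type guard: checks `type`, `actor`, and the required strings.
    function isPendingShareCreated(value: unknown): value is PendingShareCreated {
      if (typeof value !== "object" || value === null) return false;
      const record = value as Record<string, unknown>;
      const requiredStrings = ["invitee_email", "resource_id", "resource_type", "role"];
      return (
        record.type === "pending_share_created" &&
        typeof record.actor === "object" &&
        record.actor !== null &&
        requiredStrings.every((field) => typeof record[field] === "string")
      );
    }
    ```

    Optional fields such as `id` and `created_at` are not checked, so an entry that omits them still passes.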

  - `PendingShareRevoked object`

    A pending share of a project or skill was revoked before the invitee joined the organization.

    - `type: optional "pending_share_revoked"`

      default: pending_share_revoked

    - `actor: APIActor or UserActor or UnauthenticatedUserActor or 9 more`

      - `APIActor object`

        - `type: optional "api_actor"`

          default: api_actor

        - `api_key_id: string`

        - `ip_address: string`

        - `user_agent: string`

      - `UserActor object`

        - `type: optional "user_actor"`

          default: user_actor

        - `email_address: string`

          format: email

        - `ip_address: string`

        - `user_agent: string`

        - `user_id: string`

      - `UnauthenticatedUserActor object`

        - `type: optional "unauthenticated_user_actor"`

          default: unauthenticated_user_actor

        - `ip_address: string`

        - `user_agent: string`

        - `unauthenticated_email_address: optional string or null`

          format: email

      - `AnthropicActor object`

        - `type: optional "anthropic_actor"`

          default: anthropic_actor

        - `email_address: optional string or null`

          format: email

      - `SystemActor object`

        Automated background processing performed by Anthropic systems, acting
        without a user or customer credential.

        - `type: optional "system_actor"`

          default: system_actor

        - `service: optional string or null`

          Name of the automated process that performed the action, when known.

      - `AgentActor object`

        An agent acting under its own identity rather than a user's.

        - `type: optional "agent_actor"`

          default: agent_actor

        - `agent_id: string`

          The agent's ID, such as "cagt_01HX...".

      - `AdminAPIKeyActor object`

        - `type: optional "admin_api_key_actor"`

          default: admin_api_key_actor

        - `admin_api_key_id: string`

        - `ip_address: string`

        - `user_agent: string`

      - `ServiceAccountActor object`

        - `type: optional "service_account_actor"`

          default: service_account_actor

        - `ip_address: string`

        - `service_account_id: string`

        - `user_agent: string`

      - `ScimDirectorySyncActor object`

        - `type: optional "scim_directory_sync_actor"`

          default: scim_directory_sync_actor

        - `directory_id: string`

        - `workos_event_id: string`

        - `idp_connection_type: optional string or null`

      - `FederatedIdentityActor object`

        A federated external workload authenticated via a verified OIDC token.

        Carries the verified issuer, subject, and audience claims from the
        presented JWT.

        - `type: optional "federated_identity_actor"`

          default: federated_identity_actor

        - `issuer: string`

        - `subject: string`

        - `audience: optional array of string`

        - `ip_address: optional string or null`

        - `user_agent: optional string or null`

      - `FederatedActor object`

        An external identity asserted by a trusted provider — a cloud-provider
        gateway or a customer-registered federation issuer — acting without an
        Anthropic-provisioned account or service account.

        - `type: optional "federated_actor"`

          default: federated_actor

        - `provider: Aws or Azure or Gcp or Oidc`

          - `Aws object`

            Asserting party: the AWS account the organization is bound to.

            - `type: optional "aws"`

              default: aws

            - `account_id: string`

            - `signed_principal: string`

              The AWS-signed ARN of the IAM principal that requested the token.

          - `Azure object`

            Asserting party: the Azure subscription the organization is bound to.

            - `type: optional "azure"`

              default: azure

            - `subscription_id: string`

          - `Gcp object`

            Asserting party: the GCP project the organization is bound to.

            - `type: optional "gcp"`

              default: gcp

            - `project_number: string`

          - `Oidc object`

            Asserting party: a customer-registered OIDC federation issuer.

            - `type: optional "oidc"`

              default: oidc

            - `issuer: optional string or null`

              The federation issuer's URL. Null when the presented credential failed verification.

        - `ip_address: optional string or null`

        - `subject: optional string or null`

          The provider's verified identifier for the caller; its form depends on the provider.

        - `user_agent: optional string or null`

      - `AttestedDeviceActor object`

        An attested mobile device authenticated via Apple App Attest.

        - `type: optional "attested_device_actor"`

          default: attested_device_actor

        - `external_client_id: string`

        - `kid_hash: string`

        - `ip_address: optional string or null`

        - `user_agent: optional string or null`

    - `invitee_email: string`

      Email address the share was created for.

    - `resource_id: string`

      Tagged ID of the resource that was shared.

    - `resource_type: string`

      The type of resource that was shared.

    - `id: optional string`

      Unique identifier for the activity, e.g. `activity_abcd1234`.

    - `created_at: optional string`

      When this activity occurred.

      format: date-time

    - `organization_id: optional string or null`

      ID of the organization this activity is associated with.

    - `organization_uuid: optional string or null`

      Organization UUID where the activity occurred. Null when the activity is not tied to an organization (for example, login and logout events or calls to the Compliance API).
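
    Created and revoked activities both carry `invitee_email`, `resource_id`, and `resource_type`, so they can be matched against each other. The sketch below replays them in time order to find shares that were never revoked. It matches activities on those three fields and skips any activity without `type` or `created_at`, which the schema marks optional; `ShareEvent` and `unrevokedShares` are hypothetical names.

    ```typescript
    // Hypothetical type; `type` and `created_at` are optional in the schema.
    interface ShareEvent {
      type?: "pending_share_created" | "pending_share_revoked";
      invitee_email: string;
      resource_id: string;
      resource_type: string;
      created_at?: string;
    }

    // Hypothetical helper: returns created events with no later revocation.
    function unrevokedShares(events: ShareEvent[]): ShareEvent[] {
      // Skip incomplete events, then sort oldest first so a revocation follows its creation.
      const ordered = events
        .filter(
          (e): e is Required<ShareEvent> => e.type !== undefined && e.created_at !== undefined,
        )
        .sort((a, b) => Date.parse(a.created_at) - Date.parse(b.created_at));
      const remaining = new Map<string, ShareEvent>();
      for (const event of ordered) {
        // Match created and revoked events on the three fields they both carry.
        const key = JSON.stringify([event.resource_type, event.resource_id, event.invitee_email]);
        if (event.type === "pending_share_created") {
          remaining.set(key, event);
        } else {
          remaining.delete(key);
        }
      }
      return Array.from(remaining.values());
    }
    ```

    The result means "not revoked" rather than "still pending": these two activity types alone don't show whether the invitee has since joined the organization.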

  - `PhoneCodeSent object`

    A user requested a phone verification code.

    - `type: optional "phone_code_sent"`

      default: phone_code_sent

    - `actor: APIActor or UserActor or UnauthenticatedUserActor or 9 more`

      - `APIActor object`

        - `type: optional "api_actor"`

          default: api_actor

        - `api_key_id: string`

        - `ip_address: string`

        - `user_agent: string`

      - `UserActor object`

        - `type: optional "user_actor"`

          default: user_actor

        - `email_address: string`

          format: email

        - `ip_address: string`

        - `user_agent: string`

        - `user_id: string`

      - `UnauthenticatedUserActor object`

        - `type: optional "unauthenticated_user_actor"`

          default: unauthenticated_user_actor

        - `ip_address: string`

        - `user_agent: string`

        - `unauthenticated_email_address: optional string or null`

          format: email

      - `AnthropicActor object`

        - `type: optional "anthropic_actor"`

          default: anthropic_actor

        - `email_address: optional string or null`

          format: email

      - `SystemActor object`

        Automated background processing performed by Anthropic systems, acting
        without a user or customer credential.

        - `type: optional "system_actor"`

          default: system_actor

        - `service: optional string or null`

          Name of the automated process that performed the action, when known.

      - `AgentActor object`

        An agent acting under its own identity rather than a user's.

        - `type: optional "agent_actor"`

          default: agent_actor

        - `agent_id: string`

          The agent's ID, such as "cagt_01HX...".

      - `AdminAPIKeyActor object`

        - `type: optional "admin_api_key_actor"`

          default: admin_api_key_actor

        - `admin_api_key_id: string`

        - `ip_address: string`

        - `user_agent: string`

      - `ServiceAccountActor object`

        - `type: optional "service_account_actor"`

          default: service_account_actor

        - `ip_address: string`

        - `service_account_id: string`

        - `user_agent: string`

      - `ScimDirectorySyncActor object`

        - `type: optional "scim_directory_sync_actor"`

          default: scim_directory_sync_actor

        - `directory_id: string`

        - `workos_event_id: string`

        - `idp_connection_type: optional string or null`

      - `FederatedIdentityActor object`

        A federated external workload authenticated via a verified OIDC token.

        Carries the verified issuer, subject, and audience claims from the
        presented JWT.

        - `type: optional "federated_identity_actor"`

          default: federated_identity_actor

        - `issuer: string`

        - `subject: string`

        - `audience: optional array of string`

        - `ip_address: optional string or null`

        - `user_agent: optional string or null`

      - `FederatedActor object`

        An external identity asserted by a trusted provider — a cloud-provider
        gateway or a customer-registered federation issuer — acting without an
        Anthropic-provisioned account or service account.

        - `type: optional "federated_actor"`

          default: federated_actor

        - `provider: Aws or Azure or Gcp or Oidc`

          - `Aws object`

            Asserting party: the AWS account the organization is bound to.

            - `type: optional "aws"`

              default: aws

            - `account_id: string`

            - `signed_principal: string`

              The AWS-signed ARN of the IAM principal that requested the token.

          - `Azure object`

            Asserting party: the Azure subscription the organization is bound to.

            - `type: optional "azure"`

              default: azure

            - `subscription_id: string`

          - `Gcp object`

            Asserting party: the GCP project the organization is bound to.

            - `type: optional "gcp"`

              default: gcp

            - `project_number: string`

          - `Oidc object`

            Asserting party: a customer-registered OIDC federation issuer.

            - `type: optional "oidc"`

              default: oidc

            - `issuer: optional string or null`

              The federation issuer's URL. Null when the presented credential failed verification.

        - `ip_address: optional string or null`

        - `subject: optional string or null`

          The provider's verified identifier for the caller; its form depends on the provider.

        - `user_agent: optional string or null`

      - `AttestedDeviceActor object`

        An attested mobile device authenticated via Apple App Attest.

        - `type: optional "attested_device_actor"`

          default: attested_device_actor

        - `external_client_id: string`

        - `kid_hash: string`

        - `ip_address: optional string or null`

        - `user_agent: optional string or null`

    - `id: optional string`

      Unique identifier for the activity, e.g. `activity_abcd1234`.

    - `created_at: optional string`

      When this activity occurred.

      format: date-time

    - `organization_id: optional string or null`

      ID of the organization this activity is associated with.

    - `organization_uuid: optional string or null`

      Organization UUID where the activity occurred. Null when the activity is not tied to an organization (for example, login and logout events or calls to the Compliance API).
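
    To review phone verification activity on its own, a request can filter with `activity_types[]`. A minimal sketch of building the request path follows. It assumes the filter accepts the same strings as the `type` field and that multiple values are sent by repeating the parameter; `activitiesPath` is a hypothetical name.

    ```typescript
    // Hypothetical helper: builds the path and query string for the list endpoint.
    function activitiesPath(activityTypes: string[]): string {
      const path = "/v1/compliance/activities";
      const key = encodeURIComponent("activity_types[]");
      // Assumption: array values are sent by repeating the parameter.
      const query = activityTypes
        .map((activityType) => `${key}=${encodeURIComponent(activityType)}`)
        .join("&");
      return query ? `${path}?${query}` : path;
    }

    // Assumption: filter values match the `type` strings in the response.
    console.log(activitiesPath(["phone_code_sent", "phone_code_verified"]));
    ```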

  - `PhoneCodeVerified object`

    A user successfully verified their phone verification code.

    - `type: optional "phone_code_verified"`

      default: phone_code_verified

    - `actor: APIActor or UserActor or UnauthenticatedUserActor or 9 more`

      - `APIActor object`

        - `type: optional "api_actor"`

          default: api_actor

        - `api_key_id: string`

        - `ip_address: string`

        - `user_agent: string`

      - `UserActor object`

        - `type: optional "user_actor"`

          default: user_actor

        - `email_address: string`

          format: email

        - `ip_address: string`

        - `user_agent: string`

        - `user_id: string`

      - `UnauthenticatedUserActor object`

        - `type: optional "unauthenticated_user_actor"`

          default: unauthenticated_user_actor

        - `ip_address: string`

        - `user_agent: string`

        - `unauthenticated_email_address: optional string or null`

          format: email

      - `AnthropicActor object`

        - `type: optional "anthropic_actor"`

          default: anthropic_actor

        - `email_address: optional string or null`

          format: email

      - `SystemActor object`

        Automated background processing performed by Anthropic systems, acting
        without a user or customer credential.

        - `type: optional "system_actor"`

          default: system_actor

        - `service: optional string or null`

          Name of the automated process that performed the action, when known.

      - `AgentActor object`

        An agent acting under its own identity rather than a user's.

        - `type: optional "agent_actor"`

          default: agent_actor

        - `agent_id: string`

          The agent's ID, such as "cagt_01HX...".

      - `AdminAPIKeyActor object`

        - `type: optional "admin_api_key_actor"`

          default: admin_api_key_actor

        - `admin_api_key_id: string`

        - `ip_address: string`

        - `user_agent: string`

      - `ServiceAccountActor object`

        - `type: optional "service_account_actor"`

          default: service_account_actor

        - `ip_address: string`

        - `service_account_id: string`

        - `user_agent: string`

      - `ScimDirectorySyncActor object`

        - `type: optional "scim_directory_sync_actor"`

          default: scim_directory_sync_actor

        - `directory_id: string`

        - `workos_event_id: string`

        - `idp_connection_type: optional string or null`

      - `FederatedIdentityActor object`

        A federated external workload authenticated via a verified OIDC token.

        Carries the verified issuer, subject, and audience claims from the
        presented JWT.

        - `type: optional "federated_identity_actor"`

          default: federated_identity_actor

        - `issuer: string`

        - `subject: string`

        - `audience: optional array of string`

        - `ip_address: optional string or null`

        - `user_agent: optional string or null`

      - `FederatedActor object`

        An external identity asserted by a trusted provider — a cloud-provider
        gateway or a customer-registered federation issuer — acting without an
        Anthropic-provisioned account or service account.

        - `type: optional "federated_actor"`

          default: federated_actor

        - `provider: Aws or Azure or Gcp or Oidc`

          - `Aws object`

            Asserting party: the AWS account the organization is bound to.

            - `type: optional "aws"`

              default: aws

            - `account_id: string`

            - `signed_principal: string`

              The AWS-signed ARN of the IAM principal that requested the token.

          - `Azure object`

            Asserting party: the Azure subscription the organization is bound to.

            - `type: optional "azure"`

              default: azure

            - `subscription_id: string`

          - `Gcp object`

            Asserting party: the GCP project the organization is bound to.

            - `type: optional "gcp"`

              default: gcp

            - `project_number: string`

          - `Oidc object`

            Asserting party: a customer-registered OIDC federation issuer.

            - `type: optional "oidc"`

              default: oidc

            - `issuer: optional string or null`

              The federation issuer's URL. Null when the presented credential failed verification.

        - `ip_address: optional string or null`

        - `subject: optional string or null`

          The provider's verified identifier for the caller; its form depends on the provider.

        - `user_agent: optional string or null`

      - `AttestedDeviceActor object`

        An attested mobile device authenticated via Apple App Attest.

        - `type: optional "attested_device_actor"`

          default: attested_device_actor

        - `external_client_id: string`

        - `kid_hash: string`

        - `ip_address: optional string or null`

        - `user_agent: optional string or null`

    - `id: optional string`

      Unique identifier for the activity, e.g. "activity_abcd1234".

    - `created_at: optional string`

      When this activity occurred.

      format: date-time

    - `organization_id: optional string or null`

      ID of the organization this activity is associated with.

    - `organization_uuid: optional string or null`

      UUID of the organization where the activity occurred. Null when the activity is not tied to an organization (for example, login and logout events or calls to the Compliance API).
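
    The `actor` variants carry different sets of fields, so a consumer usually branches on `type`. The following is a minimal sketch that also handles a missing `type`, which the schema marks optional. The `Actor` type lists only the fields used here, and `actorLabel` and its label format are hypothetical.

    ```typescript
    // Hypothetical, trimmed view of the actor variants.
    // `type` is optional in the schema.
    type Actor =
      | { type?: "api_actor"; api_key_id: string }
      | { type?: "user_actor"; email_address: string }
      | { type?: "unauthenticated_user_actor"; ip_address: string; unauthenticated_email_address?: string | null }
      | { type?: "anthropic_actor"; email_address?: string | null }
      | { type?: "system_actor"; service?: string | null }
      | { type?: "agent_actor"; agent_id: string }
      | { type?: "admin_api_key_actor"; admin_api_key_id: string }
      | { type?: "service_account_actor"; service_account_id: string }
      | { type?: "scim_directory_sync_actor"; directory_id: string }
      | { type?: "federated_identity_actor"; issuer: string; subject: string }
      | { type?: "federated_actor"; subject?: string | null }
      | { type?: "attested_device_actor"; external_client_id: string };

    // Hypothetical helper: returns a short "kind:identifier" label.
    // Missing or null identifiers fall back to another field or to "unknown".
    function actorLabel(actor: Actor): string {
      switch (actor.type) {
        case "api_actor":
          return `api_key:${actor.api_key_id}`;
        case "user_actor":
          return `user:${actor.email_address}`;
        case "unauthenticated_user_actor":
          return `unauthenticated:${actor.unauthenticated_email_address ?? actor.ip_address}`;
        case "anthropic_actor":
          return `anthropic:${actor.email_address ?? "unknown"}`;
        case "system_actor":
          return `system:${actor.service ?? "unknown"}`;
        case "agent_actor":
          return `agent:${actor.agent_id}`;
        case "admin_api_key_actor":
          return `admin_api_key:${actor.admin_api_key_id}`;
        case "service_account_actor":
          return `service_account:${actor.service_account_id}`;
        case "scim_directory_sync_actor":
          return `scim:${actor.directory_id}`;
        case "federated_identity_actor":
          return `federated_identity:${actor.issuer}#${actor.subject}`;
        case "federated_actor":
          return `federated:${actor.subject ?? "unknown"}`;
        case "attested_device_actor":
          return `device:${actor.external_client_id}`;
        default:
          return "unknown";
      }
    }
    ```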

  - `PlatformAgentArchived object`

    An agent was archived on the API platform.

    - `type: optional "platform_agent_archived"`

      default: platform_agent_archived

    - `actor: APIActor or UserActor or UnauthenticatedUserActor or 9 more`

      - `APIActor object`

        - `type: optional "api_actor"`

          default: api_actor

        - `api_key_id: string`

        - `ip_address: string`

        - `user_agent: string`

      - `UserActor object`

        - `type: optional "user_actor"`

          default: user_actor

        - `email_address: string`

          format: email

        - `ip_address: string`

        - `user_agent: string`

        - `user_id: string`

      - `UnauthenticatedUserActor object`

        - `type: optional "unauthenticated_user_actor"`

          default: unauthenticated_user_actor

        - `ip_address: string`

        - `user_agent: string`

        - `unauthenticated_email_address: optional string or null`

          format: email

      - `AnthropicActor object`

        - `type: optional "anthropic_actor"`

          default: anthropic_actor

        - `email_address: optional string or null`

          format: email

      - `SystemActor object`

        Automated background processing performed by Anthropic systems, acting
        without a user or customer credential.

        - `type: optional "system_actor"`

          default: system_actor

        - `service: optional string or null`

          Name of the automated process that performed the action, when known.

      - `AgentActor object`

        An agent acting under its own identity rather than a user's.

        - `type: optional "agent_actor"`

          default: agent_actor

        - `agent_id: string`

          The agent's ID, such as "cagt_01HX...".

      - `AdminAPIKeyActor object`

        - `type: optional "admin_api_key_actor"`

          default: admin_api_key_actor

        - `admin_api_key_id: string`

        - `ip_address: string`

        - `user_agent: string`

      - `ServiceAccountActor object`

        - `type: optional "service_account_actor"`

          default: service_account_actor

        - `ip_address: string`

        - `service_account_id: string`

        - `user_agent: string`

      - `ScimDirectorySyncActor object`

        - `type: optional "scim_directory_sync_actor"`

          default: scim_directory_sync_actor

        - `directory_id: string`

        - `workos_event_id: string`

        - `idp_connection_type: optional string or null`

      - `FederatedIdentityActor object`

        A federated external workload authenticated via a verified OIDC token.

        Carries the verified issuer, subject, and audience claims from the
        presented JWT.

        - `type: optional "federated_identity_actor"`

          default: federated_identity_actor

        - `issuer: string`

        - `subject: string`

        - `audience: optional array of string`

        - `ip_address: optional string or null`

        - `user_agent: optional string or null`

      - `FederatedActor object`

        An external identity asserted by a trusted provider — a cloud-provider
        gateway or a customer-registered federation issuer — acting without an
        Anthropic-provisioned account or service account.

        - `type: optional "federated_actor"`

          default: federated_actor

        - `provider: Aws or Azure or Gcp or Oidc`

          - `Aws object`

            Asserting party: the AWS account the organization is bound to.

            - `type: optional "aws"`

              default: aws

            - `account_id: string`

            - `signed_principal: string`

              The AWS-signed ARN of the IAM principal that requested the token.

          - `Azure object`

            Asserting party: the Azure subscription the organization is bound to.

            - `type: optional "azure"`

              default: azure

            - `subscription_id: string`

          - `Gcp object`

            Asserting party: the GCP project the organization is bound to.

            - `type: optional "gcp"`

              default: gcp

            - `project_number: string`

          - `Oidc object`

            Asserting party: a customer-registered OIDC federation issuer.

            - `type: optional "oidc"`

              default: oidc

            - `issuer: optional string or null`

              The federation issuer's URL. Null when the presented credential failed verification.

        - `ip_address: optional string or null`

        - `subject: optional string or null`

          The provider's verified identifier for the caller; its form depends on the provider.

        - `user_agent: optional string or null`

      - `AttestedDeviceActor object`

        An attested mobile device authenticated via Apple App Attest.

        - `type: optional "attested_device_actor"`

          default: attested_device_actor

        - `external_client_id: string`

        - `kid_hash: string`

        - `ip_address: optional string or null`

        - `user_agent: optional string or null`

    - `agent_id: string`

      ID of the agent that was archived, e.g. "agent_01HX...".

    - `id: optional string`

      Unique identifier for the activity, e.g. "activity_abcd1234".

    - `created_at: optional string`

      When this activity occurred.

      format: date-time

    - `organization_id: optional string or null`

      ID of the organization this activity is associated with.

    - `organization_uuid: optional string or null`

      UUID of the organization where the activity occurred. Null when the activity is not tied to an organization (for example, login and logout events or calls to the Compliance API).

    - `workspace_id: optional string or null`

      Tagged workspace ID, e.g. "wrkspc_01HX...". Optional because org-scoped credentials may not resolve a workspace at request time.
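
    This activity can contain two fields named `agent_id`: the top-level one identifies the archived agent, while `actor.agent_id` identifies the agent that performed the action when the actor is an `AgentActor`. A minimal sketch of keeping them apart, assuming `actor.type` is present. The `ArchiveActivity` type, the `archiveParties` helper, and the sample values are hypothetical.

    ```typescript
    // Hypothetical, trimmed view of a platform_agent_archived activity.
    interface ArchiveActivity {
      type?: "platform_agent_archived";
      actor: { type?: string; agent_id?: string };
      agent_id: string;
    }

    // Hypothetical helper: separates the archived agent from the acting agent.
    // Assumption: `actor.type` is present; otherwise `actingAgent` is null.
    function archiveParties(activity: ArchiveActivity): {
      archivedAgent: string;
      actingAgent: string | null;
    } {
      const { actor } = activity;
      return {
        archivedAgent: activity.agent_id,
        actingAgent: actor.type === "agent_actor" ? actor.agent_id ?? null : null,
      };
    }

    // Placeholder IDs, not real data.
    const sampleArchive: ArchiveActivity = {
      type: "platform_agent_archived",
      actor: { type: "agent_actor", agent_id: "cagt_example" },
      agent_id: "agent_example",
    };
    console.log(archiveParties(sampleArchive));
    ```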

  - `PlatformAgentCreated object`

    An agent was created on the API platform.

    - `type: optional "platform_agent_created"`

      default: platform_agent_created

    - `actor: APIActor or UserActor or UnauthenticatedUserActor or 9 more`

      - `APIActor object`

        - `type: optional "api_actor"`

          default: api_actor

        - `api_key_id: string`

        - `ip_address: string`

        - `user_agent: string`

      - `UserActor object`

        - `type: optional "user_actor"`

          default: user_actor

        - `email_address: string`

          format: email

        - `ip_address: string`

        - `user_agent: string`

        - `user_id: string`

      - `UnauthenticatedUserActor object`

        - `type: optional "unauthenticated_user_actor"`

          default: unauthenticated_user_actor

        - `ip_address: string`

        - `user_agent: string`

        - `unauthenticated_email_address: optional string or null`

          format: email

      - `AnthropicActor object`

        - `type: optional "anthropic_actor"`

          default: anthropic_actor

        - `email_address: optional string or null`

          format: email

      - `SystemActor object`

        Automated background processing performed by Anthropic systems, acting
        without a user or customer credential.

        - `type: optional "system_actor"`

          default: system_actor

        - `service: optional string or null`

          Name of the automated process that performed the action, when known.

      - `AgentActor object`

        An agent acting under its own identity rather than a user's.

        - `type: optional "agent_actor"`

          default: agent_actor

        - `agent_id: string`

          The agent's ID, such as "cagt_01HX...".

      - `AdminAPIKeyActor object`

        - `type: optional "admin_api_key_actor"`

          default: admin_api_key_actor

        - `admin_api_key_id: string`

        - `ip_address: string`

        - `user_agent: string`

      - `ServiceAccountActor object`

        - `type: optional "service_account_actor"`

          default: service_account_actor

        - `ip_address: string`

        - `service_account_id: string`

        - `user_agent: string`

      - `ScimDirectorySyncActor object`

        - `type: optional "scim_directory_sync_actor"`

          default: scim_directory_sync_actor

        - `directory_id: string`

        - `workos_event_id: string`

        - `idp_connection_type: optional string or null`

      - `FederatedIdentityActor object`

        A federated external workload authenticated via a verified OIDC token.

        Carries the verified issuer, subject, and audience claims from the
        presented JWT.

        - `type: optional "federated_identity_actor"`

          default: federated_identity_actor

        - `issuer: string`

        - `subject: string`

        - `audience: optional array of string`

        - `ip_address: optional string or null`

        - `user_agent: optional string or null`

      - `FederatedActor object`

        An external identity asserted by a trusted provider — a cloud-provider
        gateway or a customer-registered federation issuer — acting without an
        Anthropic-provisioned account or service account.

        - `type: optional "federated_actor"`

          default: federated_actor

        - `provider: Aws or Azure or Gcp or Oidc`

          - `Aws object`

            Asserting party: the AWS account the organization is bound to.

            - `type: optional "aws"`

              default: aws

            - `account_id: string`

            - `signed_principal: string`

              The AWS-signed ARN of the IAM principal that requested the token.

          - `Azure object`

            Asserting party: the Azure subscription the organization is bound to.

            - `type: optional "azure"`

              default: azure

            - `subscription_id: string`

          - `Gcp object`

            Asserting party: the GCP project the organization is bound to.

            - `type: optional "gcp"`

              default: gcp

            - `project_number: string`

          - `Oidc object`

            Asserting party: a customer-registered OIDC federation issuer.

            - `type: optional "oidc"`

              default: oidc

            - `issuer: optional string or null`

              The federation issuer's URL. Null when the presented credential failed verification.

        - `ip_address: optional string or null`

        - `subject: optional string or null`

          The provider's verified identifier for the caller; its form depends on the provider.

        - `user_agent: optional string or null`

      - `AttestedDeviceActor object`

        An attested mobile device authenticated via Apple App Attest.

        - `type: optional "attested_device_actor"`

          default: attested_device_actor

        - `external_client_id: string`

        - `kid_hash: string`

        - `ip_address: optional string or null`

        - `user_agent: optional string or null`

    - `agent_id: string`

      ID of the agent that was created, e.g. "agent_01HX...".

    - `id: optional string`

      Unique identifier for the activity, e.g. "activity_abcd1234".

    - `created_at: optional string`

      When this activity occurred.

      format: date-time

    - `organization_id: optional string or null`

      ID of the organization this activity is associated with.

    - `organization_uuid: optional string or null`

      UUID of the organization where the activity occurred. Null when the activity is not tied to an organization (for example, login and logout events or calls to the Compliance API).

    - `workspace_id: optional string or null`

      Tagged workspace ID, e.g. "wrkspc_01HX...". Optional because org-scoped credentials may not resolve a workspace at request time.
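
    When the actor is a `FederatedActor`, its `provider` object names the asserting party, and the identifying field differs per provider. A minimal sketch of reading it, which also handles a missing `provider.type` because the schema marks it optional. The `Provider` type, the `assertingParty` helper, and its labels are hypothetical.

    ```typescript
    // Hypothetical view of the `provider` variants.
    // `type` is optional in the schema.
    type Provider =
      | { type?: "aws"; account_id: string; signed_principal: string }
      | { type?: "azure"; subscription_id: string }
      | { type?: "gcp"; project_number: string }
      | { type?: "oidc"; issuer?: string | null };

    // Hypothetical helper: labels the party that asserted the identity.
    function assertingParty(provider: Provider): string {
      switch (provider.type) {
        case "aws":
          return `aws:${provider.account_id}`;
        case "azure":
          return `azure:${provider.subscription_id}`;
        case "gcp":
          return `gcp:${provider.project_number}`;
        case "oidc":
          // A null issuer means the presented credential failed verification.
          if (provider.issuer === null) return "oidc:verification_failed";
          // An absent issuer has no documented meaning, so it is labeled unknown.
          return `oidc:${provider.issuer ?? "unknown"}`;
        default:
          return "unknown";
      }
    }
    ```

    The sketch treats a null `issuer` and an absent `issuer` separately because only the null case has a documented meaning.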

  - `PlatformAgentDeleted object`

    An agent was deleted from the API platform.

    - `type: optional "platform_agent_deleted"`

      default: platform_agent_deleted

    - `actor: APIActor or UserActor or UnauthenticatedUserActor or 9 more`

      - `APIActor object`

        - `type: optional "api_actor"`

          default: api_actor

        - `api_key_id: string`

        - `ip_address: string`

        - `user_agent: string`

      - `UserActor object`

        - `type: optional "user_actor"`

          default: user_actor

        - `email_address: string`

          format: email

        - `ip_address: string`

        - `user_agent: string`

        - `user_id: string`

      - `UnauthenticatedUserActor object`

        - `type: optional "unauthenticated_user_actor"`

          default: unauthenticated_user_actor

        - `ip_address: string`

        - `user_agent: string`

        - `unauthenticated_email_address: optional string or null`

          format: email

      - `AnthropicActor object`

        - `type: optional "anthropic_actor"`

          default: anthropic_actor

        - `email_address: optional string or null`

          format: email

      - `SystemActor object`

        Automated background processing performed by Anthropic systems, acting
        without a user or customer credential.

        - `type: optional "system_actor"`

          default: system_actor

        - `service: optional string or null`

          Name of the automated process that performed the action, when known.

      - `AgentActor object`

        An agent acting under its own identity rather than a user's.

        - `type: optional "agent_actor"`

          default: agent_actor

        - `agent_id: string`

          The agent's ID, such as "cagt_01HX...".

      - `AdminAPIKeyActor object`

        - `type: optional "admin_api_key_actor"`

          default: admin_api_key_actor

        - `admin_api_key_id: string`

        - `ip_address: string`

        - `user_agent: string`

      - `ServiceAccountActor object`

        - `type: optional "service_account_actor"`

          default: service_account_actor

        - `ip_address: string`

        - `service_account_id: string`

        - `user_agent: string`

      - `ScimDirectorySyncActor object`

        - `type: optional "scim_directory_sync_actor"`

          default: scim_directory_sync_actor

        - `directory_id: string`

        - `workos_event_id: string`

        - `idp_connection_type: optional string or null`

      - `FederatedIdentityActor object`

        A federated external workload authenticated via a verified OIDC token.

        Carries the verified issuer, subject, and audience claims from the
        presented JWT.

        - `type: optional "federated_identity_actor"`

          default: federated_identity_actor

        - `issuer: string`

        - `subject: string`

        - `audience: optional array of string`

        - `ip_address: optional string or null`

        - `user_agent: optional string or null`

      - `FederatedActor object`

        An external identity asserted by a trusted provider — a cloud-provider
        gateway or a customer-registered federation issuer — acting without an
        Anthropic-provisioned account or service account.

        - `type: optional "federated_actor"`

          default: federated_actor

        - `provider: Aws or Azure or Gcp or Oidc`

          - `Aws object`

            Asserting party: the AWS account the organization is bound to.

            - `type: optional "aws"`

              default: aws

            - `account_id: string`

            - `signed_principal: string`

              The AWS-signed ARN of the IAM principal that requested the token.

          - `Azure object`

            Asserting party: the Azure subscription the organization is bound to.

            - `type: optional "azure"`

              default: azure

            - `subscription_id: string`

          - `Gcp object`

            Asserting party: the GCP project the organization is bound to.

            - `type: optional "gcp"`

              default: gcp

            - `project_number: string`

          - `Oidc object`

            Asserting party: a customer-registered OIDC federation issuer.

            - `type: optional "oidc"`

              default: oidc

            - `issuer: optional string or null`

              The federation issuer's URL. Null when the presented credential failed verification.

        - `ip_address: optional string or null`

        - `subject: optional string or null`

          The provider's verified identifier for the caller; its form depends on the provider.

        - `user_agent: optional string or null`

      - `AttestedDeviceActor object`

        An attested mobile device authenticated via Apple App Attest.

        - `type: optional "attested_device_actor"`

          default: attested_device_actor

        - `external_client_id: string`

        - `kid_hash: string`

        - `ip_address: optional string or null`

        - `user_agent: optional string or null`

    - `agent_id: string`

      ID of the agent that was deleted, e.g. "agent_01HX...".

    - `id: optional string`

      Unique identifier for the activity, e.g. "activity_abcd1234".

    - `created_at: optional string`

      When this activity occurred.

      format: date-time

    - `organization_id: optional string or null`

      ID of the organization this activity is associated with.

    - `organization_uuid: optional string or null`

      UUID of the organization where the activity occurred. Null when the activity is not tied to an organization (for example, login and logout events or calls to the Compliance API).

    - `workspace_id: optional string or null`

      Tagged workspace ID, e.g. "wrkspc_01HX...". Optional because org-scoped credentials may not resolve a workspace at request time.
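
    The created, archived, and deleted activities all identify the agent by `agent_id`, so they can be combined to find the most recent of these three events per agent. A minimal sketch that skips activities without `type` or `created_at`, which the schema marks optional. `AgentActivity` and `latestAgentActivity` are hypothetical names.

    ```typescript
    // Hypothetical, trimmed view of three platform agent activities.
    // `type` and `created_at` are optional in the schema.
    interface AgentActivity {
      type?: "platform_agent_created" | "platform_agent_archived" | "platform_agent_deleted";
      agent_id: string;
      created_at?: string;
    }

    // Hypothetical helper: maps each agent ID to its most recent activity type.
    function latestAgentActivity(
      activities: AgentActivity[],
    ): Record<string, NonNullable<AgentActivity["type"]>> {
      // Activities without a type or a date are skipped.
      const dated = activities.filter(
        (a): a is Required<AgentActivity> => a.type !== undefined && a.created_at !== undefined,
      );
      // Sort oldest first so that later activities overwrite earlier ones.
      dated.sort((a, b) => Date.parse(a.created_at) - Date.parse(b.created_at));

      const latest: Record<string, NonNullable<AgentActivity["type"]>> = {};
      for (const activity of dated) {
        latest[activity.agent_id] = activity.type;
      }
      return latest;
    }
    ```

    Sorting locally keeps the result independent of the order in which activities were fetched.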

  - `PlatformAgentDeploymentArchived object`

    An agent deployment was archived on the API platform.

    - `type: optional "platform_agent_deployment_archived"`

      default: platform_agent_deployment_archived

    - `actor: APIActor or UserActor or UnauthenticatedUserActor or 9 more`

      - `APIActor object`

        - `type: optional "api_actor"`

          default: api_actor

        - `api_key_id: string`

        - `ip_address: string`

        - `user_agent: string`

      - `UserActor object`

        - `type: optional "user_actor"`

          default: user_actor

        - `email_address: string`

          format: email

        - `ip_address: string`

        - `user_agent: string`

        - `user_id: string`

      - `UnauthenticatedUserActor object`

        - `type: optional "unauthenticated_user_actor"`

          default: unauthenticated_user_actor

        - `ip_address: string`

        - `user_agent: string`

        - `unauthenticated_email_address: optional string or null`

          format: email

      - `AnthropicActor object`

        - `type: optional "anthropic_actor"`

          default: anthropic_actor

        - `email_address: optional string or null`

          format: email

      - `SystemActor object`

        Automated background processing performed by Anthropic systems, acting
        without a user or customer credential.

        - `type: optional "system_actor"`

          default: system_actor

        - `service: optional string or null`

          Name of the automated process that performed the action, when known.

      - `AgentActor object`

        An agent acting under its own identity rather than a user's.

        - `type: optional "agent_actor"`

          default: agent_actor

        - `agent_id: string`

          The agent's ID, such as "cagt_01HX...".

      - `AdminAPIKeyActor object`

        - `type: optional "admin_api_key_actor"`

          default: admin_api_key_actor

        - `admin_api_key_id: string`

        - `ip_address: string`

        - `user_agent: string`

      - `ServiceAccountActor object`

        - `type: optional "service_account_actor"`

          default: service_account_actor

        - `ip_address: string`

        - `service_account_id: string`

        - `user_agent: string`

      - `ScimDirectorySyncActor object`

        - `type: optional "scim_directory_sync_actor"`

          default: scim_directory_sync_actor

        - `directory_id: string`

        - `workos_event_id: string`

        - `idp_connection_type: optional string or null`

      - `FederatedIdentityActor object`

        A federated external workload authenticated via a verified OIDC token.

        Carries the verified issuer, subject, and audience claims from the
        presented JWT.

        - `type: optional "federated_identity_actor"`

          default: federated_identity_actor

        - `issuer: string`

        - `subject: string`

        - `audience: optional array of string`

        - `ip_address: optional string or null`

        - `user_agent: optional string or null`

      - `FederatedActor object`

        An external identity asserted by a trusted provider — a cloud-provider
        gateway or a customer-registered federation issuer — acting without an
        Anthropic-provisioned account or service account.

        - `type: optional "federated_actor"`

          default: federated_actor

        - `provider: Aws or Azure or Gcp or Oidc`

          - `Aws object`

            Asserting party: the AWS account the organization is bound to.

            - `type: optional "aws"`

              default: aws

            - `account_id: string`

            - `signed_principal: string`

              The AWS-signed ARN of the IAM principal that requested the token.

          - `Azure object`

            Asserting party: the Azure subscription the organization is bound to.

            - `type: optional "azure"`

              default: azure

            - `subscription_id: string`

          - `Gcp object`

            Asserting party: the GCP project the organization is bound to.

            - `type: optional "gcp"`

              default: gcp

            - `project_number: string`

          - `Oidc object`

            Asserting party: a customer-registered OIDC federation issuer.

            - `type: optional "oidc"`

              default: oidc

            - `issuer: optional string or null`

              The federation issuer's URL. Null when the presented credential failed verification.

        - `ip_address: optional string or null`

        - `subject: optional string or null`

          The provider's verified identifier for the caller; its form depends on the provider.

        - `user_agent: optional string or null`

      - `AttestedDeviceActor object`

        An attested mobile device authenticated via Apple App Attest.

        - `type: optional "attested_device_actor"`

          default: attested_device_actor

        - `external_client_id: string`

        - `kid_hash: string`

        - `ip_address: optional string or null`

        - `user_agent: optional string or null`

    - `deployment_id: string`

      ID of the agent deployment that was archived, e.g. "depl_01HX...".

    - `id: optional string`

      Unique identifier for the activity, e.g. "activity_abcd1234".

    - `created_at: optional string`

      When this activity occurred.

      format: date-time

    - `organization_id: optional string or null`

      ID of the organization this activity is associated with.

    - `organization_uuid: optional string or null`

      UUID of the organization where the activity occurred. Null when the activity is not tied to an organization (for example, login and logout events or calls to the Compliance API).

    - `workspace_id: optional string or null`

      Tagged workspace ID, e.g. "wrkspc_01HX...". Optional because org-scoped credentials may not resolve a workspace at request time.
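
    Because `workspace_id` can be null or absent, a per-workspace report needs a place for activities that have no resolved workspace. A minimal sketch; `DeploymentActivity`, `deploymentsByWorkspace`, and the `"unresolved"` bucket name are hypothetical.

    ```typescript
    // Hypothetical, trimmed view of a deployment activity.
    interface DeploymentActivity {
      deployment_id: string;
      workspace_id?: string | null;
    }

    // Hypothetical helper: groups deployment IDs by workspace ID.
    function deploymentsByWorkspace(
      activities: DeploymentActivity[],
    ): Record<string, string[]> {
      const groups: Record<string, string[]> = {};
      for (const activity of activities) {
        // Null and absent workspace IDs share one bucket (name is an assumption).
        const key = activity.workspace_id ?? "unresolved";
        if (groups[key] === undefined) {
          groups[key] = [];
        }
        groups[key].push(activity.deployment_id);
      }
      return groups;
    }
    ```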

  - `PlatformAgentDeploymentCreated object`

    An agent deployment was created on the API platform.

    - `type: optional "platform_agent_deployment_created"`

      default: platform_agent_deployment_created

    - `actor: APIActor or UserActor or UnauthenticatedUserActor or 9 more`

      - `APIActor object`

        - `type: optional "api_actor"`

          default: api_actor

        - `api_key_id: string`

        - `ip_address: string`

        - `user_agent: string`

      - `UserActor object`

        - `type: optional "user_actor"`

          default: user_actor

        - `email_address: string`

          format: email

        - `ip_address: string`

        - `user_agent: string`

        - `user_id: string`

      - `UnauthenticatedUserActor object`

        - `type: optional "unauthenticated_user_actor"`

          default: unauthenticated_user_actor

        - `ip_address: string`

        - `user_agent: string`

        - `unauthenticated_email_address: optional string or null`

          format: email

      - `AnthropicActor object`

        - `type: optional "anthropic_actor"`

          default: anthropic_actor

        - `email_address: optional string or null`

          format: email

      - `SystemActor object`

        Automated background processing performed by Anthropic systems, acting
        without a user or customer credential.

        - `type: optional "system_actor"`

          default: system_actor

        - `service: optional string or null`

          Name of the automated process that performed the action, when known.

      - `AgentActor object`

        An agent acting under its own identity rather than a user's.

        - `type: optional "agent_actor"`

          default: agent_actor

        - `agent_id: string`

          The agent's ID, such as "cagt_01HX...".

      - `AdminAPIKeyActor object`

        - `type: optional "admin_api_key_actor"`

          default: admin_api_key_actor

        - `admin_api_key_id: string`

        - `ip_address: string`

        - `user_agent: string`

      - `ServiceAccountActor object`

        - `type: optional "service_account_actor"`

          default: service_account_actor

        - `ip_address: string`

        - `service_account_id: string`

        - `user_agent: string`

      - `ScimDirectorySyncActor object`

        - `type: optional "scim_directory_sync_actor"`

          default: scim_directory_sync_actor

        - `directory_id: string`

        - `workos_event_id: string`

        - `idp_connection_type: optional string or null`

      - `FederatedIdentityActor object`

        A federated external workload authenticated via a verified OIDC token.

        Carries the verified issuer, subject, and audience claims from the
        presented JWT.

        - `type: optional "federated_identity_actor"`

          default: federated_identity_actor

        - `issuer: string`

        - `subject: string`

        - `audience: optional array of string`

        - `ip_address: optional string or null`

        - `user_agent: optional string or null`

      - `FederatedActor object`

        An external identity asserted by a trusted provider — a cloud-provider
        gateway or a customer-registered federation issuer — acting without an
        Anthropic-provisioned account or service account.

        - `type: optional "federated_actor"`

          default: federated_actor

        - `provider: Aws or Azure or Gcp or Oidc`

          - `Aws object`

            Asserting party: the AWS account the organization is bound to.

            - `type: optional "aws"`

              default: aws

            - `account_id: string`

            - `signed_principal: string`

              The AWS-signed ARN of the IAM principal that requested the token.

          - `Azure object`

            Asserting party: the Azure subscription the organization is bound to.

            - `type: optional "azure"`

              default: azure

            - `subscription_id: string`

          - `Gcp object`

            Asserting party: the GCP project the organization is bound to.

            - `type: optional "gcp"`

              default: gcp

            - `project_number: string`

          - `Oidc object`

            Asserting party: a customer-registered OIDC federation issuer.

            - `type: optional "oidc"`

              default: oidc

            - `issuer: optional string or null`

              The federation issuer's URL. Null when the presented credential failed verification.

        - `ip_address: optional string or null`

        - `subject: optional string or null`

          The provider's verified identifier for the caller; its form depends on the provider.

        - `user_agent: optional string or null`

      - `AttestedDeviceActor object`

        An attested mobile device authenticated via Apple App Attest.

        - `type: optional "attested_device_actor"`

          default: attested_device_actor

        - `external_client_id: string`

        - `kid_hash: string`

        - `ip_address: optional string or null`

        - `user_agent: optional string or null`

    - `deployment_id: string`

      ID of the agent deployment that was created, e.g. "depl_01HX...".

    - `id: optional string`

      Unique identifier for the activity, e.g. "activity_abcd1234".

    - `created_at: optional string`

      When this activity occurred.

      format: date-time

    - `organization_id: optional string or null`

      ID of the organization this activity is associated with.

    - `organization_uuid: optional string or null`

      UUID of the organization where the activity occurred. Null when the activity is not tied to an organization (for example, login and logout events or calls to the Compliance API).

    - `workspace_id: optional string or null`

      Tagged workspace ID, e.g. "wrkspc_01HX...". Optional because org-scoped credentials may not resolve a workspace at request time.
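
    A `FederatedActor` carries one of four `provider` shapes, and `type` is optional on each. The minimal sketch below shows one way a client might tell them apart by their required fields. The function name `assertingParty`, its label format, and the sample values are hypothetical, not part of the API.

    ```typescript
    // The four `provider` variants, with the fields listed in the schema.
    type Provider =
      | { type?: "aws"; account_id: string; signed_principal: string }
      | { type?: "azure"; subscription_id: string }
      | { type?: "gcp"; project_number: string }
      | { type?: "oidc"; issuer?: string | null };

    // Hypothetical helper: returns a short label for the asserting party.
    function assertingParty(provider: Provider): string {
      // `type` may be absent, so narrow on each variant's required field.
      if ("account_id" in provider) return `aws:${provider.account_id}`;
      if ("subscription_id" in provider) return `azure:${provider.subscription_id}`;
      if ("project_number" in provider) return `gcp:${provider.project_number}`;
      // A null issuer means the presented credential failed verification.
      if (provider.issuer === null) return "oidc:unverified";
      return `oidc:${provider.issuer ?? "unknown"}`;
    }

    // Hypothetical sample value.
    console.log(assertingParty({ type: "oidc", issuer: null })); // prints "oidc:unverified"
    ```

    `Oidc` is checked last because it is the only variant with no required field.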

  - `PlatformAgentDeploymentDeleted object`

    An agent deployment was deleted from the API platform.

    - `type: optional "platform_agent_deployment_deleted"`

      default: platform_agent_deployment_deleted

    - `actor: APIActor or UserActor or UnauthenticatedUserActor or 9 more`

      - `APIActor object`

        - `type: optional "api_actor"`

          default: api_actor

        - `api_key_id: string`

        - `ip_address: string`

        - `user_agent: string`

      - `UserActor object`

        - `type: optional "user_actor"`

          default: user_actor

        - `email_address: string`

          format: email

        - `ip_address: string`

        - `user_agent: string`

        - `user_id: string`

      - `UnauthenticatedUserActor object`

        - `type: optional "unauthenticated_user_actor"`

          default: unauthenticated_user_actor

        - `ip_address: string`

        - `user_agent: string`

        - `unauthenticated_email_address: optional string or null`

          format: email

      - `AnthropicActor object`

        - `type: optional "anthropic_actor"`

          default: anthropic_actor

        - `email_address: optional string or null`

          format: email

      - `SystemActor object`

        Automated background processing performed by Anthropic systems, acting
        without a user or customer credential.

        - `type: optional "system_actor"`

          default: system_actor

        - `service: optional string or null`

          Name of the automated process that performed the action, when known.

      - `AgentActor object`

        An agent acting under its own identity rather than a user's.

        - `type: optional "agent_actor"`

          default: agent_actor

        - `agent_id: string`

          The agent's ID, such as "cagt_01HX...".

      - `AdminAPIKeyActor object`

        - `type: optional "admin_api_key_actor"`

          default: admin_api_key_actor

        - `admin_api_key_id: string`

        - `ip_address: string`

        - `user_agent: string`

      - `ServiceAccountActor object`

        - `type: optional "service_account_actor"`

          default: service_account_actor

        - `ip_address: string`

        - `service_account_id: string`

        - `user_agent: string`

      - `ScimDirectorySyncActor object`

        - `type: optional "scim_directory_sync_actor"`

          default: scim_directory_sync_actor

        - `directory_id: string`

        - `workos_event_id: string`

        - `idp_connection_type: optional string or null`

      - `FederatedIdentityActor object`

        A federated external workload authenticated via a verified OIDC token.

        Carries the verified issuer, subject, and audience claims from the
        presented JWT.

        - `type: optional "federated_identity_actor"`

          default: federated_identity_actor

        - `issuer: string`

        - `subject: string`

        - `audience: optional array of string`

        - `ip_address: optional string or null`

        - `user_agent: optional string or null`

      - `FederatedActor object`

        An external identity asserted by a trusted provider (a cloud-provider
        gateway or a customer-registered federation issuer) and acting without an
        Anthropic-provisioned account or service account.

        - `type: optional "federated_actor"`

          default: federated_actor

        - `provider: Aws or Azure or Gcp or Oidc`

          - `Aws object`

            Asserting party: the AWS account the organization is bound to.

            - `type: optional "aws"`

              default: aws

            - `account_id: string`

            - `signed_principal: string`

              The AWS-signed ARN of the IAM principal that requested the token.

          - `Azure object`

            Asserting party: the Azure subscription the organization is bound to.

            - `type: optional "azure"`

              default: azure

            - `subscription_id: string`

          - `Gcp object`

            Asserting party: the GCP project the organization is bound to.

            - `type: optional "gcp"`

              default: gcp

            - `project_number: string`

          - `Oidc object`

            Asserting party: a customer-registered OIDC federation issuer.

            - `type: optional "oidc"`

              default: oidc

            - `issuer: optional string or null`

              The federation issuer's URL. Null when the presented credential failed verification.

        - `ip_address: optional string or null`

        - `subject: optional string or null`

          The provider's verified identifier for the caller; its form depends on the provider.

        - `user_agent: optional string or null`

      - `AttestedDeviceActor object`

        An attested mobile device authenticated via Apple App Attest.

        - `type: optional "attested_device_actor"`

          default: attested_device_actor

        - `external_client_id: string`

        - `kid_hash: string`

        - `ip_address: optional string or null`

        - `user_agent: optional string or null`

    - `deployment_id: string`

      ID of the agent deployment that was deleted, e.g. "depl_01HX...".

    - `id: optional string`

      Unique identifier for the activity, e.g. "activity_abcd1234".

    - `created_at: optional string`

      When this activity occurred.

      format: date-time

    - `organization_id: optional string or null`

      ID of the organization this activity is associated with.

    - `organization_uuid: optional string or null`

      UUID of the organization where the activity occurred. Null when the activity is not tied to an organization (for example, login and logout events or calls to the Compliance API).

    - `workspace_id: optional string or null`

      Tagged workspace ID, e.g. "wrkspc_01HX...". Optional because org-scoped credentials may not resolve a workspace at request time.
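
    The twelve `actor` variants carry different sets of fields. The sketch below maps every `type` value to one field so that a report can show who deleted a deployment. The choice of field per variant, the names `ID_FIELD` and `actorLabel`, and the sample ID are assumptions made for illustration.

    ```typescript
    // Loose view of an actor: an optional `type` plus variant-specific fields.
    type Actor = { type?: string; [field: string]: unknown };

    // Assumption: one identifying field per variant, chosen for illustration.
    const ID_FIELD: Record<string, string | undefined> = {
      api_actor: "api_key_id",
      user_actor: "user_id",
      unauthenticated_user_actor: "unauthenticated_email_address",
      anthropic_actor: "email_address",
      system_actor: "service",
      agent_actor: "agent_id",
      admin_api_key_actor: "admin_api_key_id",
      service_account_actor: "service_account_id",
      scim_directory_sync_actor: "directory_id",
      federated_identity_actor: "subject",
      federated_actor: "subject",
      attested_device_actor: "external_client_id",
    };

    // Hypothetical helper: "<type>:<id>", or just the type when no ID is present.
    function actorLabel(actor: Actor): string {
      const kind = actor.type ?? "unknown_actor";
      const field = ID_FIELD[kind];
      const value = field === undefined ? undefined : actor[field];
      // Several of these fields are nullable, so accept only strings.
      return typeof value === "string" ? `${kind}:${value}` : kind;
    }

    // Hypothetical sample value.
    console.log(actorLabel({ type: "api_actor", api_key_id: "key_example" })); // prints "api_actor:key_example"
    ```

    A `subject` is scoped to the issuer or provider that verified it, so a real report may want to include that context as well.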

  - `PlatformAgentDeploymentPaused object`

    An agent deployment was paused on the API platform.

    - `type: optional "platform_agent_deployment_paused"`

      default: platform_agent_deployment_paused

    - `actor: APIActor or UserActor or UnauthenticatedUserActor or 9 more`

      - `APIActor object`

        - `type: optional "api_actor"`

          default: api_actor

        - `api_key_id: string`

        - `ip_address: string`

        - `user_agent: string`

      - `UserActor object`

        - `type: optional "user_actor"`

          default: user_actor

        - `email_address: string`

          format: email

        - `ip_address: string`

        - `user_agent: string`

        - `user_id: string`

      - `UnauthenticatedUserActor object`

        - `type: optional "unauthenticated_user_actor"`

          default: unauthenticated_user_actor

        - `ip_address: string`

        - `user_agent: string`

        - `unauthenticated_email_address: optional string or null`

          format: email

      - `AnthropicActor object`

        - `type: optional "anthropic_actor"`

          default: anthropic_actor

        - `email_address: optional string or null`

          format: email

      - `SystemActor object`

        Automated background processing performed by Anthropic systems, acting
        without a user or customer credential.

        - `type: optional "system_actor"`

          default: system_actor

        - `service: optional string or null`

          Name of the automated process that performed the action, when known.

      - `AgentActor object`

        An agent acting under its own identity rather than a user's.

        - `type: optional "agent_actor"`

          default: agent_actor

        - `agent_id: string`

          The agent's ID, such as "cagt_01HX...".

      - `AdminAPIKeyActor object`

        - `type: optional "admin_api_key_actor"`

          default: admin_api_key_actor

        - `admin_api_key_id: string`

        - `ip_address: string`

        - `user_agent: string`

      - `ServiceAccountActor object`

        - `type: optional "service_account_actor"`

          default: service_account_actor

        - `ip_address: string`

        - `service_account_id: string`

        - `user_agent: string`

      - `ScimDirectorySyncActor object`

        - `type: optional "scim_directory_sync_actor"`

          default: scim_directory_sync_actor

        - `directory_id: string`

        - `workos_event_id: string`

        - `idp_connection_type: optional string or null`

      - `FederatedIdentityActor object`

        A federated external workload authenticated via a verified OIDC token.

        Carries the verified issuer, subject, and audience claims from the
        presented JWT.

        - `type: optional "federated_identity_actor"`

          default: federated_identity_actor

        - `issuer: string`

        - `subject: string`

        - `audience: optional array of string`

        - `ip_address: optional string or null`

        - `user_agent: optional string or null`

      - `FederatedActor object`

        An external identity asserted by a trusted provider (a cloud-provider
        gateway or a customer-registered federation issuer) and acting without an
        Anthropic-provisioned account or service account.

        - `type: optional "federated_actor"`

          default: federated_actor

        - `provider: Aws or Azure or Gcp or Oidc`

          - `Aws object`

            Asserting party: the AWS account the organization is bound to.

            - `type: optional "aws"`

              default: aws

            - `account_id: string`

            - `signed_principal: string`

              The AWS-signed ARN of the IAM principal that requested the token.

          - `Azure object`

            Asserting party: the Azure subscription the organization is bound to.

            - `type: optional "azure"`

              default: azure

            - `subscription_id: string`

          - `Gcp object`

            Asserting party: the GCP project the organization is bound to.

            - `type: optional "gcp"`

              default: gcp

            - `project_number: string`

          - `Oidc object`

            Asserting party: a customer-registered OIDC federation issuer.

            - `type: optional "oidc"`

              default: oidc

            - `issuer: optional string or null`

              The federation issuer's URL. Null when the presented credential failed verification.

        - `ip_address: optional string or null`

        - `subject: optional string or null`

          The provider's verified identifier for the caller; its form depends on the provider.

        - `user_agent: optional string or null`

      - `AttestedDeviceActor object`

        An attested mobile device authenticated via Apple App Attest.

        - `type: optional "attested_device_actor"`

          default: attested_device_actor

        - `external_client_id: string`

        - `kid_hash: string`

        - `ip_address: optional string or null`

        - `user_agent: optional string or null`

    - `deployment_id: string`

      ID of the agent deployment that was paused, e.g. "depl_01HX...".

    - `id: optional string`

      Unique identifier for the activity, e.g. "activity_abcd1234".

    - `created_at: optional string`

      When this activity occurred.

      format: date-time

    - `organization_id: optional string or null`

      ID of the organization this activity is associated with.

    - `organization_uuid: optional string or null`

      UUID of the organization where the activity occurred. Null when the activity is not tied to an organization (for example, login and logout events or calls to the Compliance API).

    - `workspace_id: optional string or null`

      Tagged workspace ID, e.g. "wrkspc_01HX...". Optional because org-scoped credentials may not resolve a workspace at request time.
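
    To retrieve only pause and resume events, pass their `type` values to the `activity_types[]` filter. This minimal sketch builds the request path and assumes the array is sent by repeating the key once per value. The helper name `activitiesPath` is hypothetical, and the host and authentication are left out.

    ```typescript
    // Hypothetical helper: builds the path for a type-filtered request.
    function activitiesPath(types: string[]): string {
      const base = "/v1/compliance/activities";
      if (types.length === 0) return base;
      // Assumption: array values are encoded by repeating the key.
      const key = encodeURIComponent("activity_types[]");
      const query = types.map((t) => `${key}=${encodeURIComponent(t)}`).join("&");
      return `${base}?${query}`;
    }

    const pausePath = activitiesPath([
      "platform_agent_deployment_paused",
      "platform_agent_deployment_unpaused",
    ]);
    console.log(pausePath);
    ```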

  - `PlatformAgentDeploymentRunTriggered object`

    An agent deployment was run on demand on the API platform.

    - `type: optional "platform_agent_deployment_run_triggered"`

      default: platform_agent_deployment_run_triggered

    - `actor: APIActor or UserActor or UnauthenticatedUserActor or 9 more`

      - `APIActor object`

        - `type: optional "api_actor"`

          default: api_actor

        - `api_key_id: string`

        - `ip_address: string`

        - `user_agent: string`

      - `UserActor object`

        - `type: optional "user_actor"`

          default: user_actor

        - `email_address: string`

          format: email

        - `ip_address: string`

        - `user_agent: string`

        - `user_id: string`

      - `UnauthenticatedUserActor object`

        - `type: optional "unauthenticated_user_actor"`

          default: unauthenticated_user_actor

        - `ip_address: string`

        - `user_agent: string`

        - `unauthenticated_email_address: optional string or null`

          format: email

      - `AnthropicActor object`

        - `type: optional "anthropic_actor"`

          default: anthropic_actor

        - `email_address: optional string or null`

          format: email

      - `SystemActor object`

        Automated background processing performed by Anthropic systems, acting
        without a user or customer credential.

        - `type: optional "system_actor"`

          default: system_actor

        - `service: optional string or null`

          Name of the automated process that performed the action, when known.

      - `AgentActor object`

        An agent acting under its own identity rather than a user's.

        - `type: optional "agent_actor"`

          default: agent_actor

        - `agent_id: string`

          The agent's ID, such as "cagt_01HX...".

      - `AdminAPIKeyActor object`

        - `type: optional "admin_api_key_actor"`

          default: admin_api_key_actor

        - `admin_api_key_id: string`

        - `ip_address: string`

        - `user_agent: string`

      - `ServiceAccountActor object`

        - `type: optional "service_account_actor"`

          default: service_account_actor

        - `ip_address: string`

        - `service_account_id: string`

        - `user_agent: string`

      - `ScimDirectorySyncActor object`

        - `type: optional "scim_directory_sync_actor"`

          default: scim_directory_sync_actor

        - `directory_id: string`

        - `workos_event_id: string`

        - `idp_connection_type: optional string or null`

      - `FederatedIdentityActor object`

        A federated external workload authenticated via a verified OIDC token.

        Carries the verified issuer, subject, and audience claims from the
        presented JWT.

        - `type: optional "federated_identity_actor"`

          default: federated_identity_actor

        - `issuer: string`

        - `subject: string`

        - `audience: optional array of string`

        - `ip_address: optional string or null`

        - `user_agent: optional string or null`

      - `FederatedActor object`

        An external identity asserted by a trusted provider (a cloud-provider
        gateway or a customer-registered federation issuer) and acting without an
        Anthropic-provisioned account or service account.

        - `type: optional "federated_actor"`

          default: federated_actor

        - `provider: Aws or Azure or Gcp or Oidc`

          - `Aws object`

            Asserting party: the AWS account the organization is bound to.

            - `type: optional "aws"`

              default: aws

            - `account_id: string`

            - `signed_principal: string`

              The AWS-signed ARN of the IAM principal that requested the token.

          - `Azure object`

            Asserting party: the Azure subscription the organization is bound to.

            - `type: optional "azure"`

              default: azure

            - `subscription_id: string`

          - `Gcp object`

            Asserting party: the GCP project the organization is bound to.

            - `type: optional "gcp"`

              default: gcp

            - `project_number: string`

          - `Oidc object`

            Asserting party: a customer-registered OIDC federation issuer.

            - `type: optional "oidc"`

              default: oidc

            - `issuer: optional string or null`

              The federation issuer's URL. Null when the presented credential failed verification.

        - `ip_address: optional string or null`

        - `subject: optional string or null`

          The provider's verified identifier for the caller; its form depends on the provider.

        - `user_agent: optional string or null`

      - `AttestedDeviceActor object`

        An attested mobile device authenticated via Apple App Attest.

        - `type: optional "attested_device_actor"`

          default: attested_device_actor

        - `external_client_id: string`

        - `kid_hash: string`

        - `ip_address: optional string or null`

        - `user_agent: optional string or null`

    - `deployment_id: string`

      ID of the agent deployment that was run, e.g. "depl_01HX...".

    - `id: optional string`

      Unique identifier for the activity, e.g. "activity_abcd1234".

    - `created_at: optional string`

      When this activity occurred.

      format: date-time

    - `organization_id: optional string or null`

      ID of the organization this activity is associated with.

    - `organization_uuid: optional string or null`

      UUID of the organization where the activity occurred. Null when the activity is not tied to an organization (for example, login and logout events or calls to the Compliance API).

    - `workspace_id: optional string or null`

      Tagged workspace ID, e.g. "wrkspc_01HX...". Optional because org-scoped credentials may not resolve a workspace at request time.
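
    Because `workspace_id` can be missing or null, any per-workspace tally needs a bucket for unresolved workspaces. The sketch below counts on-demand runs that way. The function `runsByWorkspace`, the bucket name `"(unresolved)"`, and the sample IDs are hypothetical.

    ```typescript
    // Only the fields this example reads.
    interface RunActivity {
      type?: string;
      workspace_id?: string | null;
    }

    // Hypothetical helper: counts on-demand runs per workspace.
    function runsByWorkspace(activities: RunActivity[]): Record<string, number> {
      const counts: Record<string, number> = {};
      for (const activity of activities) {
        if (activity.type !== "platform_agent_deployment_run_triggered") continue;
        // Org-scoped credentials may leave the workspace missing or null.
        const key = activity.workspace_id ?? "(unresolved)";
        counts[key] = (counts[key] ?? 0) + 1;
      }
      return counts;
    }

    // Hypothetical sample values.
    const runCounts = runsByWorkspace([
      { type: "platform_agent_deployment_run_triggered", workspace_id: "wrkspc_example" },
      { type: "platform_agent_deployment_run_triggered", workspace_id: null },
      { type: "platform_agent_deployment_paused", workspace_id: "wrkspc_example" },
    ]);
    console.log(runCounts["wrkspc_example"]); // prints 1
    ```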

  - `PlatformAgentDeploymentUnpaused object`

    An agent deployment was resumed on the API platform.

    - `type: optional "platform_agent_deployment_unpaused"`

      default: platform_agent_deployment_unpaused

    - `actor: APIActor or UserActor or UnauthenticatedUserActor or 9 more`

      - `APIActor object`

        - `type: optional "api_actor"`

          default: api_actor

        - `api_key_id: string`

        - `ip_address: string`

        - `user_agent: string`

      - `UserActor object`

        - `type: optional "user_actor"`

          default: user_actor

        - `email_address: string`

          format: email

        - `ip_address: string`

        - `user_agent: string`

        - `user_id: string`

      - `UnauthenticatedUserActor object`

        - `type: optional "unauthenticated_user_actor"`

          default: unauthenticated_user_actor

        - `ip_address: string`

        - `user_agent: string`

        - `unauthenticated_email_address: optional string or null`

          format: email

      - `AnthropicActor object`

        - `type: optional "anthropic_actor"`

          default: anthropic_actor

        - `email_address: optional string or null`

          format: email

      - `SystemActor object`

        Automated background processing performed by Anthropic systems, acting
        without a user or customer credential.

        - `type: optional "system_actor"`

          default: system_actor

        - `service: optional string or null`

          Name of the automated process that performed the action, when known.

      - `AgentActor object`

        An agent acting under its own identity rather than a user's.

        - `type: optional "agent_actor"`

          default: agent_actor

        - `agent_id: string`

          The agent's ID, such as "cagt_01HX...".

      - `AdminAPIKeyActor object`

        - `type: optional "admin_api_key_actor"`

          default: admin_api_key_actor

        - `admin_api_key_id: string`

        - `ip_address: string`

        - `user_agent: string`

      - `ServiceAccountActor object`

        - `type: optional "service_account_actor"`

          default: service_account_actor

        - `ip_address: string`

        - `service_account_id: string`

        - `user_agent: string`

      - `ScimDirectorySyncActor object`

        - `type: optional "scim_directory_sync_actor"`

          default: scim_directory_sync_actor

        - `directory_id: string`

        - `workos_event_id: string`

        - `idp_connection_type: optional string or null`

      - `FederatedIdentityActor object`

        A federated external workload authenticated via a verified OIDC token.

        Carries the verified issuer, subject, and audience claims from the
        presented JWT.

        - `type: optional "federated_identity_actor"`

          default: federated_identity_actor

        - `issuer: string`

        - `subject: string`

        - `audience: optional array of string`

        - `ip_address: optional string or null`

        - `user_agent: optional string or null`

      - `FederatedActor object`

        An external identity asserted by a trusted provider (a cloud-provider
        gateway or a customer-registered federation issuer) and acting without an
        Anthropic-provisioned account or service account.

        - `type: optional "federated_actor"`

          default: federated_actor

        - `provider: Aws or Azure or Gcp or Oidc`

          - `Aws object`

            Asserting party: the AWS account the organization is bound to.

            - `type: optional "aws"`

              default: aws

            - `account_id: string`

            - `signed_principal: string`

              The AWS-signed ARN of the IAM principal that requested the token.

          - `Azure object`

            Asserting party: the Azure subscription the organization is bound to.

            - `type: optional "azure"`

              default: azure

            - `subscription_id: string`

          - `Gcp object`

            Asserting party: the GCP project the organization is bound to.

            - `type: optional "gcp"`

              default: gcp

            - `project_number: string`

          - `Oidc object`

            Asserting party: a customer-registered OIDC federation issuer.

            - `type: optional "oidc"`

              default: oidc

            - `issuer: optional string or null`

              The federation issuer's URL. Null when the presented credential failed verification.

        - `ip_address: optional string or null`

        - `subject: optional string or null`

          The provider's verified identifier for the caller; its form depends on the provider.

        - `user_agent: optional string or null`

      - `AttestedDeviceActor object`

        An attested mobile device authenticated via Apple App Attest.

        - `type: optional "attested_device_actor"`

          default: attested_device_actor

        - `external_client_id: string`

        - `kid_hash: string`

        - `ip_address: optional string or null`

        - `user_agent: optional string or null`

    - `deployment_id: string`

      ID of the agent deployment that was resumed, e.g. "depl_01HX...".

    - `id: optional string`

      Unique identifier for the activity, e.g. "activity_abcd1234".

    - `created_at: optional string`

      When this activity occurred.

      format: date-time

    - `organization_id: optional string or null`

      ID of the organization this activity is associated with.

    - `organization_uuid: optional string or null`

      UUID of the organization where the activity occurred. Null when the activity is not tied to an organization (for example, login and logout events or calls to the Compliance API).

    - `workspace_id: optional string or null`

      Tagged workspace ID, e.g. "wrkspc_01HX...". Optional because org-scoped credentials may not resolve a workspace at request time.
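
    The paused, unpaused, and deleted activities share `deployment_id` and `created_at`, so a client can replay them in time order to estimate each deployment's last known state. This is a sketch, assuming `created_at` parses with `Date.parse`; the state names, `lastKnownStates`, and the sample values are hypothetical and not returned by the API.

    ```typescript
    // Only the fields this example reads.
    interface DeploymentActivity {
      type?: string;
      deployment_id: string;
      created_at?: string;
    }

    // Hypothetical state names, not API values.
    type DeploymentState = "paused" | "active" | "deleted";

    const TRANSITIONS: Record<string, DeploymentState | undefined> = {
      platform_agent_deployment_paused: "paused",
      platform_agent_deployment_unpaused: "active",
      platform_agent_deployment_deleted: "deleted",
    };

    // Hypothetical helper: the latest state-changing activity wins.
    function lastKnownStates(
      activities: DeploymentActivity[],
    ): Record<string, DeploymentState> {
      // Activities without a timestamp cannot be ordered, so skip them.
      const ordered = activities
        .filter((a) => a.created_at !== undefined)
        .sort((a, b) => Date.parse(a.created_at!) - Date.parse(b.created_at!));
      const states: Record<string, DeploymentState> = {};
      for (const activity of ordered) {
        const next = TRANSITIONS[activity.type ?? ""];
        if (next !== undefined) states[activity.deployment_id] = next;
      }
      return states;
    }

    // Hypothetical sample values, deliberately out of order.
    const deploymentStates = lastKnownStates([
      { type: "platform_agent_deployment_unpaused", deployment_id: "depl_example", created_at: "2025-01-02T00:00:00Z" },
      { type: "platform_agent_deployment_paused", deployment_id: "depl_example", created_at: "2025-01-01T00:00:00Z" },
    ]);
    console.log(deploymentStates["depl_example"]); // prints "active"
    ```

    The result reflects only the activities passed in, so collect every page (until `has_more` is `false`) before replaying.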

  - `PlatformAgentDeploymentUpdated object`

    An agent deployment was updated on the API platform.

    - `type: optional "platform_agent_deployment_updated"`

      default: platform_agent_deployment_updated

    - `actor: APIActor or UserActor or UnauthenticatedUserActor or 9 more`

      - `APIActor object`

        - `type: optional "api_actor"`

          default: api_actor

        - `api_key_id: string`

        - `ip_address: string`

        - `user_agent: string`

      - `UserActor object`

        - `type: optional "user_actor"`

          default: user_actor

        - `email_address: string`

          format: email

        - `ip_address: string`

        - `user_agent: string`

        - `user_id: string`

      - `UnauthenticatedUserActor object`

        - `type: optional "unauthenticated_user_actor"`

          default: unauthenticated_user_actor

        - `ip_address: string`

        - `user_agent: string`

        - `unauthenticated_email_address: optional string or null`

          format: email

      - `AnthropicActor object`

        - `type: optional "anthropic_actor"`

          default: anthropic_actor

        - `email_address: optional string or null`

          format: email

      - `SystemActor object`

        Automated background processing performed by Anthropic systems, acting
        without a user or customer credential.

        - `type: optional "system_actor"`

          default: system_actor

        - `service: optional string or null`

          Name of the automated process that performed the action, when known.

      - `AgentActor object`

        An agent acting under its own identity rather than a user's.

        - `type: optional "agent_actor"`

          default: agent_actor

        - `agent_id: string`

          The agent's ID, such as "cagt_01HX...".

      - `AdminAPIKeyActor object`

        - `type: optional "admin_api_key_actor"`

          default: admin_api_key_actor

        - `admin_api_key_id: string`

        - `ip_address: string`

        - `user_agent: string`

      - `ServiceAccountActor object`

        - `type: optional "service_account_actor"`

          default: service_account_actor

        - `ip_address: string`

        - `service_account_id: string`

        - `user_agent: string`

      - `ScimDirectorySyncActor object`

        - `type: optional "scim_directory_sync_actor"`

          default: scim_directory_sync_actor

        - `directory_id: string`

        - `workos_event_id: string`

        - `idp_connection_type: optional string or null`

      - `FederatedIdentityActor object`

        A federated external workload authenticated via a verified OIDC token.

        Carries the verified issuer, subject, and audience claims from the
        presented JWT.

        - `type: optional "federated_identity_actor"`

          default: federated_identity_actor

        - `issuer: string`

        - `subject: string`

        - `audience: optional array of string`

        - `ip_address: optional string or null`

        - `user_agent: optional string or null`

      - `FederatedActor object`

        An external identity asserted by a trusted provider (a cloud-provider
        gateway or a customer-registered federation issuer) and acting without an
        Anthropic-provisioned account or service account.

        - `type: optional "federated_actor"`

          default: federated_actor

        - `provider: Aws or Azure or Gcp or Oidc`

          - `Aws object`

            Asserting party: the AWS account the organization is bound to.

            - `type: optional "aws"`

              default: aws

            - `account_id: string`

            - `signed_principal: string`

              The AWS-signed ARN of the IAM principal that requested the token.

          - `Azure object`

            Asserting party: the Azure subscription the organization is bound to.

            - `type: optional "azure"`

              default: azure

            - `subscription_id: string`

          - `Gcp object`

            Asserting party: the GCP project the organization is bound to.

            - `type: optional "gcp"`

              default: gcp

            - `project_number: string`

          - `Oidc object`

            Asserting party: a customer-registered OIDC federation issuer.

            - `type: optional "oidc"`

              default: oidc

            - `issuer: optional string or null`

              The federation issuer's URL. Null when the presented credential failed verification.

        - `ip_address: optional string or null`

        - `subject: optional string or null`

          The provider's verified identifier for the caller; its form depends on the provider.

        - `user_agent: optional string or null`

      - `AttestedDeviceActor object`

        An attested mobile device authenticated via Apple App Attest.

        - `type: optional "attested_device_actor"`

          default: attested_device_actor

        - `external_client_id: string`

        - `kid_hash: string`

        - `ip_address: optional string or null`

        - `user_agent: optional string or null`

    - `deployment_id: string`

      ID of the agent deployment that was updated, e.g. "depl_01HX...".

    - `id: optional string`

      Unique identifier for the activity, e.g. "activity_abcd1234".

    - `created_at: optional string`

      When this activity occurred.

      format: date-time

    - `organization_id: optional string or null`

      ID of the organization this activity is associated with.

    - `organization_uuid: optional string or null`

      UUID of the organization where the activity occurred. Null when the activity is not tied to an organization (for example, login and logout events or calls to the Compliance API).

    - `workspace_id: optional string or null`

      Tagged workspace ID, e.g. "wrkspc_01HX...". Optional because org-scoped credentials may not resolve a workspace at request time.

  - `PlatformAgentSessionArchived object`

    An agent session was archived on the API platform.

    - `type: optional "platform_agent_session_archived"`

      default: platform_agent_session_archived

    - `actor: APIActor or UserActor or UnauthenticatedUserActor or 9 more`

      - `APIActor object`

        - `type: optional "api_actor"`

          default: api_actor

        - `api_key_id: string`

        - `ip_address: string`

        - `user_agent: string`

      - `UserActor object`

        - `type: optional "user_actor"`

          default: user_actor

        - `email_address: string`

          format: email

        - `ip_address: string`

        - `user_agent: string`

        - `user_id: string`

      - `UnauthenticatedUserActor object`

        - `type: optional "unauthenticated_user_actor"`

          default: unauthenticated_user_actor

        - `ip_address: string`

        - `user_agent: string`

        - `unauthenticated_email_address: optional string or null`

          format: email

      - `AnthropicActor object`

        - `type: optional "anthropic_actor"`

          default: anthropic_actor

        - `email_address: optional string or null`

          format: email

      - `SystemActor object`

        Automated background processing performed by Anthropic systems, acting
        without a user or customer credential.

        - `type: optional "system_actor"`

          default: system_actor

        - `service: optional string or null`

          Name of the automated process that performed the action, when known.

      - `AgentActor object`

        An agent acting under its own identity rather than a user's.

        - `type: optional "agent_actor"`

          default: agent_actor

        - `agent_id: string`

          The agent's ID, such as "cagt_01HX...".

      - `AdminAPIKeyActor object`

        - `type: optional "admin_api_key_actor"`

          default: admin_api_key_actor

        - `admin_api_key_id: string`

        - `ip_address: string`

        - `user_agent: string`

      - `ServiceAccountActor object`

        - `type: optional "service_account_actor"`

          default: service_account_actor

        - `ip_address: string`

        - `service_account_id: string`

        - `user_agent: string`

      - `ScimDirectorySyncActor object`

        - `type: optional "scim_directory_sync_actor"`

          default: scim_directory_sync_actor

        - `directory_id: string`

        - `workos_event_id: string`

        - `idp_connection_type: optional string or null`

      - `FederatedIdentityActor object`

        A federated external workload authenticated via a verified OIDC token.

        Carries the verified issuer, subject, and audience claims from the
        presented JWT.

        - `type: optional "federated_identity_actor"`

          default: federated_identity_actor

        - `issuer: string`

        - `subject: string`

        - `audience: optional array of string`

        - `ip_address: optional string or null`

        - `user_agent: optional string or null`

      - `FederatedActor object`

        An external identity asserted by a trusted provider (a cloud-provider
        gateway or a customer-registered federation issuer), acting without an
        Anthropic-provisioned account or service account.

        - `type: optional "federated_actor"`

          default: federated_actor

        - `provider: Aws or Azure or Gcp or Oidc`

          - `Aws object`

            Asserting party: the AWS account the organization is bound to.

            - `type: optional "aws"`

              default: aws

            - `account_id: string`

            - `signed_principal: string`

              The AWS-signed ARN of the IAM principal that requested the token.

          - `Azure object`

            Asserting party: the Azure subscription the organization is bound to.

            - `type: optional "azure"`

              default: azure

            - `subscription_id: string`

          - `Gcp object`

            Asserting party: the GCP project the organization is bound to.

            - `type: optional "gcp"`

              default: gcp

            - `project_number: string`

          - `Oidc object`

            Asserting party: a customer-registered OIDC federation issuer.

            - `type: optional "oidc"`

              default: oidc

            - `issuer: optional string or null`

              The federation issuer's URL. Null when the presented credential failed verification.

        - `ip_address: optional string or null`

        - `subject: optional string or null`

          The provider's verified identifier for the caller; its form depends on the provider.

        - `user_agent: optional string or null`

      - `AttestedDeviceActor object`

        An attested mobile device authenticated via Apple App Attest.

        - `type: optional "attested_device_actor"`

          default: attested_device_actor

        - `external_client_id: string`

        - `kid_hash: string`

        - `ip_address: optional string or null`

        - `user_agent: optional string or null`

    - `session_id: string`

      ID of the agent session that was archived, e.g. "session_01HX...".

    - `id: optional string`

      Unique identifier for the activity, e.g. "activity_abcd1234".

    - `created_at: optional string`

      When this activity occurred.

      format: date-time

    - `organization_id: optional string or null`

      ID of the organization this activity is associated with.

    - `organization_uuid: optional string or null`

      Organization UUID where the activity occurred. Null when the activity is not tied to an organization (for example, login and logout events or calls to the Compliance API).

    - `workspace_id: optional string or null`

      Tagged workspace ID, e.g. "wrkspc_01HX...". Optional because org-scoped credentials may not resolve a workspace at request time.
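
    The twelve `actor` variants identify the caller through different fields. One way to produce a uniform label is to map each actor `type` to a representative field, as in this minimal sketch. The `type` values and field names come from the schema above; the choice of representative field, the label format, `describeActor`, and the `"unknown_actor"` fallback are assumptions made for illustration.

    ```typescript
    // Hypothetical loose view of an actor object as parsed from JSON.
    interface RawActor {
      type?: string;
      [field: string]: unknown;
    }

    // Assumption: the field chosen for each variant is a useful display identifier.
    const PRIMARY_ID_FIELD: Record<string, string | undefined> = {
      api_actor: "api_key_id",
      user_actor: "user_id",
      unauthenticated_user_actor: "unauthenticated_email_address",
      anthropic_actor: "email_address",
      system_actor: "service",
      agent_actor: "agent_id",
      admin_api_key_actor: "admin_api_key_id",
      service_account_actor: "service_account_id",
      scim_directory_sync_actor: "directory_id",
      federated_identity_actor: "subject",
      federated_actor: "subject",
      attested_device_actor: "external_client_id",
    };

    // Returns "type:identifier", or just the type when no identifier is available.
    function describeActor(actor: RawActor): string {
      const actorType = actor.type ?? "unknown_actor"; // hypothetical fallback label
      const field = PRIMARY_ID_FIELD[actorType];
      const value = field === undefined ? undefined : actor[field];
      return typeof value === "string" ? `${actorType}:${value}` : actorType;
    }

    console.log(describeActor({ type: "system_actor", service: null })); // prints "system_actor"
    ```

    A lookup table with a fallback keeps the client working if it receives an actor type it does not recognize.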

  - `PlatformAgentSessionCreated object`

    An agent session was created on the API platform.

    - `type: optional "platform_agent_session_created"`

      default: platform_agent_session_created

    - `actor: APIActor or UserActor or UnauthenticatedUserActor or 9 more`

      - `APIActor object`

        - `type: optional "api_actor"`

          default: api_actor

        - `api_key_id: string`

        - `ip_address: string`

        - `user_agent: string`

      - `UserActor object`

        - `type: optional "user_actor"`

          default: user_actor

        - `email_address: string`

          format: email

        - `ip_address: string`

        - `user_agent: string`

        - `user_id: string`

      - `UnauthenticatedUserActor object`

        - `type: optional "unauthenticated_user_actor"`

          default: unauthenticated_user_actor

        - `ip_address: string`

        - `user_agent: string`

        - `unauthenticated_email_address: optional string or null`

          format: email

      - `AnthropicActor object`

        - `type: optional "anthropic_actor"`

          default: anthropic_actor

        - `email_address: optional string or null`

          format: email

      - `SystemActor object`

        Automated background processing performed by Anthropic systems, acting
        without a user or customer credential.

        - `type: optional "system_actor"`

          default: system_actor

        - `service: optional string or null`

          Name of the automated process that performed the action, when known.

      - `AgentActor object`

        An agent acting under its own identity rather than a user's.

        - `type: optional "agent_actor"`

          default: agent_actor

        - `agent_id: string`

          The agent's ID, such as "cagt_01HX...".

      - `AdminAPIKeyActor object`

        - `type: optional "admin_api_key_actor"`

          default: admin_api_key_actor

        - `admin_api_key_id: string`

        - `ip_address: string`

        - `user_agent: string`

      - `ServiceAccountActor object`

        - `type: optional "service_account_actor"`

          default: service_account_actor

        - `ip_address: string`

        - `service_account_id: string`

        - `user_agent: string`

      - `ScimDirectorySyncActor object`

        - `type: optional "scim_directory_sync_actor"`

          default: scim_directory_sync_actor

        - `directory_id: string`

        - `workos_event_id: string`

        - `idp_connection_type: optional string or null`

      - `FederatedIdentityActor object`

        A federated external workload authenticated via a verified OIDC token.

        Carries the verified issuer, subject, and audience claims from the
        presented JWT.

        - `type: optional "federated_identity_actor"`

          default: federated_identity_actor

        - `issuer: string`

        - `subject: string`

        - `audience: optional array of string`

        - `ip_address: optional string or null`

        - `user_agent: optional string or null`

      - `FederatedActor object`

        An external identity asserted by a trusted provider (a cloud-provider
        gateway or a customer-registered federation issuer), acting without an
        Anthropic-provisioned account or service account.

        - `type: optional "federated_actor"`

          default: federated_actor

        - `provider: Aws or Azure or Gcp or Oidc`

          - `Aws object`

            Asserting party: the AWS account the organization is bound to.

            - `type: optional "aws"`

              default: aws

            - `account_id: string`

            - `signed_principal: string`

              The AWS-signed ARN of the IAM principal that requested the token.

          - `Azure object`

            Asserting party: the Azure subscription the organization is bound to.

            - `type: optional "azure"`

              default: azure

            - `subscription_id: string`

          - `Gcp object`

            Asserting party: the GCP project the organization is bound to.

            - `type: optional "gcp"`

              default: gcp

            - `project_number: string`

          - `Oidc object`

            Asserting party: a customer-registered OIDC federation issuer.

            - `type: optional "oidc"`

              default: oidc

            - `issuer: optional string or null`

              The federation issuer's URL. Null when the presented credential failed verification.

        - `ip_address: optional string or null`

        - `subject: optional string or null`

          The provider's verified identifier for the caller; its form depends on the provider.

        - `user_agent: optional string or null`

      - `AttestedDeviceActor object`

        An attested mobile device authenticated via Apple App Attest.

        - `type: optional "attested_device_actor"`

          default: attested_device_actor

        - `external_client_id: string`

        - `kid_hash: string`

        - `ip_address: optional string or null`

        - `user_agent: optional string or null`

    - `session_id: string`

      ID of the agent session that was created, e.g. "session_01HX...".

    - `id: optional string`

      Unique identifier for the activity, e.g. "activity_abcd1234".

    - `created_at: optional string`

      When this activity occurred.

      format: date-time

    - `organization_id: optional string or null`

      ID of the organization this activity is associated with.

    - `organization_uuid: optional string or null`

      Organization UUID where the activity occurred. Null when the activity is not tied to an organization (for example, login and logout events or calls to the Compliance API).

    - `workspace_id: optional string or null`

      Tagged workspace ID, e.g. "wrkspc_01HX...". Optional because org-scoped credentials may not resolve a workspace at request time.
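
    When the actor is a `FederatedActor`, its `provider` names the party that asserted the identity. Since `type` is optional on each provider variant, this minimal sketch tells them apart by their required fields instead. The variant shapes follow the schema above; `assertingParty`, its output strings, and the sample value are hypothetical.

    ```typescript
    // Provider variants as listed in the schema for FederatedActor.
    type Provider =
      | { type?: "aws"; account_id: string; signed_principal: string }
      | { type?: "azure"; subscription_id: string }
      | { type?: "gcp"; project_number: string }
      | { type?: "oidc"; issuer?: string | null };

    // Hypothetical helper: describes the asserting party in one line.
    function assertingParty(provider: Provider): string {
      if ("account_id" in provider) return `aws account ${provider.account_id}`;
      if ("subscription_id" in provider) return `azure subscription ${provider.subscription_id}`;
      if ("project_number" in provider) return `gcp project ${provider.project_number}`;
      // Oidc has no required fields, so it is handled last.
      if (provider.issuer === null) return "oidc (credential failed verification)";
      if (provider.issuer === undefined) return "oidc (issuer not reported)";
      return `oidc issuer ${provider.issuer}`;
    }

    console.log(assertingParty({ type: "gcp", project_number: "123" })); // prints "gcp project 123"
    ```

    The sketch keeps a null `issuer` separate from an absent one because the schema ties the null value to a failed verification.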

  - `PlatformAgentSessionDeleted object`

    An agent session was deleted from the API platform.

    - `type: optional "platform_agent_session_deleted"`

      default: platform_agent_session_deleted

    - `actor: APIActor or UserActor or UnauthenticatedUserActor or 9 more`

      - `APIActor object`

        - `type: optional "api_actor"`

          default: api_actor

        - `api_key_id: string`

        - `ip_address: string`

        - `user_agent: string`

      - `UserActor object`

        - `type: optional "user_actor"`

          default: user_actor

        - `email_address: string`

          format: email

        - `ip_address: string`

        - `user_agent: string`

        - `user_id: string`

      - `UnauthenticatedUserActor object`

        - `type: optional "unauthenticated_user_actor"`

          default: unauthenticated_user_actor

        - `ip_address: string`

        - `user_agent: string`

        - `unauthenticated_email_address: optional string or null`

          format: email

      - `AnthropicActor object`

        - `type: optional "anthropic_actor"`

          default: anthropic_actor

        - `email_address: optional string or null`

          format: email

      - `SystemActor object`

        Automated background processing performed by Anthropic systems, acting
        without a user or customer credential.

        - `type: optional "system_actor"`

          default: system_actor

        - `service: optional string or null`

          Name of the automated process that performed the action, when known.

      - `AgentActor object`

        An agent acting under its own identity rather than a user's.

        - `type: optional "agent_actor"`

          default: agent_actor

        - `agent_id: string`

          The agent's ID, such as "cagt_01HX...".

      - `AdminAPIKeyActor object`

        - `type: optional "admin_api_key_actor"`

          default: admin_api_key_actor

        - `admin_api_key_id: string`

        - `ip_address: string`

        - `user_agent: string`

      - `ServiceAccountActor object`

        - `type: optional "service_account_actor"`

          default: service_account_actor

        - `ip_address: string`

        - `service_account_id: string`

        - `user_agent: string`

      - `ScimDirectorySyncActor object`

        - `type: optional "scim_directory_sync_actor"`

          default: scim_directory_sync_actor

        - `directory_id: string`

        - `workos_event_id: string`

        - `idp_connection_type: optional string or null`

      - `FederatedIdentityActor object`

        A federated external workload authenticated via a verified OIDC token.

        Carries the verified issuer, subject, and audience claims from the
        presented JWT.

        - `type: optional "federated_identity_actor"`

          default: federated_identity_actor

        - `issuer: string`

        - `subject: string`

        - `audience: optional array of string`

        - `ip_address: optional string or null`

        - `user_agent: optional string or null`

      - `FederatedActor object`

        An external identity asserted by a trusted provider (a cloud-provider
        gateway or a customer-registered federation issuer), acting without an
        Anthropic-provisioned account or service account.

        - `type: optional "federated_actor"`

          default: federated_actor

        - `provider: Aws or Azure or Gcp or Oidc`

          - `Aws object`

            Asserting party: the AWS account the organization is bound to.

            - `type: optional "aws"`

              default: aws

            - `account_id: string`

            - `signed_principal: string`

              The AWS-signed ARN of the IAM principal that requested the token.

          - `Azure object`

            Asserting party: the Azure subscription the organization is bound to.

            - `type: optional "azure"`

              default: azure

            - `subscription_id: string`

          - `Gcp object`

            Asserting party: the GCP project the organization is bound to.

            - `type: optional "gcp"`

              default: gcp

            - `project_number: string`

          - `Oidc object`

            Asserting party: a customer-registered OIDC federation issuer.

            - `type: optional "oidc"`

              default: oidc

            - `issuer: optional string or null`

              The federation issuer's URL. Null when the presented credential failed verification.

        - `ip_address: optional string or null`

        - `subject: optional string or null`

          The provider's verified identifier for the caller; its form depends on the provider.

        - `user_agent: optional string or null`

      - `AttestedDeviceActor object`

        An attested mobile device authenticated via Apple App Attest.

        - `type: optional "attested_device_actor"`

          default: attested_device_actor

        - `external_client_id: string`

        - `kid_hash: string`

        - `ip_address: optional string or null`

        - `user_agent: optional string or null`

    - `session_id: string`

      ID of the agent session that was deleted, e.g. "session_01HX...".

    - `id: optional string`

      Unique identifier for the activity, e.g. "activity_abcd1234".

    - `created_at: optional string`

      When this activity occurred.

      format: date-time

    - `organization_id: optional string or null`

      ID of the organization this activity is associated with.

    - `organization_uuid: optional string or null`

      Organization UUID where the activity occurred. Null when the activity is not tied to an organization (for example, login and logout events or calls to the Compliance API).

    - `workspace_id: optional string or null`

      Tagged workspace ID, e.g. "wrkspc_01HX...". Optional because org-scoped credentials may not resolve a workspace at request time.
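
    The created, archived, and deleted activities all carry a `session_id`, so a client can fold them into the last observed state of each session. This minimal sketch assumes that `created_at` order matches the order of events and skips activities that lack a timestamp. `latestSessionStates`, the state names, and the sample values are hypothetical.

    ```typescript
    interface SessionActivity {
      type?: string;
      session_id: string;
      created_at?: string; // date-time string
    }

    type SessionState = "created" | "archived" | "deleted"; // hypothetical labels

    const STATE_BY_TYPE: Record<string, SessionState | undefined> = {
      platform_agent_session_created: "created",
      platform_agent_session_archived: "archived",
      platform_agent_session_deleted: "deleted",
    };

    // Assumption: sorting by created_at reproduces the order of events.
    function latestSessionStates(activities: SessionActivity[]): Record<string, SessionState> {
      const ordered = activities
        .filter((a) => a.created_at !== undefined) // copies, so sort leaves the input intact
        .sort((a, b) => Date.parse(a.created_at as string) - Date.parse(b.created_at as string));

      const states: Record<string, SessionState> = {};
      for (const activity of ordered) {
        const state = STATE_BY_TYPE[activity.type ?? ""];
        if (state !== undefined) states[activity.session_id] = state; // latest event wins
      }
      return states;
    }

    const observed = latestSessionStates([
      { type: "platform_agent_session_archived", session_id: "s1", created_at: "2025-01-02T00:00:00Z" },
      { type: "platform_agent_session_created", session_id: "s1", created_at: "2025-01-01T00:00:00Z" },
    ]);
    console.log(observed["s1"]); // prints "archived"
    ```

    The result reflects only the activities passed in, so fetch every page before relying on it.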

  - `PlatformAgentSessionResourceAdded object`

    A resource was attached to an agent session.

    - `type: optional "platform_agent_session_resource_added"`

      default: platform_agent_session_resource_added

    - `actor: APIActor or UserActor or UnauthenticatedUserActor or 9 more`

      - `APIActor object`

        - `type: optional "api_actor"`

          default: api_actor

        - `api_key_id: string`

        - `ip_address: string`

        - `user_agent: string`

      - `UserActor object`

        - `type: optional "user_actor"`

          default: user_actor

        - `email_address: string`

          format: email

        - `ip_address: string`

        - `user_agent: string`

        - `user_id: string`

      - `UnauthenticatedUserActor object`

        - `type: optional "unauthenticated_user_actor"`

          default: unauthenticated_user_actor

        - `ip_address: string`

        - `user_agent: string`

        - `unauthenticated_email_address: optional string or null`

          format: email

      - `AnthropicActor object`

        - `type: optional "anthropic_actor"`

          default: anthropic_actor

        - `email_address: optional string or null`

          format: email

      - `SystemActor object`

        Automated background processing performed by Anthropic systems, acting
        without a user or customer credential.

        - `type: optional "system_actor"`

          default: system_actor

        - `service: optional string or null`

          Name of the automated process that performed the action, when known.

      - `AgentActor object`

        An agent acting under its own identity rather than a user's.

        - `type: optional "agent_actor"`

          default: agent_actor

        - `agent_id: string`

          The agent's ID, such as "cagt_01HX...".

      - `AdminAPIKeyActor object`

        - `type: optional "admin_api_key_actor"`

          default: admin_api_key_actor

        - `admin_api_key_id: string`

        - `ip_address: string`

        - `user_agent: string`

      - `ServiceAccountActor object`

        - `type: optional "service_account_actor"`

          default: service_account_actor

        - `ip_address: string`

        - `service_account_id: string`

        - `user_agent: string`

      - `ScimDirectorySyncActor object`

        - `type: optional "scim_directory_sync_actor"`

          default: scim_directory_sync_actor

        - `directory_id: string`

        - `workos_event_id: string`

        - `idp_connection_type: optional string or null`

      - `FederatedIdentityActor object`

        A federated external workload authenticated via a verified OIDC token.

        Carries the verified issuer, subject, and audience claims from the
        presented JWT.

        - `type: optional "federated_identity_actor"`

          default: federated_identity_actor

        - `issuer: string`

        - `subject: string`

        - `audience: optional array of string`

        - `ip_address: optional string or null`

        - `user_agent: optional string or null`

      - `FederatedActor object`

        An external identity asserted by a trusted provider (a cloud-provider
        gateway or a customer-registered federation issuer), acting without an
        Anthropic-provisioned account or service account.

        - `type: optional "federated_actor"`

          default: federated_actor

        - `provider: Aws or Azure or Gcp or Oidc`

          - `Aws object`

            Asserting party: the AWS account the organization is bound to.

            - `type: optional "aws"`

              default: aws

            - `account_id: string`

            - `signed_principal: string`

              The AWS-signed ARN of the IAM principal that requested the token.

          - `Azure object`

            Asserting party: the Azure subscription the organization is bound to.

            - `type: optional "azure"`

              default: azure

            - `subscription_id: string`

          - `Gcp object`

            Asserting party: the GCP project the organization is bound to.

            - `type: optional "gcp"`

              default: gcp

            - `project_number: string`

          - `Oidc object`

            Asserting party: a customer-registered OIDC federation issuer.

            - `type: optional "oidc"`

              default: oidc

            - `issuer: optional string or null`

              The federation issuer's URL. Null when the presented credential failed verification.

        - `ip_address: optional string or null`

        - `subject: optional string or null`

          The provider's verified identifier for the caller; its form depends on the provider.

        - `user_agent: optional string or null`

      - `AttestedDeviceActor object`

        An attested mobile device authenticated via Apple App Attest.

        - `type: optional "attested_device_actor"`

          default: attested_device_actor

        - `external_client_id: string`

        - `kid_hash: string`

        - `ip_address: optional string or null`

        - `user_agent: optional string or null`

    - `resource_id: string`

      ID of the resource that was attached, e.g. "resource_01HX...".

    - `session_id: string`

      ID of the agent session the resource was attached to, e.g. "session_01HX...".

    - `id: optional string`

      Unique identifier for the activity, e.g. "activity_abcd1234".

    - `created_at: optional string`

      When this activity occurred.

      format: date-time

    - `organization_id: optional string or null`

      ID of the organization this activity is associated with.

    - `organization_uuid: optional string or null`

      Organization UUID where the activity occurred. Null when the activity is not tied to an organization (for example, login and logout events or calls to the Compliance API).

    - `workspace_id: optional string or null`

      Tagged workspace ID, e.g. "wrkspc_01HX...". Optional because org-scoped credentials may not resolve a workspace at request time.
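
    To request only this kind of activity, pass it through the `activity_types[]` query parameter. This minimal sketch builds the request path under two assumptions: the response `type` value is also accepted as a filter value, and array parameters are sent by repeating the key. `activitiesPath` is a hypothetical helper.

    ```typescript
    // Hypothetical helper: builds the path for GET /v1/compliance/activities.
    function activitiesPath(activityTypes: string[]): string {
      const basePath = "/v1/compliance/activities";
      if (activityTypes.length === 0) return basePath;
      // Assumption: the array is encoded as one activity_types[] pair per value.
      const key = encodeURIComponent("activity_types[]");
      const query = activityTypes
        .map((activityType) => `${key}=${encodeURIComponent(activityType)}`)
        .join("&");
      return `${basePath}?${query}`;
    }

    // Assumption: the response type value doubles as the filter value.
    console.log(activitiesPath(["platform_agent_session_resource_added"]));
    // prints "/v1/compliance/activities?activity_types%5B%5D=platform_agent_session_resource_added"
    ```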

  - `PlatformAgentSessionResourceDeleted object`

    A resource attached to an agent session was removed.

    - `type: optional "platform_agent_session_resource_deleted"`

      default: platform_agent_session_resource_deleted

    - `actor: APIActor or UserActor or UnauthenticatedUserActor or 9 more`

      - `APIActor object`

        - `type: optional "api_actor"`

          default: api_actor

        - `api_key_id: string`

        - `ip_address: string`

        - `user_agent: string`

      - `UserActor object`

        - `type: optional "user_actor"`

          default: user_actor

        - `email_address: string`

          format: email

        - `ip_address: string`

        - `user_agent: string`

        - `user_id: string`

      - `UnauthenticatedUserActor object`

        - `type: optional "unauthenticated_user_actor"`

          default: unauthenticated_user_actor

        - `ip_address: string`

        - `user_agent: string`

        - `unauthenticated_email_address: optional string or null`

          format: email

      - `AnthropicActor object`

        - `type: optional "anthropic_actor"`

          default: anthropic_actor

        - `email_address: optional string or null`

          format: email

      - `SystemActor object`

        Automated background processing performed by Anthropic systems, acting
        without a user or customer credential.

        - `type: optional "system_actor"`

          default: system_actor

        - `service: optional string or null`

          Name of the automated process that performed the action, when known.

      - `AgentActor object`

        An agent acting under its own identity rather than a user's.

        - `type: optional "agent_actor"`

          default: agent_actor

        - `agent_id: string`

          The agent's ID, such as "cagt_01HX...".

      - `AdminAPIKeyActor object`

        - `type: optional "admin_api_key_actor"`

          default: admin_api_key_actor

        - `admin_api_key_id: string`

        - `ip_address: string`

        - `user_agent: string`

      - `ServiceAccountActor object`

        - `type: optional "service_account_actor"`

          default: service_account_actor

        - `ip_address: string`

        - `service_account_id: string`

        - `user_agent: string`

      - `ScimDirectorySyncActor object`

        - `type: optional "scim_directory_sync_actor"`

          default: scim_directory_sync_actor

        - `directory_id: string`

        - `workos_event_id: string`

        - `idp_connection_type: optional string or null`

      - `FederatedIdentityActor object`

        A federated external workload authenticated via a verified OIDC token.

        Carries the verified issuer, subject, and audience claims from the
        presented JWT.

        - `type: optional "federated_identity_actor"`

          default: federated_identity_actor

        - `issuer: string`

        - `subject: string`

        - `audience: optional array of string`

        - `ip_address: optional string or null`

        - `user_agent: optional string or null`

      - `FederatedActor object`

        An external identity asserted by a trusted provider (a cloud-provider
        gateway or a customer-registered federation issuer), acting without an
        Anthropic-provisioned account or service account.

        - `type: optional "federated_actor"`

          default: federated_actor

        - `provider: Aws or Azure or Gcp or Oidc`

          - `Aws object`

            Asserting party: the AWS account the organization is bound to.

            - `type: optional "aws"`

              default: aws

            - `account_id: string`

            - `signed_principal: string`

              The AWS-signed ARN of the IAM principal that requested the token.

          - `Azure object`

            Asserting party: the Azure subscription the organization is bound to.

            - `type: optional "azure"`

              default: azure

            - `subscription_id: string`

          - `Gcp object`

            Asserting party: the GCP project the organization is bound to.

            - `type: optional "gcp"`

              default: gcp

            - `project_number: string`

          - `Oidc object`

            Asserting party: a customer-registered OIDC federation issuer.

            - `type: optional "oidc"`

              default: oidc

            - `issuer: optional string or null`

              The federation issuer's URL. Null when the presented credential failed verification.

        - `ip_address: optional string or null`

        - `subject: optional string or null`

          The provider's verified identifier for the caller; its form depends on the provider.

        - `user_agent: optional string or null`

      - `AttestedDeviceActor object`

        An attested mobile device authenticated via Apple App Attest.

        - `type: optional "attested_device_actor"`

          default: attested_device_actor

        - `external_client_id: string`

        - `kid_hash: string`

        - `ip_address: optional string or null`

        - `user_agent: optional string or null`

    - `resource_id: string`

      ID of the resource that was removed, e.g. "resource_01HX...".

    - `session_id: string`

      ID of the agent session the resource belonged to, e.g. "session_01HX...".

    - `id: optional string`

      Unique identifier for the activity, e.g. "activity_abcd1234".

    - `created_at: optional string`

      When this activity occurred.

      format: date-time

    - `organization_id: optional string or null`

      ID of the organization this activity is associated with.

    - `organization_uuid: optional string or null`

      Organization UUID where the activity occurred. Null when the activity is not tied to an organization (for example, login and logout events or calls to the Compliance API).

    - `workspace_id: optional string or null`

      Tagged workspace ID, e.g. "wrkspc_01HX...". Optional because org-scoped credentials may not resolve a workspace at request time.
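
    The resource-added and resource-deleted activities share `session_id` and `resource_id`, so replaying them yields the resources still attached to each session. This minimal sketch assumes the caller has already sorted the activities oldest first. `attachedResources` and the sample IDs are hypothetical.

    ```typescript
    interface ResourceActivity {
      type?: string;
      session_id: string;
      resource_id: string;
    }

    // Assumption: activities arrive sorted oldest first.
    function attachedResources(activities: ResourceActivity[]): Record<string, string[]> {
      const bySession: Record<string, string[]> = {};
      for (const { type, session_id, resource_id } of activities) {
        // Start from the session's list with this resource left out.
        const others = (bySession[session_id] ?? []).filter((id) => id !== resource_id);
        if (type === "platform_agent_session_resource_added") {
          bySession[session_id] = others.concat(resource_id); // add once, no duplicates
        } else if (type === "platform_agent_session_resource_deleted") {
          bySession[session_id] = others;
        }
        // Any other type leaves the membership unchanged.
      }
      return bySession;
    }

    const attached = attachedResources([
      { type: "platform_agent_session_resource_added", session_id: "s1", resource_id: "r1" },
      { type: "platform_agent_session_resource_added", session_id: "s1", resource_id: "r2" },
      { type: "platform_agent_session_resource_deleted", session_id: "s1", resource_id: "r1" },
    ]);
    console.log(JSON.stringify(attached)); // prints {"s1":["r2"]}
    ```

    A resource whose added activity falls outside the replayed set does not appear in the result.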

  - `PlatformAgentSessionResourceUpdated object`

    A resource attached to an agent session was updated.

    - `type: optional "platform_agent_session_resource_updated"`

      default: platform_agent_session_resource_updated

    - `actor: APIActor or UserActor or UnauthenticatedUserActor or 9 more`

      - `APIActor object`

        - `type: optional "api_actor"`

          default: api_actor

        - `api_key_id: string`

        - `ip_address: string`

        - `user_agent: string`

      - `UserActor object`

        - `type: optional "user_actor"`

          default: user_actor

        - `email_address: string`

          format: email

        - `ip_address: string`

        - `user_agent: string`

        - `user_id: string`

      - `UnauthenticatedUserActor object`

        - `type: optional "unauthenticated_user_actor"`

          default: unauthenticated_user_actor

        - `ip_address: string`

        - `user_agent: string`

        - `unauthenticated_email_address: optional string or null`

          format: email

      - `AnthropicActor object`

        - `type: optional "anthropic_actor"`

          default: anthropic_actor

        - `email_address: optional string or null`

          format: email

      - `SystemActor object`

        Automated background processing performed by Anthropic systems, acting
        without a user or customer credential.

        - `type: optional "system_actor"`

          default: system_actor

        - `service: optional string or null`

          Name of the automated process that performed the action, when known.

      - `AgentActor object`

        An agent acting under its own identity rather than a user's.

        - `type: optional "agent_actor"`

          default: agent_actor

        - `agent_id: string`

          The agent's ID, such as "cagt_01HX...".

      - `AdminAPIKeyActor object`

        - `type: optional "admin_api_key_actor"`

          default: admin_api_key_actor

        - `admin_api_key_id: string`

        - `ip_address: string`

        - `user_agent: string`

      - `ServiceAccountActor object`

        - `type: optional "service_account_actor"`

          default: service_account_actor

        - `ip_address: string`

        - `service_account_id: string`

        - `user_agent: string`

      - `ScimDirectorySyncActor object`

        - `type: optional "scim_directory_sync_actor"`

          default: scim_directory_sync_actor

        - `directory_id: string`

        - `workos_event_id: string`

        - `idp_connection_type: optional string or null`

      - `FederatedIdentityActor object`

        A federated external workload authenticated via a verified OIDC token.

        Carries the verified issuer, subject, and audience claims from the
        presented JWT.

        - `type: optional "federated_identity_actor"`

          default: federated_identity_actor

        - `issuer: string`

        - `subject: string`

        - `audience: optional array of string`

        - `ip_address: optional string or null`

        - `user_agent: optional string or null`

      - `FederatedActor object`

        An external identity asserted by a trusted provider (a cloud-provider
        gateway or a customer-registered federation issuer) that acts without an
        Anthropic-provisioned account or service account.

        - `type: optional "federated_actor"`

          default: federated_actor

        - `provider: Aws or Azure or Gcp or Oidc`

          - `Aws object`

            Asserting party: the AWS account the organization is bound to.

            - `type: optional "aws"`

              default: aws

            - `account_id: string`

            - `signed_principal: string`

              The AWS-signed ARN of the IAM principal that requested the token.

          - `Azure object`

            Asserting party: the Azure subscription the organization is bound to.

            - `type: optional "azure"`

              default: azure

            - `subscription_id: string`

          - `Gcp object`

            Asserting party: the GCP project the organization is bound to.

            - `type: optional "gcp"`

              default: gcp

            - `project_number: string`

          - `Oidc object`

            Asserting party: a customer-registered OIDC federation issuer.

            - `type: optional "oidc"`

              default: oidc

            - `issuer: optional string or null`

              The federation issuer's URL. Null when the presented credential failed verification.

        - `ip_address: optional string or null`

        - `subject: optional string or null`

          The provider's verified identifier for the caller; its form depends on the provider.

        - `user_agent: optional string or null`

      - `AttestedDeviceActor object`

        An attested mobile device authenticated via Apple App Attest.

        - `type: optional "attested_device_actor"`

          default: attested_device_actor

        - `external_client_id: string`

        - `kid_hash: string`

        - `ip_address: optional string or null`

        - `user_agent: optional string or null`

    - `resource_id: string`

      The resource that was updated, e.g. "resource_01HX...".

    - `session_id: string`

      The agent session the resource belongs to, e.g. "session_01HX...".

    - `id: optional string`

      Unique identifier for the activity, e.g. "activity_abcd1234".

    - `created_at: optional string`

      When this activity occurred.

      format: date-time

    - `organization_id: optional string or null`

      ID of the organization this activity is associated with.

    - `organization_uuid: optional string or null`

      UUID of the organization where the activity occurred. Null when the activity is not tied to an organization (for example, login and logout events or calls to the Compliance API).

    - `workspace_id: optional string or null`

      Tagged workspace ID, e.g. "wrkspc_01HX...". Optional because org-scoped credentials may not resolve a workspace at request time.
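
Because `workspace_id` can be null or absent while `session_id` and `resource_id` are required, a report needs a bucket for activities with no resolved workspace. The following is a minimal sketch, assuming the activities are already parsed from JSON and filtered to this type; `group_resources` and the sample IDs are hypothetical.

```python
from collections import defaultdict
from typing import Any, Optional


# Hypothetical helper: workspace_id -> session_id -> set of updated resource IDs.
def group_resources(
    activities: list[dict[str, Any]],
) -> dict[Optional[str], dict[str, set[str]]]:
    grouped: dict = defaultdict(lambda: defaultdict(set))
    for activity in activities:
        # .get() maps both a null and a missing workspace_id to the None bucket.
        workspace = activity.get("workspace_id")
        grouped[workspace][activity["session_id"]].add(activity["resource_id"])
    # Convert the nested defaultdicts to plain dicts for the caller.
    return {ws: dict(sessions) for ws, sessions in grouped.items()}


# Placeholder data, not real IDs.
sample = [
    {"session_id": "session_a", "resource_id": "resource_1", "workspace_id": "wrkspc_x"},
    {"session_id": "session_a", "resource_id": "resource_2", "workspace_id": "wrkspc_x"},
    {"session_id": "session_b", "resource_id": "resource_3", "workspace_id": None},
    {"session_id": "session_b", "resource_id": "resource_4"},
]
report = group_resources(sample)
print(report)
```

Keying the fallback bucket on `None` rather than a made-up string avoids any collision with a real workspace ID.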

  - `PlatformAgentSessionThreadArchived object`

    A thread within an agent session was archived.

    - `type: optional "platform_agent_session_thread_archived"`

      default: platform_agent_session_thread_archived

    - `actor: APIActor or UserActor or UnauthenticatedUserActor or 9 more`

      - `APIActor object`

        - `type: optional "api_actor"`

          default: api_actor

        - `api_key_id: string`

        - `ip_address: string`

        - `user_agent: string`

      - `UserActor object`

        - `type: optional "user_actor"`

          default: user_actor

        - `email_address: string`

          format: email

        - `ip_address: string`

        - `user_agent: string`

        - `user_id: string`

      - `UnauthenticatedUserActor object`

        - `type: optional "unauthenticated_user_actor"`

          default: unauthenticated_user_actor

        - `ip_address: string`

        - `user_agent: string`

        - `unauthenticated_email_address: optional string or null`

          format: email

      - `AnthropicActor object`

        - `type: optional "anthropic_actor"`

          default: anthropic_actor

        - `email_address: optional string or null`

          format: email

      - `SystemActor object`

        Automated background processing performed by Anthropic systems, acting
        without a user or customer credential.

        - `type: optional "system_actor"`

          default: system_actor

        - `service: optional string or null`

          Name of the automated process that performed the action, when known.

      - `AgentActor object`

        An agent acting under its own identity rather than a user's.

        - `type: optional "agent_actor"`

          default: agent_actor

        - `agent_id: string`

          The agent's ID, such as "cagt_01HX...".

      - `AdminAPIKeyActor object`

        - `type: optional "admin_api_key_actor"`

          default: admin_api_key_actor

        - `admin_api_key_id: string`

        - `ip_address: string`

        - `user_agent: string`

      - `ServiceAccountActor object`

        - `type: optional "service_account_actor"`

          default: service_account_actor

        - `ip_address: string`

        - `service_account_id: string`

        - `user_agent: string`

      - `ScimDirectorySyncActor object`

        - `type: optional "scim_directory_sync_actor"`

          default: scim_directory_sync_actor

        - `directory_id: string`

        - `workos_event_id: string`

        - `idp_connection_type: optional string or null`

      - `FederatedIdentityActor object`

        A federated external workload authenticated via a verified OIDC token.

        Carries the verified issuer, subject, and audience claims from the
        presented JWT.

        - `type: optional "federated_identity_actor"`

          default: federated_identity_actor

        - `issuer: string`

        - `subject: string`

        - `audience: optional array of string`

        - `ip_address: optional string or null`

        - `user_agent: optional string or null`

      - `FederatedActor object`

        An external identity asserted by a trusted provider (a cloud-provider
        gateway or a customer-registered federation issuer) that acts without an
        Anthropic-provisioned account or service account.

        - `type: optional "federated_actor"`

          default: federated_actor

        - `provider: Aws or Azure or Gcp or Oidc`

          - `Aws object`

            Asserting party: the AWS account the organization is bound to.

            - `type: optional "aws"`

              default: aws

            - `account_id: string`

            - `signed_principal: string`

              The AWS-signed ARN of the IAM principal that requested the token.

          - `Azure object`

            Asserting party: the Azure subscription the organization is bound to.

            - `type: optional "azure"`

              default: azure

            - `subscription_id: string`

          - `Gcp object`

            Asserting party: the GCP project the organization is bound to.

            - `type: optional "gcp"`

              default: gcp

            - `project_number: string`

          - `Oidc object`

            Asserting party: a customer-registered OIDC federation issuer.

            - `type: optional "oidc"`

              default: oidc

            - `issuer: optional string or null`

              The federation issuer's URL. Null when the presented credential failed verification.

        - `ip_address: optional string or null`

        - `subject: optional string or null`

          The provider's verified identifier for the caller; its form depends on the provider.

        - `user_agent: optional string or null`

      - `AttestedDeviceActor object`

        An attested mobile device authenticated via Apple App Attest.

        - `type: optional "attested_device_actor"`

          default: attested_device_actor

        - `external_client_id: string`

        - `kid_hash: string`

        - `ip_address: optional string or null`

        - `user_agent: optional string or null`

    - `session_id: string`

      The agent session the thread belongs to, e.g. "session_01HX...".

    - `thread_id: string`

      The thread that was archived, e.g. "thread_01HX...".

    - `id: optional string`

      Unique identifier for the activity, e.g. "activity_abcd1234".

    - `created_at: optional string`

      When this activity occurred.

      format: date-time

    - `organization_id: optional string or null`

      ID of the organization this activity is associated with.

    - `organization_uuid: optional string or null`

      UUID of the organization where the activity occurred. Null when the activity is not tied to an organization (for example, login and logout events or calls to the Compliance API).

    - `workspace_id: optional string or null`

      Tagged workspace ID, e.g. "wrkspc_01HX...". Optional because org-scoped credentials may not resolve a workspace at request time.
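
The `actor` field is a union of twelve object shapes told apart by `type`, and `type` tells you which other fields are present. Below is a minimal sketch of a one-line label for an audit view. The field names come from the schema, but the choice of which field to show for each actor is this example's own, and `describe_actor` and the sample values are hypothetical.

```python
from typing import Any

# This example's choice of field to show for each actor `type`.
ACTOR_ID_FIELD = {
    "api_actor": "api_key_id",
    "user_actor": "user_id",
    "unauthenticated_user_actor": "unauthenticated_email_address",
    "anthropic_actor": "email_address",  # always null, so the label is the bare type
    "system_actor": "service",
    "agent_actor": "agent_id",
    "admin_api_key_actor": "admin_api_key_id",
    "service_account_actor": "service_account_id",
    "scim_directory_sync_actor": "directory_id",
    "federated_identity_actor": "subject",
    "federated_actor": "subject",
    "attested_device_actor": "external_client_id",
}


# Hypothetical helper: returns "type:identifier", or just the type when the
# identifier is null, missing, or the type is not in the table.
def describe_actor(actor: dict[str, Any]) -> str:
    kind = actor.get("type", "unknown")  # `type` is optional in the schema
    field = ACTOR_ID_FIELD.get(kind)
    value = actor.get(field) if field else None
    return kind if value is None else f"{kind}:{value}"


# Placeholder data, not real IDs.
activity = {
    "type": "platform_agent_session_thread_archived",
    "actor": {"type": "agent_actor", "agent_id": "cagt_example"},
    "session_id": "session_example",
    "thread_id": "thread_example",
}
print(describe_actor(activity["actor"]))  # agent_actor:cagt_example
```

Falling back to the bare type keeps the label usable when an optional field such as `service` is null.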

  - `PlatformAgentSessionUpdated object`

    An agent session was updated on the API platform.

    - `type: optional "platform_agent_session_updated"`

      default: platform_agent_session_updated

    - `actor: APIActor or UserActor or UnauthenticatedUserActor or 9 more`

      - `APIActor object`

        - `type: optional "api_actor"`

          default: api_actor

        - `api_key_id: string`

        - `ip_address: string`

        - `user_agent: string`

      - `UserActor object`

        - `type: optional "user_actor"`

          default: user_actor

        - `email_address: string`

          format: email

        - `ip_address: string`

        - `user_agent: string`

        - `user_id: string`

      - `UnauthenticatedUserActor object`

        - `type: optional "unauthenticated_user_actor"`

          default: unauthenticated_user_actor

        - `ip_address: string`

        - `user_agent: string`

        - `unauthenticated_email_address: optional string or null`

          format: email

      - `AnthropicActor object`

        - `type: optional "anthropic_actor"`

          default: anthropic_actor

        - `email_address: optional string or null`

          format: email

      - `SystemActor object`

        Automated background processing performed by Anthropic systems, acting
        without a user or customer credential.

        - `type: optional "system_actor"`

          default: system_actor

        - `service: optional string or null`

          Name of the automated process that performed the action, when known.

      - `AgentActor object`

        An agent acting under its own identity rather than a user's.

        - `type: optional "agent_actor"`

          default: agent_actor

        - `agent_id: string`

          The agent's ID, such as "cagt_01HX...".

      - `AdminAPIKeyActor object`

        - `type: optional "admin_api_key_actor"`

          default: admin_api_key_actor

        - `admin_api_key_id: string`

        - `ip_address: string`

        - `user_agent: string`

      - `ServiceAccountActor object`

        - `type: optional "service_account_actor"`

          default: service_account_actor

        - `ip_address: string`

        - `service_account_id: string`

        - `user_agent: string`

      - `ScimDirectorySyncActor object`

        - `type: optional "scim_directory_sync_actor"`

          default: scim_directory_sync_actor

        - `directory_id: string`

        - `workos_event_id: string`

        - `idp_connection_type: optional string or null`

      - `FederatedIdentityActor object`

        A federated external workload authenticated via a verified OIDC token.

        Carries the verified issuer, subject, and audience claims from the
        presented JWT.

        - `type: optional "federated_identity_actor"`

          default: federated_identity_actor

        - `issuer: string`

        - `subject: string`

        - `audience: optional array of string`

        - `ip_address: optional string or null`

        - `user_agent: optional string or null`

      - `FederatedActor object`

        An external identity asserted by a trusted provider (a cloud-provider
        gateway or a customer-registered federation issuer) that acts without an
        Anthropic-provisioned account or service account.

        - `type: optional "federated_actor"`

          default: federated_actor

        - `provider: Aws or Azure or Gcp or Oidc`

          - `Aws object`

            Asserting party: the AWS account the organization is bound to.

            - `type: optional "aws"`

              default: aws

            - `account_id: string`

            - `signed_principal: string`

              The AWS-signed ARN of the IAM principal that requested the token.

          - `Azure object`

            Asserting party: the Azure subscription the organization is bound to.

            - `type: optional "azure"`

              default: azure

            - `subscription_id: string`

          - `Gcp object`

            Asserting party: the GCP project the organization is bound to.

            - `type: optional "gcp"`

              default: gcp

            - `project_number: string`

          - `Oidc object`

            Asserting party: a customer-registered OIDC federation issuer.

            - `type: optional "oidc"`

              default: oidc

            - `issuer: optional string or null`

              The federation issuer's URL. Null when the presented credential failed verification.

        - `ip_address: optional string or null`

        - `subject: optional string or null`

          The provider's verified identifier for the caller; its form depends on the provider.

        - `user_agent: optional string or null`

      - `AttestedDeviceActor object`

        An attested mobile device authenticated via Apple App Attest.

        - `type: optional "attested_device_actor"`

          default: attested_device_actor

        - `external_client_id: string`

        - `kid_hash: string`

        - `ip_address: optional string or null`

        - `user_agent: optional string or null`

    - `session_id: string`

      The agent session that was updated, e.g. "session_01HX...".

    - `id: optional string`

      Unique identifier for the activity, e.g. "activity_abcd1234".

    - `created_at: optional string`

      When this activity occurred.

      format: date-time

    - `organization_id: optional string or null`

      ID of the organization this activity is associated with.

    - `organization_uuid: optional string or null`

      UUID of the organization where the activity occurred. Null when the activity is not tied to an organization (for example, login and logout events or calls to the Compliance API).

    - `workspace_id: optional string or null`

      Tagged workspace ID, e.g. "wrkspc_01HX...". Optional because org-scoped credentials may not resolve a workspace at request time.
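
A `FederatedActor` nests a second union, `provider`, which names the asserting party. One way to read it is sketched here, assuming `provider.type` is present and treating a missing OIDC `issuer` the same as a null one; `asserting_party`, its output wording, and the sample values are hypothetical.

```python
from typing import Any


# Hypothetical helper: names the party that asserted a federated_actor.
def asserting_party(actor: dict[str, Any]) -> str:
    provider = actor["provider"]
    kind = provider.get("type")
    if kind == "aws":
        return f"AWS account {provider['account_id']} as {provider['signed_principal']}"
    if kind == "azure":
        return f"Azure subscription {provider['subscription_id']}"
    if kind == "gcp":
        return f"GCP project {provider['project_number']}"
    if kind == "oidc":
        issuer = provider.get("issuer")
        # A null issuer means the credential failed verification.
        # Assumption: a missing issuer is handled the same way.
        return f"OIDC issuer {issuer}" if issuer else "OIDC (unverified credential)"
    return "unknown provider"


# Placeholder data, not a real project.
actor = {
    "type": "federated_actor",
    "provider": {"type": "gcp", "project_number": "000000000000"},
    "subject": None,
}
print(asserting_party(actor))  # GCP project 000000000000
```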

  - `PlatformAgentUpdated object`

    An agent was updated on the API platform.

    - `type: optional "platform_agent_updated"`

      default: platform_agent_updated

    - `actor: APIActor or UserActor or UnauthenticatedUserActor or 9 more`

      - `APIActor object`

        - `type: optional "api_actor"`

          default: api_actor

        - `api_key_id: string`

        - `ip_address: string`

        - `user_agent: string`

      - `UserActor object`

        - `type: optional "user_actor"`

          default: user_actor

        - `email_address: string`

          format: email

        - `ip_address: string`

        - `user_agent: string`

        - `user_id: string`

      - `UnauthenticatedUserActor object`

        - `type: optional "unauthenticated_user_actor"`

          default: unauthenticated_user_actor

        - `ip_address: string`

        - `user_agent: string`

        - `unauthenticated_email_address: optional string or null`

          format: email

      - `AnthropicActor object`

        - `type: optional "anthropic_actor"`

          default: anthropic_actor

        - `email_address: optional string or null`

          format: email

      - `SystemActor object`

        Automated background processing performed by Anthropic systems, acting
        without a user or customer credential.

        - `type: optional "system_actor"`

          default: system_actor

        - `service: optional string or null`

          Name of the automated process that performed the action, when known.

      - `AgentActor object`

        An agent acting under its own identity rather than a user's.

        - `type: optional "agent_actor"`

          default: agent_actor

        - `agent_id: string`

          The agent's ID, such as "cagt_01HX...".

      - `AdminAPIKeyActor object`

        - `type: optional "admin_api_key_actor"`

          default: admin_api_key_actor

        - `admin_api_key_id: string`

        - `ip_address: string`

        - `user_agent: string`

      - `ServiceAccountActor object`

        - `type: optional "service_account_actor"`

          default: service_account_actor

        - `ip_address: string`

        - `service_account_id: string`

        - `user_agent: string`

      - `ScimDirectorySyncActor object`

        - `type: optional "scim_directory_sync_actor"`

          default: scim_directory_sync_actor

        - `directory_id: string`

        - `workos_event_id: string`

        - `idp_connection_type: optional string or null`

      - `FederatedIdentityActor object`

        A federated external workload authenticated via a verified OIDC token.

        Carries the verified issuer, subject, and audience claims from the
        presented JWT.

        - `type: optional "federated_identity_actor"`

          default: federated_identity_actor

        - `issuer: string`

        - `subject: string`

        - `audience: optional array of string`

        - `ip_address: optional string or null`

        - `user_agent: optional string or null`

      - `FederatedActor object`

        An external identity asserted by a trusted provider (a cloud-provider
        gateway or a customer-registered federation issuer) that acts without an
        Anthropic-provisioned account or service account.

        - `type: optional "federated_actor"`

          default: federated_actor

        - `provider: Aws or Azure or Gcp or Oidc`

          - `Aws object`

            Asserting party: the AWS account the organization is bound to.

            - `type: optional "aws"`

              default: aws

            - `account_id: string`

            - `signed_principal: string`

              The AWS-signed ARN of the IAM principal that requested the token.

          - `Azure object`

            Asserting party: the Azure subscription the organization is bound to.

            - `type: optional "azure"`

              default: azure

            - `subscription_id: string`

          - `Gcp object`

            Asserting party: the GCP project the organization is bound to.

            - `type: optional "gcp"`

              default: gcp

            - `project_number: string`

          - `Oidc object`

            Asserting party: a customer-registered OIDC federation issuer.

            - `type: optional "oidc"`

              default: oidc

            - `issuer: optional string or null`

              The federation issuer's URL. Null when the presented credential failed verification.

        - `ip_address: optional string or null`

        - `subject: optional string or null`

          The provider's verified identifier for the caller; its form depends on the provider.

        - `user_agent: optional string or null`

      - `AttestedDeviceActor object`

        An attested mobile device authenticated via Apple App Attest.

        - `type: optional "attested_device_actor"`

          default: attested_device_actor

        - `external_client_id: string`

        - `kid_hash: string`

        - `ip_address: optional string or null`

        - `user_agent: optional string or null`

    - `agent_id: string`

      The agent that was updated, e.g. "agent_01HX...".

    - `id: optional string`

      Unique identifier for the activity, e.g. "activity_abcd1234".

    - `created_at: optional string`

      When this activity occurred.

      format: date-time

    - `organization_id: optional string or null`

      ID of the organization this activity is associated with.

    - `organization_uuid: optional string or null`

      UUID of the organization where the activity occurred. Null when the activity is not tied to an organization (for example, login and logout events or calls to the Compliance API).

    - `workspace_id: optional string or null`

      Tagged workspace ID, e.g. "wrkspc_01HX...". Optional because org-scoped credentials may not resolve a workspace at request time.
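
`agent_id` and `created_at` are enough to find when each agent last changed. This is a minimal sketch, assuming `created_at` is an RFC 3339 timestamp with a `Z` suffix or numeric offset, and skipping activities that omit it; `last_update_per_agent` and the sample records are hypothetical.

```python
from datetime import datetime
from typing import Any


# Hypothetical helper: agent_id -> time of its most recent update.
def last_update_per_agent(activities: list[dict[str, Any]]) -> dict[str, datetime]:
    latest: dict[str, datetime] = {}
    for activity in activities:
        if activity.get("type") != "platform_agent_updated":
            continue
        raw = activity.get("created_at")
        if raw is None:  # created_at is optional
            continue
        # Assumption: RFC 3339 input. Rewrite "Z" for Python versions before 3.11.
        when = datetime.fromisoformat(raw.replace("Z", "+00:00"))
        agent = activity["agent_id"]
        if agent not in latest or when > latest[agent]:
            latest[agent] = when
    return latest


# Placeholder data, not real IDs or times.
sample = [
    {"type": "platform_agent_updated", "agent_id": "agent_a",
     "created_at": "2025-01-01T12:00:00Z"},
    {"type": "platform_agent_updated", "agent_id": "agent_a",
     "created_at": "2025-01-01T13:30:00+02:00"},
    {"type": "platform_agent_updated", "agent_id": "agent_b"},
]
latest = last_update_per_agent(sample)
print(latest["agent_a"].isoformat())  # 2025-01-01T12:00:00+00:00
```

Comparing parsed datetimes instead of raw strings matters if offsets differ: `13:30+02:00` sorts after `12:00Z` as text but is 30 minutes earlier.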

  - `PlatformAPIKeyCreated object`

    An API key was created.

    - `type: optional "platform_api_key_created"`

      default: platform_api_key_created

    - `actor: APIActor or UserActor or UnauthenticatedUserActor or 9 more`

      - `APIActor object`

        - `type: optional "api_actor"`

          default: api_actor

        - `api_key_id: string`

        - `ip_address: string`

        - `user_agent: string`

      - `UserActor object`

        - `type: optional "user_actor"`

          default: user_actor

        - `email_address: string`

          format: email

        - `ip_address: string`

        - `user_agent: string`

        - `user_id: string`

      - `UnauthenticatedUserActor object`

        - `type: optional "unauthenticated_user_actor"`

          default: unauthenticated_user_actor

        - `ip_address: string`

        - `user_agent: string`

        - `unauthenticated_email_address: optional string or null`

          format: email

      - `AnthropicActor object`

        - `type: optional "anthropic_actor"`

          default: anthropic_actor

        - `email_address: optional string or null`

          format: email

      - `SystemActor object`

        Automated background processing performed by Anthropic systems, acting
        without a user or customer credential.

        - `type: optional "system_actor"`

          default: system_actor

        - `service: optional string or null`

          Name of the automated process that performed the action, when known.

      - `AgentActor object`

        An agent acting under its own identity rather than a user's.

        - `type: optional "agent_actor"`

          default: agent_actor

        - `agent_id: string`

          The agent's ID, such as "cagt_01HX...".

      - `AdminAPIKeyActor object`

        - `type: optional "admin_api_key_actor"`

          default: admin_api_key_actor

        - `admin_api_key_id: string`

        - `ip_address: string`

        - `user_agent: string`

      - `ServiceAccountActor object`

        - `type: optional "service_account_actor"`

          default: service_account_actor

        - `ip_address: string`

        - `service_account_id: string`

        - `user_agent: string`

      - `ScimDirectorySyncActor object`

        - `type: optional "scim_directory_sync_actor"`

          default: scim_directory_sync_actor

        - `directory_id: string`

        - `workos_event_id: string`

        - `idp_connection_type: optional string or null`

      - `FederatedIdentityActor object`

        A federated external workload authenticated via a verified OIDC token.

        Carries the verified issuer, subject, and audience claims from the
        presented JWT.

        - `type: optional "federated_identity_actor"`

          default: federated_identity_actor

        - `issuer: string`

        - `subject: string`

        - `audience: optional array of string`

        - `ip_address: optional string or null`

        - `user_agent: optional string or null`

      - `FederatedActor object`

        An external identity asserted by a trusted provider (a cloud-provider
        gateway or a customer-registered federation issuer) that acts without an
        Anthropic-provisioned account or service account.

        - `type: optional "federated_actor"`

          default: federated_actor

        - `provider: Aws or Azure or Gcp or Oidc`

          - `Aws object`

            Asserting party: the AWS account the organization is bound to.

            - `type: optional "aws"`

              default: aws

            - `account_id: string`

            - `signed_principal: string`

              The AWS-signed ARN of the IAM principal that requested the token.

          - `Azure object`

            Asserting party: the Azure subscription the organization is bound to.

            - `type: optional "azure"`

              default: azure

            - `subscription_id: string`

          - `Gcp object`

            Asserting party: the GCP project the organization is bound to.

            - `type: optional "gcp"`

              default: gcp

            - `project_number: string`

          - `Oidc object`

            Asserting party: a customer-registered OIDC federation issuer.

            - `type: optional "oidc"`

              default: oidc

            - `issuer: optional string or null`

              The federation issuer's URL. Null when the presented credential failed verification.

        - `ip_address: optional string or null`

        - `subject: optional string or null`

          The provider's verified identifier for the caller; its form depends on the provider.

        - `user_agent: optional string or null`

      - `AttestedDeviceActor object`

        An attested mobile device authenticated via Apple App Attest.

        - `type: optional "attested_device_actor"`

          default: attested_device_actor

        - `external_client_id: string`

        - `kid_hash: string`

        - `ip_address: optional string or null`

        - `user_agent: optional string or null`

    - `api_key_id: string`

      Tagged ID of the created API key.

    - `id: optional string`

      Unique identifier for the activity, e.g. "activity_abcd1234".

    - `created_at: optional string`

      When this activity occurred.

      format: date-time

    - `organization_id: optional string or null`

      ID of the organization this activity is associated with.

    - `organization_uuid: optional string or null`

      UUID of the organization where the activity occurred. Null when the activity is not tied to an organization (for example, login and logout events or calls to the Compliance API).

    - `principal_id: optional string or null`

      For an identity-linked API key, the tagged ID of the user (e.g. "user_01HX...") or service account (e.g. "svac_01HX...") the key acts as. Absent for keys not linked to an identity.

    - `principal_type: optional "service_account" or "unspecified" or "user" or null`

      For an identity-linked API key, the kind of identity the key acts as: "user" or "service_account". Absent for keys not linked to an identity.

      - `"service_account"`

      - `"unspecified"`

      - `"user"`

    - `scope: optional Organization or Workspace or null`

      Where the API key belongs. A key in one workspace has `{"type": "workspace", "workspace_id": "wrkspc_..."}`, with the workspace's ID even when it is the organization's default workspace. An identity-linked API key that has no workspace belongs to the whole organization and has `{"type": "organization"}`. May be absent on activities recorded before this field was introduced.

      - `Organization object`

        The API key belongs to the whole organization and has no workspace.

        - `type: optional "organization"`

          default: organization

      - `Workspace object`

        The API key belongs to one workspace.

        - `type: optional "workspace"`

          default: workspace

        - `workspace_id: string`

          Tagged ID of the workspace the API key belongs to, including when that is the organization's default workspace.
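
`scope`, `principal_id`, and `principal_type` together describe where a new key lives and whom it acts as, and all three can be absent. The sketch below shows one way to combine them; `describe_new_key`, its output wording, and the sample IDs are hypothetical.

```python
from typing import Any


# Hypothetical helper: summarizes a platform_api_key_created activity.
def describe_new_key(activity: dict[str, Any]) -> str:
    scope = activity.get("scope")
    if scope is None:
        # Older activities may predate the scope field.
        where = "scope not recorded"
    elif "workspace_id" in scope:
        # Only the Workspace variant carries workspace_id.
        where = f"workspace {scope['workspace_id']}"
    else:
        where = "whole organization"

    principal = activity.get("principal_id")
    if principal is None:
        who = "not identity-linked"
    else:
        # "unknown" is this helper's own label for a null or missing principal_type.
        kind = activity.get("principal_type") or "unknown"
        who = f"acts as {kind} {principal}"

    return f"{activity['api_key_id']}: {where}, {who}"


# Placeholder data, not real IDs.
activity = {
    "type": "platform_api_key_created",
    "api_key_id": "key_example",
    "principal_id": "svac_example",
    "principal_type": "service_account",
    "scope": {"type": "organization"},
}
print(describe_new_key(activity))
# key_example: whole organization, acts as service_account svac_example
```

Checking for `workspace_id` rather than `scope.type` still works if the optional `type` field is omitted, and a missing `scope` is reported separately instead of being read as organization-wide.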

  - `PlatformAPIKeyUpdated object`

    An API key was updated.

    - `type: optional "platform_api_key_updated"`

      default: platform_api_key_updated

    - `actor: APIActor or UserActor or UnauthenticatedUserActor or 9 more`

      - `APIActor object`

        - `type: optional "api_actor"`

          default: api_actor

        - `api_key_id: string`

        - `ip_address: string`

        - `user_agent: string`

      - `UserActor object`

        - `type: optional "user_actor"`

          default: user_actor

        - `email_address: string`

          format: email

        - `ip_address: string`

        - `user_agent: string`

        - `user_id: string`

      - `UnauthenticatedUserActor object`

        - `type: optional "unauthenticated_user_actor"`

          default: unauthenticated_user_actor

        - `ip_address: string`

        - `user_agent: string`

        - `unauthenticated_email_address: optional string or null`

          format: email

      - `AnthropicActor object`

        - `type: optional "anthropic_actor"`

          default: anthropic_actor

        - `email_address: optional string or null`

          format: email

      - `SystemActor object`

        Automated background processing performed by Anthropic systems, acting
        without a user or customer credential.

        - `type: optional "system_actor"`

          default: system_actor

        - `service: optional string or null`

          Name of the automated process that performed the action, when known.

      - `AgentActor object`

        An agent acting under its own identity rather than a user's.

        - `type: optional "agent_actor"`

          default: agent_actor

        - `agent_id: string`

          The agent's ID, such as "cagt_01HX...".

      - `AdminAPIKeyActor object`

        - `type: optional "admin_api_key_actor"`

          default: admin_api_key_actor

        - `admin_api_key_id: string`

        - `ip_address: string`

        - `user_agent: string`

      - `ServiceAccountActor object`

        - `type: optional "service_account_actor"`

          default: service_account_actor

        - `ip_address: string`

        - `service_account_id: string`

        - `user_agent: string`

      - `ScimDirectorySyncActor object`

        - `type: optional "scim_directory_sync_actor"`

          default: scim_directory_sync_actor

        - `directory_id: string`

        - `workos_event_id: string`

        - `idp_connection_type: optional string or null`

      - `FederatedIdentityActor object`

        A federated external workload authenticated via a verified OIDC token.

        Carries the verified issuer, subject, and audience claims from the
        presented JWT.

        - `type: optional "federated_identity_actor"`

          default: federated_identity_actor

        - `issuer: string`

        - `subject: string`

        - `audience: optional array of string`

        - `ip_address: optional string or null`

        - `user_agent: optional string or null`

      - `FederatedActor object`

        An external identity asserted by a trusted provider (a cloud-provider
        gateway or a customer-registered federation issuer) that acts without an
        Anthropic-provisioned account or service account.

        - `type: optional "federated_actor"`

          default: federated_actor

        - `provider: Aws or Azure or Gcp or Oidc`

          - `Aws object`

            Asserting party: the AWS account the organization is bound to.

            - `type: optional "aws"`

              default: aws

            - `account_id: string`

            - `signed_principal: string`

              The AWS-signed ARN of the IAM principal that requested the token.

          - `Azure object`

            Asserting party: the Azure subscription the organization is bound to.

            - `type: optional "azure"`

              default: azure

            - `subscription_id: string`

          - `Gcp object`

            Asserting party: the GCP project the organization is bound to.

            - `type: optional "gcp"`

              default: gcp

            - `project_number: string`

          - `Oidc object`

            Asserting party: a customer-registered OIDC federation issuer.

            - `type: optional "oidc"`

              default: oidc

            - `issuer: optional string or null`

              The federation issuer's URL. Null when the presented credential failed verification.

        - `ip_address: optional string or null`

        - `subject: optional string or null`

          The provider's verified identifier for the caller; its form depends on the provider.

        - `user_agent: optional string or null`

      - `AttestedDeviceActor object`

        An attested mobile device authenticated via Apple App Attest.

        - `type: optional "attested_device_actor"`

          default: attested_device_actor

        - `external_client_id: string`

        - `kid_hash: string`

        - `ip_address: optional string or null`

        - `user_agent: optional string or null`

    - `api_key_id: string`

      Tagged ID of the updated API key.

    - `id: optional string`

      Unique identifier for the activity, e.g. "activity_abcd1234".

    - `created_at: optional string`

      When this activity occurred.

      format: date-time

    - `organization_id: optional string or null`

      ID of the organization this activity is associated with.

    - `organization_uuid: optional string or null`

      UUID of the organization where the activity occurred. Null when the activity is not tied to an organization (for example, login and logout events or calls to the Compliance API).

    - `updates: optional array of object`

      The field-level changes applied in this update.

      - `type: "name" or "status" or "unspecified" or "workspace"`

        The API key field that changed.

        - `"name"`

        - `"status"`

        - `"unspecified"`

        - `"workspace"`

      - `current_value: string`

        Field value immediately after this change.

      - `previous_value: string`

        Field value immediately before this change.
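
    A minimal sketch of turning the `updates` array into one readable line per change. The field names come from this schema; the `ApiKeyUpdate` type, the `summarizeUpdates` helper, and the sample values are hypothetical.

    ```typescript
    // Hypothetical type name; the fields mirror one entry of `updates`.
    type ApiKeyUpdate = {
      type: "name" | "status" | "unspecified" | "workspace";
      current_value: string;
      previous_value: string;
    };

    // Hypothetical helper: formats each change as "field: before -> after".
    function summarizeUpdates(updates?: ApiKeyUpdate[]): string[] {
      // `updates` is optional, so a missing array is treated as "no changes".
      return (updates ?? []).map(
        (u) => `${u.type}: ${u.previous_value} -> ${u.current_value}`,
      );
    }

    // Placeholder values for illustration only.
    const changes = summarizeUpdates([
      { type: "name", previous_value: "old-key", current_value: "new-key" },
    ]);
    // changes is ["name: old-key -> new-key"]
    ```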

  - `PlatformAppAttestAuthentication object`

    An attested mobile device attempted to exchange an Apple App Attest assertion for Anthropic API credentials.

    - `type: optional "platform_app_attest_authentication"`

      default: platform_app_attest_authentication

    - `actor: APIActor or UserActor or UnauthenticatedUserActor or 9 more`

      - `APIActor object`

        - `type: optional "api_actor"`

          default: api_actor

        - `api_key_id: string`

        - `ip_address: string`

        - `user_agent: string`

      - `UserActor object`

        - `type: optional "user_actor"`

          default: user_actor

        - `email_address: string`

          format: email

        - `ip_address: string`

        - `user_agent: string`

        - `user_id: string`

      - `UnauthenticatedUserActor object`

        - `type: optional "unauthenticated_user_actor"`

          default: unauthenticated_user_actor

        - `ip_address: string`

        - `user_agent: string`

        - `unauthenticated_email_address: optional string or null`

          format: email

      - `AnthropicActor object`

        - `type: optional "anthropic_actor"`

          default: anthropic_actor

        - `email_address: optional string or null`

          format: email

      - `SystemActor object`

        Automated background processing performed by Anthropic systems, acting
        without a user or customer credential.

        - `type: optional "system_actor"`

          default: system_actor

        - `service: optional string or null`

          Name of the automated process that performed the action, when known.

      - `AgentActor object`

        An agent acting under its own identity rather than a user's.

        - `type: optional "agent_actor"`

          default: agent_actor

        - `agent_id: string`

          The agent's ID, such as "cagt_01HX...".

      - `AdminAPIKeyActor object`

        - `type: optional "admin_api_key_actor"`

          default: admin_api_key_actor

        - `admin_api_key_id: string`

        - `ip_address: string`

        - `user_agent: string`

      - `ServiceAccountActor object`

        - `type: optional "service_account_actor"`

          default: service_account_actor

        - `ip_address: string`

        - `service_account_id: string`

        - `user_agent: string`

      - `ScimDirectorySyncActor object`

        - `type: optional "scim_directory_sync_actor"`

          default: scim_directory_sync_actor

        - `directory_id: string`

        - `workos_event_id: string`

        - `idp_connection_type: optional string or null`

      - `FederatedIdentityActor object`

        A federated external workload authenticated via a verified OIDC token.

        Carries the verified issuer, subject, and audience claims from the
        presented JWT.

        - `type: optional "federated_identity_actor"`

          default: federated_identity_actor

        - `issuer: string`

        - `subject: string`

        - `audience: optional array of string`

        - `ip_address: optional string or null`

        - `user_agent: optional string or null`

      - `FederatedActor object`

        An external identity asserted by a trusted provider (a cloud-provider
        gateway or a customer-registered federation issuer), acting without an
        Anthropic-provisioned account or service account.

        - `type: optional "federated_actor"`

          default: federated_actor

        - `provider: Aws or Azure or Gcp or Oidc`

          - `Aws object`

            Asserting party: the AWS account the organization is bound to.

            - `type: optional "aws"`

              default: aws

            - `account_id: string`

            - `signed_principal: string`

              The AWS-signed ARN of the IAM principal that requested the token.

          - `Azure object`

            Asserting party: the Azure subscription the organization is bound to.

            - `type: optional "azure"`

              default: azure

            - `subscription_id: string`

          - `Gcp object`

            Asserting party: the GCP project the organization is bound to.

            - `type: optional "gcp"`

              default: gcp

            - `project_number: string`

          - `Oidc object`

            Asserting party: a customer-registered OIDC federation issuer.

            - `type: optional "oidc"`

              default: oidc

            - `issuer: optional string or null`

              The federation issuer's URL. Null when the presented credential failed verification.

        - `ip_address: optional string or null`

        - `subject: optional string or null`

          The provider's verified identifier for the caller; its form depends on the provider.

        - `user_agent: optional string or null`

      - `AttestedDeviceActor object`

        An attested mobile device authenticated via Apple App Attest.

        - `type: optional "attested_device_actor"`

          default: attested_device_actor

        - `external_client_id: string`

        - `kid_hash: string`

        - `ip_address: optional string or null`

        - `user_agent: optional string or null`

    - `id: optional string`

      Unique identifier for the activity, e.g. "activity_abcd1234".

    - `created_at: optional string`

      When this activity occurred.

      format: date-time

    - `event_data: optional object or null`

      Details of the authentication attempt.

      - `external_client_id: optional string or null`

        The registered external client the device presented, e.g. "clid_01HXZ4J2N8K5P7R9T3V6W1Y4M0".

      - `kid_hash: optional string or null`

        A truncated hash of the device's attested key identifier.

      - `workspace_id: optional string or null`

        The tagged ID of the workspace the minted token is bound to.

    - `organization_id: optional string or null`

      ID of the organization this activity is associated with.

    - `organization_uuid: optional string or null`

      UUID of the organization where the activity occurred. Null when the activity is not tied to an organization (for example, login and logout events or calls to the Compliance API).

    - `request_id: optional string or null`

      The Anthropic API request identifier for correlation.

    - `status: optional object or null`

      The outcome of the token exchange.

      - `outcome: string`

        Whether the token exchange succeeded or was denied.

      - `reason: optional string or null`

        A short reason code when the exchange did not succeed.
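
    Because `status` and `reason` can each be absent or null, a consumer has to guard both. A minimal sketch that counts token exchanges by outcome and reason follows. The schema does not enumerate the `outcome` or `reason` strings, so the sample values, the `"unknown"` fallback, and the names `AppAttestAuthentication` and `countByOutcome` are hypothetical.

    ```typescript
    // Hypothetical type name; only the `status` field is modeled here.
    type AppAttestAuthentication = {
      status?: { outcome: string; reason?: string | null } | null;
    };

    // Hypothetical helper: counts activities per "outcome" or "outcome/reason".
    function countByOutcome(
      activities: AppAttestAuthentication[],
    ): Record<string, number> {
      const counts: Record<string, number> = {};
      for (const activity of activities) {
        // Assumption: "unknown" is a local label for a missing or null status.
        const outcome = activity.status?.outcome ?? "unknown";
        const reason = activity.status?.reason;
        const key = reason ? `${outcome}/${reason}` : outcome;
        counts[key] = (counts[key] ?? 0) + 1;
      }
      return counts;
    }

    // Placeholder outcome and reason strings, not documented API values.
    const tally = countByOutcome([
      { status: { outcome: "example_ok" } },
      { status: { outcome: "example_denied", reason: "example_reason" } },
      { status: { outcome: "example_ok", reason: null } },
      { status: null },
    ]);
    // tally is { example_ok: 2, "example_denied/example_reason": 1, unknown: 1 }
    ```

    Grouping on whatever strings arrive avoids hard-coding outcome values the schema does not list.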

  - `PlatformBillingUpgradedToPrepaid object`

    The organization's API billing was upgraded to the prepaid plan.

    - `type: optional "platform_billing_upgraded_to_prepaid"`

      default: platform_billing_upgraded_to_prepaid

    - `actor: APIActor or UserActor or UnauthenticatedUserActor or 9 more`

      - `APIActor object`

        - `type: optional "api_actor"`

          default: api_actor

        - `api_key_id: string`

        - `ip_address: string`

        - `user_agent: string`

      - `UserActor object`

        - `type: optional "user_actor"`

          default: user_actor

        - `email_address: string`

          format: email

        - `ip_address: string`

        - `user_agent: string`

        - `user_id: string`

      - `UnauthenticatedUserActor object`

        - `type: optional "unauthenticated_user_actor"`

          default: unauthenticated_user_actor

        - `ip_address: string`

        - `user_agent: string`

        - `unauthenticated_email_address: optional string or null`

          format: email

      - `AnthropicActor object`

        - `type: optional "anthropic_actor"`

          default: anthropic_actor

        - `email_address: optional string or null`

          format: email

      - `SystemActor object`

        Automated background processing performed by Anthropic systems, acting
        without a user or customer credential.

        - `type: optional "system_actor"`

          default: system_actor

        - `service: optional string or null`

          Name of the automated process that performed the action, when known.

      - `AgentActor object`

        An agent acting under its own identity rather than a user's.

        - `type: optional "agent_actor"`

          default: agent_actor

        - `agent_id: string`

          The agent's ID, such as "cagt_01HX...".

      - `AdminAPIKeyActor object`

        - `type: optional "admin_api_key_actor"`

          default: admin_api_key_actor

        - `admin_api_key_id: string`

        - `ip_address: string`

        - `user_agent: string`

      - `ServiceAccountActor object`

        - `type: optional "service_account_actor"`

          default: service_account_actor

        - `ip_address: string`

        - `service_account_id: string`

        - `user_agent: string`

      - `ScimDirectorySyncActor object`

        - `type: optional "scim_directory_sync_actor"`

          default: scim_directory_sync_actor

        - `directory_id: string`

        - `workos_event_id: string`

        - `idp_connection_type: optional string or null`

      - `FederatedIdentityActor object`

        A federated external workload authenticated via a verified OIDC token.

        Carries the verified issuer, subject, and audience claims from the
        presented JWT.

        - `type: optional "federated_identity_actor"`

          default: federated_identity_actor

        - `issuer: string`

        - `subject: string`

        - `audience: optional array of string`

        - `ip_address: optional string or null`

        - `user_agent: optional string or null`

      - `FederatedActor object`

        An external identity asserted by a trusted provider (a cloud-provider
        gateway or a customer-registered federation issuer), acting without an
        Anthropic-provisioned account or service account.

        - `type: optional "federated_actor"`

          default: federated_actor

        - `provider: Aws or Azure or Gcp or Oidc`

          - `Aws object`

            Asserting party: the AWS account the organization is bound to.

            - `type: optional "aws"`

              default: aws

            - `account_id: string`

            - `signed_principal: string`

              The AWS-signed ARN of the IAM principal that requested the token.

          - `Azure object`

            Asserting party: the Azure subscription the organization is bound to.

            - `type: optional "azure"`

              default: azure

            - `subscription_id: string`

          - `Gcp object`

            Asserting party: the GCP project the organization is bound to.

            - `type: optional "gcp"`

              default: gcp

            - `project_number: string`

          - `Oidc object`

            Asserting party: a customer-registered OIDC federation issuer.

            - `type: optional "oidc"`

              default: oidc

            - `issuer: optional string or null`

              The federation issuer's URL. Null when the presented credential failed verification.

        - `ip_address: optional string or null`

        - `subject: optional string or null`

          The provider's verified identifier for the caller; its form depends on the provider.

        - `user_agent: optional string or null`

      - `AttestedDeviceActor object`

        An attested mobile device authenticated via Apple App Attest.

        - `type: optional "attested_device_actor"`

          default: attested_device_actor

        - `external_client_id: string`

        - `kid_hash: string`

        - `ip_address: optional string or null`

        - `user_agent: optional string or null`

    - `previous_billing_type: string`

      The organization's billing type before this upgrade, for example "api_evaluation".

    - `id: optional string`

      Unique identifier for the activity, e.g. "activity_abcd1234".

    - `created_at: optional string`

      When this activity occurred.

      format: date-time

    - `organization_id: optional string or null`

      ID of the organization this activity is associated with.

    - `organization_uuid: optional string or null`

      UUID of the organization where the activity occurred. Null when the activity is not tied to an organization (for example, login and logout events or calls to the Compliance API).
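
    The `actor` field is a union whose variants carry different identifying fields. A minimal sketch of picking one identifier per variant, with a fallback for an actor that has no `type` (the schema marks it optional with a default). The `Actor` type, the `actorLabel` helper, the fallback labels, and the sample values are hypothetical.

    ```typescript
    // Hypothetical union; each variant keeps only the field used for its label.
    // `type` is optional in the schema.
    type Actor =
      | { type?: "api_actor"; api_key_id: string }
      | { type?: "user_actor"; email_address: string }
      | { type?: "unauthenticated_user_actor"; unauthenticated_email_address?: string | null }
      | { type?: "anthropic_actor"; email_address?: string | null }
      | { type?: "system_actor"; service?: string | null }
      | { type?: "agent_actor"; agent_id: string }
      | { type?: "admin_api_key_actor"; admin_api_key_id: string }
      | { type?: "service_account_actor"; service_account_id: string }
      | { type?: "scim_directory_sync_actor"; directory_id: string }
      | { type?: "federated_identity_actor"; issuer: string; subject: string }
      | { type?: "federated_actor"; subject?: string | null }
      | { type?: "attested_device_actor"; external_client_id: string };

    // Hypothetical helper: returns a display label for whoever acted.
    function actorLabel(actor: Actor): string {
      switch (actor.type) {
        case "api_actor":
          return actor.api_key_id;
        case "user_actor":
          return actor.email_address;
        case "unauthenticated_user_actor":
          return actor.unauthenticated_email_address ?? "unauthenticated user";
        case "anthropic_actor":
          return actor.email_address ?? "Anthropic";
        case "system_actor":
          return actor.service ?? "system";
        case "agent_actor":
          return actor.agent_id;
        case "admin_api_key_actor":
          return actor.admin_api_key_id;
        case "service_account_actor":
          return actor.service_account_id;
        case "scim_directory_sync_actor":
          return actor.directory_id;
        case "federated_identity_actor":
          // Pair the claims, since a subject is scoped to its issuer.
          return `${actor.issuer} ${actor.subject}`;
        case "federated_actor":
          return actor.subject ?? "federated identity";
        case "attested_device_actor":
          return actor.external_client_id;
        default:
          return "unknown actor";
      }
    }

    // Placeholder address for illustration only.
    const upgradedBy = actorLabel({
      type: "user_actor",
      email_address: "admin@example.com",
    });
    // upgradedBy is "admin@example.com"
    ```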

  - `PlatformClearanceWorkspaceGrantRequestCleared object`

    A workspace's clearance grant request was removed.

    - `type: optional "platform_clearance_workspace_grant_request_cleared"`

      default: platform_clearance_workspace_grant_request_cleared

    - `actor: APIActor or UserActor or UnauthenticatedUserActor or 9 more`

      - `APIActor object`

        - `type: optional "api_actor"`

          default: api_actor

        - `api_key_id: string`

        - `ip_address: string`

        - `user_agent: string`

      - `UserActor object`

        - `type: optional "user_actor"`

          default: user_actor

        - `email_address: string`

          format: email

        - `ip_address: string`

        - `user_agent: string`

        - `user_id: string`

      - `UnauthenticatedUserActor object`

        - `type: optional "unauthenticated_user_actor"`

          default: unauthenticated_user_actor

        - `ip_address: string`

        - `user_agent: string`

        - `unauthenticated_email_address: optional string or null`

          format: email

      - `AnthropicActor object`

        - `type: optional "anthropic_actor"`

          default: anthropic_actor

        - `email_address: optional string or null`

          format: email

      - `SystemActor object`

        Automated background processing performed by Anthropic systems, acting
        without a user or customer credential.

        - `type: optional "system_actor"`

          default: system_actor

        - `service: optional string or null`

          Name of the automated process that performed the action, when known.

      - `AgentActor object`

        An agent acting under its own identity rather than a user's.

        - `type: optional "agent_actor"`

          default: agent_actor

        - `agent_id: string`

          The agent's ID, such as "cagt_01HX...".

      - `AdminAPIKeyActor object`

        - `type: optional "admin_api_key_actor"`

          default: admin_api_key_actor

        - `admin_api_key_id: string`

        - `ip_address: string`

        - `user_agent: string`

      - `ServiceAccountActor object`

        - `type: optional "service_account_actor"`

          default: service_account_actor

        - `ip_address: string`

        - `service_account_id: string`

        - `user_agent: string`

      - `ScimDirectorySyncActor object`

        - `type: optional "scim_directory_sync_actor"`

          default: scim_directory_sync_actor

        - `directory_id: string`

        - `workos_event_id: string`

        - `idp_connection_type: optional string or null`

      - `FederatedIdentityActor object`

        A federated external workload authenticated via a verified OIDC token.

        Carries the verified issuer, subject, and audience claims from the
        presented JWT.

        - `type: optional "federated_identity_actor"`

          default: federated_identity_actor

        - `issuer: string`

        - `subject: string`

        - `audience: optional array of string`

        - `ip_address: optional string or null`

        - `user_agent: optional string or null`

      - `FederatedActor object`

        An external identity asserted by a trusted provider (a cloud-provider
        gateway or a customer-registered federation issuer), acting without an
        Anthropic-provisioned account or service account.

        - `type: optional "federated_actor"`

          default: federated_actor

        - `provider: Aws or Azure or Gcp or Oidc`

          - `Aws object`

            Asserting party: the AWS account the organization is bound to.

            - `type: optional "aws"`

              default: aws

            - `account_id: string`

            - `signed_principal: string`

              The AWS-signed ARN of the IAM principal that requested the token.

          - `Azure object`

            Asserting party: the Azure subscription the organization is bound to.

            - `type: optional "azure"`

              default: azure

            - `subscription_id: string`

          - `Gcp object`

            Asserting party: the GCP project the organization is bound to.

            - `type: optional "gcp"`

              default: gcp

            - `project_number: string`

          - `Oidc object`

            Asserting party: a customer-registered OIDC federation issuer.

            - `type: optional "oidc"`

              default: oidc

            - `issuer: optional string or null`

              The federation issuer's URL. Null when the presented credential failed verification.

        - `ip_address: optional string or null`

        - `subject: optional string or null`

          The provider's verified identifier for the caller; its form depends on the provider.

        - `user_agent: optional string or null`

      - `AttestedDeviceActor object`

        An attested mobile device authenticated via Apple App Attest.

        - `type: optional "attested_device_actor"`

          default: attested_device_actor

        - `external_client_id: string`

        - `kid_hash: string`

        - `ip_address: optional string or null`

        - `user_agent: optional string or null`

    - `grant_type: string`

      The clearance grant type.

    - `workspace_id: string`

      Tagged ID of the workspace.

    - `id: optional string`

      Unique identifier for the activity, e.g. "activity_abcd1234".

    - `created_at: optional string`

      When this activity occurred.

      format: date-time

    - `organization_id: optional string or null`

      ID of the organization this activity is associated with.

    - `organization_uuid: optional string or null`

      UUID of the organization where the activity occurred. Null when the activity is not tied to an organization (for example, login and logout events or calls to the Compliance API).
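
    When `actor` is a `FederatedActor`, its `provider` is a second, nested union. A minimal sketch of naming the asserting party for each provider, with a fallback for a provider that has no `type` (the schema marks it optional with a default). The `FederatedProvider` type, the `assertingParty` helper, its label format, and the sample values are hypothetical.

    ```typescript
    // Hypothetical type name; the fields mirror the `provider` variants.
    // `type` is optional in the schema.
    type FederatedProvider =
      | { type?: "aws"; account_id: string; signed_principal: string }
      | { type?: "azure"; subscription_id: string }
      | { type?: "gcp"; project_number: string }
      | { type?: "oidc"; issuer?: string | null };

    // Hypothetical helper: labels the party that asserted the identity.
    function assertingParty(provider: FederatedProvider): string {
      switch (provider.type) {
        case "aws":
          return `aws:${provider.account_id}`;
        case "azure":
          return `azure:${provider.subscription_id}`;
        case "gcp":
          return `gcp:${provider.project_number}`;
        case "oidc":
          // `issuer` is null when the credential failed verification.
          if (provider.issuer === null) return "oidc:unverified";
          return `oidc:${provider.issuer ?? "unknown"}`;
        default:
          return "unknown provider";
      }
    }

    const party = assertingParty({ type: "oidc", issuer: null });
    // party is "oidc:unverified"
    ```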

  - `PlatformClearanceWorkspaceGrantRequestSet object`

    A workspace's clearance grant request was created or updated.

    - `type: optional "platform_clearance_workspace_grant_request_set"`

      default: platform_clearance_workspace_grant_request_set

    - `actor: APIActor or UserActor or UnauthenticatedUserActor or 9 more`

      - `APIActor object`

        - `type: optional "api_actor"`

          default: api_actor

        - `api_key_id: string`

        - `ip_address: string`

        - `user_agent: string`

      - `UserActor object`

        - `type: optional "user_actor"`

          default: user_actor

        - `email_address: string`

          format: email

        - `ip_address: string`

        - `user_agent: string`

        - `user_id: string`

      - `UnauthenticatedUserActor object`

        - `type: optional "unauthenticated_user_actor"`

          default: unauthenticated_user_actor

        - `ip_address: string`

        - `user_agent: string`

        - `unauthenticated_email_address: optional string or null`

          format: email

      - `AnthropicActor object`

        - `type: optional "anthropic_actor"`

          default: anthropic_actor

        - `email_address: optional string or null`

          format: email

      - `SystemActor object`

        Automated background processing performed by Anthropic systems, acting
        without a user or customer credential.

        - `type: optional "system_actor"`

          default: system_actor

        - `service: optional string or null`

          Name of the automated process that performed the action, when known.

      - `AgentActor object`

        An agent acting under its own identity rather than a user's.

        - `type: optional "agent_actor"`

          default: agent_actor

        - `agent_id: string`

          The agent's ID, such as "cagt_01HX...".

      - `AdminAPIKeyActor object`

        - `type: optional "admin_api_key_actor"`

          default: admin_api_key_actor

        - `admin_api_key_id: string`

        - `ip_address: string`

        - `user_agent: string`

      - `ServiceAccountActor object`

        - `type: optional "service_account_actor"`

          default: service_account_actor

        - `ip_address: string`

        - `service_account_id: string`

        - `user_agent: string`

      - `ScimDirectorySyncActor object`

        - `type: optional "scim_directory_sync_actor"`

          default: scim_directory_sync_actor

        - `directory_id: string`

        - `workos_event_id: string`

        - `idp_connection_type: optional string or null`

      - `FederatedIdentityActor object`

        A federated external workload authenticated via a verified OIDC token.

        Carries the verified issuer, subject, and audience claims from the
        presented JWT.

        - `type: optional "federated_identity_actor"`

          default: federated_identity_actor

        - `issuer: string`

        - `subject: string`

        - `audience: optional array of string`

        - `ip_address: optional string or null`

        - `user_agent: optional string or null`

      - `FederatedActor object`

        An external identity asserted by a trusted provider (a cloud-provider
        gateway or a customer-registered federation issuer), acting without an
        Anthropic-provisioned account or service account.

        - `type: optional "federated_actor"`

          default: federated_actor

        - `provider: Aws or Azure or Gcp or Oidc`

          - `Aws object`

            Asserting party: the AWS account the organization is bound to.

            - `type: optional "aws"`

              default: aws

            - `account_id: string`

            - `signed_principal: string`

              The AWS-signed ARN of the IAM principal that requested the token.

          - `Azure object`

            Asserting party: the Azure subscription the organization is bound to.

            - `type: optional "azure"`

              default: azure

            - `subscription_id: string`

          - `Gcp object`

            Asserting party: the GCP project the organization is bound to.

            - `type: optional "gcp"`

              default: gcp

            - `project_number: string`

          - `Oidc object`

            Asserting party: a customer-registered OIDC federation issuer.

            - `type: optional "oidc"`

              default: oidc

            - `issuer: optional string or null`

              The federation issuer's URL. Null when the presented credential failed verification.

        - `ip_address: optional string or null`

        - `subject: optional string or null`

          The provider's verified identifier for the caller; its form depends on the provider.

        - `user_agent: optional string or null`

      - `AttestedDeviceActor object`

        An attested mobile device authenticated via Apple App Attest.

        - `type: optional "attested_device_actor"`

          default: attested_device_actor

        - `external_client_id: string`

        - `kid_hash: string`

        - `ip_address: optional string or null`

        - `user_agent: optional string or null`

    - `grant_type: string`

      The clearance grant type.

    - `opt_decision: "opt_in" or "opt_out" or "unspecified"`

      Whether the workspace is opted in to or out of the grant.

      - `"opt_in"`

      - `"opt_out"`

      - `"unspecified"`

    - `workspace_id: string`

      Tagged ID of the workspace.

    - `id: optional string`

      Unique identifier for the activity, e.g. "activity_abcd1234".

    - `created_at: optional string`

      When this activity occurred.

      format: date-time

    - `organization_id: optional string or null`

      ID of the organization this activity is associated with.

    - `organization_uuid: optional string or null`

      UUID of the organization where the activity occurred. Null when the activity is not tied to an organization (for example, login and logout events or calls to the Compliance API).
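
    This activity pairs with `platform_clearance_workspace_grant_request_cleared`. A minimal sketch of replaying both types to find the latest decision per workspace and grant type, grouping activities by `workspace_id` plus `grant_type`. `type` and `created_at` are optional, so pass in only activities that include both. The type names, the `latestGrantRequests` helper, and the sample values are hypothetical.

    ```typescript
    type OptDecision = "opt_in" | "opt_out" | "unspecified";

    // `type` and `created_at` are optional; pass in only activities that include both.
    type GrantBase = { workspace_id: string; grant_type: string; created_at: string };
    type GrantActivity =
      | (GrantBase & {
          type: "platform_clearance_workspace_grant_request_set";
          opt_decision: OptDecision;
        })
      | (GrantBase & { type: "platform_clearance_workspace_grant_request_cleared" });

    // Hypothetical helper: applies activities oldest first.
    function latestGrantRequests(
      activities: GrantActivity[],
    ): Record<string, OptDecision> {
      const ordered = activities
        .slice()
        .sort((a, b) => Date.parse(a.created_at) - Date.parse(b.created_at));
      const state: Record<string, OptDecision> = {};
      for (const activity of ordered) {
        // Group by workspace and grant type.
        const key = `${activity.workspace_id}:${activity.grant_type}`;
        if (activity.type === "platform_clearance_workspace_grant_request_set") {
          state[key] = activity.opt_decision; // created or updated
        } else {
          delete state[key]; // removed
        }
      }
      return state;
    }

    // Placeholder IDs, grant type, and timestamps, deliberately out of order.
    const grants = latestGrantRequests([
      {
        type: "platform_clearance_workspace_grant_request_cleared",
        workspace_id: "workspace_a",
        grant_type: "example_grant",
        created_at: "2025-01-02T00:00:00Z",
      },
      {
        type: "platform_clearance_workspace_grant_request_set",
        workspace_id: "workspace_a",
        grant_type: "example_grant",
        opt_decision: "opt_in",
        created_at: "2025-01-01T00:00:00Z",
      },
      {
        type: "platform_clearance_workspace_grant_request_set",
        workspace_id: "workspace_b",
        grant_type: "example_grant",
        opt_decision: "opt_out",
        created_at: "2025-01-03T00:00:00Z",
      },
    ]);
    // grants is { "workspace_b:example_grant": "opt_out" }
    ```

    The result reflects only the activities passed in, so it is complete only if every page was fetched first.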

  - `PlatformClearanceWorkspaceProgramRequestCleared object`

    A workspace's clearance program assignment was removed.

    - `type: optional "platform_clearance_workspace_program_request_cleared"`

      default: platform_clearance_workspace_program_request_cleared

    - `actor: APIActor or UserActor or UnauthenticatedUserActor or 9 more`

      - `APIActor object`

        - `type: optional "api_actor"`

          default: api_actor

        - `api_key_id: string`

        - `ip_address: string`

        - `user_agent: string`

      - `UserActor object`

        - `type: optional "user_actor"`

          default: user_actor

        - `email_address: string`

          format: email

        - `ip_address: string`

        - `user_agent: string`

        - `user_id: string`

      - `UnauthenticatedUserActor object`

        - `type: optional "unauthenticated_user_actor"`

          default: unauthenticated_user_actor

        - `ip_address: string`

        - `user_agent: string`

        - `unauthenticated_email_address: optional string or null`

          format: email

      - `AnthropicActor object`

        - `type: optional "anthropic_actor"`

          default: anthropic_actor

        - `email_address: optional string or null`

          format: email

      - `SystemActor object`

        Automated background processing performed by Anthropic systems, acting
        without a user or customer credential.

        - `type: optional "system_actor"`

          default: system_actor

        - `service: optional string or null`

          Name of the automated process that performed the action, when known.

      - `AgentActor object`

        An agent acting under its own identity rather than a user's.

        - `type: optional "agent_actor"`

          default: agent_actor

        - `agent_id: string`

          The agent's ID, such as "cagt_01HX...".

      - `AdminAPIKeyActor object`

        - `type: optional "admin_api_key_actor"`

          default: admin_api_key_actor

        - `admin_api_key_id: string`

        - `ip_address: string`

        - `user_agent: string`

      - `ServiceAccountActor object`

        - `type: optional "service_account_actor"`

          default: service_account_actor

        - `ip_address: string`

        - `service_account_id: string`

        - `user_agent: string`

      - `ScimDirectorySyncActor object`

        - `type: optional "scim_directory_sync_actor"`

          default: scim_directory_sync_actor

        - `directory_id: string`

        - `workos_event_id: string`

        - `idp_connection_type: optional string or null`

      - `FederatedIdentityActor object`

        A federated external workload authenticated via a verified OIDC token.

        Carries the verified issuer, subject, and audience claims from the
        presented JWT.

        - `type: optional "federated_identity_actor"`

          default: federated_identity_actor

        - `issuer: string`

        - `subject: string`

        - `audience: optional array of string`

        - `ip_address: optional string or null`

        - `user_agent: optional string or null`

      - `FederatedActor object`

        An external identity asserted by a trusted provider (a cloud-provider
        gateway or a customer-registered federation issuer), acting without an
        Anthropic-provisioned account or service account.

        - `type: optional "federated_actor"`

          default: federated_actor

        - `provider: Aws or Azure or Gcp or Oidc`

          - `Aws object`

            Asserting party: the AWS account the organization is bound to.

            - `type: optional "aws"`

              default: aws

            - `account_id: string`

            - `signed_principal: string`

              The AWS-signed ARN of the IAM principal that requested the token.

          - `Azure object`

            Asserting party: the Azure subscription the organization is bound to.

            - `type: optional "azure"`

              default: azure

            - `subscription_id: string`

          - `Gcp object`

            Asserting party: the GCP project the organization is bound to.

            - `type: optional "gcp"`

              default: gcp

            - `project_number: string`

          - `Oidc object`

            Asserting party: a customer-registered OIDC federation issuer.

            - `type: optional "oidc"`

              default: oidc

            - `issuer: optional string or null`

              The federation issuer's URL. Null when the presented credential failed verification.

        - `ip_address: optional string or null`

        - `subject: optional string or null`

          The provider's verified identifier for the caller; its form depends on the provider.

        - `user_agent: optional string or null`

      - `AttestedDeviceActor object`

        An attested mobile device authenticated via Apple App Attest.

        - `type: optional "attested_device_actor"`

          default: attested_device_actor

        - `external_client_id: string`

        - `kid_hash: string`

        - `ip_address: optional string or null`

        - `user_agent: optional string or null`

    - `program_slug: string`

      The clearance program's identifier.

    - `workspace_id: string`

      Tagged ID of the workspace

    - `id: optional string`

      Unique identifier for the activity e.g. 'activity_abcd1234'

    - `created_at: optional string`

      When this activity occurred.

      format: date-time

    - `organization_id: optional string or null`

      ID of the organization this activity is associated with.

    - `organization_uuid: optional string or null`

      UUID of the organization where the activity occurred. Null when the activity is not tied to an organization (for example, login and logout events or calls to the Compliance API).
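
    The `provider` of a `FederatedActor` is one of four shapes, and each identifies the asserting party with a different field. The sketch below shows one way to narrow on it. It assumes `type` is populated in responses, although the schema marks it optional. The `Provider` type and the `describeProvider` helper are hypothetical names, not part of an SDK.

    ```typescript
    // Shapes follow the schema. Assumption: `type` is always present.
    type Provider =
      | { type: "aws"; account_id: string; signed_principal: string }
      | { type: "azure"; subscription_id: string }
      | { type: "gcp"; project_number: string }
      | { type: "oidc"; issuer?: string | null };

    // Hypothetical helper: returns a readable label for the asserting party.
    function describeProvider(provider: Provider): string {
      switch (provider.type) {
        case "aws":
          return `AWS account ${provider.account_id} (${provider.signed_principal})`;
        case "azure":
          return `Azure subscription ${provider.subscription_id}`;
        case "gcp":
          return `GCP project ${provider.project_number}`;
        case "oidc":
          // A null issuer means the presented credential failed verification.
          if (provider.issuer === null) {
            return "OIDC credential that failed verification";
          }
          // The field is optional, so it may also be absent.
          if (provider.issuer === undefined) {
            return "OIDC issuer not reported";
          }
          return `OIDC issuer ${provider.issuer}`;
      }
    }
    ```

    Checking `null` separately from an absent field keeps failed verifications distinguishable in an audit log.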

  - `PlatformClearanceWorkspaceProgramRequestSet object`

    A workspace's clearance program assignment was created or updated.

    - `type: optional "platform_clearance_workspace_program_request_set"`

      default: platform_clearance_workspace_program_request_set

    - `actor: APIActor or UserActor or UnauthenticatedUserActor or 9 more`

      - `APIActor object`

        - `type: optional "api_actor"`

          default: api_actor

        - `api_key_id: string`

        - `ip_address: string`

        - `user_agent: string`

      - `UserActor object`

        - `type: optional "user_actor"`

          default: user_actor

        - `email_address: string`

          format: email

        - `ip_address: string`

        - `user_agent: string`

        - `user_id: string`

      - `UnauthenticatedUserActor object`

        - `type: optional "unauthenticated_user_actor"`

          default: unauthenticated_user_actor

        - `ip_address: string`

        - `user_agent: string`

        - `unauthenticated_email_address: optional string or null`

          format: email

      - `AnthropicActor object`

        - `type: optional "anthropic_actor"`

          default: anthropic_actor

        - `email_address: optional string or null`

          format: email

      - `SystemActor object`

        Automated background processing performed by Anthropic systems, acting
        without a user or customer credential.

        - `type: optional "system_actor"`

          default: system_actor

        - `service: optional string or null`

          Name of the automated process that performed the action, when known.

      - `AgentActor object`

        An agent acting under its own identity rather than a user's.

        - `type: optional "agent_actor"`

          default: agent_actor

        - `agent_id: string`

          The agent's ID, such as "cagt_01HX...".

      - `AdminAPIKeyActor object`

        - `type: optional "admin_api_key_actor"`

          default: admin_api_key_actor

        - `admin_api_key_id: string`

        - `ip_address: string`

        - `user_agent: string`

      - `ServiceAccountActor object`

        - `type: optional "service_account_actor"`

          default: service_account_actor

        - `ip_address: string`

        - `service_account_id: string`

        - `user_agent: string`

      - `ScimDirectorySyncActor object`

        - `type: optional "scim_directory_sync_actor"`

          default: scim_directory_sync_actor

        - `directory_id: string`

        - `workos_event_id: string`

        - `idp_connection_type: optional string or null`

      - `FederatedIdentityActor object`

        A federated external workload authenticated via a verified OIDC token.

        Carries the verified issuer, subject, and audience claims from the
        presented JWT.

        - `type: optional "federated_identity_actor"`

          default: federated_identity_actor

        - `issuer: string`

        - `subject: string`

        - `audience: optional array of string`

        - `ip_address: optional string or null`

        - `user_agent: optional string or null`

      - `FederatedActor object`

        An external identity asserted by a trusted provider — a cloud-provider
        gateway or a customer-registered federation issuer — acting without an
        Anthropic-provisioned account or service account.

        - `type: optional "federated_actor"`

          default: federated_actor

        - `provider: Aws or Azure or Gcp or Oidc`

          - `Aws object`

            Asserting party: the AWS account the organization is bound to.

            - `type: optional "aws"`

              default: aws

            - `account_id: string`

            - `signed_principal: string`

              The AWS-signed ARN of the IAM principal that requested the token.

          - `Azure object`

            Asserting party: the Azure subscription the organization is bound to.

            - `type: optional "azure"`

              default: azure

            - `subscription_id: string`

          - `Gcp object`

            Asserting party: the GCP project the organization is bound to.

            - `type: optional "gcp"`

              default: gcp

            - `project_number: string`

          - `Oidc object`

            Asserting party: a customer-registered OIDC federation issuer.

            - `type: optional "oidc"`

              default: oidc

            - `issuer: optional string or null`

              The federation issuer's URL. Null when the presented credential failed verification.

        - `ip_address: optional string or null`

        - `subject: optional string or null`

          The provider's verified identifier for the caller; its form depends on the provider.

        - `user_agent: optional string or null`

      - `AttestedDeviceActor object`

        An attested mobile device authenticated via Apple App Attest.

        - `type: optional "attested_device_actor"`

          default: attested_device_actor

        - `external_client_id: string`

        - `kid_hash: string`

        - `ip_address: optional string or null`

        - `user_agent: optional string or null`

    - `opt_decision: "opt_in" or "opt_out" or "unspecified"`

      Whether the workspace is opted in to or out of the program.

      - `"opt_in"`

      - `"opt_out"`

      - `"unspecified"`

    - `program_slug: string`

      The clearance program's identifier.

    - `workspace_id: string`

      Tagged ID of the workspace.

    - `id: optional string`

      Unique identifier for the activity, e.g. "activity_abcd1234".

    - `created_at: optional string`

      When this activity occurred.

      format: date-time

    - `organization_id: optional string or null`

      ID of the organization this activity is associated with.

    - `organization_uuid: optional string or null`

      UUID of the organization where the activity occurred. Null when the activity is not tied to an organization (for example, login and logout events or calls to the Compliance API).
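
    Because this activity is recorded both when an assignment is created and when it is updated, one workspace and program pair can appear more than once. A minimal sketch of finding the most recent `opt_decision` per pair follows. The `ProgramRequestSet` and `latestDecisions` names and the `workspace/program` key format are hypothetical, and the key assumes workspace IDs contain no `/`.

    ```typescript
    type OptDecision = "opt_in" | "opt_out" | "unspecified";

    // Hypothetical type holding only the fields this sketch reads.
    interface ProgramRequestSet {
      workspace_id: string;
      program_slug: string;
      opt_decision: OptDecision;
      created_at?: string;
    }

    // Hypothetical helper: newest decision for each workspace and program pair.
    function latestDecisions(
      activities: ProgramRequestSet[]
    ): Record<string, OptDecision> {
      const newest: Record<string, { at: number; decision: OptDecision }> = {};
      for (const activity of activities) {
        // `created_at` is optional; undated activities cannot be ordered.
        if (activity.created_at === undefined) continue;
        const at = Date.parse(activity.created_at);
        // Assumption: workspace IDs contain no "/", so keys do not collide.
        const key = `${activity.workspace_id}/${activity.program_slug}`;
        const seen = newest[key];
        if (seen === undefined || at > seen.at) {
          newest[key] = { at, decision: activity.opt_decision };
        }
      }
      const result: Record<string, OptDecision> = {};
      for (const key of Object.keys(newest)) {
        result[key] = newest[key].decision;
      }
      return result;
    }
    ```

    Comparing timestamps avoids relying on feed order. The result reflects this activity type only, so it may not match the current assignment if other activity types also change it.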

  - `PlatformCostReportViewed object`

    The cost report was viewed.

    - `type: optional "platform_cost_report_viewed"`

      default: platform_cost_report_viewed

    - `actor: APIActor or UserActor or UnauthenticatedUserActor or 9 more`

      - `APIActor object`

        - `type: optional "api_actor"`

          default: api_actor

        - `api_key_id: string`

        - `ip_address: string`

        - `user_agent: string`

      - `UserActor object`

        - `type: optional "user_actor"`

          default: user_actor

        - `email_address: string`

          format: email

        - `ip_address: string`

        - `user_agent: string`

        - `user_id: string`

      - `UnauthenticatedUserActor object`

        - `type: optional "unauthenticated_user_actor"`

          default: unauthenticated_user_actor

        - `ip_address: string`

        - `user_agent: string`

        - `unauthenticated_email_address: optional string or null`

          format: email

      - `AnthropicActor object`

        - `type: optional "anthropic_actor"`

          default: anthropic_actor

        - `email_address: optional string or null`

          format: email

      - `SystemActor object`

        Automated background processing performed by Anthropic systems, acting
        without a user or customer credential.

        - `type: optional "system_actor"`

          default: system_actor

        - `service: optional string or null`

          Name of the automated process that performed the action, when known.

      - `AgentActor object`

        An agent acting under its own identity rather than a user's.

        - `type: optional "agent_actor"`

          default: agent_actor

        - `agent_id: string`

          The agent's ID, such as "cagt_01HX...".

      - `AdminAPIKeyActor object`

        - `type: optional "admin_api_key_actor"`

          default: admin_api_key_actor

        - `admin_api_key_id: string`

        - `ip_address: string`

        - `user_agent: string`

      - `ServiceAccountActor object`

        - `type: optional "service_account_actor"`

          default: service_account_actor

        - `ip_address: string`

        - `service_account_id: string`

        - `user_agent: string`

      - `ScimDirectorySyncActor object`

        - `type: optional "scim_directory_sync_actor"`

          default: scim_directory_sync_actor

        - `directory_id: string`

        - `workos_event_id: string`

        - `idp_connection_type: optional string or null`

      - `FederatedIdentityActor object`

        A federated external workload authenticated via a verified OIDC token.

        Carries the verified issuer, subject, and audience claims from the
        presented JWT.

        - `type: optional "federated_identity_actor"`

          default: federated_identity_actor

        - `issuer: string`

        - `subject: string`

        - `audience: optional array of string`

        - `ip_address: optional string or null`

        - `user_agent: optional string or null`

      - `FederatedActor object`

        An external identity asserted by a trusted provider — a cloud-provider
        gateway or a customer-registered federation issuer — acting without an
        Anthropic-provisioned account or service account.

        - `type: optional "federated_actor"`

          default: federated_actor

        - `provider: Aws or Azure or Gcp or Oidc`

          - `Aws object`

            Asserting party: the AWS account the organization is bound to.

            - `type: optional "aws"`

              default: aws

            - `account_id: string`

            - `signed_principal: string`

              The AWS-signed ARN of the IAM principal that requested the token.

          - `Azure object`

            Asserting party: the Azure subscription the organization is bound to.

            - `type: optional "azure"`

              default: azure

            - `subscription_id: string`

          - `Gcp object`

            Asserting party: the GCP project the organization is bound to.

            - `type: optional "gcp"`

              default: gcp

            - `project_number: string`

          - `Oidc object`

            Asserting party: a customer-registered OIDC federation issuer.

            - `type: optional "oidc"`

              default: oidc

            - `issuer: optional string or null`

              The federation issuer's URL. Null when the presented credential failed verification.

        - `ip_address: optional string or null`

        - `subject: optional string or null`

          The provider's verified identifier for the caller; its form depends on the provider.

        - `user_agent: optional string or null`

      - `AttestedDeviceActor object`

        An attested mobile device authenticated via Apple App Attest.

        - `type: optional "attested_device_actor"`

          default: attested_device_actor

        - `external_client_id: string`

        - `kid_hash: string`

        - `ip_address: optional string or null`

        - `user_agent: optional string or null`

    - `id: optional string`

      Unique identifier for the activity, e.g. "activity_abcd1234".

    - `created_at: optional string`

      When this activity occurred.

      format: date-time

    - `organization_id: optional string or null`

      ID of the organization this activity is associated with.

    - `organization_uuid: optional string or null`

      UUID of the organization where the activity occurred. Null when the activity is not tied to an organization (for example, login and logout events or calls to the Compliance API).
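
    This activity has no type-specific fields, so `actor` is what tells you who viewed the report. The sketch below picks one identifying field from each of the twelve actor types. `type` is optional in the schema, so the sketch returns null when it is absent. The `Actor` and `actorIdentifier` names are hypothetical, and the field chosen for each type is one reasonable option among several.

    ```typescript
    // Hypothetical type holding only the fields this sketch reads.
    type Actor =
      | { type?: "api_actor"; api_key_id: string }
      | { type?: "user_actor"; user_id: string }
      | {
          type?: "unauthenticated_user_actor";
          unauthenticated_email_address?: string | null;
        }
      | { type?: "anthropic_actor"; email_address?: string | null }
      | { type?: "system_actor"; service?: string | null }
      | { type?: "agent_actor"; agent_id: string }
      | { type?: "admin_api_key_actor"; admin_api_key_id: string }
      | { type?: "service_account_actor"; service_account_id: string }
      | { type?: "scim_directory_sync_actor"; directory_id: string }
      | { type?: "federated_identity_actor"; issuer: string; subject: string }
      | { type?: "federated_actor"; subject?: string | null }
      | { type?: "attested_device_actor"; external_client_id: string };

    // Hypothetical helper: returns null when the actor carries no identifier or no `type`.
    function actorIdentifier(actor: Actor): string | null {
      switch (actor.type) {
        case "api_actor":
          return actor.api_key_id;
        case "user_actor":
          return actor.user_id;
        case "unauthenticated_user_actor":
          return actor.unauthenticated_email_address ?? null;
        case "anthropic_actor":
          return actor.email_address ?? null;
        case "system_actor":
          return actor.service ?? null;
        case "agent_actor":
          return actor.agent_id;
        case "admin_api_key_actor":
          return actor.admin_api_key_id;
        case "service_account_actor":
          return actor.service_account_id;
        case "scim_directory_sync_actor":
          return actor.directory_id;
        case "federated_identity_actor":
          // An OIDC subject is unique only within its issuer, so keep both.
          return `${actor.issuer} ${actor.subject}`;
        case "federated_actor":
          return actor.subject ?? null;
        case "attested_device_actor":
          return actor.external_client_id;
        default:
          return null;
      }
    }
    ```

    Store `type` alongside the returned value, since identifiers from different actor types are not comparable.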

  - `PlatformDreamArchived object`

    A Dream (asynchronous memory-consolidation job) was archived.

    - `type: optional "platform_dream_archived"`

      default: platform_dream_archived

    - `actor: APIActor or UserActor or UnauthenticatedUserActor or 9 more`

      - `APIActor object`

        - `type: optional "api_actor"`

          default: api_actor

        - `api_key_id: string`

        - `ip_address: string`

        - `user_agent: string`

      - `UserActor object`

        - `type: optional "user_actor"`

          default: user_actor

        - `email_address: string`

          format: email

        - `ip_address: string`

        - `user_agent: string`

        - `user_id: string`

      - `UnauthenticatedUserActor object`

        - `type: optional "unauthenticated_user_actor"`

          default: unauthenticated_user_actor

        - `ip_address: string`

        - `user_agent: string`

        - `unauthenticated_email_address: optional string or null`

          format: email

      - `AnthropicActor object`

        - `type: optional "anthropic_actor"`

          default: anthropic_actor

        - `email_address: optional string or null`

          format: email

      - `SystemActor object`

        Automated background processing performed by Anthropic systems, acting
        without a user or customer credential.

        - `type: optional "system_actor"`

          default: system_actor

        - `service: optional string or null`

          Name of the automated process that performed the action, when known.

      - `AgentActor object`

        An agent acting under its own identity rather than a user's.

        - `type: optional "agent_actor"`

          default: agent_actor

        - `agent_id: string`

          The agent's ID, such as "cagt_01HX...".

      - `AdminAPIKeyActor object`

        - `type: optional "admin_api_key_actor"`

          default: admin_api_key_actor

        - `admin_api_key_id: string`

        - `ip_address: string`

        - `user_agent: string`

      - `ServiceAccountActor object`

        - `type: optional "service_account_actor"`

          default: service_account_actor

        - `ip_address: string`

        - `service_account_id: string`

        - `user_agent: string`

      - `ScimDirectorySyncActor object`

        - `type: optional "scim_directory_sync_actor"`

          default: scim_directory_sync_actor

        - `directory_id: string`

        - `workos_event_id: string`

        - `idp_connection_type: optional string or null`

      - `FederatedIdentityActor object`

        A federated external workload authenticated via a verified OIDC token.

        Carries the verified issuer, subject, and audience claims from the
        presented JWT.

        - `type: optional "federated_identity_actor"`

          default: federated_identity_actor

        - `issuer: string`

        - `subject: string`

        - `audience: optional array of string`

        - `ip_address: optional string or null`

        - `user_agent: optional string or null`

      - `FederatedActor object`

        An external identity asserted by a trusted provider — a cloud-provider
        gateway or a customer-registered federation issuer — acting without an
        Anthropic-provisioned account or service account.

        - `type: optional "federated_actor"`

          default: federated_actor

        - `provider: Aws or Azure or Gcp or Oidc`

          - `Aws object`

            Asserting party: the AWS account the organization is bound to.

            - `type: optional "aws"`

              default: aws

            - `account_id: string`

            - `signed_principal: string`

              The AWS-signed ARN of the IAM principal that requested the token.

          - `Azure object`

            Asserting party: the Azure subscription the organization is bound to.

            - `type: optional "azure"`

              default: azure

            - `subscription_id: string`

          - `Gcp object`

            Asserting party: the GCP project the organization is bound to.

            - `type: optional "gcp"`

              default: gcp

            - `project_number: string`

          - `Oidc object`

            Asserting party: a customer-registered OIDC federation issuer.

            - `type: optional "oidc"`

              default: oidc

            - `issuer: optional string or null`

              The federation issuer's URL. Null when the presented credential failed verification.

        - `ip_address: optional string or null`

        - `subject: optional string or null`

          The provider's verified identifier for the caller; its form depends on the provider.

        - `user_agent: optional string or null`

      - `AttestedDeviceActor object`

        An attested mobile device authenticated via Apple App Attest.

        - `type: optional "attested_device_actor"`

          default: attested_device_actor

        - `external_client_id: string`

        - `kid_hash: string`

        - `ip_address: optional string or null`

        - `user_agent: optional string or null`

    - `dream_id: string`

      Tagged dream ID, e.g. "drm_01HX...".

    - `id: optional string`

      Unique identifier for the activity, e.g. "activity_abcd1234".

    - `created_at: optional string`

      When this activity occurred.

      format: date-time

    - `organization_id: optional string or null`

      ID of the organization this activity is associated with.

    - `organization_uuid: optional string or null`

      UUID of the organization where the activity occurred. Null when the activity is not tied to an organization (for example, login and logout events or calls to the Compliance API).

    - `workspace_id: optional string or null`

      Tagged ID of the workspace the dream belongs to, e.g. "wrkspc_01HX...". For organization-scoped credentials, this is the organization's default workspace.

  - `PlatformDreamCancelled object`

    A Dream (asynchronous memory-consolidation job) was cancelled before it completed.

    - `type: optional "platform_dream_cancelled"`

      default: platform_dream_cancelled

    - `actor: APIActor or UserActor or UnauthenticatedUserActor or 9 more`

      - `APIActor object`

        - `type: optional "api_actor"`

          default: api_actor

        - `api_key_id: string`

        - `ip_address: string`

        - `user_agent: string`

      - `UserActor object`

        - `type: optional "user_actor"`

          default: user_actor

        - `email_address: string`

          format: email

        - `ip_address: string`

        - `user_agent: string`

        - `user_id: string`

      - `UnauthenticatedUserActor object`

        - `type: optional "unauthenticated_user_actor"`

          default: unauthenticated_user_actor

        - `ip_address: string`

        - `user_agent: string`

        - `unauthenticated_email_address: optional string or null`

          format: email

      - `AnthropicActor object`

        - `type: optional "anthropic_actor"`

          default: anthropic_actor

        - `email_address: optional string or null`

          format: email

      - `SystemActor object`

        Automated background processing performed by Anthropic systems, acting
        without a user or customer credential.

        - `type: optional "system_actor"`

          default: system_actor

        - `service: optional string or null`

          Name of the automated process that performed the action, when known.

      - `AgentActor object`

        An agent acting under its own identity rather than a user's.

        - `type: optional "agent_actor"`

          default: agent_actor

        - `agent_id: string`

          The agent's ID, such as "cagt_01HX...".

      - `AdminAPIKeyActor object`

        - `type: optional "admin_api_key_actor"`

          default: admin_api_key_actor

        - `admin_api_key_id: string`

        - `ip_address: string`

        - `user_agent: string`

      - `ServiceAccountActor object`

        - `type: optional "service_account_actor"`

          default: service_account_actor

        - `ip_address: string`

        - `service_account_id: string`

        - `user_agent: string`

      - `ScimDirectorySyncActor object`

        - `type: optional "scim_directory_sync_actor"`

          default: scim_directory_sync_actor

        - `directory_id: string`

        - `workos_event_id: string`

        - `idp_connection_type: optional string or null`

      - `FederatedIdentityActor object`

        A federated external workload authenticated via a verified OIDC token.

        Carries the verified issuer, subject, and audience claims from the
        presented JWT.

        - `type: optional "federated_identity_actor"`

          default: federated_identity_actor

        - `issuer: string`

        - `subject: string`

        - `audience: optional array of string`

        - `ip_address: optional string or null`

        - `user_agent: optional string or null`

      - `FederatedActor object`

        An external identity asserted by a trusted provider — a cloud-provider
        gateway or a customer-registered federation issuer — acting without an
        Anthropic-provisioned account or service account.

        - `type: optional "federated_actor"`

          default: federated_actor

        - `provider: Aws or Azure or Gcp or Oidc`

          - `Aws object`

            Asserting party: the AWS account the organization is bound to.

            - `type: optional "aws"`

              default: aws

            - `account_id: string`

            - `signed_principal: string`

              The AWS-signed ARN of the IAM principal that requested the token.

          - `Azure object`

            Asserting party: the Azure subscription the organization is bound to.

            - `type: optional "azure"`

              default: azure

            - `subscription_id: string`

          - `Gcp object`

            Asserting party: the GCP project the organization is bound to.

            - `type: optional "gcp"`

              default: gcp

            - `project_number: string`

          - `Oidc object`

            Asserting party: a customer-registered OIDC federation issuer.

            - `type: optional "oidc"`

              default: oidc

            - `issuer: optional string or null`

              The federation issuer's URL. Null when the presented credential failed verification.

        - `ip_address: optional string or null`

        - `subject: optional string or null`

          The provider's verified identifier for the caller; its form depends on the provider.

        - `user_agent: optional string or null`

      - `AttestedDeviceActor object`

        An attested mobile device authenticated via Apple App Attest.

        - `type: optional "attested_device_actor"`

          default: attested_device_actor

        - `external_client_id: string`

        - `kid_hash: string`

        - `ip_address: optional string or null`

        - `user_agent: optional string or null`

    - `dream_id: string`

      Tagged dream ID, e.g. "drm_01HX...".

    - `id: optional string`

      Unique identifier for the activity, e.g. "activity_abcd1234".

    - `created_at: optional string`

      When this activity occurred.

      format: date-time

    - `organization_id: optional string or null`

      ID of the organization this activity is associated with.

    - `organization_uuid: optional string or null`

      UUID of the organization where the activity occurred. Null when the activity is not tied to an organization (for example, login and logout events or calls to the Compliance API).

    - `workspace_id: optional string or null`

      Tagged ID of the workspace the dream belongs to, e.g. "wrkspc_01HX...". For organization-scoped credentials, this is the organization's default workspace.
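
    To retrieve only archived and cancelled dreams, filter with the `activity_types[]` query parameter. The sketch below builds the request path. It assumes the parameter is repeated once per value and that it accepts the same strings as the `type` field. The `activitiesPath` helper is hypothetical.

    ```typescript
    // Hypothetical helper: builds a request path filtered by activity type.
    function activitiesPath(types: string[]): string {
      // Percent-encode the brackets in the parameter name.
      const name = encodeURIComponent("activity_types[]");
      // Assumption: array values are sent by repeating the parameter.
      const query = types
        .map((type) => `${name}=${encodeURIComponent(type)}`)
        .join("&");
      return `/v1/compliance/activities?${query}`;
    }

    const dreamPath = activitiesPath([
      "platform_dream_archived",
      "platform_dream_cancelled",
    ]);
    ```

    The path omits the host, authentication, and pagination, which a real request also needs.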

  - `PlatformDreamCreated object`

    A Dream (asynchronous memory-consolidation job) was created.

    - `type: optional "platform_dream_created"`

      default: platform_dream_created

    - `actor: APIActor or UserActor or UnauthenticatedUserActor or 9 more`

      - `APIActor object`

        - `type: optional "api_actor"`

          default: api_actor

        - `api_key_id: string`

        - `ip_address: string`

        - `user_agent: string`

      - `UserActor object`

        - `type: optional "user_actor"`

          default: user_actor

        - `email_address: string`

          format: email

        - `ip_address: string`

        - `user_agent: string`

        - `user_id: string`

      - `UnauthenticatedUserActor object`

        - `type: optional "unauthenticated_user_actor"`

          default: unauthenticated_user_actor

        - `ip_address: string`

        - `user_agent: string`

        - `unauthenticated_email_address: optional string or null`

          format: email

      - `AnthropicActor object`

        - `type: optional "anthropic_actor"`

          default: anthropic_actor

        - `email_address: optional string or null`

          format: email

      - `SystemActor object`

        Automated background processing performed by Anthropic systems, acting
        without a user or customer credential.

        - `type: optional "system_actor"`

          default: system_actor

        - `service: optional string or null`

          Name of the automated process that performed the action, when known.

      - `AgentActor object`

        An agent acting under its own identity rather than a user's.

        - `type: optional "agent_actor"`

          default: agent_actor

        - `agent_id: string`

          The agent's ID, such as "cagt_01HX...".

      - `AdminAPIKeyActor object`

        - `type: optional "admin_api_key_actor"`

          default: admin_api_key_actor

        - `admin_api_key_id: string`

        - `ip_address: string`

        - `user_agent: string`

      - `ServiceAccountActor object`

        - `type: optional "service_account_actor"`

          default: service_account_actor

        - `ip_address: string`

        - `service_account_id: string`

        - `user_agent: string`

      - `ScimDirectorySyncActor object`

        - `type: optional "scim_directory_sync_actor"`

          default: scim_directory_sync_actor

        - `directory_id: string`

        - `workos_event_id: string`

        - `idp_connection_type: optional string or null`

      - `FederatedIdentityActor object`

        A federated external workload authenticated via a verified OIDC token.

        Carries the verified issuer, subject, and audience claims from the
        presented JWT.

        - `type: optional "federated_identity_actor"`

          default: federated_identity_actor

        - `issuer: string`

        - `subject: string`

        - `audience: optional array of string`

        - `ip_address: optional string or null`

        - `user_agent: optional string or null`

      - `FederatedActor object`

        An external identity asserted by a trusted provider — a cloud-provider
        gateway or a customer-registered federation issuer — acting without an
        Anthropic-provisioned account or service account.

        - `type: optional "federated_actor"`

          default: federated_actor

        - `provider: Aws or Azure or Gcp or Oidc`

          - `Aws object`

            Asserting party: the AWS account the organization is bound to.

            - `type: optional "aws"`

              default: aws

            - `account_id: string`

            - `signed_principal: string`

              The AWS-signed ARN of the IAM principal that requested the token.

          - `Azure object`

            Asserting party: the Azure subscription the organization is bound to.

            - `type: optional "azure"`

              default: azure

            - `subscription_id: string`

          - `Gcp object`

            Asserting party: the GCP project the organization is bound to.

            - `type: optional "gcp"`

              default: gcp

            - `project_number: string`

          - `Oidc object`

            Asserting party: a customer-registered OIDC federation issuer.

            - `type: optional "oidc"`

              default: oidc

            - `issuer: optional string or null`

              The federation issuer's URL. Null when the presented credential failed verification.

        - `ip_address: optional string or null`

        - `subject: optional string or null`

          The provider's verified identifier for the caller; its form depends on the provider.

        - `user_agent: optional string or null`

      - `AttestedDeviceActor object`

        An attested mobile device authenticated via Apple App Attest.

        - `type: optional "attested_device_actor"`

          default: attested_device_actor

        - `external_client_id: string`

        - `kid_hash: string`

        - `ip_address: optional string or null`

        - `user_agent: optional string or null`

    - `dream_id: string`

      Tagged dream ID, e.g. "drm_01HX...".

    - `id: optional string`

      Unique identifier for the activity, e.g. "activity_abcd1234".

    - `created_at: optional string`

      When this activity occurred.

      format: date-time

    - `organization_id: optional string or null`

      ID of the organization this activity is associated with.

    - `organization_uuid: optional string or null`

      UUID of the organization where the activity occurred. Null when the activity is not tied to an organization (for example, login and logout events or calls to the Compliance API).

    - `workspace_id: optional string or null`

      Tagged ID of the workspace the dream belongs to, e.g. "wrkspc_01HX...". For organization-scoped credentials, this is the organization's default workspace.
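
    The created, cancelled, and archived activities all carry `dream_id`, so they can be joined into a per-dream timeline. A minimal sketch follows. The `DreamActivity` and `dreamTimelines` names are hypothetical.

    ```typescript
    type DreamActivityType =
      | "platform_dream_created"
      | "platform_dream_cancelled"
      | "platform_dream_archived";

    // Hypothetical type holding only the fields this sketch reads.
    interface DreamActivity {
      type?: DreamActivityType;
      dream_id: string;
      created_at?: string;
    }

    // Hypothetical helper: activity types per dream, oldest first.
    function dreamTimelines(
      activities: DreamActivity[]
    ): Record<string, DreamActivityType[]> {
      // `type` and `created_at` are optional; drop activities missing either, then sort the copy.
      const dated = activities
        .filter(
          (activity) =>
            activity.type !== undefined && activity.created_at !== undefined
        )
        .sort((a, b) => Date.parse(a.created_at!) - Date.parse(b.created_at!));
      const timelines: Record<string, DreamActivityType[]> = {};
      for (const activity of dated) {
        if (timelines[activity.dream_id] === undefined) {
          timelines[activity.dream_id] = [];
        }
        timelines[activity.dream_id].push(activity.type!);
      }
      return timelines;
    }
    ```

    Collect every page before grouping, because one dream's activities may be spread across pages.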

  - `PlatformFederatedAuthentication object`

    A federated workload identity attempted to exchange an OIDC token for Anthropic API credentials, or an OAuth app attempted to authenticate with a token from its identity provider.

    - `type: optional "platform_federated_authentication"`

      default: platform_federated_authentication

    - `actor: APIActor or UserActor or UnauthenticatedUserActor or 9 more`

      - `APIActor object`

        - `type: optional "api_actor"`

          default: api_actor

        - `api_key_id: string`

        - `ip_address: string`

        - `user_agent: string`

      - `UserActor object`

        - `type: optional "user_actor"`

          default: user_actor

        - `email_address: string`

          format: email

        - `ip_address: string`

        - `user_agent: string`

        - `user_id: string`

      - `UnauthenticatedUserActor object`

        - `type: optional "unauthenticated_user_actor"`

          default: unauthenticated_user_actor

        - `ip_address: string`

        - `user_agent: string`

        - `unauthenticated_email_address: optional string or null`

          format: email

      - `AnthropicActor object`

        - `type: optional "anthropic_actor"`

          default: anthropic_actor

        - `email_address: optional string or null`

          format: email

      - `SystemActor object`

        Automated background processing performed by Anthropic systems, acting
        without a user or customer credential.

        - `type: optional "system_actor"`

          default: system_actor

        - `service: optional string or null`

          Name of the automated process that performed the action, when known.

      - `AgentActor object`

        An agent acting under its own identity rather than a user's.

        - `type: optional "agent_actor"`

          default: agent_actor

        - `agent_id: string`

          The agent's ID, such as "cagt_01HX...".

      - `AdminAPIKeyActor object`

        - `type: optional "admin_api_key_actor"`

          default: admin_api_key_actor

        - `admin_api_key_id: string`

        - `ip_address: string`

        - `user_agent: string`

      - `ServiceAccountActor object`

        - `type: optional "service_account_actor"`

          default: service_account_actor

        - `ip_address: string`

        - `service_account_id: string`

        - `user_agent: string`

      - `ScimDirectorySyncActor object`

        - `type: optional "scim_directory_sync_actor"`

          default: scim_directory_sync_actor

        - `directory_id: string`

        - `workos_event_id: string`

        - `idp_connection_type: optional string or null`

      - `FederatedIdentityActor object`

        A federated external workload authenticated via a verified OIDC token.

        Carries the verified issuer, subject, and audience claims from the
        presented JWT.

        - `type: optional "federated_identity_actor"`

          default: federated_identity_actor

        - `issuer: string`

        - `subject: string`

        - `audience: optional array of string`

        - `ip_address: optional string or null`

        - `user_agent: optional string or null`

      - `FederatedActor object`

        An external identity asserted by a trusted provider — a cloud-provider
        gateway or a customer-registered federation issuer — acting without an
        Anthropic-provisioned account or service account.

        - `type: optional "federated_actor"`

          default: federated_actor

        - `provider: Aws or Azure or Gcp or Oidc`

          - `Aws object`

            Asserting party: the AWS account the organization is bound to.

            - `type: optional "aws"`

              default: aws

            - `account_id: string`

            - `signed_principal: string`

              The AWS-signed ARN of the IAM principal that requested the token.

          - `Azure object`

            Asserting party: the Azure subscription the organization is bound to.

            - `type: optional "azure"`

              default: azure

            - `subscription_id: string`

          - `Gcp object`

            Asserting party: the GCP project the organization is bound to.

            - `type: optional "gcp"`

              default: gcp

            - `project_number: string`

          - `Oidc object`

            Asserting party: a customer-registered OIDC federation issuer.

            - `type: optional "oidc"`

              default: oidc

            - `issuer: optional string or null`

              The federation issuer's URL. Null when the presented credential failed verification.

        - `ip_address: optional string or null`

        - `subject: optional string or null`

          The provider's verified identifier for the caller; its form depends on the provider.

        - `user_agent: optional string or null`

      - `AttestedDeviceActor object`

        An attested mobile device authenticated via Apple App Attest.

        - `type: optional "attested_device_actor"`

          default: attested_device_actor

        - `external_client_id: string`

        - `kid_hash: string`

        - `ip_address: optional string or null`

        - `user_agent: optional string or null`

    - `id: optional string`

      Unique identifier for the activity, e.g. "activity_abcd1234".

    - `created_at: optional string`

      When this activity occurred.

      format: date-time

    - `event_data: optional object or null`

      Details of the authentication attempt.

      - `federation_rule_id: optional string or null`

        The federation rule that matched the request, e.g. "fdrl_01HXZ4J2N8K5P7R9T3V6W1Y4M0".

      - `issuer_id: optional string or null`

        The registered identity issuer for the request, e.g. "fdis_01HXZ4H5M3K8P1R7T9V2W6Y4N0".

      - `oauth_app_id: optional string or null`

        The OAuth app the caller requested to authenticate as, e.g. "clid_01HXZ4...". Absent when the caller was not authenticating as an OAuth app.

      - `oidc_token: optional object or null`

        Details of the presented OIDC token.

        - `claims: optional map[unknown] or null`

          The verified claims from the presented OIDC token.

        - `jti: optional string or null`

          The presented token's unique identifier (its `jti` claim).

      - `requested_service_account_id: optional string or null`

        The service account the caller requested to authenticate as, e.g. "svac_01HXZ4...".

    - `organization_id: optional string or null`

      ID of the organization this activity is associated with.

    - `organization_uuid: optional string or null`

      UUID of the organization where the activity occurred. Null when the activity is not tied to an organization (for example, login and logout events or calls to the Compliance API).

    - `request_id: optional string or null`

      The Anthropic API request identifier for correlation, e.g. "req_01HXZ4K7M9P2QR5T8V6W3Y1N0B".

    - `resources: optional array of object`

      The resources involved in the exchange.

      - `type: string`

        The kind of resource involved in the exchange.

      - `id: string`

        The identifier of the resource involved in the exchange.

    - `status: optional object or null`

      The outcome of the token exchange.

      - `outcome: string`

        Whether the token exchange succeeded or was denied. For an OAuth app's attempt, "success" means that the app authenticated, not that credentials were issued.

      - `detail: optional string or null`

        A human-readable explanation when the exchange did not succeed. May contain error text and values copied verbatim from the presented token's header (e.g. `kid`, `alg`); treat it as caller-supplied free text.

      - `reason: optional string or null`

        A short reason code when the exchange did not succeed.
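
A minimal sketch of reading a `platform_federated_authentication` activity, covering the nullable `event_data` and `status` objects, the narrower meaning of "success" for OAuth apps, and the untrusted `detail` text. The helper `summarize_auth_attempt` and the sample values are hypothetical. It assumes that "success" is also the outcome value for workload token exchanges and that any other value is a denial.

```python
from typing import Any


def summarize_auth_attempt(activity: dict[str, Any]) -> str:
    """Hypothetical helper: one-line summary of an authentication attempt."""
    # event_data and status are optional and nullable, so default to empty dicts.
    event = activity.get("event_data") or {}
    status = activity.get("status") or {}
    outcome = status.get("outcome")

    if outcome is None:
        return "outcome not recorded"

    if outcome == "success":
        if event.get("oauth_app_id"):
            # The app authenticated; this does not mean credentials were issued.
            return f"OAuth app {event['oauth_app_id']} authenticated"
        # Assumption: "success" is also used for workload token exchanges.
        return "token exchange succeeded"

    # Assumption: every outcome other than "success" is a denial.
    reason = status.get("reason") or "no reason code"
    detail = status.get("detail")
    if not detail:
        return f"denied ({reason})"
    # detail is caller-supplied; repr() escapes newlines and control characters.
    return f"denied ({reason}): {detail!r}"


# Hypothetical outcome, reason, and detail values.
sample = {"status": {"outcome": "denied", "reason": "example_reason", "detail": "bad\nkid"}}
print(summarize_auth_attempt(sample))
```

The `repr()` call keeps `detail` on a single line in a plain-text log. Output rendered as HTML or written to CSV would need escaping suited to that format.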

  - `PlatformFederationIssuerArchived object`

    An OIDC federation issuer was archived.

    - `type: optional "platform_federation_issuer_archived"`

      default: platform_federation_issuer_archived

    - `actor: APIActor or UserActor or UnauthenticatedUserActor or 9 more`

      - `APIActor object`

        - `type: optional "api_actor"`

          default: api_actor

        - `api_key_id: string`

        - `ip_address: string`

        - `user_agent: string`

      - `UserActor object`

        - `type: optional "user_actor"`

          default: user_actor

        - `email_address: string`

          format: email

        - `ip_address: string`

        - `user_agent: string`

        - `user_id: string`

      - `UnauthenticatedUserActor object`

        - `type: optional "unauthenticated_user_actor"`

          default: unauthenticated_user_actor

        - `ip_address: string`

        - `user_agent: string`

        - `unauthenticated_email_address: optional string or null`

          format: email

      - `AnthropicActor object`

        - `type: optional "anthropic_actor"`

          default: anthropic_actor

        - `email_address: optional string or null`

          format: email

      - `SystemActor object`

        Automated background processing performed by Anthropic systems, acting
        without a user or customer credential.

        - `type: optional "system_actor"`

          default: system_actor

        - `service: optional string or null`

          Name of the automated process that performed the action, when known.

      - `AgentActor object`

        An agent acting under its own identity rather than a user's.

        - `type: optional "agent_actor"`

          default: agent_actor

        - `agent_id: string`

          The agent's ID, such as "cagt_01HX...".

      - `AdminAPIKeyActor object`

        - `type: optional "admin_api_key_actor"`

          default: admin_api_key_actor

        - `admin_api_key_id: string`

        - `ip_address: string`

        - `user_agent: string`

      - `ServiceAccountActor object`

        - `type: optional "service_account_actor"`

          default: service_account_actor

        - `ip_address: string`

        - `service_account_id: string`

        - `user_agent: string`

      - `ScimDirectorySyncActor object`

        - `type: optional "scim_directory_sync_actor"`

          default: scim_directory_sync_actor

        - `directory_id: string`

        - `workos_event_id: string`

        - `idp_connection_type: optional string or null`

      - `FederatedIdentityActor object`

        A federated external workload authenticated via a verified OIDC token.

        Carries the verified issuer, subject, and audience claims from the
        presented JWT.

        - `type: optional "federated_identity_actor"`

          default: federated_identity_actor

        - `issuer: string`

        - `subject: string`

        - `audience: optional array of string`

        - `ip_address: optional string or null`

        - `user_agent: optional string or null`

      - `FederatedActor object`

        An external identity asserted by a trusted provider — a cloud-provider
        gateway or a customer-registered federation issuer — acting without an
        Anthropic-provisioned account or service account.

        - `type: optional "federated_actor"`

          default: federated_actor

        - `provider: Aws or Azure or Gcp or Oidc`

          - `Aws object`

            Asserting party: the AWS account the organization is bound to.

            - `type: optional "aws"`

              default: aws

            - `account_id: string`

            - `signed_principal: string`

              The AWS-signed ARN of the IAM principal that requested the token.

          - `Azure object`

            Asserting party: the Azure subscription the organization is bound to.

            - `type: optional "azure"`

              default: azure

            - `subscription_id: string`

          - `Gcp object`

            Asserting party: the GCP project the organization is bound to.

            - `type: optional "gcp"`

              default: gcp

            - `project_number: string`

          - `Oidc object`

            Asserting party: a customer-registered OIDC federation issuer.

            - `type: optional "oidc"`

              default: oidc

            - `issuer: optional string or null`

              The federation issuer's URL. Null when the presented credential failed verification.

        - `ip_address: optional string or null`

        - `subject: optional string or null`

          The provider's verified identifier for the caller; its form depends on the provider.

        - `user_agent: optional string or null`

      - `AttestedDeviceActor object`

        An attested mobile device authenticated via Apple App Attest.

        - `type: optional "attested_device_actor"`

          default: attested_device_actor

        - `external_client_id: string`

        - `kid_hash: string`

        - `ip_address: optional string or null`

        - `user_agent: optional string or null`

    - `federation_issuer_id: string`

      Tagged ID of the archived issuer.

    - `id: optional string`

      Unique identifier for the activity, e.g. "activity_abcd1234".

    - `created_at: optional string`

      When this activity occurred.

      format: date-time

    - `organization_id: optional string or null`

      ID of the organization this activity is associated with.

    - `organization_uuid: optional string or null`

      UUID of the organization where the activity occurred. Null when the activity is not tied to an organization (for example, login and logout events or calls to the Compliance API).
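
The `actor` field is a union of twelve object types, each with a different identifying field. One possible way to report who archived an issuer is to dispatch on `actor.type`, as sketched here. The names `ACTOR_ID_FIELD` and `describe_actor`, the choice of field for each type, and the sample IDs are illustrative assumptions.

```python
from typing import Any

# Hypothetical mapping: the field chosen to identify each actor type.
ACTOR_ID_FIELD = {
    "api_actor": "api_key_id",
    "user_actor": "user_id",
    "unauthenticated_user_actor": "unauthenticated_email_address",
    "anthropic_actor": "email_address",
    "system_actor": "service",
    "agent_actor": "agent_id",
    "admin_api_key_actor": "admin_api_key_id",
    "service_account_actor": "service_account_id",
    "scim_directory_sync_actor": "directory_id",
    "federated_identity_actor": "subject",
    "federated_actor": "subject",
    "attested_device_actor": "external_client_id",
}


def describe_actor(actor: dict[str, Any]) -> str:
    """Hypothetical helper: render an actor as 'kind:identifier'."""
    # type is optional in the schema, so a missing value is reported as unknown.
    kind = actor.get("type") or "unknown"
    field = ACTOR_ID_FIELD.get(kind)
    identifier = actor.get(field) if field else None

    if kind == "federated_actor":
        # The form of subject depends on the provider, so include the provider type.
        kind = f"{kind}/{actor['provider'].get('type', 'unknown')}"

    # Several identifying fields are nullable; "-" stands in for a missing value.
    return f"{kind}:{identifier or '-'}"


# Hypothetical activity with placeholder IDs.
archived = {
    "federation_issuer_id": "issuer-example",
    "actor": {"type": "admin_api_key_actor", "admin_api_key_id": "key-example"},
}
print(archived["federation_issuer_id"], "archived by", describe_actor(archived["actor"]))
```

A lookup table with a fallback lets the code keep running if it meets an actor type it does not recognize.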

  - `PlatformFederationIssuerCreated object`

    An OIDC federation issuer was created, registering an external identity provider that federation rules can trust for workload authentication.

    - `type: optional "platform_federation_issuer_created"`

      default: platform_federation_issuer_created

    - `actor: APIActor or UserActor or UnauthenticatedUserActor or 9 more`

      - `APIActor object`

        - `type: optional "api_actor"`

          default: api_actor

        - `api_key_id: string`

        - `ip_address: string`

        - `user_agent: string`

      - `UserActor object`

        - `type: optional "user_actor"`

          default: user_actor

        - `email_address: string`

          format: email

        - `ip_address: string`

        - `user_agent: string`

        - `user_id: string`

      - `UnauthenticatedUserActor object`

        - `type: optional "unauthenticated_user_actor"`

          default: unauthenticated_user_actor

        - `ip_address: string`

        - `user_agent: string`

        - `unauthenticated_email_address: optional string or null`

          format: email

      - `AnthropicActor object`

        - `type: optional "anthropic_actor"`

          default: anthropic_actor

        - `email_address: optional string or null`

          format: email

      - `SystemActor object`

        Automated background processing performed by Anthropic systems, acting
        without a user or customer credential.

        - `type: optional "system_actor"`

          default: system_actor

        - `service: optional string or null`

          Name of the automated process that performed the action, when known.

      - `AgentActor object`

        An agent acting under its own identity rather than a user's.

        - `type: optional "agent_actor"`

          default: agent_actor

        - `agent_id: string`

          The agent's ID, such as "cagt_01HX...".

      - `AdminAPIKeyActor object`

        - `type: optional "admin_api_key_actor"`

          default: admin_api_key_actor

        - `admin_api_key_id: string`

        - `ip_address: string`

        - `user_agent: string`

      - `ServiceAccountActor object`

        - `type: optional "service_account_actor"`

          default: service_account_actor

        - `ip_address: string`

        - `service_account_id: string`

        - `user_agent: string`

      - `ScimDirectorySyncActor object`

        - `type: optional "scim_directory_sync_actor"`

          default: scim_directory_sync_actor

        - `directory_id: string`

        - `workos_event_id: string`

        - `idp_connection_type: optional string or null`

      - `FederatedIdentityActor object`

        A federated external workload authenticated via a verified OIDC token.

        Carries the verified issuer, subject, and audience claims from the
        presented JWT.

        - `type: optional "federated_identity_actor"`

          default: federated_identity_actor

        - `issuer: string`

        - `subject: string`

        - `audience: optional array of string`

        - `ip_address: optional string or null`

        - `user_agent: optional string or null`

      - `FederatedActor object`

        An external identity asserted by a trusted provider — a cloud-provider
        gateway or a customer-registered federation issuer — acting without an
        Anthropic-provisioned account or service account.

        - `type: optional "federated_actor"`

          default: federated_actor

        - `provider: Aws or Azure or Gcp or Oidc`

          - `Aws object`

            Asserting party: the AWS account the organization is bound to.

            - `type: optional "aws"`

              default: aws

            - `account_id: string`

            - `signed_principal: string`

              The AWS-signed ARN of the IAM principal that requested the token.

          - `Azure object`

            Asserting party: the Azure subscription the organization is bound to.

            - `type: optional "azure"`

              default: azure

            - `subscription_id: string`

          - `Gcp object`

            Asserting party: the GCP project the organization is bound to.

            - `type: optional "gcp"`

              default: gcp

            - `project_number: string`

          - `Oidc object`

            Asserting party: a customer-registered OIDC federation issuer.

            - `type: optional "oidc"`

              default: oidc

            - `issuer: optional string or null`

              The federation issuer's URL. Null when the presented credential failed verification.

        - `ip_address: optional string or null`

        - `subject: optional string or null`

          The provider's verified identifier for the caller; its form depends on the provider.

        - `user_agent: optional string or null`

      - `AttestedDeviceActor object`

        An attested mobile device authenticated via Apple App Attest.

        - `type: optional "attested_device_actor"`

          default: attested_device_actor

        - `external_client_id: string`

        - `kid_hash: string`

        - `ip_address: optional string or null`

        - `user_agent: optional string or null`

    - `federation_issuer_id: string`

      Tagged ID of the created issuer, e.g. "fdis_...".

    - `issuer_url: string`

      URL of the external OIDC identity provider that was registered.

    - `jwks_source: string`

      How the issuer's token-signing keys are obtained. Typically "discovery" (the issuer's OIDC discovery document), "explicit_url" (a fixed JWKS URL), or "inline" (keys supplied directly at registration). An unrecognized source is recorded verbatim.

    - `id: optional string`

      Unique identifier for the activity, e.g. "activity_abcd1234".

    - `created_at: optional string`

      When this activity occurred.

      format: date-time

    - `discovery_base: optional string or null`

      Base URL for the OIDC discovery document, if a custom base was registered. Only present when `jwks_source` is "discovery".

    - `jwks_url: optional string or null`

      The fixed URL where the issuer publishes its token-signing keys. Only present when `jwks_source` is "explicit_url".

    - `organization_id: optional string or null`

      ID of the organization this activity is associated with.

    - `organization_uuid: optional string or null`

      UUID of the organization where the activity occurred. Null when the activity is not tied to an organization (for example, login and logout events or calls to the Compliance API).
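
Which URL field is populated depends on `jwks_source`. The sketch that follows shows how a reader of `platform_federation_issuer_created` activities might work out where the signing keys come from. The helper `describe_key_source` and the example URLs are hypothetical. It assumes that discovery uses `issuer_url` when no `discovery_base` was registered, and that the standard OpenID Connect path `/.well-known/openid-configuration` applies.

```python
from typing import Any


def describe_key_source(activity: dict[str, Any]) -> str:
    """Hypothetical helper: say where a new issuer's signing keys come from."""
    source = activity["jwks_source"]

    if source == "discovery":
        # Assumption: without a custom base, discovery starts from issuer_url.
        base = activity.get("discovery_base") or activity["issuer_url"]
        # Assumption: the standard OpenID Connect discovery path is used.
        return f"discovery: {base.rstrip('/')}/.well-known/openid-configuration"
    if source == "explicit_url":
        # jwks_url is optional and nullable even for this source.
        return f"explicit_url: {activity.get('jwks_url') or 'URL not recorded'}"
    if source == "inline":
        return "inline: keys supplied at registration"
    # Unrecognized sources are recorded verbatim, so pass them through quoted.
    return f"unrecognized source: {source!r}"


# Hypothetical issuer URL.
created = {"jwks_source": "discovery", "issuer_url": "https://idp.example.com/"}
print(describe_key_source(created))
# discovery: https://idp.example.com/.well-known/openid-configuration
```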

  - `PlatformFederationIssuerUpdated object`

    An OIDC federation issuer was updated.

    - `type: optional "platform_federation_issuer_updated"`

      default: platform_federation_issuer_updated

    - `actor: APIActor or UserActor or UnauthenticatedUserActor or 9 more`

      - `APIActor object`

        - `type: optional "api_actor"`

          default: api_actor

        - `api_key_id: string`

        - `ip_address: string`

        - `user_agent: string`

      - `UserActor object`

        - `type: optional "user_actor"`

          default: user_actor

        - `email_address: string`

          format: email

        - `ip_address: string`

        - `user_agent: string`

        - `user_id: string`

      - `UnauthenticatedUserActor object`

        - `type: optional "unauthenticated_user_actor"`

          default: unauthenticated_user_actor

        - `ip_address: string`

        - `user_agent: string`

        - `unauthenticated_email_address: optional string or null`

          format: email

      - `AnthropicActor object`

        - `type: optional "anthropic_actor"`

          default: anthropic_actor

        - `email_address: optional string or null`

          format: email

      - `SystemActor object`

        Automated background processing performed by Anthropic systems, acting
        without a user or customer credential.

        - `type: optional "system_actor"`

          default: system_actor

        - `service: optional string or null`

          Name of the automated process that performed the action, when known.

      - `AgentActor object`

        An agent acting under its own identity rather than a user's.

        - `type: optional "agent_actor"`

          default: agent_actor

        - `agent_id: string`

          The agent's ID, such as "cagt_01HX...".

      - `AdminAPIKeyActor object`

        - `type: optional "admin_api_key_actor"`

          default: admin_api_key_actor

        - `admin_api_key_id: string`

        - `ip_address: string`

        - `user_agent: string`

      - `ServiceAccountActor object`

        - `type: optional "service_account_actor"`

          default: service_account_actor

        - `ip_address: string`

        - `service_account_id: string`

        - `user_agent: string`

      - `ScimDirectorySyncActor object`

        - `type: optional "scim_directory_sync_actor"`

          default: scim_directory_sync_actor

        - `directory_id: string`

        - `workos_event_id: string`

        - `idp_connection_type: optional string or null`

      - `FederatedIdentityActor object`

        A federated external workload authenticated via a verified OIDC token.

        Carries the verified issuer, subject, and audience claims from the
        presented JWT.

        - `type: optional "federated_identity_actor"`

          default: federated_identity_actor

        - `issuer: string`

        - `subject: string`

        - `audience: optional array of string`

        - `ip_address: optional string or null`

        - `user_agent: optional string or null`

      - `FederatedActor object`

        An external identity asserted by a trusted provider — a cloud-provider
        gateway or a customer-registered federation issuer — acting without an
        Anthropic-provisioned account or service account.

        - `type: optional "federated_actor"`

          default: federated_actor

        - `provider: Aws or Azure or Gcp or Oidc`

          - `Aws object`

            Asserting party: the AWS account the organization is bound to.

            - `type: optional "aws"`

              default: aws

            - `account_id: string`

            - `signed_principal: string`

              The AWS-signed ARN of the IAM principal that requested the token.

          - `Azure object`

            Asserting party: the Azure subscription the organization is bound to.

            - `type: optional "azure"`

              default: azure

            - `subscription_id: string`

          - `Gcp object`

            Asserting party: the GCP project the organization is bound to.

            - `type: optional "gcp"`

              default: gcp

            - `project_number: string`

          - `Oidc object`

            Asserting party: a customer-registered OIDC federation issuer.

            - `type: optional "oidc"`

              default: oidc

            - `issuer: optional string or null`

              The federation issuer's URL. Null when the presented credential failed verification.

        - `ip_address: optional string or null`

        - `subject: optional string or null`

          The provider's verified identifier for the caller; its form depends on the provider.

        - `user_agent: optional string or null`

      - `AttestedDeviceActor object`

        An attested mobile device authenticated via Apple App Attest.

        - `type: optional "attested_device_actor"`

          default: attested_device_actor

        - `external_client_id: string`

        - `kid_hash: string`

        - `ip_address: optional string or null`

        - `user_agent: optional string or null`

    - `federation_issuer_id: string`

      Tagged ID of the updated issuer.

    - `id: optional string`

      Unique identifier for the activity, e.g. "activity_abcd1234".

    - `created_at: optional string`

      When this activity occurred.

      format: date-time

    - `organization_id: optional string or null`

      ID of the organization this activity is associated with.

    - `organization_uuid: optional string or null`

      UUID of the organization where the activity occurred. Null when the activity is not tied to an organization (for example, login and logout events or calls to the Compliance API).

    - `updates: optional array of object`

      The field-level changes applied in this update.

      - `type: "ca_cert_pem_sha256" or "check_jti" or "discovery_base" or 8 more`

        The OIDC federation issuer field that changed.

        - `"ca_cert_pem_sha256"`

        - `"check_jti"`

        - `"discovery_base"`

        - `"issuer_url"`

        - `"jwks_keys_sha256"`

        - `"jwks_polling_disabled_at"`

        - `"jwks_source"`

        - `"jwks_url"`

        - `"max_jwt_lifetime_seconds"`

        - `"name"`

        - `"unspecified"`

      - `current_value: string`

        The field's value immediately after this change.

      - `previous_value: string`

        The field's value immediately before this change.
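
Each entry in `updates` pairs a field name with its previous and current value, which can be rendered as a change log. In this sketch, the helper `format_issuer_updates`, the `REVIEW_FIELDS` set (an assumed selection of fields worth a closer look), and the sample values are hypothetical.

```python
from typing import Any

# Hypothetical selection: fields assumed to affect which signing keys are trusted.
REVIEW_FIELDS = {
    "ca_cert_pem_sha256",
    "discovery_base",
    "issuer_url",
    "jwks_keys_sha256",
    "jwks_source",
    "jwks_url",
}


def format_issuer_updates(activity: dict[str, Any]) -> list[str]:
    """Hypothetical helper: one line per changed field, marking REVIEW_FIELDS with '!'."""
    lines = []
    # updates is optional, so treat a missing array as no recorded changes.
    for update in activity.get("updates") or []:
        field = update["type"]
        marker = "!" if field in REVIEW_FIELDS else "-"
        lines.append(
            f"{marker} {field}: {update['previous_value']!r} -> {update['current_value']!r}"
        )
    return lines


# Hypothetical values.
updated = {
    "updates": [
        {"type": "jwks_source", "previous_value": "discovery", "current_value": "inline"},
        {"type": "max_jwt_lifetime_seconds", "previous_value": "3600", "current_value": "600"},
    ]
}
print("\n".join(format_issuer_updates(updated)))
# ! jwks_source: 'discovery' -> 'inline'
# - max_jwt_lifetime_seconds: '3600' -> '600'
```

Both values are typed as strings for every field, including `max_jwt_lifetime_seconds`, so a numeric comparison would need an explicit conversion first.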

  - `PlatformFederationRuleArchived object`

    An OIDC federation rule was archived.

    - `type: optional "platform_federation_rule_archived"`

      default: platform_federation_rule_archived

    - `actor: APIActor or UserActor or UnauthenticatedUserActor or 9 more`

      - `APIActor object`

        - `type: optional "api_actor"`

          default: api_actor

        - `api_key_id: string`

        - `ip_address: string`

        - `user_agent: string`

      - `UserActor object`

        - `type: optional "user_actor"`

          default: user_actor

        - `email_address: string`

          format: email

        - `ip_address: string`

        - `user_agent: string`

        - `user_id: string`

      - `UnauthenticatedUserActor object`

        - `type: optional "unauthenticated_user_actor"`

          default: unauthenticated_user_actor

        - `ip_address: string`

        - `user_agent: string`

        - `unauthenticated_email_address: optional string or null`

          format: email

      - `AnthropicActor object`

        - `type: optional "anthropic_actor"`

          default: anthropic_actor

        - `email_address: optional string or null`

          format: email

      - `SystemActor object`

        Automated background processing performed by Anthropic systems, acting
        without a user or customer credential.

        - `type: optional "system_actor"`

          default: system_actor

        - `service: optional string or null`

          Name of the automated process that performed the action, when known.

      - `AgentActor object`

        An agent acting under its own identity rather than a user's.

        - `type: optional "agent_actor"`

          default: agent_actor

        - `agent_id: string`

          The agent's ID, such as "cagt_01HX...".

      - `AdminAPIKeyActor object`

        - `type: optional "admin_api_key_actor"`

          default: admin_api_key_actor

        - `admin_api_key_id: string`

        - `ip_address: string`

        - `user_agent: string`

      - `ServiceAccountActor object`

        - `type: optional "service_account_actor"`

          default: service_account_actor

        - `ip_address: string`

        - `service_account_id: string`

        - `user_agent: string`

      - `ScimDirectorySyncActor object`

        - `type: optional "scim_directory_sync_actor"`

          default: scim_directory_sync_actor

        - `directory_id: string`

        - `workos_event_id: string`

        - `idp_connection_type: optional string or null`

      - `FederatedIdentityActor object`

        A federated external workload authenticated via a verified OIDC token.

        Carries the verified issuer, subject, and audience claims from the
        presented JWT.

        - `type: optional "federated_identity_actor"`

          default: federated_identity_actor

        - `issuer: string`

        - `subject: string`

        - `audience: optional array of string`

        - `ip_address: optional string or null`

        - `user_agent: optional string or null`

      - `FederatedActor object`

        An external identity asserted by a trusted provider — a cloud-provider
        gateway or a customer-registered federation issuer — acting without an
        Anthropic-provisioned account or service account.

        - `type: optional "federated_actor"`

          default: federated_actor

        - `provider: Aws or Azure or Gcp or Oidc`

          - `Aws object`

            Asserting party: the AWS account the organization is bound to.

            - `type: optional "aws"`

              default: aws

            - `account_id: string`

            - `signed_principal: string`

              The AWS-signed ARN of the IAM principal that requested the token.

          - `Azure object`

            Asserting party: the Azure subscription the organization is bound to.

            - `type: optional "azure"`

              default: azure

            - `subscription_id: string`

          - `Gcp object`

            Asserting party: the GCP project the organization is bound to.

            - `type: optional "gcp"`

              default: gcp

            - `project_number: string`

          - `Oidc object`

            Asserting party: a customer-registered OIDC federation issuer.

            - `type: optional "oidc"`

              default: oidc

            - `issuer: optional string or null`

              The federation issuer's URL. Null when the presented credential failed verification.

        - `ip_address: optional string or null`

        - `subject: optional string or null`

          The provider's verified identifier for the caller; its form depends on the provider.

        - `user_agent: optional string or null`

      - `AttestedDeviceActor object`

        An attested mobile device authenticated via Apple App Attest.

        - `type: optional "attested_device_actor"`

          default: attested_device_actor

        - `external_client_id: string`

        - `kid_hash: string`

        - `ip_address: optional string or null`

        - `user_agent: optional string or null`

    - `federation_rule_id: string`

      Tagged ID of the archived rule.

    - `id: optional string`

      Unique identifier for the activity, e.g. "activity_abcd1234".

    - `created_at: optional string`

      When this activity occurred.

      format: date-time

    - `organization_id: optional string or null`

      ID of the organization this activity is associated with.

    - `organization_uuid: optional string or null`

      UUID of the organization where the activity occurred. Null when the activity is not tied to an organization (for example, login and logout events or calls to the Compliance API).
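
A rule ID appears both here, as `federation_rule_id`, and in `event_data.federation_rule_id` on `platform_federated_authentication` activities, so the two types can be joined. As a sketch, the hypothetical helper `attempts_after_archive` lists attempts that cite a rule after it was archived. It assumes the input already holds every page of both activity types, that `type` is populated, and that `created_at` carries a UTC offset or a trailing `Z`. The sample IDs and timestamps are placeholders.

```python
from datetime import datetime
from typing import Any


def parse_time(value: str) -> datetime:
    # Python versions before 3.11 reject a trailing "Z", so rewrite it as an offset.
    return datetime.fromisoformat(value.replace("Z", "+00:00"))


def attempts_after_archive(activities: list[dict[str, Any]]) -> list[dict[str, Any]]:
    """Hypothetical helper: attempts that cite a rule after its archive time."""
    # First pass: record when each rule was archived (created_at is optional).
    archived_at = {
        a["federation_rule_id"]: parse_time(a["created_at"])
        for a in activities
        if a.get("type") == "platform_federation_rule_archived" and a.get("created_at")
    }

    # Second pass: keep attempts on an archived rule that happened later.
    matches = []
    for a in activities:
        if a.get("type") != "platform_federated_authentication" or not a.get("created_at"):
            continue
        rule_id = (a.get("event_data") or {}).get("federation_rule_id")
        if rule_id in archived_at and parse_time(a["created_at"]) > archived_at[rule_id]:
            matches.append(a)
    return matches


# Hypothetical feed with placeholder IDs and timestamps.
feed = [
    {"id": "late", "type": "platform_federated_authentication",
     "created_at": "2025-01-03T00:00:00Z", "event_data": {"federation_rule_id": "rule-1"}},
    {"id": "archive", "type": "platform_federation_rule_archived",
     "created_at": "2025-01-02T00:00:00Z", "federation_rule_id": "rule-1"},
    {"id": "early", "type": "platform_federated_authentication",
     "created_at": "2025-01-01T00:00:00Z", "event_data": {"federation_rule_id": "rule-1"}},
]
print([a["id"] for a in attempts_after_archive(feed)])  # ['late']
```

Two passes keep the result independent of the order in which activities are returned.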

  - `PlatformFederationRuleCreated object`

    An OIDC federation rule was created, allowing tokens from a federation issuer to authenticate as a service account, a user, or an OAuth app. A rule may also match on token claims or a condition expression; this event does not include those criteria.

    - `type: optional "platform_federation_rule_created"`

      default: platform_federation_rule_created

    - `actor: APIActor or UserActor or UnauthenticatedUserActor or 9 more`

      - `APIActor object`

        - `type: optional "api_actor"`

          default: api_actor

        - `api_key_id: string`

        - `ip_address: string`

        - `user_agent: string`

      - `UserActor object`

        - `type: optional "user_actor"`

          default: user_actor

        - `email_address: string`

          format: email

        - `ip_address: string`

        - `user_agent: string`

        - `user_id: string`

      - `UnauthenticatedUserActor object`

        - `type: optional "unauthenticated_user_actor"`

          default: unauthenticated_user_actor

        - `ip_address: string`

        - `user_agent: string`

        - `unauthenticated_email_address: optional string or null`

          format: email

      - `AnthropicActor object`

        - `type: optional "anthropic_actor"`

          default: anthropic_actor

        - `email_address: optional string or null`

          format: email

      - `SystemActor object`

        Automated background processing performed by Anthropic systems, acting
        without a user or customer credential.

        - `type: optional "system_actor"`

          default: system_actor

        - `service: optional string or null`

          Name of the automated process that performed the action, when known.

      - `AgentActor object`

        An agent acting under its own identity rather than a user's.

        - `type: optional "agent_actor"`

          default: agent_actor

        - `agent_id: string`

          The agent's ID, such as "cagt_01HX...".

      - `AdminAPIKeyActor object`

        - `type: optional "admin_api_key_actor"`

          default: admin_api_key_actor

        - `admin_api_key_id: string`

        - `ip_address: string`

        - `user_agent: string`

      - `ServiceAccountActor object`

        - `type: optional "service_account_actor"`

          default: service_account_actor

        - `ip_address: string`

        - `service_account_id: string`

        - `user_agent: string`

      - `ScimDirectorySyncActor object`

        - `type: optional "scim_directory_sync_actor"`

          default: scim_directory_sync_actor

        - `directory_id: string`

        - `workos_event_id: string`

        - `idp_connection_type: optional string or null`

      - `FederatedIdentityActor object`

        A federated external workload authenticated via a verified OIDC token.

        Carries the verified issuer, subject, and audience claims from the
        presented JWT.

        - `type: optional "federated_identity_actor"`

          default: federated_identity_actor

        - `issuer: string`

        - `subject: string`

        - `audience: optional array of string`

        - `ip_address: optional string or null`

        - `user_agent: optional string or null`

      - `FederatedActor object`

        An external identity asserted by a trusted provider (a cloud-provider
        gateway or a customer-registered federation issuer), acting without an
        Anthropic-provisioned account or service account.

        - `type: optional "federated_actor"`

          default: federated_actor

        - `provider: Aws or Azure or Gcp or Oidc`

          - `Aws object`

            Asserting party: the AWS account the organization is bound to.

            - `type: optional "aws"`

              default: aws

            - `account_id: string`

            - `signed_principal: string`

              The AWS-signed ARN of the IAM principal that requested the token.

          - `Azure object`

            Asserting party: the Azure subscription the organization is bound to.

            - `type: optional "azure"`

              default: azure

            - `subscription_id: string`

          - `Gcp object`

            Asserting party: the GCP project the organization is bound to.

            - `type: optional "gcp"`

              default: gcp

            - `project_number: string`

          - `Oidc object`

            Asserting party: a customer-registered OIDC federation issuer.

            - `type: optional "oidc"`

              default: oidc

            - `issuer: optional string or null`

              The federation issuer's URL. Null when the presented credential failed verification.

        - `ip_address: optional string or null`

        - `subject: optional string or null`

          The provider's verified identifier for the caller; its form depends on the provider.

        - `user_agent: optional string or null`

      - `AttestedDeviceActor object`

        An attested mobile device authenticated via Apple App Attest.

        - `type: optional "attested_device_actor"`

          default: attested_device_actor

        - `external_client_id: string`

        - `kid_hash: string`

        - `ip_address: optional string or null`

        - `user_agent: optional string or null`

    - `applies_to_all_workspaces: boolean`

      Whether the rule applies to all workspaces in the organization.

    - `federation_issuer_id: string`

      Tagged ID of the federation issuer the rule trusts.

    - `federation_rule_id: string`

      Tagged ID of the created rule, e.g. `fdrl_...`.

    - `oauth_scope: string`

      Space-separated OAuth scopes carried by tokens minted through the rule, e.g. `workspace:inference` or `org:admin`. Empty when `target_type` is `"oauth_app"`, because such a rule issues no tokens.

    - `target_type: string`

      What the rule authenticates as: typically `"service_account"`, `"user"`, or `"oauth_app"`. An unrecognized kind is recorded verbatim.

    - `id: optional string`

      Unique identifier for the activity, e.g. `activity_abcd1234`.

    - `created_at: optional string`

      When this activity occurred.

      format: date-time

    - `match_audience: optional string or null`

      Token audience the rule matches, if one was set.

    - `match_subject_prefix: optional string or null`

      Matcher for the token's `sub` claim, if one was set. The match is exact unless the value ends with `*`, which makes it a prefix match. An empty value matches any subject. Example: `repo:acme/*`.

    - `oauth_app_id: optional string or null`

      Tagged ID of the OAuth app the rule targets, e.g. `clid_...`. Only present when `target_type` is `"oauth_app"`.

    - `organization_id: optional string or null`

      ID of the organization this activity is associated with.

    - `organization_uuid: optional string or null`

      Organization UUID where the activity occurred. Null when the activity is not tied to an organization (for example, login and logout events or calls to the Compliance API).

    - `target_id: optional string or null`

      Tagged ID of the service account the rule authenticates as, e.g. `svac_...`. Absent when `target_type` is `"user"`, because user rules identify the target by token-claim lookup rather than a fixed ID. Also absent when `target_type` is `"oauth_app"`; in that case `oauth_app_id` names the app.

    - `target_lookup_attr: optional string or null`

      Name of the rule attribute whose value resolves the target user. Only present when `target_type` is `"user"`.

    - `workspace_id: optional string or null`

      Tagged ID of the workspace the rule references, if one was set. May be set alongside `applies_to_all_workspaces`, which takes precedence: the rule then covers every workspace in the organization.
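
    Several of these fields depend on one another. A minimal sketch of how a consumer might interpret them, assuming the event is already parsed from JSON; the `RuleCreated` type and all helper names are hypothetical, not part of any SDK:

    ```typescript
    // Assumption: a hand-written subset of the documented fields.
    interface RuleCreated {
      applies_to_all_workspaces: boolean;
      oauth_scope: string;
      target_type: string;
      oauth_app_id?: string | null;
      target_id?: string | null;
      target_lookup_attr?: string | null;
      workspace_id?: string | null;
    }

    // Hypothetical helper: empty matches anything, a trailing "*" is a prefix
    // match, and any other value must equal the subject exactly.
    function subjectMatches(matcher: string, sub: string): boolean {
      if (matcher === "") return true;
      if (matcher.endsWith("*")) return sub.startsWith(matcher.slice(0, -1));
      return sub === matcher;
    }

    // Hypothetical helper: the field that names the target depends on target_type.
    function describeTarget(rule: RuleCreated): string {
      switch (rule.target_type) {
        case "service_account":
          return `service account ${rule.target_id ?? "(not recorded)"}`;
        case "user":
          return `user resolved by ${rule.target_lookup_attr ?? "(not recorded)"}`;
        case "oauth_app":
          return `OAuth app ${rule.oauth_app_id ?? "(not recorded)"}`;
        default:
          return `unrecognized target type ${rule.target_type}`;
      }
    }

    // Hypothetical helper: applies_to_all_workspaces wins over workspace_id.
    function workspaceScope(rule: RuleCreated): string {
      if (rule.applies_to_all_workspaces) return "all workspaces";
      return rule.workspace_id ?? "(no workspace recorded)";
    }

    // Hypothetical helper: an empty oauth_scope yields an empty list.
    function grantedScopes(rule: RuleCreated): string[] {
      return rule.oauth_scope.split(" ").filter((scope) => scope !== "");
    }
    ```

    A subject match alone does not show that a token would be accepted, because claim matchers and condition expressions are not included in this event.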

  - `PlatformFederationRuleUpdated object`

    An OIDC federation rule was updated.

    - `type: optional "platform_federation_rule_updated"`

      default: platform_federation_rule_updated

    - `actor: APIActor or UserActor or UnauthenticatedUserActor or 9 more`

      - `APIActor object`

        - `type: optional "api_actor"`

          default: api_actor

        - `api_key_id: string`

        - `ip_address: string`

        - `user_agent: string`

      - `UserActor object`

        - `type: optional "user_actor"`

          default: user_actor

        - `email_address: string`

          format: email

        - `ip_address: string`

        - `user_agent: string`

        - `user_id: string`

      - `UnauthenticatedUserActor object`

        - `type: optional "unauthenticated_user_actor"`

          default: unauthenticated_user_actor

        - `ip_address: string`

        - `user_agent: string`

        - `unauthenticated_email_address: optional string or null`

          format: email

      - `AnthropicActor object`

        - `type: optional "anthropic_actor"`

          default: anthropic_actor

        - `email_address: optional string or null`

          format: email

      - `SystemActor object`

        Automated background processing performed by Anthropic systems, acting
        without a user or customer credential.

        - `type: optional "system_actor"`

          default: system_actor

        - `service: optional string or null`

          Name of the automated process that performed the action, when known.

      - `AgentActor object`

        An agent acting under its own identity rather than a user's.

        - `type: optional "agent_actor"`

          default: agent_actor

        - `agent_id: string`

          The agent's ID, such as "cagt_01HX...".

      - `AdminAPIKeyActor object`

        - `type: optional "admin_api_key_actor"`

          default: admin_api_key_actor

        - `admin_api_key_id: string`

        - `ip_address: string`

        - `user_agent: string`

      - `ServiceAccountActor object`

        - `type: optional "service_account_actor"`

          default: service_account_actor

        - `ip_address: string`

        - `service_account_id: string`

        - `user_agent: string`

      - `ScimDirectorySyncActor object`

        - `type: optional "scim_directory_sync_actor"`

          default: scim_directory_sync_actor

        - `directory_id: string`

        - `workos_event_id: string`

        - `idp_connection_type: optional string or null`

      - `FederatedIdentityActor object`

        A federated external workload authenticated via a verified OIDC token.

        Carries the verified issuer, subject, and audience claims from the
        presented JWT.

        - `type: optional "federated_identity_actor"`

          default: federated_identity_actor

        - `issuer: string`

        - `subject: string`

        - `audience: optional array of string`

        - `ip_address: optional string or null`

        - `user_agent: optional string or null`

      - `FederatedActor object`

        An external identity asserted by a trusted provider (a cloud-provider
        gateway or a customer-registered federation issuer), acting without an
        Anthropic-provisioned account or service account.

        - `type: optional "federated_actor"`

          default: federated_actor

        - `provider: Aws or Azure or Gcp or Oidc`

          - `Aws object`

            Asserting party: the AWS account the organization is bound to.

            - `type: optional "aws"`

              default: aws

            - `account_id: string`

            - `signed_principal: string`

              The AWS-signed ARN of the IAM principal that requested the token.

          - `Azure object`

            Asserting party: the Azure subscription the organization is bound to.

            - `type: optional "azure"`

              default: azure

            - `subscription_id: string`

          - `Gcp object`

            Asserting party: the GCP project the organization is bound to.

            - `type: optional "gcp"`

              default: gcp

            - `project_number: string`

          - `Oidc object`

            Asserting party: a customer-registered OIDC federation issuer.

            - `type: optional "oidc"`

              default: oidc

            - `issuer: optional string or null`

              The federation issuer's URL. Null when the presented credential failed verification.

        - `ip_address: optional string or null`

        - `subject: optional string or null`

          The provider's verified identifier for the caller; its form depends on the provider.

        - `user_agent: optional string or null`

      - `AttestedDeviceActor object`

        An attested mobile device authenticated via Apple App Attest.

        - `type: optional "attested_device_actor"`

          default: attested_device_actor

        - `external_client_id: string`

        - `kid_hash: string`

        - `ip_address: optional string or null`

        - `user_agent: optional string or null`

    - `federation_rule_id: string`

      Tagged ID of the updated rule.

    - `id: optional string`

      Unique identifier for the activity, e.g. `activity_abcd1234`.

    - `created_at: optional string`

      When this activity occurred.

      format: date-time

    - `organization_id: optional string or null`

      ID of the organization this activity is associated with.

    - `organization_uuid: optional string or null`

      Organization UUID where the activity occurred. Null when the activity is not tied to an organization (for example, login and logout events or calls to the Compliance API).

    - `updates: optional array of object`

      The field-level changes applied in this update.

      - `type: "applies_to_all_workspaces" or "attributes" or "description" or 12 more`

        The OIDC federation rule field that changed.

        - `"applies_to_all_workspaces"`

        - `"attributes"`

        - `"description"`

        - `"match_audience"`

        - `"match_claims"`

        - `"match_condition"`

        - `"match_subject_prefix"`

        - `"name"`

        - `"oauth_scope"`

        - `"target_id"`

        - `"target_lookup_attr"`

        - `"target_type"`

        - `"token_lifetime_seconds"`

        - `"unspecified"`

        - `"workspace_id"`

      - `current_value: string`

        Field value immediately after this change.

      - `previous_value: string`

        Field value immediately before this change.
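
    The `updates` array can be rendered as a before-and-after change log. A minimal sketch, assuming the event is already parsed from JSON; the type, the function name, and the set of fields flagged for review are hypothetical choices rather than API behavior:

    ```typescript
    // Assumption: mirrors one entry of the documented `updates` array.
    interface RuleFieldUpdate {
      type: string;
      current_value: string;
      previous_value: string;
    }

    // Hypothetical policy: fields a reviewer might want to inspect first.
    const REVIEW_FIELDS = new Set([
      "applies_to_all_workspaces",
      "match_subject_prefix",
      "oauth_scope",
      "target_id",
      "target_type",
    ]);

    // `updates` is optional, so a missing array is treated as no changes.
    // JSON.stringify quotes each value so empty strings stay visible.
    function summarizeUpdates(updates: RuleFieldUpdate[] = []): string[] {
      return updates.map((update) => {
        const flag = REVIEW_FIELDS.has(update.type) ? "[review] " : "";
        const before = JSON.stringify(update.previous_value);
        const after = JSON.stringify(update.current_value);
        return `${flag}${update.type}: ${before} -> ${after}`;
      });
    }
    ```

    Both values are typed as strings for every field, including `applies_to_all_workspaces` and `token_lifetime_seconds`, so the sketch prints them without parsing.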

  - `PlatformFederationRuleWorkspaceAdded object`

    A federation rule was enabled for a workspace.

    - `type: optional "platform_federation_rule_workspace_added"`

      default: platform_federation_rule_workspace_added

    - `actor: APIActor or UserActor or UnauthenticatedUserActor or 9 more`

      - `APIActor object`

        - `type: optional "api_actor"`

          default: api_actor

        - `api_key_id: string`

        - `ip_address: string`

        - `user_agent: string`

      - `UserActor object`

        - `type: optional "user_actor"`

          default: user_actor

        - `email_address: string`

          format: email

        - `ip_address: string`

        - `user_agent: string`

        - `user_id: string`

      - `UnauthenticatedUserActor object`

        - `type: optional "unauthenticated_user_actor"`

          default: unauthenticated_user_actor

        - `ip_address: string`

        - `user_agent: string`

        - `unauthenticated_email_address: optional string or null`

          format: email

      - `AnthropicActor object`

        - `type: optional "anthropic_actor"`

          default: anthropic_actor

        - `email_address: optional string or null`

          format: email

      - `SystemActor object`

        Automated background processing performed by Anthropic systems, acting
        without a user or customer credential.

        - `type: optional "system_actor"`

          default: system_actor

        - `service: optional string or null`

          Name of the automated process that performed the action, when known.

      - `AgentActor object`

        An agent acting under its own identity rather than a user's.

        - `type: optional "agent_actor"`

          default: agent_actor

        - `agent_id: string`

          The agent's ID, such as "cagt_01HX...".

      - `AdminAPIKeyActor object`

        - `type: optional "admin_api_key_actor"`

          default: admin_api_key_actor

        - `admin_api_key_id: string`

        - `ip_address: string`

        - `user_agent: string`

      - `ServiceAccountActor object`

        - `type: optional "service_account_actor"`

          default: service_account_actor

        - `ip_address: string`

        - `service_account_id: string`

        - `user_agent: string`

      - `ScimDirectorySyncActor object`

        - `type: optional "scim_directory_sync_actor"`

          default: scim_directory_sync_actor

        - `directory_id: string`

        - `workos_event_id: string`

        - `idp_connection_type: optional string or null`

      - `FederatedIdentityActor object`

        A federated external workload authenticated via a verified OIDC token.

        Carries the verified issuer, subject, and audience claims from the
        presented JWT.

        - `type: optional "federated_identity_actor"`

          default: federated_identity_actor

        - `issuer: string`

        - `subject: string`

        - `audience: optional array of string`

        - `ip_address: optional string or null`

        - `user_agent: optional string or null`

      - `FederatedActor object`

        An external identity asserted by a trusted provider (a cloud-provider
        gateway or a customer-registered federation issuer), acting without an
        Anthropic-provisioned account or service account.

        - `type: optional "federated_actor"`

          default: federated_actor

        - `provider: Aws or Azure or Gcp or Oidc`

          - `Aws object`

            Asserting party: the AWS account the organization is bound to.

            - `type: optional "aws"`

              default: aws

            - `account_id: string`

            - `signed_principal: string`

              The AWS-signed ARN of the IAM principal that requested the token.

          - `Azure object`

            Asserting party: the Azure subscription the organization is bound to.

            - `type: optional "azure"`

              default: azure

            - `subscription_id: string`

          - `Gcp object`

            Asserting party: the GCP project the organization is bound to.

            - `type: optional "gcp"`

              default: gcp

            - `project_number: string`

          - `Oidc object`

            Asserting party: a customer-registered OIDC federation issuer.

            - `type: optional "oidc"`

              default: oidc

            - `issuer: optional string or null`

              The federation issuer's URL. Null when the presented credential failed verification.

        - `ip_address: optional string or null`

        - `subject: optional string or null`

          The provider's verified identifier for the caller; its form depends on the provider.

        - `user_agent: optional string or null`

      - `AttestedDeviceActor object`

        An attested mobile device authenticated via Apple App Attest.

        - `type: optional "attested_device_actor"`

          default: attested_device_actor

        - `external_client_id: string`

        - `kid_hash: string`

        - `ip_address: optional string or null`

        - `user_agent: optional string or null`

    - `federation_rule_id: string`

      Tagged ID of the federation rule.

    - `workspace_id: string`

      Tagged ID of the workspace the rule was enabled for.

    - `id: optional string`

      Unique identifier for the activity, e.g. `activity_abcd1234`.

    - `created_at: optional string`

      When this activity occurred.

      format: date-time

    - `organization_id: optional string or null`

      ID of the organization this activity is associated with.

    - `organization_uuid: optional string or null`

      Organization UUID where the activity occurred. Null when the activity is not tied to an organization (for example, login and logout events or calls to the Compliance API).
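
    When the actor is a `FederatedActor`, the asserting party is stored in a different field for each `provider` variant. A minimal sketch of reading it, with a fallback for when `provider.type` is absent because the schema marks it optional; the type and function names are hypothetical:

    ```typescript
    // `type` is optional in the schema, so the switch needs a fallback.
    type FederatedProvider =
      | { type?: "aws"; account_id: string; signed_principal: string }
      | { type?: "azure"; subscription_id: string }
      | { type?: "gcp"; project_number: string }
      | { type?: "oidc"; issuer?: string | null };

    // Hypothetical helper: labels the party that asserted the identity.
    function assertingParty(provider: FederatedProvider): string {
      switch (provider.type) {
        case "aws":
          return `AWS account ${provider.account_id} (${provider.signed_principal})`;
        case "azure":
          return `Azure subscription ${provider.subscription_id}`;
        case "gcp":
          return `GCP project ${provider.project_number}`;
        case "oidc":
          // A null issuer means the presented credential failed verification.
          if (provider.issuer === null) return "OIDC issuer (failed verification)";
          return `OIDC issuer ${provider.issuer ?? "(not recorded)"}`;
        default:
          return "Unknown provider";
      }
    }
    ```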

  - `PlatformFederationRuleWorkspaceRemoved object`

    A federation rule was disabled for a workspace.

    - `type: optional "platform_federation_rule_workspace_removed"`

      default: platform_federation_rule_workspace_removed

    - `actor: APIActor or UserActor or UnauthenticatedUserActor or 9 more`

      - `APIActor object`

        - `type: optional "api_actor"`

          default: api_actor

        - `api_key_id: string`

        - `ip_address: string`

        - `user_agent: string`

      - `UserActor object`

        - `type: optional "user_actor"`

          default: user_actor

        - `email_address: string`

          format: email

        - `ip_address: string`

        - `user_agent: string`

        - `user_id: string`

      - `UnauthenticatedUserActor object`

        - `type: optional "unauthenticated_user_actor"`

          default: unauthenticated_user_actor

        - `ip_address: string`

        - `user_agent: string`

        - `unauthenticated_email_address: optional string or null`

          format: email

      - `AnthropicActor object`

        - `type: optional "anthropic_actor"`

          default: anthropic_actor

        - `email_address: optional string or null`

          format: email

      - `SystemActor object`

        Automated background processing performed by Anthropic systems, acting
        without a user or customer credential.

        - `type: optional "system_actor"`

          default: system_actor

        - `service: optional string or null`

          Name of the automated process that performed the action, when known.

      - `AgentActor object`

        An agent acting under its own identity rather than a user's.

        - `type: optional "agent_actor"`

          default: agent_actor

        - `agent_id: string`

          The agent's ID, such as "cagt_01HX...".

      - `AdminAPIKeyActor object`

        - `type: optional "admin_api_key_actor"`

          default: admin_api_key_actor

        - `admin_api_key_id: string`

        - `ip_address: string`

        - `user_agent: string`

      - `ServiceAccountActor object`

        - `type: optional "service_account_actor"`

          default: service_account_actor

        - `ip_address: string`

        - `service_account_id: string`

        - `user_agent: string`

      - `ScimDirectorySyncActor object`

        - `type: optional "scim_directory_sync_actor"`

          default: scim_directory_sync_actor

        - `directory_id: string`

        - `workos_event_id: string`

        - `idp_connection_type: optional string or null`

      - `FederatedIdentityActor object`

        A federated external workload authenticated via a verified OIDC token.

        Carries the verified issuer, subject, and audience claims from the
        presented JWT.

        - `type: optional "federated_identity_actor"`

          default: federated_identity_actor

        - `issuer: string`

        - `subject: string`

        - `audience: optional array of string`

        - `ip_address: optional string or null`

        - `user_agent: optional string or null`

      - `FederatedActor object`

        An external identity asserted by a trusted provider (a cloud-provider
        gateway or a customer-registered federation issuer), acting without an
        Anthropic-provisioned account or service account.

        - `type: optional "federated_actor"`

          default: federated_actor

        - `provider: Aws or Azure or Gcp or Oidc`

          - `Aws object`

            Asserting party: the AWS account the organization is bound to.

            - `type: optional "aws"`

              default: aws

            - `account_id: string`

            - `signed_principal: string`

              The AWS-signed ARN of the IAM principal that requested the token.

          - `Azure object`

            Asserting party: the Azure subscription the organization is bound to.

            - `type: optional "azure"`

              default: azure

            - `subscription_id: string`

          - `Gcp object`

            Asserting party: the GCP project the organization is bound to.

            - `type: optional "gcp"`

              default: gcp

            - `project_number: string`

          - `Oidc object`

            Asserting party: a customer-registered OIDC federation issuer.

            - `type: optional "oidc"`

              default: oidc

            - `issuer: optional string or null`

              The federation issuer's URL. Null when the presented credential failed verification.

        - `ip_address: optional string or null`

        - `subject: optional string or null`

          The provider's verified identifier for the caller; its form depends on the provider.

        - `user_agent: optional string or null`

      - `AttestedDeviceActor object`

        An attested mobile device authenticated via Apple App Attest.

        - `type: optional "attested_device_actor"`

          default: attested_device_actor

        - `external_client_id: string`

        - `kid_hash: string`

        - `ip_address: optional string or null`

        - `user_agent: optional string or null`

    - `federation_rule_id: string`

      Tagged ID of the federation rule.

    - `workspace_id: string`

      Tagged ID of the workspace the rule was disabled for.

    - `id: optional string`

      Unique identifier for the activity, e.g. `activity_abcd1234`.

    - `created_at: optional string`

      When this activity occurred.

      format: date-time

    - `organization_id: optional string or null`

      ID of the organization this activity is associated with.

    - `organization_uuid: optional string or null`

      Organization UUID where the activity occurred. Null when the activity is not tied to an organization (for example, login and logout events or calls to the Compliance API).
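
    Workspace-added and workspace-removed activities carry the same `federation_rule_id` and `workspace_id` pair, so they can be replayed in time order. A minimal sketch, assuming every event includes `type` and `created_at` (both optional in the schema) and that the input covers the full history of interest; the type and function names are hypothetical:

    ```typescript
    // Assumption: `type` and `created_at` are present on every event.
    interface WorkspaceChange {
      type:
        | "platform_federation_rule_workspace_added"
        | "platform_federation_rule_workspace_removed";
      federation_rule_id: string;
      workspace_id: string;
      created_at: string;
    }

    // Hypothetical helper: maps each rule ID to the workspaces left enabled.
    function replayWorkspaceChanges(
      changes: WorkspaceChange[],
    ): Map<string, Set<string>> {
      // Sort a copy oldest first so later events override earlier ones.
      const ordered = changes
        .slice()
        .sort((a, b) => Date.parse(a.created_at) - Date.parse(b.created_at));

      const enabled = new Map<string, Set<string>>();
      for (const change of ordered) {
        const workspaces = enabled.get(change.federation_rule_id) ?? new Set<string>();
        if (change.type === "platform_federation_rule_workspace_added") {
          workspaces.add(change.workspace_id);
        } else {
          workspaces.delete(change.workspace_id);
        }
        enabled.set(change.federation_rule_id, workspaces);
      }
      return enabled;
    }
    ```

    The result reflects only these two activity types. It does not account for `applies_to_all_workspaces` or for a `workspace_id` recorded when the rule was created or updated.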

  - `PlatformFileContentDownloaded object`

    File content was downloaded via `GET /v1/files/{file_id}/content`.

    - `type: optional "platform_file_content_downloaded"`

      default: platform_file_content_downloaded

    - `actor: APIActor or UserActor or UnauthenticatedUserActor or 9 more`

      - `APIActor object`

        - `type: optional "api_actor"`

          default: api_actor

        - `api_key_id: string`

        - `ip_address: string`

        - `user_agent: string`

      - `UserActor object`

        - `type: optional "user_actor"`

          default: user_actor

        - `email_address: string`

          format: email

        - `ip_address: string`

        - `user_agent: string`

        - `user_id: string`

      - `UnauthenticatedUserActor object`

        - `type: optional "unauthenticated_user_actor"`

          default: unauthenticated_user_actor

        - `ip_address: string`

        - `user_agent: string`

        - `unauthenticated_email_address: optional string or null`

          format: email

      - `AnthropicActor object`

        - `type: optional "anthropic_actor"`

          default: anthropic_actor

        - `email_address: optional string or null`

          format: email

      - `SystemActor object`

        Automated background processing performed by Anthropic systems, acting
        without a user or customer credential.

        - `type: optional "system_actor"`

          default: system_actor

        - `service: optional string or null`

          Name of the automated process that performed the action, when known.

      - `AgentActor object`

        An agent acting under its own identity rather than a user's.

        - `type: optional "agent_actor"`

          default: agent_actor

        - `agent_id: string`

          The agent's ID, such as "cagt_01HX...".

      - `AdminAPIKeyActor object`

        - `type: optional "admin_api_key_actor"`

          default: admin_api_key_actor

        - `admin_api_key_id: string`

        - `ip_address: string`

        - `user_agent: string`

      - `ServiceAccountActor object`

        - `type: optional "service_account_actor"`

          default: service_account_actor

        - `ip_address: string`

        - `service_account_id: string`

        - `user_agent: string`

      - `ScimDirectorySyncActor object`

        - `type: optional "scim_directory_sync_actor"`

          default: scim_directory_sync_actor

        - `directory_id: string`

        - `workos_event_id: string`

        - `idp_connection_type: optional string or null`

      - `FederatedIdentityActor object`

        A federated external workload authenticated via a verified OIDC token.

        Carries the verified issuer, subject, and audience claims from the
        presented JWT.

        - `type: optional "federated_identity_actor"`

          default: federated_identity_actor

        - `issuer: string`

        - `subject: string`

        - `audience: optional array of string`

        - `ip_address: optional string or null`

        - `user_agent: optional string or null`

      - `FederatedActor object`

        An external identity asserted by a trusted provider (a cloud-provider
        gateway or a customer-registered federation issuer), acting without an
        Anthropic-provisioned account or service account.

        - `type: optional "federated_actor"`

          default: federated_actor

        - `provider: Aws or Azure or Gcp or Oidc`

          - `Aws object`

            Asserting party: the AWS account the organization is bound to.

            - `type: optional "aws"`

              default: aws

            - `account_id: string`

            - `signed_principal: string`

              The AWS-signed ARN of the IAM principal that requested the token.

          - `Azure object`

            Asserting party: the Azure subscription the organization is bound to.

            - `type: optional "azure"`

              default: azure

            - `subscription_id: string`

          - `Gcp object`

            Asserting party: the GCP project the organization is bound to.

            - `type: optional "gcp"`

              default: gcp

            - `project_number: string`

          - `Oidc object`

            Asserting party: a customer-registered OIDC federation issuer.

            - `type: optional "oidc"`

              default: oidc

            - `issuer: optional string or null`

              The federation issuer's URL. Null when the presented credential failed verification.

        - `ip_address: optional string or null`

        - `subject: optional string or null`

          The provider's verified identifier for the caller; its form depends on the provider.

        - `user_agent: optional string or null`

      - `AttestedDeviceActor object`

        An attested mobile device authenticated via Apple App Attest.

        - `type: optional "attested_device_actor"`

          default: attested_device_actor

        - `external_client_id: string`

        - `kid_hash: string`

        - `ip_address: optional string or null`

        - `user_agent: optional string or null`

    - `file_id: string`

      Tagged ID of the downloaded file.

    - `id: optional string`

      Unique identifier for the activity, e.g. `activity_abcd1234`.

    - `created_at: optional string`

      When this activity occurred.

      format: date-time

    - `organization_id: optional string or null`

      ID of the organization this activity is associated with.

    - `organization_uuid: optional string or null`

      Organization UUID where the activity occurred. Null when the activity is not tied to an organization (for example, login and logout events or calls to the Compliance API).
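
    Each actor variant keeps its identifier in a different field, which matters when grouping downloads by who performed them. A minimal sketch, assuming the events are already parsed from JSON; the choice of identifying field per actor type and all type and function names are hypothetical:

    ```typescript
    // Assumption: actors are read loosely, as a bag of documented fields.
    interface ActorFields {
      type?: string;
      [field: string]: unknown;
    }

    interface FileDownload {
      actor: ActorFields;
      file_id: string;
    }

    // Hypothetical choice of the field that best identifies each actor type.
    const ID_FIELD = new Map<string, string>([
      ["api_actor", "api_key_id"],
      ["user_actor", "user_id"],
      ["unauthenticated_user_actor", "unauthenticated_email_address"],
      ["anthropic_actor", "email_address"],
      ["system_actor", "service"],
      ["agent_actor", "agent_id"],
      ["admin_api_key_actor", "admin_api_key_id"],
      ["service_account_actor", "service_account_id"],
      ["scim_directory_sync_actor", "directory_id"],
      ["federated_identity_actor", "subject"],
      ["federated_actor", "subject"],
      ["attested_device_actor", "external_client_id"],
    ]);

    // Falls back to "unknown" when the type is missing or the field is null or absent.
    function actorKey(actor: ActorFields): string {
      const kind = actor.type ?? "unknown";
      const field = ID_FIELD.get(kind);
      const value = field === undefined ? undefined : actor[field];
      return `${kind}:${typeof value === "string" ? value : "unknown"}`;
    }

    // Groups downloaded file IDs under the key of the actor that fetched them.
    function downloadsByActor(downloads: FileDownload[]): Map<string, string[]> {
      const grouped = new Map<string, string[]>();
      for (const download of downloads) {
        const key = actorKey(download.actor);
        const files = grouped.get(key) ?? [];
        files.push(download.file_id);
        grouped.set(key, files);
      }
      return grouped;
    }
    ```

    Prefixing the key with the actor type keeps identifiers from different variants apart. For federated actors, a subject may only be unique within its issuer or provider, so a stricter key would include that as well.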

  - `PlatformFileDeleted object`

    A file was deleted via `DELETE /v1/files/{file_id}`.

    - `type: optional "platform_file_deleted"`

      default: platform_file_deleted

    - `actor: APIActor or UserActor or UnauthenticatedUserActor or 9 more`

      - `APIActor object`

        - `type: optional "api_actor"`

          default: api_actor

        - `api_key_id: string`

        - `ip_address: string`

        - `user_agent: string`

      - `UserActor object`

        - `type: optional "user_actor"`

          default: user_actor

        - `email_address: string`

          format: email

        - `ip_address: string`

        - `user_agent: string`

        - `user_id: string`

      - `UnauthenticatedUserActor object`

        - `type: optional "unauthenticated_user_actor"`

          default: unauthenticated_user_actor

        - `ip_address: string`

        - `user_agent: string`

        - `unauthenticated_email_address: optional string or null`

          format: email

      - `AnthropicActor object`

        - `type: optional "anthropic_actor"`

          default: anthropic_actor

        - `email_address: optional string or null`

          format: email

      - `SystemActor object`

        Automated background processing performed by Anthropic systems, acting
        without a user or customer credential.

        - `type: optional "system_actor"`

          default: system_actor

        - `service: optional string or null`

          Name of the automated process that performed the action, when known.

      - `AgentActor object`

        An agent acting under its own identity rather than a user's.

        - `type: optional "agent_actor"`

          default: agent_actor

        - `agent_id: string`

          The agent's ID, such as "cagt_01HX...".

      - `AdminAPIKeyActor object`

        - `type: optional "admin_api_key_actor"`

          default: admin_api_key_actor

        - `admin_api_key_id: string`

        - `ip_address: string`

        - `user_agent: string`

      - `ServiceAccountActor object`

        - `type: optional "service_account_actor"`

          default: service_account_actor

        - `ip_address: string`

        - `service_account_id: string`

        - `user_agent: string`

      - `ScimDirectorySyncActor object`

        - `type: optional "scim_directory_sync_actor"`

          default: scim_directory_sync_actor

        - `directory_id: string`

        - `workos_event_id: string`

        - `idp_connection_type: optional string or null`

      - `FederatedIdentityActor object`

        A federated external workload authenticated via a verified OIDC token.

        Carries the verified issuer, subject, and audience claims from the
        presented JWT.

        - `type: optional "federated_identity_actor"`

          default: federated_identity_actor

        - `issuer: string`

        - `subject: string`

        - `audience: optional array of string`

        - `ip_address: optional string or null`

        - `user_agent: optional string or null`

      - `FederatedActor object`

        An external identity asserted by a trusted provider — a cloud-provider
        gateway or a customer-registered federation issuer — acting without an
        Anthropic-provisioned account or service account.

        - `type: optional "federated_actor"`

          default: federated_actor

        - `provider: Aws or Azure or Gcp or Oidc`

          - `Aws object`

            Asserting party: the AWS account the organization is bound to.

            - `type: optional "aws"`

              default: aws

            - `account_id: string`

            - `signed_principal: string`

              The AWS-signed ARN of the IAM principal that requested the token.

          - `Azure object`

            Asserting party: the Azure subscription the organization is bound to.

            - `type: optional "azure"`

              default: azure

            - `subscription_id: string`

          - `Gcp object`

            Asserting party: the GCP project the organization is bound to.

            - `type: optional "gcp"`

              default: gcp

            - `project_number: string`

          - `Oidc object`

            Asserting party: a customer-registered OIDC federation issuer.

            - `type: optional "oidc"`

              default: oidc

            - `issuer: optional string or null`

              The federation issuer's URL. Null when the presented credential failed verification.

        - `ip_address: optional string or null`

        - `subject: optional string or null`

          The provider's verified identifier for the caller; its form depends on the provider.

        - `user_agent: optional string or null`

      - `AttestedDeviceActor object`

        An attested mobile device authenticated via Apple App Attest.

        - `type: optional "attested_device_actor"`

          default: attested_device_actor

        - `external_client_id: string`

        - `kid_hash: string`

        - `ip_address: optional string or null`

        - `user_agent: optional string or null`

    - `file_id: string`

      The tagged ID of the deleted file.

    - `id: optional string`

      Unique identifier for the activity, e.g. "activity_abcd1234".

    - `created_at: optional string`

      When this activity occurred.

      format: date-time

    - `organization_id: optional string or null`

      ID of the organization this activity is associated with.

    - `organization_uuid: optional string or null`

      Organization UUID where the activity occurred. Null when the activity is not tied to an organization (for example, login and logout events or calls to the Compliance API).
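
    Because `actor` is a union of twelve object shapes, a client typically branches on `actor.type` before reading any other field. A minimal sketch, assuming responses include `type` (the schema marks it optional with a default): the types keep only the fields used here, and `describeProvider`, `describeActor`, and the label format are hypothetical.

    ```typescript
    // Assumption: `type` is present on every actor and provider in a response.
    type Provider =
      | { type: "aws"; account_id: string; signed_principal: string }
      | { type: "azure"; subscription_id: string }
      | { type: "gcp"; project_number: string }
      | { type: "oidc"; issuer?: string | null };

    // Only the fields needed for a label are modeled; the schema lists more.
    type Actor =
      | { type: "api_actor"; api_key_id: string }
      | { type: "user_actor"; email_address: string }
      | { type: "unauthenticated_user_actor"; ip_address: string }
      | { type: "anthropic_actor"; email_address?: string | null }
      | { type: "system_actor"; service?: string | null }
      | { type: "agent_actor"; agent_id: string }
      | { type: "admin_api_key_actor"; admin_api_key_id: string }
      | { type: "service_account_actor"; service_account_id: string }
      | { type: "scim_directory_sync_actor"; directory_id: string }
      | { type: "federated_identity_actor"; issuer: string; subject: string }
      | { type: "federated_actor"; provider: Provider; subject?: string | null }
      | { type: "attested_device_actor"; external_client_id: string };

    // Hypothetical helper: names the party that asserted a federated identity.
    function describeProvider(p: Provider): string {
      switch (p.type) {
        case "aws":
          return `aws:${p.account_id}`;
        case "azure":
          return `azure:${p.subscription_id}`;
        case "gcp":
          return `gcp:${p.project_number}`;
        case "oidc":
          // `issuer` is null when the credential failed verification.
          return `oidc:${p.issuer ?? "unverified"}`;
      }
    }

    // Hypothetical helper: builds a one-line label for an audit log row.
    function describeActor(a: Actor): string {
      switch (a.type) {
        case "api_actor":
          return `API key ${a.api_key_id}`;
        case "user_actor":
          return `user ${a.email_address}`;
        case "unauthenticated_user_actor":
          return `unauthenticated user at ${a.ip_address}`;
        case "anthropic_actor":
          return `Anthropic (${a.email_address ?? "unknown"})`;
        case "system_actor":
          return `system (${a.service ?? "unknown service"})`;
        case "agent_actor":
          return `agent ${a.agent_id}`;
        case "admin_api_key_actor":
          return `admin API key ${a.admin_api_key_id}`;
        case "service_account_actor":
          return `service account ${a.service_account_id}`;
        case "scim_directory_sync_actor":
          return `SCIM directory ${a.directory_id}`;
        case "federated_identity_actor":
          return `${a.subject} from ${a.issuer}`;
        case "federated_actor":
          return `${a.subject ?? "unknown subject"} via ${describeProvider(a.provider)}`;
        case "attested_device_actor":
          return `device ${a.external_client_id}`;
      }
    }
    ```

    With strict null checks enabled, an exhaustive `switch` lets the compiler flag a missing case when a new shape is added to the local `Actor` type.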

  - `PlatformFileUploaded object`

    Activity logged when a file is uploaded via `POST /v1/files`.

    - `type: optional "platform_file_uploaded"`

      default: platform_file_uploaded

    - `actor: APIActor or UserActor or UnauthenticatedUserActor or 9 more`

      - `APIActor object`

        - `type: optional "api_actor"`

          default: api_actor

        - `api_key_id: string`

        - `ip_address: string`

        - `user_agent: string`

      - `UserActor object`

        - `type: optional "user_actor"`

          default: user_actor

        - `email_address: string`

          format: email

        - `ip_address: string`

        - `user_agent: string`

        - `user_id: string`

      - `UnauthenticatedUserActor object`

        - `type: optional "unauthenticated_user_actor"`

          default: unauthenticated_user_actor

        - `ip_address: string`

        - `user_agent: string`

        - `unauthenticated_email_address: optional string or null`

          format: email

      - `AnthropicActor object`

        - `type: optional "anthropic_actor"`

          default: anthropic_actor

        - `email_address: optional string or null`

          format: email

      - `SystemActor object`

        Automated background processing performed by Anthropic systems, acting
        without a user or customer credential.

        - `type: optional "system_actor"`

          default: system_actor

        - `service: optional string or null`

          Name of the automated process that performed the action, when known.

      - `AgentActor object`

        An agent acting under its own identity rather than a user's.

        - `type: optional "agent_actor"`

          default: agent_actor

        - `agent_id: string`

          The agent's ID, such as "cagt_01HX...".

      - `AdminAPIKeyActor object`

        - `type: optional "admin_api_key_actor"`

          default: admin_api_key_actor

        - `admin_api_key_id: string`

        - `ip_address: string`

        - `user_agent: string`

      - `ServiceAccountActor object`

        - `type: optional "service_account_actor"`

          default: service_account_actor

        - `ip_address: string`

        - `service_account_id: string`

        - `user_agent: string`

      - `ScimDirectorySyncActor object`

        - `type: optional "scim_directory_sync_actor"`

          default: scim_directory_sync_actor

        - `directory_id: string`

        - `workos_event_id: string`

        - `idp_connection_type: optional string or null`

      - `FederatedIdentityActor object`

        A federated external workload authenticated via a verified OIDC token.

        Carries the verified issuer, subject, and audience claims from the
        presented JWT.

        - `type: optional "federated_identity_actor"`

          default: federated_identity_actor

        - `issuer: string`

        - `subject: string`

        - `audience: optional array of string`

        - `ip_address: optional string or null`

        - `user_agent: optional string or null`

      - `FederatedActor object`

        An external identity asserted by a trusted provider — a cloud-provider
        gateway or a customer-registered federation issuer — acting without an
        Anthropic-provisioned account or service account.

        - `type: optional "federated_actor"`

          default: federated_actor

        - `provider: Aws or Azure or Gcp or Oidc`

          - `Aws object`

            Asserting party: the AWS account the organization is bound to.

            - `type: optional "aws"`

              default: aws

            - `account_id: string`

            - `signed_principal: string`

              The AWS-signed ARN of the IAM principal that requested the token.

          - `Azure object`

            Asserting party: the Azure subscription the organization is bound to.

            - `type: optional "azure"`

              default: azure

            - `subscription_id: string`

          - `Gcp object`

            Asserting party: the GCP project the organization is bound to.

            - `type: optional "gcp"`

              default: gcp

            - `project_number: string`

          - `Oidc object`

            Asserting party: a customer-registered OIDC federation issuer.

            - `type: optional "oidc"`

              default: oidc

            - `issuer: optional string or null`

              The federation issuer's URL. Null when the presented credential failed verification.

        - `ip_address: optional string or null`

        - `subject: optional string or null`

          The provider's verified identifier for the caller; its form depends on the provider.

        - `user_agent: optional string or null`

      - `AttestedDeviceActor object`

        An attested mobile device authenticated via Apple App Attest.

        - `type: optional "attested_device_actor"`

          default: attested_device_actor

        - `external_client_id: string`

        - `kid_hash: string`

        - `ip_address: optional string or null`

        - `user_agent: optional string or null`

    - `file_id: string`

      The tagged ID of the uploaded file.

    - `id: optional string`

      Unique identifier for the activity, e.g. "activity_abcd1234".

    - `created_at: optional string`

      When this activity occurred.

      format: date-time

    - `organization_id: optional string or null`

      ID of the organization this activity is associated with.

    - `organization_uuid: optional string or null`

      Organization UUID where the activity occurred. Null when the activity is not tied to an organization (for example, login and logout events or calls to the Compliance API).

    - `session_id: optional string or null`

      The tagged session ID (agent-api only).
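
    Upload and delete activities both carry `file_id`, so they can be matched against each other. A minimal sketch, assuming the activities have already been fetched and include `type`; `FileActivity` and `filesWithoutDeletion` are hypothetical names.

    ```typescript
    // Hypothetical type: only the fields this sketch reads.
    interface FileActivity {
      type?: string;
      file_id: string;
    }

    // Hypothetical helper: returns IDs of uploaded files that have no
    // matching delete activity in the given list, regardless of list order.
    function filesWithoutDeletion(activities: FileActivity[]): string[] {
      const deleted: Record<string, boolean> = {};
      for (const a of activities) {
        if (a.type === "platform_file_deleted") {
          deleted[a.file_id] = true;
        }
      }
      return activities
        .filter((a) => a.type === "platform_file_uploaded" && !deleted[a.file_id])
        .map((a) => a.file_id);
    }
    ```

    The result only reflects the activities passed in, so a partial set of pages can omit a deletion; keep paging until `has_more` is `false` before relying on it.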

  - `PlatformGoogleManagedProjectDataControlsUpdated object`

    The Google-managed data controls of a Google Cloud project were updated.

    - `type: optional "platform_google_managed_project_data_controls_updated"`

      default: platform_google_managed_project_data_controls_updated

    - `actor: APIActor or UserActor or UnauthenticatedUserActor or 9 more`

      - `APIActor object`

        - `type: optional "api_actor"`

          default: api_actor

        - `api_key_id: string`

        - `ip_address: string`

        - `user_agent: string`

      - `UserActor object`

        - `type: optional "user_actor"`

          default: user_actor

        - `email_address: string`

          format: email

        - `ip_address: string`

        - `user_agent: string`

        - `user_id: string`

      - `UnauthenticatedUserActor object`

        - `type: optional "unauthenticated_user_actor"`

          default: unauthenticated_user_actor

        - `ip_address: string`

        - `user_agent: string`

        - `unauthenticated_email_address: optional string or null`

          format: email

      - `AnthropicActor object`

        - `type: optional "anthropic_actor"`

          default: anthropic_actor

        - `email_address: optional string or null`

          format: email

      - `SystemActor object`

        Automated background processing performed by Anthropic systems, acting
        without a user or customer credential.

        - `type: optional "system_actor"`

          default: system_actor

        - `service: optional string or null`

          Name of the automated process that performed the action, when known.

      - `AgentActor object`

        An agent acting under its own identity rather than a user's.

        - `type: optional "agent_actor"`

          default: agent_actor

        - `agent_id: string`

          The agent's ID, such as "cagt_01HX...".

      - `AdminAPIKeyActor object`

        - `type: optional "admin_api_key_actor"`

          default: admin_api_key_actor

        - `admin_api_key_id: string`

        - `ip_address: string`

        - `user_agent: string`

      - `ServiceAccountActor object`

        - `type: optional "service_account_actor"`

          default: service_account_actor

        - `ip_address: string`

        - `service_account_id: string`

        - `user_agent: string`

      - `ScimDirectorySyncActor object`

        - `type: optional "scim_directory_sync_actor"`

          default: scim_directory_sync_actor

        - `directory_id: string`

        - `workos_event_id: string`

        - `idp_connection_type: optional string or null`

      - `FederatedIdentityActor object`

        A federated external workload authenticated via a verified OIDC token.

        Carries the verified issuer, subject, and audience claims from the
        presented JWT.

        - `type: optional "federated_identity_actor"`

          default: federated_identity_actor

        - `issuer: string`

        - `subject: string`

        - `audience: optional array of string`

        - `ip_address: optional string or null`

        - `user_agent: optional string or null`

      - `FederatedActor object`

        An external identity asserted by a trusted provider — a cloud-provider
        gateway or a customer-registered federation issuer — acting without an
        Anthropic-provisioned account or service account.

        - `type: optional "federated_actor"`

          default: federated_actor

        - `provider: Aws or Azure or Gcp or Oidc`

          - `Aws object`

            Asserting party: the AWS account the organization is bound to.

            - `type: optional "aws"`

              default: aws

            - `account_id: string`

            - `signed_principal: string`

              The AWS-signed ARN of the IAM principal that requested the token.

          - `Azure object`

            Asserting party: the Azure subscription the organization is bound to.

            - `type: optional "azure"`

              default: azure

            - `subscription_id: string`

          - `Gcp object`

            Asserting party: the GCP project the organization is bound to.

            - `type: optional "gcp"`

              default: gcp

            - `project_number: string`

          - `Oidc object`

            Asserting party: a customer-registered OIDC federation issuer.

            - `type: optional "oidc"`

              default: oidc

            - `issuer: optional string or null`

              The federation issuer's URL. Null when the presented credential failed verification.

        - `ip_address: optional string or null`

        - `subject: optional string or null`

          The provider's verified identifier for the caller; its form depends on the provider.

        - `user_agent: optional string or null`

      - `AttestedDeviceActor object`

        An attested mobile device authenticated via Apple App Attest.

        - `type: optional "attested_device_actor"`

          default: attested_device_actor

        - `external_client_id: string`

        - `kid_hash: string`

        - `ip_address: optional string or null`

        - `user_agent: optional string or null`

    - `gcp_project_number: string`

      Number of the Google Cloud project whose data controls were updated.

    - `id: optional string`

      Unique identifier for the activity, e.g. "activity_abcd1234".

    - `created_at: optional string`

      When this activity occurred.

      format: date-time

    - `organization_id: optional string or null`

      ID of the organization this activity is associated with.

    - `organization_uuid: optional string or null`

      Organization UUID where the activity occurred. Null when the activity is not tied to an organization (for example, login and logout events or calls to the Compliance API).

    - `updates: optional array of object`

      The changes applied in this update.

      - `type: "cmek_external_key_id" or "storage_bucket" or "unspecified"`

        The setting that changed.

        - `"cmek_external_key_id"`

          The customer-managed encryption key configured for the region changed. `previous_value` and `current_value` are the IDs of the old and new External Keys.

        - `"storage_bucket"`

          The Cloud Storage bucket configured for the region changed. `previous_value` and `current_value` are the numbers of the Google Cloud projects that hold the old and new buckets, and are equal when both buckets are in one project.

        - `"unspecified"`

          Not used. No activity is recorded with this value.

      - `region: string`

        Region code the setting applies to, for example `us`.

      - `current_value: optional string or null`

        Setting value immediately after this change; absent when the region has no value.

      - `previous_value: optional string or null`

        Setting value immediately before this change; absent when the region had no value.
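
    Either value in an `updates` entry can be missing, and a `storage_bucket` change can report equal values when both buckets are in one project. A minimal sketch of one way to interpret these cases, assuming `null` and an absent field mean the same thing; `DataControlUpdate`, `summarizeUpdate`, and the wording of the summaries are hypothetical.

    ```typescript
    // Hypothetical type mirroring one entry of `updates`.
    interface DataControlUpdate {
      type: "cmek_external_key_id" | "storage_bucket" | "unspecified";
      region: string;
      current_value?: string | null;
      previous_value?: string | null;
    }

    // Hypothetical helper: describes a single change in one line.
    function summarizeUpdate(u: DataControlUpdate): string {
      // Assumption: null and an absent field are treated alike.
      const before = u.previous_value ?? null;
      const after = u.current_value ?? null;
      const label = `${u.type} (${u.region})`;

      if (before === null && after === null) return `${label}: no value`;
      if (before === null) return `${label}: set to ${after}`;
      if (after === null) return `${label}: cleared (was ${before})`;
      // For buckets the values are project numbers, so equal values still
      // mean the bucket changed, just within the same project.
      if (u.type === "storage_bucket" && before === after) {
        return `${label}: bucket changed within project ${after}`;
      }
      return `${label}: changed from ${before} to ${after}`;
    }
    ```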

  - `PlatformMemoryCreated object`

    An agent memory document was created.

    - `type: optional "platform_memory_created"`

      default: platform_memory_created

    - `actor: APIActor or UserActor or UnauthenticatedUserActor or 9 more`

      - `APIActor object`

        - `type: optional "api_actor"`

          default: api_actor

        - `api_key_id: string`

        - `ip_address: string`

        - `user_agent: string`

      - `UserActor object`

        - `type: optional "user_actor"`

          default: user_actor

        - `email_address: string`

          format: email

        - `ip_address: string`

        - `user_agent: string`

        - `user_id: string`

      - `UnauthenticatedUserActor object`

        - `type: optional "unauthenticated_user_actor"`

          default: unauthenticated_user_actor

        - `ip_address: string`

        - `user_agent: string`

        - `unauthenticated_email_address: optional string or null`

          format: email

      - `AnthropicActor object`

        - `type: optional "anthropic_actor"`

          default: anthropic_actor

        - `email_address: optional string or null`

          format: email

      - `SystemActor object`

        Automated background processing performed by Anthropic systems, acting
        without a user or customer credential.

        - `type: optional "system_actor"`

          default: system_actor

        - `service: optional string or null`

          Name of the automated process that performed the action, when known.

      - `AgentActor object`

        An agent acting under its own identity rather than a user's.

        - `type: optional "agent_actor"`

          default: agent_actor

        - `agent_id: string`

          The agent's ID, such as "cagt_01HX...".

      - `AdminAPIKeyActor object`

        - `type: optional "admin_api_key_actor"`

          default: admin_api_key_actor

        - `admin_api_key_id: string`

        - `ip_address: string`

        - `user_agent: string`

      - `ServiceAccountActor object`

        - `type: optional "service_account_actor"`

          default: service_account_actor

        - `ip_address: string`

        - `service_account_id: string`

        - `user_agent: string`

      - `ScimDirectorySyncActor object`

        - `type: optional "scim_directory_sync_actor"`

          default: scim_directory_sync_actor

        - `directory_id: string`

        - `workos_event_id: string`

        - `idp_connection_type: optional string or null`

      - `FederatedIdentityActor object`

        A federated external workload authenticated via a verified OIDC token.

        Carries the verified issuer, subject, and audience claims from the
        presented JWT.

        - `type: optional "federated_identity_actor"`

          default: federated_identity_actor

        - `issuer: string`

        - `subject: string`

        - `audience: optional array of string`

        - `ip_address: optional string or null`

        - `user_agent: optional string or null`

      - `FederatedActor object`

        An external identity asserted by a trusted provider — a cloud-provider
        gateway or a customer-registered federation issuer — acting without an
        Anthropic-provisioned account or service account.

        - `type: optional "federated_actor"`

          default: federated_actor

        - `provider: Aws or Azure or Gcp or Oidc`

          - `Aws object`

            Asserting party: the AWS account the organization is bound to.

            - `type: optional "aws"`

              default: aws

            - `account_id: string`

            - `signed_principal: string`

              The AWS-signed ARN of the IAM principal that requested the token.

          - `Azure object`

            Asserting party: the Azure subscription the organization is bound to.

            - `type: optional "azure"`

              default: azure

            - `subscription_id: string`

          - `Gcp object`

            Asserting party: the GCP project the organization is bound to.

            - `type: optional "gcp"`

              default: gcp

            - `project_number: string`

          - `Oidc object`

            Asserting party: a customer-registered OIDC federation issuer.

            - `type: optional "oidc"`

              default: oidc

            - `issuer: optional string or null`

              The federation issuer's URL. Null when the presented credential failed verification.

        - `ip_address: optional string or null`

        - `subject: optional string or null`

          The provider's verified identifier for the caller; its form depends on the provider.

        - `user_agent: optional string or null`

      - `AttestedDeviceActor object`

        An attested mobile device authenticated via Apple App Attest.

        - `type: optional "attested_device_actor"`

          default: attested_device_actor

        - `external_client_id: string`

        - `kid_hash: string`

        - `ip_address: optional string or null`

        - `user_agent: optional string or null`

    - `memory_id: string`

      Tagged memory ID, e.g. "mem_01HX...".

    - `memory_store_id: string`

      Tagged ID of the memory store the memory belongs to, e.g. "memstore_01HX...".

    - `id: optional string`

      Unique identifier for the activity, e.g. "activity_abcd1234".

    - `created_at: optional string`

      When this activity occurred.

      format: date-time

    - `memory_version_id: optional string or null`

      Tagged ID of the memory version produced by this change, e.g. "memver_01HX...". Links this event to the version history.

    - `organization_id: optional string or null`

      ID of the organization this activity is associated with.

    - `organization_uuid: optional string or null`

      Organization UUID where the activity occurred. Null when the activity is not tied to an organization (for example, login and logout events or calls to the Compliance API).

    - `workspace_id: optional string or null`

      Tagged ID of the workspace the request was scoped to, e.g. "wrkspc_01HX...". For organization-scoped credentials, this is the organization's default workspace. When the store is account-scoped, it may differ from the workspace the store was created in.
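
    Since `workspace_id` records the workspace of the request rather than of the store, one account-scoped store can appear under several workspaces. A minimal sketch that collects the distinct workspaces seen writing to each store, assuming the activities are already fetched; `MemoryCreated` and `workspacesByStore` are hypothetical names.

    ```typescript
    // Hypothetical type: only the fields this sketch reads.
    interface MemoryCreated {
      memory_store_id: string;
      workspace_id?: string | null;
    }

    // Hypothetical helper: maps each store ID to the distinct workspace IDs
    // that created memories in it, skipping activities with no workspace.
    function workspacesByStore(activities: MemoryCreated[]): Record<string, string[]> {
      const result: Record<string, string[]> = {};
      for (const a of activities) {
        if (!a.workspace_id) continue;
        const seen = result[a.memory_store_id] ?? [];
        if (seen.indexOf(a.workspace_id) === -1) {
          seen.push(a.workspace_id);
        }
        result[a.memory_store_id] = seen;
      }
      return result;
    }
    ```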

  - `PlatformMemoryDeleted object`

    An agent memory document was deleted.

    - `type: optional "platform_memory_deleted"`

      default: platform_memory_deleted

    - `actor: APIActor or UserActor or UnauthenticatedUserActor or 9 more`

      - `APIActor object`

        - `type: optional "api_actor"`

          default: api_actor

        - `api_key_id: string`

        - `ip_address: string`

        - `user_agent: string`

      - `UserActor object`

        - `type: optional "user_actor"`

          default: user_actor

        - `email_address: string`

          format: email

        - `ip_address: string`

        - `user_agent: string`

        - `user_id: string`

      - `UnauthenticatedUserActor object`

        - `type: optional "unauthenticated_user_actor"`

          default: unauthenticated_user_actor

        - `ip_address: string`

        - `user_agent: string`

        - `unauthenticated_email_address: optional string or null`

          format: email

      - `AnthropicActor object`

        - `type: optional "anthropic_actor"`

          default: anthropic_actor

        - `email_address: optional string or null`

          format: email

      - `SystemActor object`

        Automated background processing performed by Anthropic systems, acting
        without a user or customer credential.

        - `type: optional "system_actor"`

          default: system_actor

        - `service: optional string or null`

          Name of the automated process that performed the action, when known.

      - `AgentActor object`

        An agent acting under its own identity rather than a user's.

        - `type: optional "agent_actor"`

          default: agent_actor

        - `agent_id: string`

          The agent's ID, such as "cagt_01HX...".

      - `AdminAPIKeyActor object`

        - `type: optional "admin_api_key_actor"`

          default: admin_api_key_actor

        - `admin_api_key_id: string`

        - `ip_address: string`

        - `user_agent: string`

      - `ServiceAccountActor object`

        - `type: optional "service_account_actor"`

          default: service_account_actor

        - `ip_address: string`

        - `service_account_id: string`

        - `user_agent: string`

      - `ScimDirectorySyncActor object`

        - `type: optional "scim_directory_sync_actor"`

          default: scim_directory_sync_actor

        - `directory_id: string`

        - `workos_event_id: string`

        - `idp_connection_type: optional string or null`

      - `FederatedIdentityActor object`

        A federated external workload authenticated via a verified OIDC token.

        Carries the verified issuer, subject, and audience claims from the
        presented JWT.

        - `type: optional "federated_identity_actor"`

          default: federated_identity_actor

        - `issuer: string`

        - `subject: string`

        - `audience: optional array of string`

        - `ip_address: optional string or null`

        - `user_agent: optional string or null`

      - `FederatedActor object`

        An external identity asserted by a trusted provider — a cloud-provider
        gateway or a customer-registered federation issuer — acting without an
        Anthropic-provisioned account or service account.

        - `type: optional "federated_actor"`

          default: federated_actor

        - `provider: Aws or Azure or Gcp or Oidc`

          - `Aws object`

            Asserting party: the AWS account the organization is bound to.

            - `type: optional "aws"`

              default: aws

            - `account_id: string`

            - `signed_principal: string`

              The AWS-signed ARN of the IAM principal that requested the token.

          - `Azure object`

            Asserting party: the Azure subscription the organization is bound to.

            - `type: optional "azure"`

              default: azure

            - `subscription_id: string`

          - `Gcp object`

            Asserting party: the GCP project the organization is bound to.

            - `type: optional "gcp"`

              default: gcp

            - `project_number: string`

          - `Oidc object`

            Asserting party: a customer-registered OIDC federation issuer.

            - `type: optional "oidc"`

              default: oidc

            - `issuer: optional string or null`

              The federation issuer's URL. Null when the presented credential failed verification.

        - `ip_address: optional string or null`

        - `subject: optional string or null`

          The provider's verified identifier for the caller; its form depends on the provider.

        - `user_agent: optional string or null`

      - `AttestedDeviceActor object`

        An attested mobile device authenticated via Apple App Attest.

        - `type: optional "attested_device_actor"`

          default: attested_device_actor

        - `external_client_id: string`

        - `kid_hash: string`

        - `ip_address: optional string or null`

        - `user_agent: optional string or null`

    - `memory_id: string`

      Tagged memory ID, e.g. "mem_01HX...".

    - `memory_store_id: string`

      Tagged ID of the memory store the memory belongs to, e.g. "memstore_01HX...".

    - `id: optional string`

      Unique identifier for the activity, e.g. "activity_abcd1234".

    - `created_at: optional string`

      When this activity occurred.

      format: date-time

    - `memory_version_id: optional string or null`

      Tagged ID of the memory version produced by this change (the deletion tombstone), e.g. "memver_01HX...". Links this event to the version history.

    - `organization_id: optional string or null`

      ID of the organization this activity is associated with.

    - `organization_uuid: optional string or null`

      Organization UUID where the activity occurred. Null when the activity is not tied to an organization (for example, login and logout events or calls to the Compliance API).

    - `workspace_id: optional string or null`

      Tagged ID of the workspace the request was scoped to, e.g. "wrkspc_01HX...". For organization-scoped credentials, this is the organization's default workspace. When the store is account-scoped, it may differ from the workspace the store was created in.
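
    `memory_id` ties activities to one memory and `memory_version_id` ties each activity to the version it produced, so the two can be combined into a chronological trail. A minimal sketch, assuming the activities are already fetched, include `type`, and carry a `created_at` that `Date.parse` accepts; `MemoryActivity`, `TrailEntry`, and `versionTrail` are hypothetical names.

    ```typescript
    // Hypothetical type: only the fields this sketch reads.
    interface MemoryActivity {
      type?: string;
      memory_id: string;
      memory_version_id?: string | null;
      created_at?: string;
    }

    // Hypothetical type: one step in a memory's version trail.
    interface TrailEntry {
      versionId: string | null;
      tombstone: boolean;
    }

    // Hypothetical helper: lists one memory's versions, oldest first.
    function versionTrail(activities: MemoryActivity[], memoryId: string): TrailEntry[] {
      return activities
        // Activities without a timestamp cannot be ordered, so they are skipped.
        .filter((a) => a.memory_id === memoryId && a.created_at !== undefined)
        .sort((a, b) => Date.parse(a.created_at as string) - Date.parse(b.created_at as string))
        .map((a) => ({
          versionId: a.memory_version_id ?? null,
          // The version produced by a deletion is the deletion tombstone.
          tombstone: a.type === "platform_memory_deleted",
        }));
    }
    ```

    Sorting on `created_at` avoids depending on the order in which pages were returned.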

  - `PlatformMemoryStoreArchived object`

    An agent memory store was archived. Archived stores reject new memory writes and cannot be attached to new sessions; deletion and redaction remain permitted for privacy scrubbing.

    - `type: optional "platform_memory_store_archived"`

      default: platform_memory_store_archived

    - `actor: APIActor or UserActor or UnauthenticatedUserActor or 9 more`

      - `APIActor object`

        - `type: optional "api_actor"`

          default: api_actor

        - `api_key_id: string`

        - `ip_address: string`

        - `user_agent: string`

      - `UserActor object`

        - `type: optional "user_actor"`

          default: user_actor

        - `email_address: string`

          format: email

        - `ip_address: string`

        - `user_agent: string`

        - `user_id: string`

      - `UnauthenticatedUserActor object`

        - `type: optional "unauthenticated_user_actor"`

          default: unauthenticated_user_actor

        - `ip_address: string`

        - `user_agent: string`

        - `unauthenticated_email_address: optional string or null`

          format: email

      - `AnthropicActor object`

        - `type: optional "anthropic_actor"`

          default: anthropic_actor

        - `email_address: optional string or null`

          format: email

      - `SystemActor object`

        Automated background processing performed by Anthropic systems, acting
        without a user or customer credential.

        - `type: optional "system_actor"`

          default: system_actor

        - `service: optional string or null`

          Name of the automated process that performed the action, when known.

      - `AgentActor object`

        An agent acting under its own identity rather than a user's.

        - `type: optional "agent_actor"`

          default: agent_actor

        - `agent_id: string`

          The agent's ID, such as "cagt_01HX...".

      - `AdminAPIKeyActor object`

        - `type: optional "admin_api_key_actor"`

          default: admin_api_key_actor

        - `admin_api_key_id: string`

        - `ip_address: string`

        - `user_agent: string`

      - `ServiceAccountActor object`

        - `type: optional "service_account_actor"`

          default: service_account_actor

        - `ip_address: string`

        - `service_account_id: string`

        - `user_agent: string`

      - `ScimDirectorySyncActor object`

        - `type: optional "scim_directory_sync_actor"`

          default: scim_directory_sync_actor

        - `directory_id: string`

        - `workos_event_id: string`

        - `idp_connection_type: optional string or null`

      - `FederatedIdentityActor object`

        A federated external workload authenticated via a verified OIDC token.

        Carries the verified issuer, subject, and audience claims from the
        presented JWT.

        - `type: optional "federated_identity_actor"`

          default: federated_identity_actor

        - `issuer: string`

        - `subject: string`

        - `audience: optional array of string`

        - `ip_address: optional string or null`

        - `user_agent: optional string or null`

      - `FederatedActor object`

        An external identity asserted by a trusted provider — a cloud-provider
        gateway or a customer-registered federation issuer — acting without an
        Anthropic-provisioned account or service account.

        - `type: optional "federated_actor"`

          default: federated_actor

        - `provider: Aws or Azure or Gcp or Oidc`

          - `Aws object`

            Asserting party: the AWS account the organization is bound to.

            - `type: optional "aws"`

              default: aws

            - `account_id: string`

            - `signed_principal: string`

              The AWS-signed ARN of the IAM principal that requested the token.

          - `Azure object`

            Asserting party: the Azure subscription the organization is bound to.

            - `type: optional "azure"`

              default: azure

            - `subscription_id: string`

          - `Gcp object`

            Asserting party: the GCP project the organization is bound to.

            - `type: optional "gcp"`

              default: gcp

            - `project_number: string`

          - `Oidc object`

            Asserting party: a customer-registered OIDC federation issuer.

            - `type: optional "oidc"`

              default: oidc

            - `issuer: optional string or null`

              The federation issuer's URL. Null when the presented credential failed verification.

        - `ip_address: optional string or null`

        - `subject: optional string or null`

          The provider's verified identifier for the caller; its form depends on the provider.

        - `user_agent: optional string or null`

      - `AttestedDeviceActor object`

        An attested mobile device authenticated via Apple App Attest.

        - `type: optional "attested_device_actor"`

          default: attested_device_actor

        - `external_client_id: string`

        - `kid_hash: string`

        - `ip_address: optional string or null`

        - `user_agent: optional string or null`

    - `memory_store_id: string`

      Tagged memory store ID, e.g. "memstore_01HX...".

    - `id: optional string`

      Unique identifier for the activity, e.g. "activity_abcd1234".

    - `created_at: optional string`

      When this activity occurred.

      format: date-time

    - `organization_id: optional string or null`

      ID of the organization this activity is associated with.

    - `organization_uuid: optional string or null`

      Organization UUID where the activity occurred. Null when the activity is not tied to an organization (for example, login and logout events or calls to the Compliance API).

    - `workspace_id: optional string or null`

      Tagged ID of the workspace the request was scoped to, e.g. "wrkspc_01HX...". For organization-scoped credentials, this is the organization's default workspace. When the store is account-scoped, this may differ from the workspace the store was created in.
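
    The `actor` field is a union distinguished by its `type`, so a client can branch on that value to report who archived a store. A minimal sketch, assuming `type` is present on the actor and covering only four of the variants. The helper names and sample IDs are hypothetical.

    ```typescript
    // Assumption: a trimmed subset of the actor union, with `type` always present.
    type Actor =
      | { type: "api_actor"; api_key_id: string }
      | { type: "user_actor"; user_id: string; email_address: string }
      | { type: "system_actor"; service?: string | null }
      | { type: "agent_actor"; agent_id: string };

    interface StoreArchived {
      type: "platform_memory_store_archived";
      actor: Actor;
      memory_store_id: string;
    }

    // Hypothetical helper: narrows on `type` to read the variant's own fields.
    function actorLabel(actor: Actor): string {
      switch (actor.type) {
        case "api_actor":
          return `API key ${actor.api_key_id}`;
        case "user_actor":
          return `user ${actor.email_address}`;
        case "system_actor":
          // `service` is only set when the automated process is known.
          return `system process ${actor.service ?? "(unknown)"}`;
        case "agent_actor":
          return `agent ${actor.agent_id}`;
        default:
          // Variants not modeled in this sketch still get a label at runtime.
          return "other actor";
      }
    }

    // Hypothetical helper: builds a one-line audit summary.
    function describeArchive(activity: StoreArchived): string {
      return `${activity.memory_store_id} archived by ${actorLabel(activity.actor)}`;
    }

    // Hypothetical sample activity.
    const sample: StoreArchived = {
      type: "platform_memory_store_archived",
      actor: { type: "system_actor", service: null },
      memory_store_id: "memstore_example",
    };
    console.log(describeArchive(sample));
    ```

    The `default` branch keeps the summary usable when an activity carries one of the other actor variants.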

  - `PlatformMemoryStoreCreated object`

    An agent memory store was created.

    - `type: optional "platform_memory_store_created"`

      default: platform_memory_store_created

    - `actor: APIActor or UserActor or UnauthenticatedUserActor or 9 more`

      - `APIActor object`

        - `type: optional "api_actor"`

          default: api_actor

        - `api_key_id: string`

        - `ip_address: string`

        - `user_agent: string`

      - `UserActor object`

        - `type: optional "user_actor"`

          default: user_actor

        - `email_address: string`

          format: email

        - `ip_address: string`

        - `user_agent: string`

        - `user_id: string`

      - `UnauthenticatedUserActor object`

        - `type: optional "unauthenticated_user_actor"`

          default: unauthenticated_user_actor

        - `ip_address: string`

        - `user_agent: string`

        - `unauthenticated_email_address: optional string or null`

          format: email

      - `AnthropicActor object`

        - `type: optional "anthropic_actor"`

          default: anthropic_actor

        - `email_address: optional string or null`

          format: email

      - `SystemActor object`

        Automated background processing performed by Anthropic systems, acting
        without a user or customer credential.

        - `type: optional "system_actor"`

          default: system_actor

        - `service: optional string or null`

          Name of the automated process that performed the action, when known.

      - `AgentActor object`

        An agent acting under its own identity rather than a user's.

        - `type: optional "agent_actor"`

          default: agent_actor

        - `agent_id: string`

          The agent's ID, such as "cagt_01HX...".

      - `AdminAPIKeyActor object`

        - `type: optional "admin_api_key_actor"`

          default: admin_api_key_actor

        - `admin_api_key_id: string`

        - `ip_address: string`

        - `user_agent: string`

      - `ServiceAccountActor object`

        - `type: optional "service_account_actor"`

          default: service_account_actor

        - `ip_address: string`

        - `service_account_id: string`

        - `user_agent: string`

      - `ScimDirectorySyncActor object`

        - `type: optional "scim_directory_sync_actor"`

          default: scim_directory_sync_actor

        - `directory_id: string`

        - `workos_event_id: string`

        - `idp_connection_type: optional string or null`

      - `FederatedIdentityActor object`

        A federated external workload authenticated via a verified OIDC token.

        Carries the verified issuer, subject, and audience claims from the
        presented JWT.

        - `type: optional "federated_identity_actor"`

          default: federated_identity_actor

        - `issuer: string`

        - `subject: string`

        - `audience: optional array of string`

        - `ip_address: optional string or null`

        - `user_agent: optional string or null`

      - `FederatedActor object`

        An external identity asserted by a trusted provider — a cloud-provider
        gateway or a customer-registered federation issuer — acting without an
        Anthropic-provisioned account or service account.

        - `type: optional "federated_actor"`

          default: federated_actor

        - `provider: Aws or Azure or Gcp or Oidc`

          - `Aws object`

            Asserting party: the AWS account the organization is bound to.

            - `type: optional "aws"`

              default: aws

            - `account_id: string`

            - `signed_principal: string`

              The AWS-signed ARN of the IAM principal that requested the token.

          - `Azure object`

            Asserting party: the Azure subscription the organization is bound to.

            - `type: optional "azure"`

              default: azure

            - `subscription_id: string`

          - `Gcp object`

            Asserting party: the GCP project the organization is bound to.

            - `type: optional "gcp"`

              default: gcp

            - `project_number: string`

          - `Oidc object`

            Asserting party: a customer-registered OIDC federation issuer.

            - `type: optional "oidc"`

              default: oidc

            - `issuer: optional string or null`

              The federation issuer's URL. Null when the presented credential failed verification.

        - `ip_address: optional string or null`

        - `subject: optional string or null`

          The provider's verified identifier for the caller; its form depends on the provider.

        - `user_agent: optional string or null`

      - `AttestedDeviceActor object`

        An attested mobile device authenticated via Apple App Attest.

        - `type: optional "attested_device_actor"`

          default: attested_device_actor

        - `external_client_id: string`

        - `kid_hash: string`

        - `ip_address: optional string or null`

        - `user_agent: optional string or null`

    - `memory_store_id: string`

      Tagged memory store ID, e.g. "memstore_01HX...".

    - `id: optional string`

      Unique identifier for the activity, e.g. "activity_abcd1234".

    - `created_at: optional string`

      When this activity occurred.

      format: date-time

    - `organization_id: optional string or null`

      ID of the organization this activity is associated with.

    - `organization_uuid: optional string or null`

      Organization UUID where the activity occurred. Null when the activity is not tied to an organization (for example, login and logout events or calls to the Compliance API).

    - `workspace_id: optional string or null`

      Tagged ID of the workspace the request was scoped to, e.g. "wrkspc_01HX...". For organization-scoped credentials, this is the organization's default workspace. When the store is account-scoped, this may differ from the workspace the store was created in.
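
    Because `workspace_id` describes the request rather than the store, activity on an account-scoped store can come from a workspace other than the one it was created in. A minimal sketch that finds activity scoped to a workspace other than the one recorded on the store's `platform_memory_store_created` activity. The helper name and sample IDs are hypothetical.

    ```typescript
    // Assumption: only the fields this sketch reads are modeled.
    interface StoreActivity {
      type?: string;
      memory_store_id: string;
      workspace_id?: string | null;
    }

    // Hypothetical helper: returns activities scoped to a workspace other than
    // the one recorded on the store's creation activity.
    function crossWorkspaceActivities(activities: StoreActivity[]): StoreActivity[] {
      // Workspace that each store's creation request was scoped to.
      const createdIn: Record<string, string> = {};
      for (const a of activities) {
        if (a.type === "platform_memory_store_created" && a.workspace_id) {
          createdIn[a.memory_store_id] = a.workspace_id;
        }
      }
      return activities.filter((a) => {
        const home: string | undefined = createdIn[a.memory_store_id];
        // Skip stores with no known creation and activities with no workspace.
        return home !== undefined && !!a.workspace_id && a.workspace_id !== home;
      });
    }

    // Hypothetical sample feed.
    const feed: StoreActivity[] = [
      { type: "platform_memory_store_created", memory_store_id: "memstore_a", workspace_id: "wrkspc_1" },
      { type: "platform_memory_store_updated", memory_store_id: "memstore_a", workspace_id: "wrkspc_2" },
      { type: "platform_memory_store_archived", memory_store_id: "memstore_a", workspace_id: null },
    ];
    console.log(crossWorkspaceActivities(feed));
    ```

    Collecting creation activities in a first pass avoids depending on the order in which the feed returns them.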

  - `PlatformMemoryStoreDeleted object`

    An agent memory store was deleted. Memory content removal may complete asynchronously for very large stores.

    - `type: optional "platform_memory_store_deleted"`

      default: platform_memory_store_deleted

    - `actor: APIActor or UserActor or UnauthenticatedUserActor or 9 more`

      - `APIActor object`

        - `type: optional "api_actor"`

          default: api_actor

        - `api_key_id: string`

        - `ip_address: string`

        - `user_agent: string`

      - `UserActor object`

        - `type: optional "user_actor"`

          default: user_actor

        - `email_address: string`

          format: email

        - `ip_address: string`

        - `user_agent: string`

        - `user_id: string`

      - `UnauthenticatedUserActor object`

        - `type: optional "unauthenticated_user_actor"`

          default: unauthenticated_user_actor

        - `ip_address: string`

        - `user_agent: string`

        - `unauthenticated_email_address: optional string or null`

          format: email

      - `AnthropicActor object`

        - `type: optional "anthropic_actor"`

          default: anthropic_actor

        - `email_address: optional string or null`

          format: email

      - `SystemActor object`

        Automated background processing performed by Anthropic systems, acting
        without a user or customer credential.

        - `type: optional "system_actor"`

          default: system_actor

        - `service: optional string or null`

          Name of the automated process that performed the action, when known.

      - `AgentActor object`

        An agent acting under its own identity rather than a user's.

        - `type: optional "agent_actor"`

          default: agent_actor

        - `agent_id: string`

          The agent's ID, such as "cagt_01HX...".

      - `AdminAPIKeyActor object`

        - `type: optional "admin_api_key_actor"`

          default: admin_api_key_actor

        - `admin_api_key_id: string`

        - `ip_address: string`

        - `user_agent: string`

      - `ServiceAccountActor object`

        - `type: optional "service_account_actor"`

          default: service_account_actor

        - `ip_address: string`

        - `service_account_id: string`

        - `user_agent: string`

      - `ScimDirectorySyncActor object`

        - `type: optional "scim_directory_sync_actor"`

          default: scim_directory_sync_actor

        - `directory_id: string`

        - `workos_event_id: string`

        - `idp_connection_type: optional string or null`

      - `FederatedIdentityActor object`

        A federated external workload authenticated via a verified OIDC token.

        Carries the verified issuer, subject, and audience claims from the
        presented JWT.

        - `type: optional "federated_identity_actor"`

          default: federated_identity_actor

        - `issuer: string`

        - `subject: string`

        - `audience: optional array of string`

        - `ip_address: optional string or null`

        - `user_agent: optional string or null`

      - `FederatedActor object`

        An external identity asserted by a trusted provider — a cloud-provider
        gateway or a customer-registered federation issuer — acting without an
        Anthropic-provisioned account or service account.

        - `type: optional "federated_actor"`

          default: federated_actor

        - `provider: Aws or Azure or Gcp or Oidc`

          - `Aws object`

            Asserting party: the AWS account the organization is bound to.

            - `type: optional "aws"`

              default: aws

            - `account_id: string`

            - `signed_principal: string`

              The AWS-signed ARN of the IAM principal that requested the token.

          - `Azure object`

            Asserting party: the Azure subscription the organization is bound to.

            - `type: optional "azure"`

              default: azure

            - `subscription_id: string`

          - `Gcp object`

            Asserting party: the GCP project the organization is bound to.

            - `type: optional "gcp"`

              default: gcp

            - `project_number: string`

          - `Oidc object`

            Asserting party: a customer-registered OIDC federation issuer.

            - `type: optional "oidc"`

              default: oidc

            - `issuer: optional string or null`

              The federation issuer's URL. Null when the presented credential failed verification.

        - `ip_address: optional string or null`

        - `subject: optional string or null`

          The provider's verified identifier for the caller; its form depends on the provider.

        - `user_agent: optional string or null`

      - `AttestedDeviceActor object`

        An attested mobile device authenticated via Apple App Attest.

        - `type: optional "attested_device_actor"`

          default: attested_device_actor

        - `external_client_id: string`

        - `kid_hash: string`

        - `ip_address: optional string or null`

        - `user_agent: optional string or null`

    - `memory_store_id: string`

      Tagged memory store ID, e.g. "memstore_01HX...".

    - `id: optional string`

      Unique identifier for the activity, e.g. "activity_abcd1234".

    - `created_at: optional string`

      When this activity occurred.

      format: date-time

    - `organization_id: optional string or null`

      ID of the organization this activity is associated with.

    - `organization_uuid: optional string or null`

      Organization UUID where the activity occurred. Null when the activity is not tied to an organization (for example, login and logout events or calls to the Compliance API).

    - `workspace_id: optional string or null`

      Tagged ID of the workspace the request was scoped to, e.g. "wrkspc_01HX...". For organization-scoped credentials, this is the organization's default workspace. When the store is account-scoped, this may differ from the workspace the store was created in.
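
    The created, archived, and deleted activities can be replayed in time order to estimate each store's latest state. A minimal sketch, assuming the most recent lifecycle activity determines the state. The state names, helper name, and sample values are hypothetical and are not API fields.

    ```typescript
    // Hypothetical state names used only by this sketch.
    type StoreState = "active" | "archived" | "deleted";

    // Assumption: only the fields this sketch reads are modeled.
    interface LifecycleActivity {
      type: string;
      memory_store_id: string;
      created_at?: string;
    }

    const STATE_BY_TYPE: Record<string, StoreState | undefined> = {
      platform_memory_store_created: "active",
      platform_memory_store_archived: "archived",
      platform_memory_store_deleted: "deleted",
    };

    // Hypothetical helper: applies lifecycle activities from oldest to newest.
    function latestStates(activities: LifecycleActivity[]): Record<string, StoreState> {
      const ordered = activities
        // `created_at` is optional, so undated activities cannot be ordered.
        .filter((a) => a.created_at !== undefined)
        .sort((x, y) => Date.parse(x.created_at as string) - Date.parse(y.created_at as string));
      const states: Record<string, StoreState> = {};
      for (const a of ordered) {
        const next = STATE_BY_TYPE[a.type];
        // Activity types outside the lifecycle map leave the state unchanged.
        if (next) states[a.memory_store_id] = next;
      }
      return states;
    }

    // Hypothetical sample feed, deliberately out of order.
    const lifecycle: LifecycleActivity[] = [
      { type: "platform_memory_store_deleted", memory_store_id: "memstore_a", created_at: "2025-01-03T00:00:00Z" },
      { type: "platform_memory_store_created", memory_store_id: "memstore_a", created_at: "2025-01-01T00:00:00Z" },
      { type: "platform_memory_store_created", memory_store_id: "memstore_b", created_at: "2025-01-02T00:00:00Z" },
    ];
    console.log(latestStates(lifecycle));
    ```

    A `deleted` state here means the deletion was recorded. For very large stores, content removal may still be in progress.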

  - `PlatformMemoryStoreUpdated object`

    An agent memory store's name, description, or metadata was updated.

    - `type: optional "platform_memory_store_updated"`

      default: platform_memory_store_updated

    - `actor: APIActor or UserActor or UnauthenticatedUserActor or 9 more`

      - `APIActor object`

        - `type: optional "api_actor"`

          default: api_actor

        - `api_key_id: string`

        - `ip_address: string`

        - `user_agent: string`

      - `UserActor object`

        - `type: optional "user_actor"`

          default: user_actor

        - `email_address: string`

          format: email

        - `ip_address: string`

        - `user_agent: string`

        - `user_id: string`

      - `UnauthenticatedUserActor object`

        - `type: optional "unauthenticated_user_actor"`

          default: unauthenticated_user_actor

        - `ip_address: string`

        - `user_agent: string`

        - `unauthenticated_email_address: optional string or null`

          format: email

      - `AnthropicActor object`

        - `type: optional "anthropic_actor"`

          default: anthropic_actor

        - `email_address: optional string or null`

          format: email

      - `SystemActor object`

        Automated background processing performed by Anthropic systems, acting
        without a user or customer credential.

        - `type: optional "system_actor"`

          default: system_actor

        - `service: optional string or null`

          Name of the automated process that performed the action, when known.

      - `AgentActor object`

        An agent acting under its own identity rather than a user's.

        - `type: optional "agent_actor"`

          default: agent_actor

        - `agent_id: string`

          The agent's ID, such as "cagt_01HX...".

      - `AdminAPIKeyActor object`

        - `type: optional "admin_api_key_actor"`

          default: admin_api_key_actor

        - `admin_api_key_id: string`

        - `ip_address: string`

        - `user_agent: string`

      - `ServiceAccountActor object`

        - `type: optional "service_account_actor"`

          default: service_account_actor

        - `ip_address: string`

        - `service_account_id: string`

        - `user_agent: string`

      - `ScimDirectorySyncActor object`

        - `type: optional "scim_directory_sync_actor"`

          default: scim_directory_sync_actor

        - `directory_id: string`

        - `workos_event_id: string`

        - `idp_connection_type: optional string or null`

      - `FederatedIdentityActor object`

        A federated external workload authenticated via a verified OIDC token.

        Carries the verified issuer, subject, and audience claims from the
        presented JWT.

        - `type: optional "federated_identity_actor"`

          default: federated_identity_actor

        - `issuer: string`

        - `subject: string`

        - `audience: optional array of string`

        - `ip_address: optional string or null`

        - `user_agent: optional string or null`

      - `FederatedActor object`

        An external identity asserted by a trusted provider — a cloud-provider
        gateway or a customer-registered federation issuer — acting without an
        Anthropic-provisioned account or service account.

        - `type: optional "federated_actor"`

          default: federated_actor

        - `provider: Aws or Azure or Gcp or Oidc`

          - `Aws object`

            Asserting party: the AWS account the organization is bound to.

            - `type: optional "aws"`

              default: aws

            - `account_id: string`

            - `signed_principal: string`

              The AWS-signed ARN of the IAM principal that requested the token.

          - `Azure object`

            Asserting party: the Azure subscription the organization is bound to.

            - `type: optional "azure"`

              default: azure

            - `subscription_id: string`

          - `Gcp object`

            Asserting party: the GCP project the organization is bound to.

            - `type: optional "gcp"`

              default: gcp

            - `project_number: string`

          - `Oidc object`

            Asserting party: a customer-registered OIDC federation issuer.

            - `type: optional "oidc"`

              default: oidc

            - `issuer: optional string or null`

              The federation issuer's URL. Null when the presented credential failed verification.

        - `ip_address: optional string or null`

        - `subject: optional string or null`

          The provider's verified identifier for the caller; its form depends on the provider.

        - `user_agent: optional string or null`

      - `AttestedDeviceActor object`

        An attested mobile device authenticated via Apple App Attest.

        - `type: optional "attested_device_actor"`

          default: attested_device_actor

        - `external_client_id: string`

        - `kid_hash: string`

        - `ip_address: optional string or null`

        - `user_agent: optional string or null`

    - `memory_store_id: string`

      Tagged memory store ID, e.g. "memstore_01HX...".

    - `id: optional string`

      Unique identifier for the activity, e.g. "activity_abcd1234".

    - `created_at: optional string`

      When this activity occurred.

      format: date-time

    - `organization_id: optional string or null`

      ID of the organization this activity is associated with.

    - `organization_uuid: optional string or null`

      Organization UUID where the activity occurred. Null when the activity is not tied to an organization (for example, login and logout events or calls to the Compliance API).

    - `workspace_id: optional string or null`

      Tagged ID of the workspace the request was scoped to, e.g. "wrkspc_01HX...". For organization-scoped credentials, this is the organization's default workspace. When the store is account-scoped, this may differ from the workspace the store was created in.
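
    To retrieve only activities of this type, pass its `type` value in the `activity_types[]` query parameter. A minimal sketch that builds the request path, assuming each value is sent as a repeated `activity_types[]` key. The helper name is hypothetical, and the host and authentication are left out.

    ```typescript
    // Hypothetical helper: builds the path and query string for a type filter.
    function activitiesPath(activityTypes: string[]): string {
      const params = new URLSearchParams();
      for (const activityType of activityTypes) {
        // Assumption: array values are encoded as a repeated key.
        params.append("activity_types[]", activityType);
      }
      return `/v1/compliance/activities?${params.toString()}`;
    }

    // URLSearchParams percent-encodes the brackets in the key.
    console.log(activitiesPath(["platform_memory_store_updated"]));
    // prints /v1/compliance/activities?activity_types%5B%5D=platform_memory_store_updated
    ```

    A request that sets `activity_types[]` cannot also set `exclude_activity_types[]`.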

  - `PlatformMemoryUpdated object`

    An agent memory document's content or path was updated.

    - `type: optional "platform_memory_updated"`

      default: platform_memory_updated

    - `actor: APIActor or UserActor or UnauthenticatedUserActor or 9 more`

      - `APIActor object`

        - `type: optional "api_actor"`

          default: api_actor

        - `api_key_id: string`

        - `ip_address: string`

        - `user_agent: string`

      - `UserActor object`

        - `type: optional "user_actor"`

          default: user_actor

        - `email_address: string`

          format: email

        - `ip_address: string`

        - `user_agent: string`

        - `user_id: string`

      - `UnauthenticatedUserActor object`

        - `type: optional "unauthenticated_user_actor"`

          default: unauthenticated_user_actor

        - `ip_address: string`

        - `user_agent: string`

        - `unauthenticated_email_address: optional string or null`

          format: email

      - `AnthropicActor object`

        - `type: optional "anthropic_actor"`

          default: anthropic_actor

        - `email_address: optional string or null`

          format: email

      - `SystemActor object`

        Automated background processing performed by Anthropic systems, acting
        without a user or customer credential.

        - `type: optional "system_actor"`

          default: system_actor

        - `service: optional string or null`

          Name of the automated process that performed the action, when known.

      - `AgentActor object`

        An agent acting under its own identity rather than a user's.

        - `type: optional "agent_actor"`

          default: agent_actor

        - `agent_id: string`

          The agent's ID, such as "cagt_01HX...".

      - `AdminAPIKeyActor object`

        - `type: optional "admin_api_key_actor"`

          default: admin_api_key_actor

        - `admin_api_key_id: string`

        - `ip_address: string`

        - `user_agent: string`

      - `ServiceAccountActor object`

        - `type: optional "service_account_actor"`

          default: service_account_actor

        - `ip_address: string`

        - `service_account_id: string`

        - `user_agent: string`

      - `ScimDirectorySyncActor object`

        - `type: optional "scim_directory_sync_actor"`

          default: scim_directory_sync_actor

        - `directory_id: string`

        - `workos_event_id: string`

        - `idp_connection_type: optional string or null`

      - `FederatedIdentityActor object`

        A federated external workload authenticated via a verified OIDC token.

        Carries the verified issuer, subject, and audience claims from the
        presented JWT.

        - `type: optional "federated_identity_actor"`

          default: federated_identity_actor

        - `issuer: string`

        - `subject: string`

        - `audience: optional array of string`

        - `ip_address: optional string or null`

        - `user_agent: optional string or null`

      - `FederatedActor object`

        An external identity asserted by a trusted provider — a cloud-provider
        gateway or a customer-registered federation issuer — acting without an
        Anthropic-provisioned account or service account.

        - `type: optional "federated_actor"`

          default: federated_actor

        - `provider: Aws or Azure or Gcp or Oidc`

          - `Aws object`

            Asserting party: the AWS account the organization is bound to.

            - `type: optional "aws"`

              default: aws

            - `account_id: string`

            - `signed_principal: string`

              The AWS-signed ARN of the IAM principal that requested the token.

          - `Azure object`

            Asserting party: the Azure subscription the organization is bound to.

            - `type: optional "azure"`

              default: azure

            - `subscription_id: string`

          - `Gcp object`

            Asserting party: the GCP project the organization is bound to.

            - `type: optional "gcp"`

              default: gcp

            - `project_number: string`

          - `Oidc object`

            Asserting party: a customer-registered OIDC federation issuer.

            - `type: optional "oidc"`

              default: oidc

            - `issuer: optional string or null`

              The federation issuer's URL. Null when the presented credential failed verification.

        - `ip_address: optional string or null`

        - `subject: optional string or null`

          The provider's verified identifier for the caller; its form depends on the provider.

        - `user_agent: optional string or null`

      - `AttestedDeviceActor object`

        An attested mobile device authenticated via Apple App Attest.

        - `type: optional "attested_device_actor"`

          default: attested_device_actor

        - `external_client_id: string`

        - `kid_hash: string`

        - `ip_address: optional string or null`

        - `user_agent: optional string or null`

    - `memory_id: string`

      Tagged memory ID, e.g. "mem_01HX...".

    - `memory_store_id: string`

      Tagged ID of the memory store the memory belongs to, e.g. "memstore_01HX...".

    - `id: optional string`

      Unique identifier for the activity, e.g. "activity_abcd1234".

    - `created_at: optional string`

      When this activity occurred.

      format: date-time

    - `memory_version_id: optional string or null`

      Tagged ID of the memory version produced by this change, e.g. "memver_01HX...". Links this event to the version history.

    - `organization_id: optional string or null`

      ID of the organization this activity is associated with.

    - `organization_uuid: optional string or null`

      Organization UUID where the activity occurred. Null when the activity is not tied to an organization (for example, login and logout events or calls to the Compliance API).

    - `workspace_id: optional string or null`

      Tagged ID of the workspace the request was scoped to, e.g. "wrkspc_01HX...". For organization-scoped credentials, this is the organization's default workspace. When the store is account-scoped, this may differ from the workspace the store was created in.
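
    Since `memory_version_id` links each update to the version history, a client can group updates by memory to list the versions they produced. A minimal sketch, assuming the input holds only `platform_memory_updated` activities already sorted oldest first. The key format, helper name, and sample IDs are hypothetical.

    ```typescript
    // Assumption: only the fields this sketch reads are modeled.
    interface MemoryUpdated {
      memory_id: string;
      memory_store_id: string;
      memory_version_id?: string | null;
    }

    // Hypothetical helper: collects version IDs per memory, in input order.
    function versionsByMemory(updates: MemoryUpdated[]): Record<string, string[]> {
      const versions: Record<string, string[]> = {};
      for (const u of updates) {
        // The version ID is optional and nullable, so skip updates without one.
        if (!u.memory_version_id) continue;
        // Hypothetical key that keeps the owning store visible in the result.
        const key = `${u.memory_store_id}/${u.memory_id}`;
        if (!versions[key]) versions[key] = [];
        versions[key].push(u.memory_version_id);
      }
      return versions;
    }

    // Hypothetical sample updates, oldest first.
    const updates: MemoryUpdated[] = [
      { memory_id: "mem_a", memory_store_id: "memstore_a", memory_version_id: "memver_1" },
      { memory_id: "mem_a", memory_store_id: "memstore_a", memory_version_id: null },
      { memory_id: "mem_a", memory_store_id: "memstore_a", memory_version_id: "memver_2" },
    ];
    console.log(versionsByMemory(updates));
    ```

    The result covers only versions referenced by update activities, so it may not be a memory's complete version history.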

  - `PlatformMemoryVersionRedacted object`

    A historical version of an agent memory document was redacted. Redaction scrubs the stored content of a specific version while preserving the version's existence in the history.

    - `type: optional "platform_memory_version_redacted"`

      default: platform_memory_version_redacted

    - `actor: APIActor or UserActor or UnauthenticatedUserActor or 9 more`

      - `APIActor object`

        - `type: optional "api_actor"`

          default: api_actor

        - `api_key_id: string`

        - `ip_address: string`

        - `user_agent: string`

      - `UserActor object`

        - `type: optional "user_actor"`

          default: user_actor

        - `email_address: string`

          format: email

        - `ip_address: string`

        - `user_agent: string`

        - `user_id: string`

      - `UnauthenticatedUserActor object`

        - `type: optional "unauthenticated_user_actor"`

          default: unauthenticated_user_actor

        - `ip_address: string`

        - `user_agent: string`

        - `unauthenticated_email_address: optional string or null`

          format: email

      - `AnthropicActor object`

        - `type: optional "anthropic_actor"`

          default: anthropic_actor

        - `email_address: optional string or null`

          format: email

      - `SystemActor object`

        Automated background processing performed by Anthropic systems, acting
        without a user or customer credential.

        - `type: optional "system_actor"`

          default: system_actor

        - `service: optional string or null`

          Name of the automated process that performed the action, when known.

      - `AgentActor object`

        An agent acting under its own identity rather than a user's.

        - `type: optional "agent_actor"`

          default: agent_actor

        - `agent_id: string`

          The agent's ID, such as "cagt_01HX...".

      - `AdminAPIKeyActor object`

        - `type: optional "admin_api_key_actor"`

          default: admin_api_key_actor

        - `admin_api_key_id: string`

        - `ip_address: string`

        - `user_agent: string`

      - `ServiceAccountActor object`

        - `type: optional "service_account_actor"`

          default: service_account_actor

        - `ip_address: string`

        - `service_account_id: string`

        - `user_agent: string`

      - `ScimDirectorySyncActor object`

        - `type: optional "scim_directory_sync_actor"`

          default: scim_directory_sync_actor

        - `directory_id: string`

        - `workos_event_id: string`

        - `idp_connection_type: optional string or null`

      - `FederatedIdentityActor object`

        A federated external workload authenticated via a verified OIDC token.

        Carries the verified issuer, subject, and audience claims from the
        presented JWT.

        - `type: optional "federated_identity_actor"`

          default: federated_identity_actor

        - `issuer: string`

        - `subject: string`

        - `audience: optional array of string`

        - `ip_address: optional string or null`

        - `user_agent: optional string or null`

      - `FederatedActor object`

        An external identity asserted by a trusted provider (a cloud-provider
        gateway or a customer-registered federation issuer), acting without an
        Anthropic-provisioned account or service account.

        - `type: optional "federated_actor"`

          default: federated_actor

        - `provider: Aws or Azure or Gcp or Oidc`

          - `Aws object`

            Asserting party: the AWS account the organization is bound to.

            - `type: optional "aws"`

              default: aws

            - `account_id: string`

            - `signed_principal: string`

              The AWS-signed ARN of the IAM principal that requested the token.

          - `Azure object`

            Asserting party: the Azure subscription the organization is bound to.

            - `type: optional "azure"`

              default: azure

            - `subscription_id: string`

          - `Gcp object`

            Asserting party: the GCP project the organization is bound to.

            - `type: optional "gcp"`

              default: gcp

            - `project_number: string`

          - `Oidc object`

            Asserting party: a customer-registered OIDC federation issuer.

            - `type: optional "oidc"`

              default: oidc

            - `issuer: optional string or null`

              The federation issuer's URL. Null when the presented credential failed verification.

        - `ip_address: optional string or null`

        - `subject: optional string or null`

          The provider's verified identifier for the caller; its form depends on the provider.

        - `user_agent: optional string or null`

      - `AttestedDeviceActor object`

        An attested mobile device authenticated via Apple App Attest.

        - `type: optional "attested_device_actor"`

          default: attested_device_actor

        - `external_client_id: string`

        - `kid_hash: string`

        - `ip_address: optional string or null`

        - `user_agent: optional string or null`

    - `memory_id: string`

      Tagged ID of the memory the version belongs to, e.g. "mem_01HX...".

    - `memory_store_id: string`

      Tagged ID of the memory store the memory belongs to, e.g. "memstore_01HX...".

    - `memory_version_id: string`

      Tagged ID of the memory version, e.g. "memver_01HX...".

    - `id: optional string`

      Unique identifier for the activity, e.g. "activity_abcd1234".

    - `created_at: optional string`

      When this activity occurred.

      format: date-time

    - `organization_id: optional string or null`

      ID of the organization this activity is associated with.

    - `organization_uuid: optional string or null`

      UUID of the organization where the activity occurred. Null when the activity is not tied to an organization (for example, login and logout events or calls to the Compliance API).

    - `workspace_id: optional string or null`

      Tagged ID of the workspace the request was scoped to, e.g. "wrkspc_01HX...". For organization-scoped credentials this is the organization's default workspace. May differ from the workspace the store was created in when the store is account-scoped.
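
    Because `workspace_id` reflects the request's scope and can differ from the workspace the store was created in, `memory_store_id` is the more stable key for grouping these activities. A minimal sketch, assuming the activities have already been fetched; `MemoryVersionActivity` and `workspacesByStore` are hypothetical names, and the interface models only some of the fields listed above:

    ```typescript
    // Hypothetical type: a subset of this activity's fields.
    interface MemoryVersionActivity {
      memory_id: string;
      memory_store_id: string;
      memory_version_id: string;
      workspace_id?: string | null;
    }

    // Hypothetical helper: for each store, collect the distinct workspaces
    // that requests were scoped to.
    function workspacesByStore(
      activities: MemoryVersionActivity[],
    ): Map<string, Set<string>> {
      const result = new Map<string, Set<string>>();
      for (const activity of activities) {
        let workspaces = result.get(activity.memory_store_id);
        if (workspaces === undefined) {
          workspaces = new Set<string>();
          result.set(activity.memory_store_id, workspaces);
        }
        // `!= null` skips both a null and an absent workspace_id.
        if (activity.workspace_id != null) {
          workspaces.add(activity.workspace_id);
        }
      }
      return result;
    }
    ```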

  - `PlatformMessageBatchDeleted object`

    A Message Batch, with its results, was deleted via `DELETE /v1/messages/batches/{message_batch_id}`.

    - `type: optional "platform_message_batch_deleted"`

      default: platform_message_batch_deleted

    - `actor: APIActor or UserActor or UnauthenticatedUserActor or 9 more`

      - `APIActor object`

        - `type: optional "api_actor"`

          default: api_actor

        - `api_key_id: string`

        - `ip_address: string`

        - `user_agent: string`

      - `UserActor object`

        - `type: optional "user_actor"`

          default: user_actor

        - `email_address: string`

          format: email

        - `ip_address: string`

        - `user_agent: string`

        - `user_id: string`

      - `UnauthenticatedUserActor object`

        - `type: optional "unauthenticated_user_actor"`

          default: unauthenticated_user_actor

        - `ip_address: string`

        - `user_agent: string`

        - `unauthenticated_email_address: optional string or null`

          format: email

      - `AnthropicActor object`

        - `type: optional "anthropic_actor"`

          default: anthropic_actor

        - `email_address: optional string or null`

          format: email

      - `SystemActor object`

        Automated background processing performed by Anthropic systems, acting
        without a user or customer credential.

        - `type: optional "system_actor"`

          default: system_actor

        - `service: optional string or null`

          Name of the automated process that performed the action, when known.

      - `AgentActor object`

        An agent acting under its own identity rather than a user's.

        - `type: optional "agent_actor"`

          default: agent_actor

        - `agent_id: string`

          The agent's ID, such as "cagt_01HX...".

      - `AdminAPIKeyActor object`

        - `type: optional "admin_api_key_actor"`

          default: admin_api_key_actor

        - `admin_api_key_id: string`

        - `ip_address: string`

        - `user_agent: string`

      - `ServiceAccountActor object`

        - `type: optional "service_account_actor"`

          default: service_account_actor

        - `ip_address: string`

        - `service_account_id: string`

        - `user_agent: string`

      - `ScimDirectorySyncActor object`

        - `type: optional "scim_directory_sync_actor"`

          default: scim_directory_sync_actor

        - `directory_id: string`

        - `workos_event_id: string`

        - `idp_connection_type: optional string or null`

      - `FederatedIdentityActor object`

        A federated external workload authenticated via a verified OIDC token.

        Carries the verified issuer, subject, and audience claims from the
        presented JWT.

        - `type: optional "federated_identity_actor"`

          default: federated_identity_actor

        - `issuer: string`

        - `subject: string`

        - `audience: optional array of string`

        - `ip_address: optional string or null`

        - `user_agent: optional string or null`

      - `FederatedActor object`

        An external identity asserted by a trusted provider (a cloud-provider
        gateway or a customer-registered federation issuer), acting without an
        Anthropic-provisioned account or service account.

        - `type: optional "federated_actor"`

          default: federated_actor

        - `provider: Aws or Azure or Gcp or Oidc`

          - `Aws object`

            Asserting party: the AWS account the organization is bound to.

            - `type: optional "aws"`

              default: aws

            - `account_id: string`

            - `signed_principal: string`

              The AWS-signed ARN of the IAM principal that requested the token.

          - `Azure object`

            Asserting party: the Azure subscription the organization is bound to.

            - `type: optional "azure"`

              default: azure

            - `subscription_id: string`

          - `Gcp object`

            Asserting party: the GCP project the organization is bound to.

            - `type: optional "gcp"`

              default: gcp

            - `project_number: string`

          - `Oidc object`

            Asserting party: a customer-registered OIDC federation issuer.

            - `type: optional "oidc"`

              default: oidc

            - `issuer: optional string or null`

              The federation issuer's URL. Null when the presented credential failed verification.

        - `ip_address: optional string or null`

        - `subject: optional string or null`

          The provider's verified identifier for the caller; its form depends on the provider.

        - `user_agent: optional string or null`

      - `AttestedDeviceActor object`

        An attested mobile device authenticated via Apple App Attest.

        - `type: optional "attested_device_actor"`

          default: attested_device_actor

        - `external_client_id: string`

        - `kid_hash: string`

        - `ip_address: optional string or null`

        - `user_agent: optional string or null`

    - `message_batch_id: string`

      The ID of the deleted Message Batch, e.g. "msgbatch_01HX...".

    - `id: optional string`

      Unique identifier for the activity, e.g. "activity_abcd1234".

    - `created_at: optional string`

      When this activity occurred.

      format: date-time

    - `organization_id: optional string or null`

      ID of the organization this activity is associated with.

    - `organization_uuid: optional string or null`

      UUID of the organization where the activity occurred. Null when the activity is not tied to an organization (for example, login and logout events or calls to the Compliance API).
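
    Each `actor` variant carries different identifying fields, so a consumer typically branches on `actor.type` (and, for a federated actor, on `provider.type`). A minimal sketch that models four of the variants and keeps `type` optional, as the schema marks it; the type names, the helper functions, and the label format are hypothetical:

    ```typescript
    // `type` is optional in the schema, so each switch below has a default branch.
    type Provider =
      | { type?: "aws"; account_id: string; signed_principal: string }
      | { type?: "azure"; subscription_id: string }
      | { type?: "gcp"; project_number: string }
      | { type?: "oidc"; issuer?: string | null };

    // Only four actor variants, each with a subset of its fields.
    type Actor =
      | { type?: "api_actor"; api_key_id: string }
      | { type?: "user_actor"; user_id: string; email_address: string }
      | { type?: "system_actor"; service?: string | null }
      | { type?: "federated_actor"; provider: Provider; subject?: string | null };

    // Hypothetical helper: label the party that asserted a federated identity.
    function describeProvider(provider: Provider): string {
      switch (provider.type) {
        case "aws":
          return `aws:${provider.account_id}`;
        case "azure":
          return `azure:${provider.subscription_id}`;
        case "gcp":
          return `gcp:${provider.project_number}`;
        case "oidc":
          // A null issuer means the presented credential failed verification.
          return `oidc:${provider.issuer ?? "unverified"}`;
        default:
          // Reached when `type` is absent.
          return "other provider";
      }
    }

    // Hypothetical helper: produce a short label for the actor.
    function describeActor(actor: Actor): string {
      switch (actor.type) {
        case "api_actor":
          return `API key ${actor.api_key_id}`;
        case "user_actor":
          return `user ${actor.email_address}`;
        case "system_actor":
          return `system process ${actor.service ?? "(unknown)"}`;
        case "federated_actor":
          return `${actor.subject ?? "(unknown)"} via ${describeProvider(actor.provider)}`;
        default:
          // Reached at runtime by variants this sketch does not model, or when `type` is absent.
          return "other actor";
      }
    }

    // Hypothetical helper: one audit line per deleted Message Batch.
    function summarizeBatchDeletion(activity: {
      message_batch_id: string;
      actor: Actor;
    }): string {
      return `${activity.message_batch_id} deleted by ${describeActor(activity.actor)}`;
    }
    ```

    The `default` branch keeps the helper from failing on the actor variants it leaves out.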

  - `PlatformOAuthAppClientSecretCreated object`

    A client secret was created for an OAuth app, so the app can authenticate with it.

    - `type: optional "platform_oauth_app_client_secret_created"`

      default: platform_oauth_app_client_secret_created

    - `actor: APIActor or UserActor or UnauthenticatedUserActor or 9 more`

      - `APIActor object`

        - `type: optional "api_actor"`

          default: api_actor

        - `api_key_id: string`

        - `ip_address: string`

        - `user_agent: string`

      - `UserActor object`

        - `type: optional "user_actor"`

          default: user_actor

        - `email_address: string`

          format: email

        - `ip_address: string`

        - `user_agent: string`

        - `user_id: string`

      - `UnauthenticatedUserActor object`

        - `type: optional "unauthenticated_user_actor"`

          default: unauthenticated_user_actor

        - `ip_address: string`

        - `user_agent: string`

        - `unauthenticated_email_address: optional string or null`

          format: email

      - `AnthropicActor object`

        - `type: optional "anthropic_actor"`

          default: anthropic_actor

        - `email_address: optional string or null`

          format: email

      - `SystemActor object`

        Automated background processing performed by Anthropic systems, acting
        without a user or customer credential.

        - `type: optional "system_actor"`

          default: system_actor

        - `service: optional string or null`

          Name of the automated process that performed the action, when known.

      - `AgentActor object`

        An agent acting under its own identity rather than a user's.

        - `type: optional "agent_actor"`

          default: agent_actor

        - `agent_id: string`

          The agent's ID, such as "cagt_01HX...".

      - `AdminAPIKeyActor object`

        - `type: optional "admin_api_key_actor"`

          default: admin_api_key_actor

        - `admin_api_key_id: string`

        - `ip_address: string`

        - `user_agent: string`

      - `ServiceAccountActor object`

        - `type: optional "service_account_actor"`

          default: service_account_actor

        - `ip_address: string`

        - `service_account_id: string`

        - `user_agent: string`

      - `ScimDirectorySyncActor object`

        - `type: optional "scim_directory_sync_actor"`

          default: scim_directory_sync_actor

        - `directory_id: string`

        - `workos_event_id: string`

        - `idp_connection_type: optional string or null`

      - `FederatedIdentityActor object`

        A federated external workload authenticated via a verified OIDC token.

        Carries the verified issuer, subject, and audience claims from the
        presented JWT.

        - `type: optional "federated_identity_actor"`

          default: federated_identity_actor

        - `issuer: string`

        - `subject: string`

        - `audience: optional array of string`

        - `ip_address: optional string or null`

        - `user_agent: optional string or null`

      - `FederatedActor object`

        An external identity asserted by a trusted provider (a cloud-provider
        gateway or a customer-registered federation issuer), acting without an
        Anthropic-provisioned account or service account.

        - `type: optional "federated_actor"`

          default: federated_actor

        - `provider: Aws or Azure or Gcp or Oidc`

          - `Aws object`

            Asserting party: the AWS account the organization is bound to.

            - `type: optional "aws"`

              default: aws

            - `account_id: string`

            - `signed_principal: string`

              The AWS-signed ARN of the IAM principal that requested the token.

          - `Azure object`

            Asserting party: the Azure subscription the organization is bound to.

            - `type: optional "azure"`

              default: azure

            - `subscription_id: string`

          - `Gcp object`

            Asserting party: the GCP project the organization is bound to.

            - `type: optional "gcp"`

              default: gcp

            - `project_number: string`

          - `Oidc object`

            Asserting party: a customer-registered OIDC federation issuer.

            - `type: optional "oidc"`

              default: oidc

            - `issuer: optional string or null`

              The federation issuer's URL. Null when the presented credential failed verification.

        - `ip_address: optional string or null`

        - `subject: optional string or null`

          The provider's verified identifier for the caller; its form depends on the provider.

        - `user_agent: optional string or null`

      - `AttestedDeviceActor object`

        An attested mobile device authenticated via Apple App Attest.

        - `type: optional "attested_device_actor"`

          default: attested_device_actor

        - `external_client_id: string`

        - `kid_hash: string`

        - `ip_address: optional string or null`

        - `user_agent: optional string or null`

    - `oauth_app_id: string`

      Tagged ID of the OAuth app the secret belongs to.

    - `oauth_client_secret_id: string`

      Tagged ID of the new client secret. It identifies the secret but is not the secret value itself.

    - `id: optional string`

      Unique identifier for the activity, e.g. "activity_abcd1234".

    - `created_at: optional string`

      When this activity occurred.

      format: date-time

    - `organization_id: optional string or null`

      ID of the organization this activity is associated with.

    - `organization_uuid: optional string or null`

      UUID of the organization where the activity occurred. Null when the activity is not tied to an organization (for example, login and logout events or calls to the Compliance API).
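
    To retrieve only this activity type, pass its `type` value in the `activity_types[]` query parameter. A minimal sketch that builds the request path, assuming array values are sent by repeating the parameter once per value; `activitiesPath` is a hypothetical helper, and the host and authentication headers are left out:

    ```typescript
    // Hypothetical helper: build the request path for a type-filtered query.
    // Assumption: the array parameter is repeated once per value.
    function activitiesPath(activityTypes: string[]): string {
      const path = "/v1/compliance/activities";
      const key = encodeURIComponent("activity_types[]"); // percent-encodes the brackets
      const query = activityTypes
        .map((value) => `${key}=${encodeURIComponent(value)}`)
        .join("&");
      // With no types given, return the unfiltered path.
      return query === "" ? path : `${path}?${query}`;
    }

    const secretCreatedPath = activitiesPath([
      "platform_oauth_app_client_secret_created",
    ]);
    ```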

  - `PlatformOAuthAppClientSecretRevoked object`

    A client secret of an OAuth app was revoked, so the app can no longer authenticate with it.

    - `type: optional "platform_oauth_app_client_secret_revoked"`

      default: platform_oauth_app_client_secret_revoked

    - `actor: APIActor or UserActor or UnauthenticatedUserActor or 9 more`

      - `APIActor object`

        - `type: optional "api_actor"`

          default: api_actor

        - `api_key_id: string`

        - `ip_address: string`

        - `user_agent: string`

      - `UserActor object`

        - `type: optional "user_actor"`

          default: user_actor

        - `email_address: string`

          format: email

        - `ip_address: string`

        - `user_agent: string`

        - `user_id: string`

      - `UnauthenticatedUserActor object`

        - `type: optional "unauthenticated_user_actor"`

          default: unauthenticated_user_actor

        - `ip_address: string`

        - `user_agent: string`

        - `unauthenticated_email_address: optional string or null`

          format: email

      - `AnthropicActor object`

        - `type: optional "anthropic_actor"`

          default: anthropic_actor

        - `email_address: optional string or null`

          format: email

      - `SystemActor object`

        Automated background processing performed by Anthropic systems, acting
        without a user or customer credential.

        - `type: optional "system_actor"`

          default: system_actor

        - `service: optional string or null`

          Name of the automated process that performed the action, when known.

      - `AgentActor object`

        An agent acting under its own identity rather than a user's.

        - `type: optional "agent_actor"`

          default: agent_actor

        - `agent_id: string`

          The agent's ID, such as "cagt_01HX...".

      - `AdminAPIKeyActor object`

        - `type: optional "admin_api_key_actor"`

          default: admin_api_key_actor

        - `admin_api_key_id: string`

        - `ip_address: string`

        - `user_agent: string`

      - `ServiceAccountActor object`

        - `type: optional "service_account_actor"`

          default: service_account_actor

        - `ip_address: string`

        - `service_account_id: string`

        - `user_agent: string`

      - `ScimDirectorySyncActor object`

        - `type: optional "scim_directory_sync_actor"`

          default: scim_directory_sync_actor

        - `directory_id: string`

        - `workos_event_id: string`

        - `idp_connection_type: optional string or null`

      - `FederatedIdentityActor object`

        A federated external workload authenticated via a verified OIDC token.

        Carries the verified issuer, subject, and audience claims from the
        presented JWT.

        - `type: optional "federated_identity_actor"`

          default: federated_identity_actor

        - `issuer: string`

        - `subject: string`

        - `audience: optional array of string`

        - `ip_address: optional string or null`

        - `user_agent: optional string or null`

      - `FederatedActor object`

        An external identity asserted by a trusted provider (a cloud-provider
        gateway or a customer-registered federation issuer), acting without an
        Anthropic-provisioned account or service account.

        - `type: optional "federated_actor"`

          default: federated_actor

        - `provider: Aws or Azure or Gcp or Oidc`

          - `Aws object`

            Asserting party: the AWS account the organization is bound to.

            - `type: optional "aws"`

              default: aws

            - `account_id: string`

            - `signed_principal: string`

              The AWS-signed ARN of the IAM principal that requested the token.

          - `Azure object`

            Asserting party: the Azure subscription the organization is bound to.

            - `type: optional "azure"`

              default: azure

            - `subscription_id: string`

          - `Gcp object`

            Asserting party: the GCP project the organization is bound to.

            - `type: optional "gcp"`

              default: gcp

            - `project_number: string`

          - `Oidc object`

            Asserting party: a customer-registered OIDC federation issuer.

            - `type: optional "oidc"`

              default: oidc

            - `issuer: optional string or null`

              The federation issuer's URL. Null when the presented credential failed verification.

        - `ip_address: optional string or null`

        - `subject: optional string or null`

          The provider's verified identifier for the caller; its form depends on the provider.

        - `user_agent: optional string or null`

      - `AttestedDeviceActor object`

        An attested mobile device authenticated via Apple App Attest.

        - `type: optional "attested_device_actor"`

          default: attested_device_actor

        - `external_client_id: string`

        - `kid_hash: string`

        - `ip_address: optional string or null`

        - `user_agent: optional string or null`

    - `oauth_app_id: string`

      Tagged ID of the OAuth app the secret belonged to.

    - `oauth_client_secret_id: string`

      Tagged ID of the revoked client secret. It identifies the secret but is not the secret value itself.

    - `id: optional string`

      Unique identifier for the activity, e.g. "activity_abcd1234".

    - `created_at: optional string`

      When this activity occurred.

      format: date-time

    - `organization_id: optional string or null`

      ID of the organization this activity is associated with.

    - `organization_uuid: optional string or null`

      UUID of the organization where the activity occurred. Null when the activity is not tied to an organization (for example, login and logout events or calls to the Compliance API).
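
    The created and revoked client secret activities both carry `oauth_client_secret_id`, so they can be matched to find secrets with no recorded revocation. A minimal sketch, assuming that both activities use the same ID for the same secret; `SecretActivity` and `unrevokedSecretIds` are hypothetical names:

    ```typescript
    // Hypothetical type: a subset of the fields on both activity types.
    // `type` is optional in the schema; an activity without it matches neither filter below.
    interface SecretActivity {
      type?:
        | "platform_oauth_app_client_secret_created"
        | "platform_oauth_app_client_secret_revoked";
      oauth_app_id: string;
      oauth_client_secret_id: string;
    }

    // Hypothetical helper: IDs of an app's secrets that were created but not
    // revoked within the given activities. Input order does not matter.
    function unrevokedSecretIds(
      activities: SecretActivity[],
      appId: string,
    ): string[] {
      const forApp = activities.filter((a) => a.oauth_app_id === appId);
      // Assumption: a revocation carries the same secret ID as the creation.
      const revoked = new Set(
        forApp
          .filter((a) => a.type === "platform_oauth_app_client_secret_revoked")
          .map((a) => a.oauth_client_secret_id),
      );
      return forApp
        .filter((a) => a.type === "platform_oauth_app_client_secret_created")
        .map((a) => a.oauth_client_secret_id)
        .filter((secretId) => !revoked.has(secretId));
    }
    ```

    The result covers only the activities passed in: a secret created before the fetched range does not appear, and revocation of the app itself is not considered.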

  - `PlatformOAuthAppCreated object`

    An OAuth app was created.

    - `type: optional "platform_oauth_app_created"`

      default: platform_oauth_app_created

    - `actor: APIActor or UserActor or UnauthenticatedUserActor or 9 more`

      - `APIActor object`

        - `type: optional "api_actor"`

          default: api_actor

        - `api_key_id: string`

        - `ip_address: string`

        - `user_agent: string`

      - `UserActor object`

        - `type: optional "user_actor"`

          default: user_actor

        - `email_address: string`

          format: email

        - `ip_address: string`

        - `user_agent: string`

        - `user_id: string`

      - `UnauthenticatedUserActor object`

        - `type: optional "unauthenticated_user_actor"`

          default: unauthenticated_user_actor

        - `ip_address: string`

        - `user_agent: string`

        - `unauthenticated_email_address: optional string or null`

          format: email

      - `AnthropicActor object`

        - `type: optional "anthropic_actor"`

          default: anthropic_actor

        - `email_address: optional string or null`

          format: email

      - `SystemActor object`

        Automated background processing performed by Anthropic systems, acting
        without a user or customer credential.

        - `type: optional "system_actor"`

          default: system_actor

        - `service: optional string or null`

          Name of the automated process that performed the action, when known.

      - `AgentActor object`

        An agent acting under its own identity rather than a user's.

        - `type: optional "agent_actor"`

          default: agent_actor

        - `agent_id: string`

          The agent's ID, such as "cagt_01HX...".

      - `AdminAPIKeyActor object`

        - `type: optional "admin_api_key_actor"`

          default: admin_api_key_actor

        - `admin_api_key_id: string`

        - `ip_address: string`

        - `user_agent: string`

      - `ServiceAccountActor object`

        - `type: optional "service_account_actor"`

          default: service_account_actor

        - `ip_address: string`

        - `service_account_id: string`

        - `user_agent: string`

      - `ScimDirectorySyncActor object`

        - `type: optional "scim_directory_sync_actor"`

          default: scim_directory_sync_actor

        - `directory_id: string`

        - `workos_event_id: string`

        - `idp_connection_type: optional string or null`

      - `FederatedIdentityActor object`

        A federated external workload authenticated via a verified OIDC token.

        Carries the verified issuer, subject, and audience claims from the
        presented JWT.

        - `type: optional "federated_identity_actor"`

          default: federated_identity_actor

        - `issuer: string`

        - `subject: string`

        - `audience: optional array of string`

        - `ip_address: optional string or null`

        - `user_agent: optional string or null`

      - `FederatedActor object`

        An external identity asserted by a trusted provider (a cloud-provider
        gateway or a customer-registered federation issuer), acting without an
        Anthropic-provisioned account or service account.

        - `type: optional "federated_actor"`

          default: federated_actor

        - `provider: Aws or Azure or Gcp or Oidc`

          - `Aws object`

            Asserting party: the AWS account the organization is bound to.

            - `type: optional "aws"`

              default: aws

            - `account_id: string`

            - `signed_principal: string`

              The AWS-signed ARN of the IAM principal that requested the token.

          - `Azure object`

            Asserting party: the Azure subscription the organization is bound to.

            - `type: optional "azure"`

              default: azure

            - `subscription_id: string`

          - `Gcp object`

            Asserting party: the GCP project the organization is bound to.

            - `type: optional "gcp"`

              default: gcp

            - `project_number: string`

          - `Oidc object`

            Asserting party: a customer-registered OIDC federation issuer.

            - `type: optional "oidc"`

              default: oidc

            - `issuer: optional string or null`

              The federation issuer's URL. Null when the presented credential failed verification.

        - `ip_address: optional string or null`

        - `subject: optional string or null`

          The provider's verified identifier for the caller; its form depends on the provider.

        - `user_agent: optional string or null`

      - `AttestedDeviceActor object`

        An attested mobile device authenticated via Apple App Attest.

        - `type: optional "attested_device_actor"`

          default: attested_device_actor

        - `external_client_id: string`

        - `kid_hash: string`

        - `ip_address: optional string or null`

        - `user_agent: optional string or null`

    - `oauth_app_id: string`

      Tagged ID of the created app.

    - `id: optional string`

      Unique identifier for the activity, e.g. "activity_abcd1234".

    - `created_at: optional string`

      When this activity occurred.

      format: date-time

    - `operator_service_account_id: optional string or null`

      Tagged ID of the app's operator service account, which the app's back end authenticates as when it calls the Claude API. Null or absent if none was set when the app was created, or if the app uses Apple App Attest.

    - `organization_id: optional string or null`

      ID of the organization this activity is associated with.

    - `organization_uuid: optional string or null`

      UUID of the organization where the activity occurred. Null when the activity is not tied to an organization (for example, login and logout events or calls to the Compliance API).

    - `redirect_uris: optional array of string`

      URIs that users may be sent back to after they authorize the app. Empty for an app that uses Apple App Attest.

    - `workspace_id: optional string or null`

      Tagged ID of the workspace the app is scoped to. Null or absent if the app is not scoped to a workspace.
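
    `operator_service_account_id` and `workspace_id` can each be null or absent with the same meaning, so it can help to normalize them before storing the record. A minimal sketch; `OAuthAppCreated`, `AppRecord`, and `toAppRecord` are hypothetical names:

    ```typescript
    // Hypothetical type: a subset of this activity's fields.
    interface OAuthAppCreated {
      oauth_app_id: string;
      operator_service_account_id?: string | null;
      redirect_uris?: string[];
      workspace_id?: string | null;
    }

    // Hypothetical normalized record in which every field is present.
    interface AppRecord {
      appId: string;
      operatorServiceAccountId: string | null;
      redirectUris: string[] | null;
      workspaceId: string | null;
    }

    function toAppRecord(activity: OAuthAppCreated): AppRecord {
      return {
        appId: activity.oauth_app_id,
        // `??` maps both null and absent to null.
        operatorServiceAccountId: activity.operator_service_account_id ?? null,
        redirectUris: activity.redirect_uris ?? null,
        workspaceId: activity.workspace_id ?? null,
      };
    }
    ```

    A null operator service account does not by itself identify an Apple App Attest app, since it also occurs when none was set at creation.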

  - `PlatformOAuthAppRevoked object`

    An OAuth app was revoked.

    - `type: optional "platform_oauth_app_revoked"`

      default: platform_oauth_app_revoked

    - `actor: APIActor or UserActor or UnauthenticatedUserActor or 9 more`

      - `APIActor object`

        - `type: optional "api_actor"`

          default: api_actor

        - `api_key_id: string`

        - `ip_address: string`

        - `user_agent: string`

      - `UserActor object`

        - `type: optional "user_actor"`

          default: user_actor

        - `email_address: string`

          format: email

        - `ip_address: string`

        - `user_agent: string`

        - `user_id: string`

      - `UnauthenticatedUserActor object`

        - `type: optional "unauthenticated_user_actor"`

          default: unauthenticated_user_actor

        - `ip_address: string`

        - `user_agent: string`

        - `unauthenticated_email_address: optional string or null`

          format: email

      - `AnthropicActor object`

        - `type: optional "anthropic_actor"`

          default: anthropic_actor

        - `email_address: optional string or null`

          format: email

      - `SystemActor object`

        Automated background processing performed by Anthropic systems, acting
        without a user or customer credential.

        - `type: optional "system_actor"`

          default: system_actor

        - `service: optional string or null`

          Name of the automated process that performed the action, when known.

      - `AgentActor object`

        An agent acting under its own identity rather than a user's.

        - `type: optional "agent_actor"`

          default: agent_actor

        - `agent_id: string`

          The agent's ID, such as "cagt_01HX...".

      - `AdminAPIKeyActor object`

        - `type: optional "admin_api_key_actor"`

          default: admin_api_key_actor

        - `admin_api_key_id: string`

        - `ip_address: string`

        - `user_agent: string`

      - `ServiceAccountActor object`

        - `type: optional "service_account_actor"`

          default: service_account_actor

        - `ip_address: string`

        - `service_account_id: string`

        - `user_agent: string`

      - `ScimDirectorySyncActor object`

        - `type: optional "scim_directory_sync_actor"`

          default: scim_directory_sync_actor

        - `directory_id: string`

        - `workos_event_id: string`

        - `idp_connection_type: optional string or null`

      - `FederatedIdentityActor object`

        A federated external workload authenticated via a verified OIDC token.

        Carries the verified issuer, subject, and audience claims from the
        presented JWT.

        - `type: optional "federated_identity_actor"`

          default: federated_identity_actor

        - `issuer: string`

        - `subject: string`

        - `audience: optional array of string`

        - `ip_address: optional string or null`

        - `user_agent: optional string or null`

      - `FederatedActor object`

        An external identity asserted by a trusted provider (a cloud-provider
        gateway or a customer-registered federation issuer), acting without an
        Anthropic-provisioned account or service account.

        - `type: optional "federated_actor"`

          default: federated_actor

        - `provider: Aws or Azure or Gcp or Oidc`

          - `Aws object`

            Asserting party: the AWS account the organization is bound to.

            - `type: optional "aws"`

              default: aws

            - `account_id: string`

            - `signed_principal: string`

              The AWS-signed ARN of the IAM principal that requested the token.

          - `Azure object`

            Asserting party: the Azure subscription the organization is bound to.

            - `type: optional "azure"`

              default: azure

            - `subscription_id: string`

          - `Gcp object`

            Asserting party: the GCP project the organization is bound to.

            - `type: optional "gcp"`

              default: gcp

            - `project_number: string`

          - `Oidc object`

            Asserting party: a customer-registered OIDC federation issuer.

            - `type: optional "oidc"`

              default: oidc

            - `issuer: optional string or null`

              The federation issuer's URL. Null when the presented credential failed verification.

        - `ip_address: optional string or null`

        - `subject: optional string or null`

          The provider's verified identifier for the caller; its form depends on the provider.

        - `user_agent: optional string or null`

      - `AttestedDeviceActor object`

        An attested mobile device authenticated via Apple App Attest.

        - `type: optional "attested_device_actor"`

          default: attested_device_actor

        - `external_client_id: string`

        - `kid_hash: string`

        - `ip_address: optional string or null`

        - `user_agent: optional string or null`

    - `oauth_app_id: string`

      Tagged ID of the revoked OAuth app.

    - `id: optional string`

      Unique identifier for the activity, e.g. "activity_abcd1234".

    - `created_at: optional string`

      When this activity occurred.

      format: date-time

    - `organization_id: optional string or null`

      ID of the organization this activity is associated with.

    - `organization_uuid: optional string or null`

      UUID of the organization where the activity occurred. Null when the activity is not tied to an organization (for example, login and logout events or calls to the Compliance API).
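
    The `provider` field of a `FederatedActor` is a union whose `type` tag is optional, so a client may need another way to tell the variants apart. A minimal sketch, assuming each provider object carries only the fields listed for its own variant; the `FederatedProvider` type, the `assertingParty` helper, and its output strings are hypothetical and not part of the API.

    ```typescript
    // Hypothetical type mirroring the provider variants documented above.
    type FederatedProvider =
      | { type?: "aws"; account_id: string; signed_principal: string }
      | { type?: "azure"; subscription_id: string }
      | { type?: "gcp"; project_number: string }
      | { type?: "oidc"; issuer?: string | null };

    // Hypothetical helper: names the party that asserted the identity.
    // Assumption: a variant's required field never appears on another variant,
    // so field presence identifies the variant even when `type` is omitted.
    function assertingParty(provider: FederatedProvider): string {
      if ("account_id" in provider) {
        return `AWS account ${provider.account_id}`;
      }
      if ("subscription_id" in provider) {
        return `Azure subscription ${provider.subscription_id}`;
      }
      if ("project_number" in provider) {
        return `GCP project ${provider.project_number}`;
      }
      // A null issuer means the presented credential failed verification.
      if (provider.issuer === null) {
        return "OIDC issuer (credential failed verification)";
      }
      return `OIDC issuer ${provider.issuer ?? "(not recorded)"}`;
    }
    ```

    OIDC is the fallthrough case because it is the only variant with no required field to test for.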

  - `PlatformOAuthAppUpdated object`

    An OAuth app was updated.

    - `type: optional "platform_oauth_app_updated"`

      default: platform_oauth_app_updated

    - `actor: APIActor or UserActor or UnauthenticatedUserActor or 9 more`

      - `APIActor object`

        - `type: optional "api_actor"`

          default: api_actor

        - `api_key_id: string`

        - `ip_address: string`

        - `user_agent: string`

      - `UserActor object`

        - `type: optional "user_actor"`

          default: user_actor

        - `email_address: string`

          format: email

        - `ip_address: string`

        - `user_agent: string`

        - `user_id: string`

      - `UnauthenticatedUserActor object`

        - `type: optional "unauthenticated_user_actor"`

          default: unauthenticated_user_actor

        - `ip_address: string`

        - `user_agent: string`

        - `unauthenticated_email_address: optional string or null`

          format: email

      - `AnthropicActor object`

        - `type: optional "anthropic_actor"`

          default: anthropic_actor

        - `email_address: optional string or null`

          format: email

      - `SystemActor object`

        Automated background processing performed by Anthropic systems, acting
        without a user or customer credential.

        - `type: optional "system_actor"`

          default: system_actor

        - `service: optional string or null`

          Name of the automated process that performed the action, when known.

      - `AgentActor object`

        An agent acting under its own identity rather than a user's.

        - `type: optional "agent_actor"`

          default: agent_actor

        - `agent_id: string`

          The agent's ID, such as "cagt_01HX...".

      - `AdminAPIKeyActor object`

        - `type: optional "admin_api_key_actor"`

          default: admin_api_key_actor

        - `admin_api_key_id: string`

        - `ip_address: string`

        - `user_agent: string`

      - `ServiceAccountActor object`

        - `type: optional "service_account_actor"`

          default: service_account_actor

        - `ip_address: string`

        - `service_account_id: string`

        - `user_agent: string`

      - `ScimDirectorySyncActor object`

        - `type: optional "scim_directory_sync_actor"`

          default: scim_directory_sync_actor

        - `directory_id: string`

        - `workos_event_id: string`

        - `idp_connection_type: optional string or null`

      - `FederatedIdentityActor object`

        A federated external workload authenticated via a verified OIDC token.

        Carries the verified issuer, subject, and audience claims from the
        presented JWT.

        - `type: optional "federated_identity_actor"`

          default: federated_identity_actor

        - `issuer: string`

        - `subject: string`

        - `audience: optional array of string`

        - `ip_address: optional string or null`

        - `user_agent: optional string or null`

      - `FederatedActor object`

        An external identity asserted by a trusted provider (a cloud-provider
        gateway or a customer-registered federation issuer) that acts without
        an Anthropic-provisioned account or service account.

        - `type: optional "federated_actor"`

          default: federated_actor

        - `provider: Aws or Azure or Gcp or Oidc`

          - `Aws object`

            Asserting party: the AWS account the organization is bound to.

            - `type: optional "aws"`

              default: aws

            - `account_id: string`

            - `signed_principal: string`

              The AWS-signed ARN of the IAM principal that requested the token.

          - `Azure object`

            Asserting party: the Azure subscription the organization is bound to.

            - `type: optional "azure"`

              default: azure

            - `subscription_id: string`

          - `Gcp object`

            Asserting party: the GCP project the organization is bound to.

            - `type: optional "gcp"`

              default: gcp

            - `project_number: string`

          - `Oidc object`

            Asserting party: a customer-registered OIDC federation issuer.

            - `type: optional "oidc"`

              default: oidc

            - `issuer: optional string or null`

              The federation issuer's URL. Null when the presented credential failed verification.

        - `ip_address: optional string or null`

        - `subject: optional string or null`

          The provider's verified identifier for the caller; its form depends on the provider.

        - `user_agent: optional string or null`

      - `AttestedDeviceActor object`

        An attested mobile device authenticated via Apple App Attest.

        - `type: optional "attested_device_actor"`

          default: attested_device_actor

        - `external_client_id: string`

        - `kid_hash: string`

        - `ip_address: optional string or null`

        - `user_agent: optional string or null`

    - `oauth_app_id: string`

      Tagged ID of the updated OAuth app.

    - `id: optional string`

      Unique identifier for the activity, e.g. "activity_abcd1234".

    - `created_at: optional string`

      When this activity occurred.

      format: date-time

    - `organization_id: optional string or null`

      ID of the organization this activity is associated with.

    - `organization_uuid: optional string or null`

      UUID of the organization where the activity occurred. Null when the activity is not tied to an organization (for example, login and logout events or calls to the Compliance API).

    - `updates: optional array of object`

      The field-level changes applied in this update.

      - `type: "apple_ios_attestation_environment" or "apple_ios_bundles" or "client_federation_rule_id" or 11 more`

        The OAuth app field that changed.

        - `"apple_ios_attestation_environment"`

        - `"apple_ios_bundles"`

        - `"client_federation_rule_id"`

        - `"display_name"`

        - `"homepage_uri"`

        - `"logo_image_sha256"`

        - `"logo_uri"`

        - `"name"`

        - `"redirect_uris"`

        - `"scopes"`

        - `"status"`

        - `"unspecified"`

        - `"user_restrictions"`

        - `"verification_status"`

      - `current_value: string`

        The field's value immediately after this change.

      - `previous_value: string`

        The field's value immediately before this change.
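
    Each entry in `updates` pairs a changed field with its previous and current values, which can be rendered as one audit line per change. A minimal sketch, assuming the values are displayed as opaque strings; the interface names, the `summarizeUpdates` helper, and the line format are hypothetical.

    ```typescript
    // Hypothetical types covering only the fields this helper reads.
    interface OAuthAppFieldChange {
      type: string; // the OAuth app field that changed, e.g. "scopes"
      previous_value: string;
      current_value: string;
    }

    interface OAuthAppUpdatedActivity {
      oauth_app_id: string;
      updates?: OAuthAppFieldChange[];
    }

    // Hypothetical helper: returns one line per field-level change.
    function summarizeUpdates(activity: OAuthAppUpdatedActivity): string[] {
      // `updates` is optional, so a missing array yields no lines.
      return (activity.updates ?? []).map((change) => {
        // Assumption: values are opaque text. Quoting keeps empty strings visible.
        const before = JSON.stringify(change.previous_value);
        const after = JSON.stringify(change.current_value);
        return `${activity.oauth_app_id} ${change.type}: ${before} -> ${after}`;
      });
    }
    ```

    The sketch does not parse the values, because the schema types them as strings even for plural fields such as `redirect_uris` and does not state how those are encoded.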

  - `PlatformOAuthConnectionGranted object`

    A member of the organization approved an OAuth app's request to connect, creating a new OAuth connection.

    - `type: optional "platform_oauth_connection_granted"`

      default: platform_oauth_connection_granted

    - `actor: APIActor or UserActor or UnauthenticatedUserActor or 9 more`

      - `APIActor object`

        - `type: optional "api_actor"`

          default: api_actor

        - `api_key_id: string`

        - `ip_address: string`

        - `user_agent: string`

      - `UserActor object`

        - `type: optional "user_actor"`

          default: user_actor

        - `email_address: string`

          format: email

        - `ip_address: string`

        - `user_agent: string`

        - `user_id: string`

      - `UnauthenticatedUserActor object`

        - `type: optional "unauthenticated_user_actor"`

          default: unauthenticated_user_actor

        - `ip_address: string`

        - `user_agent: string`

        - `unauthenticated_email_address: optional string or null`

          format: email

      - `AnthropicActor object`

        - `type: optional "anthropic_actor"`

          default: anthropic_actor

        - `email_address: optional string or null`

          format: email

      - `SystemActor object`

        Automated background processing performed by Anthropic systems, acting
        without a user or customer credential.

        - `type: optional "system_actor"`

          default: system_actor

        - `service: optional string or null`

          Name of the automated process that performed the action, when known.

      - `AgentActor object`

        An agent acting under its own identity rather than a user's.

        - `type: optional "agent_actor"`

          default: agent_actor

        - `agent_id: string`

          The agent's ID, such as "cagt_01HX...".

      - `AdminAPIKeyActor object`

        - `type: optional "admin_api_key_actor"`

          default: admin_api_key_actor

        - `admin_api_key_id: string`

        - `ip_address: string`

        - `user_agent: string`

      - `ServiceAccountActor object`

        - `type: optional "service_account_actor"`

          default: service_account_actor

        - `ip_address: string`

        - `service_account_id: string`

        - `user_agent: string`

      - `ScimDirectorySyncActor object`

        - `type: optional "scim_directory_sync_actor"`

          default: scim_directory_sync_actor

        - `directory_id: string`

        - `workos_event_id: string`

        - `idp_connection_type: optional string or null`

      - `FederatedIdentityActor object`

        A federated external workload authenticated via a verified OIDC token.

        Carries the verified issuer, subject, and audience claims from the
        presented JWT.

        - `type: optional "federated_identity_actor"`

          default: federated_identity_actor

        - `issuer: string`

        - `subject: string`

        - `audience: optional array of string`

        - `ip_address: optional string or null`

        - `user_agent: optional string or null`

      - `FederatedActor object`

        An external identity asserted by a trusted provider (a cloud-provider
        gateway or a customer-registered federation issuer) that acts without
        an Anthropic-provisioned account or service account.

        - `type: optional "federated_actor"`

          default: federated_actor

        - `provider: Aws or Azure or Gcp or Oidc`

          - `Aws object`

            Asserting party: the AWS account the organization is bound to.

            - `type: optional "aws"`

              default: aws

            - `account_id: string`

            - `signed_principal: string`

              The AWS-signed ARN of the IAM principal that requested the token.

          - `Azure object`

            Asserting party: the Azure subscription the organization is bound to.

            - `type: optional "azure"`

              default: azure

            - `subscription_id: string`

          - `Gcp object`

            Asserting party: the GCP project the organization is bound to.

            - `type: optional "gcp"`

              default: gcp

            - `project_number: string`

          - `Oidc object`

            Asserting party: a customer-registered OIDC federation issuer.

            - `type: optional "oidc"`

              default: oidc

            - `issuer: optional string or null`

              The federation issuer's URL. Null when the presented credential failed verification.

        - `ip_address: optional string or null`

        - `subject: optional string or null`

          The provider's verified identifier for the caller; its form depends on the provider.

        - `user_agent: optional string or null`

      - `AttestedDeviceActor object`

        An attested mobile device authenticated via Apple App Attest.

        - `type: optional "attested_device_actor"`

          default: attested_device_actor

        - `external_client_id: string`

        - `kid_hash: string`

        - `ip_address: optional string or null`

        - `user_agent: optional string or null`

    - `oauth_client_id: string`

      OAuth client ID of the app the connection was granted to: either a tagged ID (`clid_…`), which may belong to an app another organization registered, or an untagged UUID.

    - `oauth_connection_id: string`

      Tagged ID of the granted OAuth connection.

    - `id: optional string`

      Unique identifier for the activity, e.g. "activity_abcd1234".

    - `created_at: optional string`

      When this activity occurred.

      format: date-time

    - `organization_id: optional string or null`

      ID of the organization this activity is associated with.

    - `organization_uuid: optional string or null`

      UUID of the organization where the activity occurred. Null when the activity is not tied to an organization (for example, login and logout events or calls to the Compliance API).
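
    Because `oauth_client_id` can take two forms, a client that looks up apps by ID may want to classify it first. A minimal sketch, assuming untagged IDs use the standard hyphenated 8-4-4-4-12 UUID layout; the `clientIdForm` helper and its labels are hypothetical.

    ```typescript
    // Hypothetical labels for the forms an `oauth_client_id` can take.
    type ClientIdForm = "tagged" | "uuid" | "unrecognized";

    // Assumption: untagged IDs are hyphenated hexadecimal UUIDs.
    const UUID_PATTERN =
      /^[0-9a-f]{8}-[0-9a-f]{4}-[0-9a-f]{4}-[0-9a-f]{4}-[0-9a-f]{12}$/i;

    // Hypothetical helper: classifies the ID by its prefix or shape.
    function clientIdForm(oauthClientId: string): ClientIdForm {
      if (oauthClientId.startsWith("clid_")) {
        return "tagged";
      }
      return UUID_PATTERN.test(oauthClientId) ? "uuid" : "unrecognized";
    }
    ```

    A tagged result does not imply that your organization registered the app, so a failed lookup among your own apps is not necessarily an error.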

  - `PlatformOAuthConnectionRevoked object`

    An OAuth connection (the consent given to an OAuth app) was revoked, so the app can no longer get new tokens through it. Not every revocation is recorded. A revocation by the app, or by the organization that registered the app, is recorded only in that organization, if it is recorded at all.

    - `type: optional "platform_oauth_connection_revoked"`

      default: platform_oauth_connection_revoked

    - `actor: APIActor or UserActor or UnauthenticatedUserActor or 9 more`

      - `APIActor object`

        - `type: optional "api_actor"`

          default: api_actor

        - `api_key_id: string`

        - `ip_address: string`

        - `user_agent: string`

      - `UserActor object`

        - `type: optional "user_actor"`

          default: user_actor

        - `email_address: string`

          format: email

        - `ip_address: string`

        - `user_agent: string`

        - `user_id: string`

      - `UnauthenticatedUserActor object`

        - `type: optional "unauthenticated_user_actor"`

          default: unauthenticated_user_actor

        - `ip_address: string`

        - `user_agent: string`

        - `unauthenticated_email_address: optional string or null`

          format: email

      - `AnthropicActor object`

        - `type: optional "anthropic_actor"`

          default: anthropic_actor

        - `email_address: optional string or null`

          format: email

      - `SystemActor object`

        Automated background processing performed by Anthropic systems, acting
        without a user or customer credential.

        - `type: optional "system_actor"`

          default: system_actor

        - `service: optional string or null`

          Name of the automated process that performed the action, when known.

      - `AgentActor object`

        An agent acting under its own identity rather than a user's.

        - `type: optional "agent_actor"`

          default: agent_actor

        - `agent_id: string`

          The agent's ID, such as "cagt_01HX...".

      - `AdminAPIKeyActor object`

        - `type: optional "admin_api_key_actor"`

          default: admin_api_key_actor

        - `admin_api_key_id: string`

        - `ip_address: string`

        - `user_agent: string`

      - `ServiceAccountActor object`

        - `type: optional "service_account_actor"`

          default: service_account_actor

        - `ip_address: string`

        - `service_account_id: string`

        - `user_agent: string`

      - `ScimDirectorySyncActor object`

        - `type: optional "scim_directory_sync_actor"`

          default: scim_directory_sync_actor

        - `directory_id: string`

        - `workos_event_id: string`

        - `idp_connection_type: optional string or null`

      - `FederatedIdentityActor object`

        A federated external workload authenticated via a verified OIDC token.

        Carries the verified issuer, subject, and audience claims from the
        presented JWT.

        - `type: optional "federated_identity_actor"`

          default: federated_identity_actor

        - `issuer: string`

        - `subject: string`

        - `audience: optional array of string`

        - `ip_address: optional string or null`

        - `user_agent: optional string or null`

      - `FederatedActor object`

        An external identity asserted by a trusted provider (a cloud-provider
        gateway or a customer-registered federation issuer) that acts without
        an Anthropic-provisioned account or service account.

        - `type: optional "federated_actor"`

          default: federated_actor

        - `provider: Aws or Azure or Gcp or Oidc`

          - `Aws object`

            Asserting party: the AWS account the organization is bound to.

            - `type: optional "aws"`

              default: aws

            - `account_id: string`

            - `signed_principal: string`

              The AWS-signed ARN of the IAM principal that requested the token.

          - `Azure object`

            Asserting party: the Azure subscription the organization is bound to.

            - `type: optional "azure"`

              default: azure

            - `subscription_id: string`

          - `Gcp object`

            Asserting party: the GCP project the organization is bound to.

            - `type: optional "gcp"`

              default: gcp

            - `project_number: string`

          - `Oidc object`

            Asserting party: a customer-registered OIDC federation issuer.

            - `type: optional "oidc"`

              default: oidc

            - `issuer: optional string or null`

              The federation issuer's URL. Null when the presented credential failed verification.

        - `ip_address: optional string or null`

        - `subject: optional string or null`

          The provider's verified identifier for the caller; its form depends on the provider.

        - `user_agent: optional string or null`

      - `AttestedDeviceActor object`

        An attested mobile device authenticated via Apple App Attest.

        - `type: optional "attested_device_actor"`

          default: attested_device_actor

        - `external_client_id: string`

        - `kid_hash: string`

        - `ip_address: optional string or null`

        - `user_agent: optional string or null`

    - `oauth_client_id: string`

      OAuth client ID of the app the connection was granted to: either a tagged ID (`clid_…`), which may belong to an app another organization registered, or an untagged UUID.

    - `oauth_connection_id: string`

      Tagged ID of the revoked OAuth connection.

    - `id: optional string`

      Unique identifier for the activity, e.g. "activity_abcd1234".

    - `created_at: optional string`

      When this activity occurred.

      format: date-time

    - `organization_id: optional string or null`

      ID of the organization this activity is associated with.

    - `organization_uuid: optional string or null`

      UUID of the organization where the activity occurred. Null when the activity is not tied to an organization (for example, login and logout events or calls to the Compliance API).

    - `reason: optional "refresh_token_reused" or "superseded" or "unspecified" or null`

      Why the connection was revoked. Absent when a person revoked the connection directly (the actor says who), when the app itself revoked it, when a system actor revoked it for a reason not listed here, and on older records. Values may be added over time; treat an unrecognized value as another reason.

      - `"refresh_token_reused"`

        A refresh token issued through this connection was presented after it had already been replaced or revoked; the actor is a system actor, because no person acted.

      - `"superseded"`

        A member's newer approval of the same app ended this connection; the record's actor is that member.

      - `"unspecified"`

        Never recorded.
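
    The rules for `reason` call for three kinds of handling: known values, an absent value, and values added later. A minimal sketch; the `describeRevocationReason` helper and its output strings are hypothetical.

    ```typescript
    // Hypothetical helper. The parameter is typed as a plain string rather than
    // a closed union because new values may be added over time.
    function describeRevocationReason(reason?: string | null): string {
      switch (reason) {
        case "superseded":
          return "Replaced by a member's newer approval of the same app";
        case "refresh_token_reused":
          return "A replaced or revoked refresh token was presented";
        case null:
        case undefined:
          return "No reason recorded";
        default:
          // Unrecognized values are reported as another reason, not rejected.
          return `Other reason: ${reason}`;
      }
    }
    ```

    An absent `reason` covers several distinct cases, so the sketch does not infer who revoked the connection; read `actor` for that.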

  - `PlatformOrganizationCreated object`

    An owner of the organization created a Claude Console organization under the same parent organization.

    - `type: optional "platform_organization_created"`

      default: platform_organization_created

    - `actor: APIActor or UserActor or UnauthenticatedUserActor or 9 more`

      - `APIActor object`

        - `type: optional "api_actor"`

          default: api_actor

        - `api_key_id: string`

        - `ip_address: string`

        - `user_agent: string`

      - `UserActor object`

        - `type: optional "user_actor"`

          default: user_actor

        - `email_address: string`

          format: email

        - `ip_address: string`

        - `user_agent: string`

        - `user_id: string`

      - `UnauthenticatedUserActor object`

        - `type: optional "unauthenticated_user_actor"`

          default: unauthenticated_user_actor

        - `ip_address: string`

        - `user_agent: string`

        - `unauthenticated_email_address: optional string or null`

          format: email

      - `AnthropicActor object`

        - `type: optional "anthropic_actor"`

          default: anthropic_actor

        - `email_address: optional string or null`

          format: email

      - `SystemActor object`

        Automated background processing performed by Anthropic systems, acting
        without a user or customer credential.

        - `type: optional "system_actor"`

          default: system_actor

        - `service: optional string or null`

          Name of the automated process that performed the action, when known.

      - `AgentActor object`

        An agent acting under its own identity rather than a user's.

        - `type: optional "agent_actor"`

          default: agent_actor

        - `agent_id: string`

          The agent's ID, such as "cagt_01HX...".

      - `AdminAPIKeyActor object`

        - `type: optional "admin_api_key_actor"`

          default: admin_api_key_actor

        - `admin_api_key_id: string`

        - `ip_address: string`

        - `user_agent: string`

      - `ServiceAccountActor object`

        - `type: optional "service_account_actor"`

          default: service_account_actor

        - `ip_address: string`

        - `service_account_id: string`

        - `user_agent: string`

      - `ScimDirectorySyncActor object`

        - `type: optional "scim_directory_sync_actor"`

          default: scim_directory_sync_actor

        - `directory_id: string`

        - `workos_event_id: string`

        - `idp_connection_type: optional string or null`

      - `FederatedIdentityActor object`

        A federated external workload authenticated via a verified OIDC token.

        Carries the verified issuer, subject, and audience claims from the
        presented JWT.

        - `type: optional "federated_identity_actor"`

          default: federated_identity_actor

        - `issuer: string`

        - `subject: string`

        - `audience: optional array of string`

        - `ip_address: optional string or null`

        - `user_agent: optional string or null`

      - `FederatedActor object`

        An external identity asserted by a trusted provider (a cloud-provider
        gateway or a customer-registered federation issuer) that acts without
        an Anthropic-provisioned account or service account.

        - `type: optional "federated_actor"`

          default: federated_actor

        - `provider: Aws or Azure or Gcp or Oidc`

          - `Aws object`

            Asserting party: the AWS account the organization is bound to.

            - `type: optional "aws"`

              default: aws

            - `account_id: string`

            - `signed_principal: string`

              The AWS-signed ARN of the IAM principal that requested the token.

          - `Azure object`

            Asserting party: the Azure subscription the organization is bound to.

            - `type: optional "azure"`

              default: azure

            - `subscription_id: string`

          - `Gcp object`

            Asserting party: the GCP project the organization is bound to.

            - `type: optional "gcp"`

              default: gcp

            - `project_number: string`

          - `Oidc object`

            Asserting party: a customer-registered OIDC federation issuer.

            - `type: optional "oidc"`

              default: oidc

            - `issuer: optional string or null`

              The federation issuer's URL. Null when the presented credential failed verification.

        - `ip_address: optional string or null`

        - `subject: optional string or null`

          The provider's verified identifier for the caller; its form depends on the provider.

        - `user_agent: optional string or null`

      - `AttestedDeviceActor object`

        An attested mobile device authenticated via Apple App Attest.

        - `type: optional "attested_device_actor"`

          default: attested_device_actor

        - `external_client_id: string`

        - `kid_hash: string`

        - `ip_address: optional string or null`

        - `user_agent: optional string or null`

    - `admin_email: string`

      The email address of the new organization's initial administrator.

    - `parent_organization_id: string`

      The ID of the parent organization that both organizations belong to, e.g. "parent_org_01HX...".

    - `id: optional string`

      Unique identifier for the activity, e.g. "activity_abcd1234".

    - `created_at: optional string`

      When this activity occurred.

      format: date-time

    - `created_organization_uuid: optional string or null`

      The UUID of the Claude Console organization that was created. Not set on events recorded before this field existed.

    - `organization_id: optional string or null`

      ID of the organization this activity is associated with.

    - `organization_uuid: optional string or null`

      UUID of the organization where the activity occurred. Null when the activity is not tied to an organization (for example, login and logout events or calls to the Compliance API).

    - `created_organization_id: string`

      **Deprecated**

      The ID of the Claude Console organization that was created, e.g. "org_01HX...". Deprecated: use `created_organization_uuid` instead.
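
    Older events lack `created_organization_uuid`, so a client reading the full history may still need the deprecated field as a fallback. A minimal sketch, assuming callers need to know which kind of identifier they received; the type names and the `createdOrganizationRef` helper are hypothetical.

    ```typescript
    // Hypothetical type covering only the fields this helper reads.
    interface OrganizationCreatedActivity {
      created_organization_uuid?: string | null;
      created_organization_id: string; // deprecated
    }

    // Hypothetical result type: records which field supplied the value.
    interface OrganizationRef {
      kind: "uuid" | "id";
      value: string;
    }

    // Hypothetical helper: prefers the UUID and falls back to the deprecated ID.
    function createdOrganizationRef(
      activity: OrganizationCreatedActivity,
    ): OrganizationRef {
      const uuid = activity.created_organization_uuid;
      // `!= null` matches neither null nor a missing field.
      if (uuid != null) {
        return { kind: "uuid", value: uuid };
      }
      return { kind: "id", value: activity.created_organization_id };
    }
    ```

    Returning `kind` alongside the value helps avoid comparing a UUID with an "org_01HX..." style ID.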

  - `PlatformPluginDirectorySubmissionCreated object`

    A plugin directory submission was created on the API platform. A plugin directory submission is a request to list a plugin in the public plugin directory.

    - `type: optional "platform_plugin_directory_submission_created"`

      default: platform_plugin_directory_submission_created

    - `actor: APIActor or UserActor or UnauthenticatedUserActor or 9 more`

      - `APIActor object`

        - `type: optional "api_actor"`

          default: api_actor

        - `api_key_id: string`

        - `ip_address: string`

        - `user_agent: string`

      - `UserActor object`

        - `type: optional "user_actor"`

          default: user_actor

        - `email_address: string`

          format: email

        - `ip_address: string`

        - `user_agent: string`

        - `user_id: string`

      - `UnauthenticatedUserActor object`

        - `type: optional "unauthenticated_user_actor"`

          default: unauthenticated_user_actor

        - `ip_address: string`

        - `user_agent: string`

        - `unauthenticated_email_address: optional string or null`

          format: email

      - `AnthropicActor object`

        - `type: optional "anthropic_actor"`

          default: anthropic_actor

        - `email_address: optional string or null`

          format: email

      - `SystemActor object`

        Automated background processing performed by Anthropic systems, acting
        without a user or customer credential.

        - `type: optional "system_actor"`

          default: system_actor

        - `service: optional string or null`

          Name of the automated process that performed the action, when known.

      - `AgentActor object`

        An agent acting under its own identity rather than a user's.

        - `type: optional "agent_actor"`

          default: agent_actor

        - `agent_id: string`

          The agent's ID, such as "cagt_01HX...".

      - `AdminAPIKeyActor object`

        - `type: optional "admin_api_key_actor"`

          default: admin_api_key_actor

        - `admin_api_key_id: string`

        - `ip_address: string`

        - `user_agent: string`

      - `ServiceAccountActor object`

        - `type: optional "service_account_actor"`

          default: service_account_actor

        - `ip_address: string`

        - `service_account_id: string`

        - `user_agent: string`

      - `ScimDirectorySyncActor object`

        - `type: optional "scim_directory_sync_actor"`

          default: scim_directory_sync_actor

        - `directory_id: string`

        - `workos_event_id: string`

        - `idp_connection_type: optional string or null`

      - `FederatedIdentityActor object`

        A federated external workload authenticated via a verified OIDC token.

        Carries the verified issuer, subject, and audience claims from the
        presented JWT.

        - `type: optional "federated_identity_actor"`

          default: federated_identity_actor

        - `issuer: string`

        - `subject: string`

        - `audience: optional array of string`

        - `ip_address: optional string or null`

        - `user_agent: optional string or null`

      - `FederatedActor object`

        An external identity asserted by a trusted provider (a cloud-provider
        gateway or a customer-registered federation issuer) that acts without
        an Anthropic-provisioned account or service account.

        - `type: optional "federated_actor"`

          default: federated_actor

        - `provider: Aws or Azure or Gcp or Oidc`

          - `Aws object`

            Asserting party: the AWS account the organization is bound to.

            - `type: optional "aws"`

              default: aws

            - `account_id: string`

            - `signed_principal: string`

              The AWS-signed ARN of the IAM principal that requested the token.

          - `Azure object`

            Asserting party: the Azure subscription the organization is bound to.

            - `type: optional "azure"`

              default: azure

            - `subscription_id: string`

          - `Gcp object`

            Asserting party: the GCP project the organization is bound to.

            - `type: optional "gcp"`

              default: gcp

            - `project_number: string`

          - `Oidc object`

            Asserting party: a customer-registered OIDC federation issuer.

            - `type: optional "oidc"`

              default: oidc

            - `issuer: optional string or null`

              The federation issuer's URL. Null when the presented credential failed verification.

        - `ip_address: optional string or null`

        - `subject: optional string or null`

          The provider's verified identifier for the caller; its form depends on the provider.

        - `user_agent: optional string or null`

      - `AttestedDeviceActor object`

        An attested mobile device authenticated via Apple App Attest.

        - `type: optional "attested_device_actor"`

          default: attested_device_actor

        - `external_client_id: string`

        - `kid_hash: string`

        - `ip_address: optional string or null`

        - `user_agent: optional string or null`

    - `plugin_name: string`

      The name of the plugin being submitted.

    - `submission_id: string`

      ID of the submission that was created, e.g. "psub_01HX...".

    - `id: optional string`

      Unique identifier for the activity, e.g. "activity_abcd1234".

    - `created_at: optional string`

      When this activity occurred.

      format: date-time

    - `organization_id: optional string or null`

      ID of the organization this activity is associated with.

    - `organization_uuid: optional string or null`

      Organization UUID where the activity occurred. Null when the activity is not tied to an organization (for example, login and logout events or calls to the Compliance API).
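
    The `provider` field of a `FederatedActor` takes one of four shapes, and its `type` tag is optional. The following is a minimal sketch of telling the shapes apart by their required fields instead of the tag. The field names come from the schema; the `Provider` type, the `describeProvider` helper, and the label format are hypothetical.

    ```typescript
    // Hypothetical type mirroring the four `provider` variants in the schema.
    type Provider =
      | { type?: "aws"; account_id: string; signed_principal: string }
      | { type?: "azure"; subscription_id: string }
      | { type?: "gcp"; project_number: string }
      | { type?: "oidc"; issuer?: string | null };

    // Hypothetical helper: builds a short label for the asserting party.
    function describeProvider(p: Provider): string {
      // Each cloud variant has a required field that no other variant has.
      if ("account_id" in p) return `aws:${p.account_id}`;
      if ("subscription_id" in p) return `azure:${p.subscription_id}`;
      if ("project_number" in p) return `gcp:${p.project_number}`;
      // A null issuer means the presented credential failed verification.
      if (p.issuer === null) return "oidc:unverified";
      // An omitted issuer is kept distinct from an explicit null.
      return `oidc:${p.issuer ?? "unknown"}`;
    }
    ```

    `Oidc` has no required fields, so the sketch treats it as the fallback case.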

  - `PlatformPluginDirectorySubmissionDeleted object`

    A plugin directory submission was deleted on the API platform.

    - `type: optional "platform_plugin_directory_submission_deleted"`

      default: platform_plugin_directory_submission_deleted

    - `actor: APIActor or UserActor or UnauthenticatedUserActor or 9 more`

      - `APIActor object`

        - `type: optional "api_actor"`

          default: api_actor

        - `api_key_id: string`

        - `ip_address: string`

        - `user_agent: string`

      - `UserActor object`

        - `type: optional "user_actor"`

          default: user_actor

        - `email_address: string`

          format: email

        - `ip_address: string`

        - `user_agent: string`

        - `user_id: string`

      - `UnauthenticatedUserActor object`

        - `type: optional "unauthenticated_user_actor"`

          default: unauthenticated_user_actor

        - `ip_address: string`

        - `user_agent: string`

        - `unauthenticated_email_address: optional string or null`

          format: email

      - `AnthropicActor object`

        - `type: optional "anthropic_actor"`

          default: anthropic_actor

        - `email_address: optional string or null`

          format: email

      - `SystemActor object`

        Automated background processing performed by Anthropic systems, acting
        without a user or customer credential.

        - `type: optional "system_actor"`

          default: system_actor

        - `service: optional string or null`

          Name of the automated process that performed the action, when known.

      - `AgentActor object`

        An agent acting under its own identity rather than a user's.

        - `type: optional "agent_actor"`

          default: agent_actor

        - `agent_id: string`

          The agent's ID, such as "cagt_01HX...".

      - `AdminAPIKeyActor object`

        - `type: optional "admin_api_key_actor"`

          default: admin_api_key_actor

        - `admin_api_key_id: string`

        - `ip_address: string`

        - `user_agent: string`

      - `ServiceAccountActor object`

        - `type: optional "service_account_actor"`

          default: service_account_actor

        - `ip_address: string`

        - `service_account_id: string`

        - `user_agent: string`

      - `ScimDirectorySyncActor object`

        - `type: optional "scim_directory_sync_actor"`

          default: scim_directory_sync_actor

        - `directory_id: string`

        - `workos_event_id: string`

        - `idp_connection_type: optional string or null`

      - `FederatedIdentityActor object`

        A federated external workload authenticated via a verified OIDC token.

        Carries the verified issuer, subject, and audience claims from the
        presented JWT.

        - `type: optional "federated_identity_actor"`

          default: federated_identity_actor

        - `issuer: string`

        - `subject: string`

        - `audience: optional array of string`

        - `ip_address: optional string or null`

        - `user_agent: optional string or null`

      - `FederatedActor object`

        An external identity asserted by a trusted provider — a cloud-provider
        gateway or a customer-registered federation issuer — acting without an
        Anthropic-provisioned account or service account.

        - `type: optional "federated_actor"`

          default: federated_actor

        - `provider: Aws or Azure or Gcp or Oidc`

          - `Aws object`

            Asserting party: the AWS account the organization is bound to.

            - `type: optional "aws"`

              default: aws

            - `account_id: string`

            - `signed_principal: string`

              The AWS-signed ARN of the IAM principal that requested the token.

          - `Azure object`

            Asserting party: the Azure subscription the organization is bound to.

            - `type: optional "azure"`

              default: azure

            - `subscription_id: string`

          - `Gcp object`

            Asserting party: the GCP project the organization is bound to.

            - `type: optional "gcp"`

              default: gcp

            - `project_number: string`

          - `Oidc object`

            Asserting party: a customer-registered OIDC federation issuer.

            - `type: optional "oidc"`

              default: oidc

            - `issuer: optional string or null`

              The federation issuer's URL. Null when the presented credential failed verification.

        - `ip_address: optional string or null`

        - `subject: optional string or null`

          The provider's verified identifier for the caller; its form depends on the provider.

        - `user_agent: optional string or null`

      - `AttestedDeviceActor object`

        An attested mobile device authenticated via Apple App Attest.

        - `type: optional "attested_device_actor"`

          default: attested_device_actor

        - `external_client_id: string`

        - `kid_hash: string`

        - `ip_address: optional string or null`

        - `user_agent: optional string or null`

    - `submission_id: string`

      ID of the submission that was deleted, e.g. "psub_01HX...".

    - `id: optional string`

      Unique identifier for the activity, e.g. "activity_abcd1234".

    - `created_at: optional string`

      When this activity occurred.

      format: date-time

    - `organization_id: optional string or null`

      ID of the organization this activity is associated with.

    - `organization_uuid: optional string or null`

      Organization UUID where the activity occurred. Null when the activity is not tied to an organization (for example, login and logout events or calls to the Compliance API).
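
    The twelve `actor` variants identify the caller through different fields, and `ip_address` is required on some, nullable on others, and absent from the rest. One possible way to flatten them into a single record is sketched here. The type tags and field names come from the schema; which field counts as the primary identifier is an assumption, and `summarizeActor` is a hypothetical helper.

    ```typescript
    // Loose view of an actor: an optional tag plus variant-specific fields.
    type Actor = { type?: string; [field: string]: unknown };

    // Assumption: the field chosen as the primary identifier per variant.
    const ID_FIELD: Record<string, string | undefined> = {
      api_actor: "api_key_id",
      user_actor: "user_id",
      unauthenticated_user_actor: "unauthenticated_email_address",
      anthropic_actor: "email_address",
      system_actor: "service",
      agent_actor: "agent_id",
      admin_api_key_actor: "admin_api_key_id",
      service_account_actor: "service_account_id",
      scim_directory_sync_actor: "directory_id",
      federated_identity_actor: "subject",
      federated_actor: "subject",
      attested_device_actor: "external_client_id",
    };

    // Hypothetical helper: missing, null, or non-string values become null.
    function summarizeActor(actor: Actor) {
      const kind = actor.type ?? "unknown_actor"; // hypothetical fallback label
      const field = ID_FIELD[kind];
      const id = field ? actor[field] : undefined;
      const ip = actor["ip_address"];
      return {
        kind,
        id: typeof id === "string" ? id : null,
        ip: typeof ip === "string" ? ip : null,
      };
    }
    ```

    A lookup table lets an untagged or unrecognized actor yield a null `id` rather than an error.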

  - `PlatformPluginDirectorySubmissionUpdated object`

    A plugin directory submission was updated on the API platform.

    - `type: optional "platform_plugin_directory_submission_updated"`

      default: platform_plugin_directory_submission_updated

    - `actor: APIActor or UserActor or UnauthenticatedUserActor or 9 more`

      - `APIActor object`

        - `type: optional "api_actor"`

          default: api_actor

        - `api_key_id: string`

        - `ip_address: string`

        - `user_agent: string`

      - `UserActor object`

        - `type: optional "user_actor"`

          default: user_actor

        - `email_address: string`

          format: email

        - `ip_address: string`

        - `user_agent: string`

        - `user_id: string`

      - `UnauthenticatedUserActor object`

        - `type: optional "unauthenticated_user_actor"`

          default: unauthenticated_user_actor

        - `ip_address: string`

        - `user_agent: string`

        - `unauthenticated_email_address: optional string or null`

          format: email

      - `AnthropicActor object`

        - `type: optional "anthropic_actor"`

          default: anthropic_actor

        - `email_address: optional string or null`

          format: email

      - `SystemActor object`

        Automated background processing performed by Anthropic systems, acting
        without a user or customer credential.

        - `type: optional "system_actor"`

          default: system_actor

        - `service: optional string or null`

          Name of the automated process that performed the action, when known.

      - `AgentActor object`

        An agent acting under its own identity rather than a user's.

        - `type: optional "agent_actor"`

          default: agent_actor

        - `agent_id: string`

          The agent's ID, such as "cagt_01HX...".

      - `AdminAPIKeyActor object`

        - `type: optional "admin_api_key_actor"`

          default: admin_api_key_actor

        - `admin_api_key_id: string`

        - `ip_address: string`

        - `user_agent: string`

      - `ServiceAccountActor object`

        - `type: optional "service_account_actor"`

          default: service_account_actor

        - `ip_address: string`

        - `service_account_id: string`

        - `user_agent: string`

      - `ScimDirectorySyncActor object`

        - `type: optional "scim_directory_sync_actor"`

          default: scim_directory_sync_actor

        - `directory_id: string`

        - `workos_event_id: string`

        - `idp_connection_type: optional string or null`

      - `FederatedIdentityActor object`

        A federated external workload authenticated via a verified OIDC token.

        Carries the verified issuer, subject, and audience claims from the
        presented JWT.

        - `type: optional "federated_identity_actor"`

          default: federated_identity_actor

        - `issuer: string`

        - `subject: string`

        - `audience: optional array of string`

        - `ip_address: optional string or null`

        - `user_agent: optional string or null`

      - `FederatedActor object`

        An external identity asserted by a trusted provider — a cloud-provider
        gateway or a customer-registered federation issuer — acting without an
        Anthropic-provisioned account or service account.

        - `type: optional "federated_actor"`

          default: federated_actor

        - `provider: Aws or Azure or Gcp or Oidc`

          - `Aws object`

            Asserting party: the AWS account the organization is bound to.

            - `type: optional "aws"`

              default: aws

            - `account_id: string`

            - `signed_principal: string`

              The AWS-signed ARN of the IAM principal that requested the token.

          - `Azure object`

            Asserting party: the Azure subscription the organization is bound to.

            - `type: optional "azure"`

              default: azure

            - `subscription_id: string`

          - `Gcp object`

            Asserting party: the GCP project the organization is bound to.

            - `type: optional "gcp"`

              default: gcp

            - `project_number: string`

          - `Oidc object`

            Asserting party: a customer-registered OIDC federation issuer.

            - `type: optional "oidc"`

              default: oidc

            - `issuer: optional string or null`

              The federation issuer's URL. Null when the presented credential failed verification.

        - `ip_address: optional string or null`

        - `subject: optional string or null`

          The provider's verified identifier for the caller; its form depends on the provider.

        - `user_agent: optional string or null`

      - `AttestedDeviceActor object`

        An attested mobile device authenticated via Apple App Attest.

        - `type: optional "attested_device_actor"`

          default: attested_device_actor

        - `external_client_id: string`

        - `kid_hash: string`

        - `ip_address: optional string or null`

        - `user_agent: optional string or null`

    - `status: string`

      The submission's status after the update.

    - `submission_id: string`

      ID of the submission that was updated, e.g. "psub_01HX...".

    - `id: optional string`

      Unique identifier for the activity, e.g. "activity_abcd1234".

    - `created_at: optional string`

      When this activity occurred.

      format: date-time

    - `organization_id: optional string or null`

      ID of the organization this activity is associated with.

    - `organization_uuid: optional string or null`

      Organization UUID where the activity occurred. Null when the activity is not tied to an organization (for example, login and logout events or calls to the Compliance API).
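
    The created, updated, and deleted submission activities all carry `submission_id`, so they can be folded into a latest-known state per submission. This is a minimal sketch, assuming that ordering by `created_at` reflects the order of events and that activities without `created_at` sort first. The interfaces and the `foldSubmissions` helper are hypothetical.

    ```typescript
    // Hypothetical union of the fields used from the three activity types.
    interface SubmissionActivity {
      type?: string;
      submission_id: string;
      created_at?: string;
      plugin_name?: string; // present on creation
      status?: string; // present on update
    }

    interface SubmissionState {
      pluginName?: string;
      status?: string;
      deleted: boolean;
    }

    // Hypothetical helper: replays activities oldest first.
    function foldSubmissions(
      activities: SubmissionActivity[],
    ): Record<string, SubmissionState> {
      // Assumption: activities with no timestamp sort before all others.
      const time = (a: SubmissionActivity) =>
        a.created_at ? Date.parse(a.created_at) : 0;
      const ordered = activities.slice().sort((a, b) => time(a) - time(b));

      const states: Record<string, SubmissionState> = {};
      for (const a of ordered) {
        const state = states[a.submission_id] ?? { deleted: false };
        if (a.plugin_name !== undefined) state.pluginName = a.plugin_name;
        // Later updates overwrite earlier ones.
        if (a.status !== undefined) state.status = a.status;
        if (a.type === "platform_plugin_directory_submission_deleted") {
          state.deleted = true;
        }
        states[a.submission_id] = state;
      }
      return states;
    }
    ```

    The result reflects only the activities passed in, so collect every page before folding.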

  - `PlatformPrepaidCreditsPurchased object`

    Prepaid credits were purchased for the organization.

    - `type: optional "platform_prepaid_credits_purchased"`

      default: platform_prepaid_credits_purchased

    - `actor: APIActor or UserActor or UnauthenticatedUserActor or 9 more`

      - `APIActor object`

        - `type: optional "api_actor"`

          default: api_actor

        - `api_key_id: string`

        - `ip_address: string`

        - `user_agent: string`

      - `UserActor object`

        - `type: optional "user_actor"`

          default: user_actor

        - `email_address: string`

          format: email

        - `ip_address: string`

        - `user_agent: string`

        - `user_id: string`

      - `UnauthenticatedUserActor object`

        - `type: optional "unauthenticated_user_actor"`

          default: unauthenticated_user_actor

        - `ip_address: string`

        - `user_agent: string`

        - `unauthenticated_email_address: optional string or null`

          format: email

      - `AnthropicActor object`

        - `type: optional "anthropic_actor"`

          default: anthropic_actor

        - `email_address: optional string or null`

          format: email

      - `SystemActor object`

        Automated background processing performed by Anthropic systems, acting
        without a user or customer credential.

        - `type: optional "system_actor"`

          default: system_actor

        - `service: optional string or null`

          Name of the automated process that performed the action, when known.

      - `AgentActor object`

        An agent acting under its own identity rather than a user's.

        - `type: optional "agent_actor"`

          default: agent_actor

        - `agent_id: string`

          The agent's ID, such as "cagt_01HX...".

      - `AdminAPIKeyActor object`

        - `type: optional "admin_api_key_actor"`

          default: admin_api_key_actor

        - `admin_api_key_id: string`

        - `ip_address: string`

        - `user_agent: string`

      - `ServiceAccountActor object`

        - `type: optional "service_account_actor"`

          default: service_account_actor

        - `ip_address: string`

        - `service_account_id: string`

        - `user_agent: string`

      - `ScimDirectorySyncActor object`

        - `type: optional "scim_directory_sync_actor"`

          default: scim_directory_sync_actor

        - `directory_id: string`

        - `workos_event_id: string`

        - `idp_connection_type: optional string or null`

      - `FederatedIdentityActor object`

        A federated external workload authenticated via a verified OIDC token.

        Carries the verified issuer, subject, and audience claims from the
        presented JWT.

        - `type: optional "federated_identity_actor"`

          default: federated_identity_actor

        - `issuer: string`

        - `subject: string`

        - `audience: optional array of string`

        - `ip_address: optional string or null`

        - `user_agent: optional string or null`

      - `FederatedActor object`

        An external identity asserted by a trusted provider — a cloud-provider
        gateway or a customer-registered federation issuer — acting without an
        Anthropic-provisioned account or service account.

        - `type: optional "federated_actor"`

          default: federated_actor

        - `provider: Aws or Azure or Gcp or Oidc`

          - `Aws object`

            Asserting party: the AWS account the organization is bound to.

            - `type: optional "aws"`

              default: aws

            - `account_id: string`

            - `signed_principal: string`

              The AWS-signed ARN of the IAM principal that requested the token.

          - `Azure object`

            Asserting party: the Azure subscription the organization is bound to.

            - `type: optional "azure"`

              default: azure

            - `subscription_id: string`

          - `Gcp object`

            Asserting party: the GCP project the organization is bound to.

            - `type: optional "gcp"`

              default: gcp

            - `project_number: string`

          - `Oidc object`

            Asserting party: a customer-registered OIDC federation issuer.

            - `type: optional "oidc"`

              default: oidc

            - `issuer: optional string or null`

              The federation issuer's URL. Null when the presented credential failed verification.

        - `ip_address: optional string or null`

        - `subject: optional string or null`

          The provider's verified identifier for the caller; its form depends on the provider.

        - `user_agent: optional string or null`

      - `AttestedDeviceActor object`

        An attested mobile device authenticated via Apple App Attest.

        - `type: optional "attested_device_actor"`

          default: attested_device_actor

        - `external_client_id: string`

        - `kid_hash: string`

        - `ip_address: optional string or null`

        - `user_agent: optional string or null`

    - `amount_minor_units: number`

      The amount of credit granted by this purchase, in the smallest unit of `currency` (for example, cents when `currency` is "USD").

    - `currency: string`

      ISO 4217 currency code for the purchase, for example "USD".

    - `purchase_path: "api_credits" or "unspecified" or "usage_credits"`

      Which kind of credit was purchased: `api_credits` for API Console prepaid credits, or `usage_credits` for extra usage credits on a subscription plan.

      - `"api_credits"`

      - `"unspecified"`

      - `"usage_credits"`

    - `id: optional string`

      Unique identifier for the activity, e.g. "activity_abcd1234".

    - `bundle_id: optional string or null`

      The predefined credit bundle that was purchased, when the purchase was of a bundle rather than a custom amount.

    - `created_at: optional string`

      When this activity occurred.

      format: date-time

    - `organization_id: optional string or null`

      ID of the organization this activity is associated with.

    - `organization_uuid: optional string or null`

      Organization UUID where the activity occurred. Null when the activity is not tied to an organization (for example, login and logout events or calls to the Compliance API).

    - `purchase_id: optional string or null`

      ID of the purchase that was paid, e.g. "cpur_01HX...".
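
    Because `amount_minor_units` is expressed in the smallest unit of `currency`, displaying it requires the number of decimal places that currency uses. A minimal sketch follows; the `formatCredits` helper is hypothetical, and the table holds only three ISO 4217 examples, which does not imply the API accepts all of them.

    ```typescript
    // Illustrative subset of ISO 4217 minor-unit digits (not a full table).
    const MINOR_DIGITS: Record<string, number | undefined> = {
      USD: 2, // 100 cents per dollar
      JPY: 0, // no minor unit
      KWD: 3, // 1000 fils per dinar
    };

    // Hypothetical helper: converts minor units to a display string.
    function formatCredits(amountMinorUnits: number, currency: string): string {
      const digits = MINOR_DIGITS[currency];
      if (digits === undefined) {
        // Fail loudly instead of guessing the scale of an unlisted currency.
        throw new Error(`No minor-unit digits known for ${currency}`);
      }
      const major = amountMinorUnits / Math.pow(10, digits);
      return `${major.toFixed(digits)} ${currency}`;
    }
    ```

    For example, `formatCredits(12345, "USD")` returns `"123.45 USD"`. When totaling purchases, sum the minor-unit amounts per currency and convert only for display.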

  - `PlatformServiceAccountArchived object`

    A service account was archived.

    - `type: optional "platform_service_account_archived"`

      default: platform_service_account_archived

    - `actor: APIActor or UserActor or UnauthenticatedUserActor or 9 more`

      - `APIActor object`

        - `type: optional "api_actor"`

          default: api_actor

        - `api_key_id: string`

        - `ip_address: string`

        - `user_agent: string`

      - `UserActor object`

        - `type: optional "user_actor"`

          default: user_actor

        - `email_address: string`

          format: email

        - `ip_address: string`

        - `user_agent: string`

        - `user_id: string`

      - `UnauthenticatedUserActor object`

        - `type: optional "unauthenticated_user_actor"`

          default: unauthenticated_user_actor

        - `ip_address: string`

        - `user_agent: string`

        - `unauthenticated_email_address: optional string or null`

          format: email

      - `AnthropicActor object`

        - `type: optional "anthropic_actor"`

          default: anthropic_actor

        - `email_address: optional string or null`

          format: email

      - `SystemActor object`

        Automated background processing performed by Anthropic systems, acting
        without a user or customer credential.

        - `type: optional "system_actor"`

          default: system_actor

        - `service: optional string or null`

          Name of the automated process that performed the action, when known.

      - `AgentActor object`

        An agent acting under its own identity rather than a user's.

        - `type: optional "agent_actor"`

          default: agent_actor

        - `agent_id: string`

          The agent's ID, such as "cagt_01HX...".

      - `AdminAPIKeyActor object`

        - `type: optional "admin_api_key_actor"`

          default: admin_api_key_actor

        - `admin_api_key_id: string`

        - `ip_address: string`

        - `user_agent: string`

      - `ServiceAccountActor object`

        - `type: optional "service_account_actor"`

          default: service_account_actor

        - `ip_address: string`

        - `service_account_id: string`

        - `user_agent: string`

      - `ScimDirectorySyncActor object`

        - `type: optional "scim_directory_sync_actor"`

          default: scim_directory_sync_actor

        - `directory_id: string`

        - `workos_event_id: string`

        - `idp_connection_type: optional string or null`

      - `FederatedIdentityActor object`

        A federated external workload authenticated via a verified OIDC token.

        Carries the verified issuer, subject, and audience claims from the
        presented JWT.

        - `type: optional "federated_identity_actor"`

          default: federated_identity_actor

        - `issuer: string`

        - `subject: string`

        - `audience: optional array of string`

        - `ip_address: optional string or null`

        - `user_agent: optional string or null`

      - `FederatedActor object`

        An external identity asserted by a trusted provider — a cloud-provider
        gateway or a customer-registered federation issuer — acting without an
        Anthropic-provisioned account or service account.

        - `type: optional "federated_actor"`

          default: federated_actor

        - `provider: Aws or Azure or Gcp or Oidc`

          - `Aws object`

            Asserting party: the AWS account the organization is bound to.

            - `type: optional "aws"`

              default: aws

            - `account_id: string`

            - `signed_principal: string`

              The AWS-signed ARN of the IAM principal that requested the token.

          - `Azure object`

            Asserting party: the Azure subscription the organization is bound to.

            - `type: optional "azure"`

              default: azure

            - `subscription_id: string`

          - `Gcp object`

            Asserting party: the GCP project the organization is bound to.

            - `type: optional "gcp"`

              default: gcp

            - `project_number: string`

          - `Oidc object`

            Asserting party: a customer-registered OIDC federation issuer.

            - `type: optional "oidc"`

              default: oidc

            - `issuer: optional string or null`

              The federation issuer's URL. Null when the presented credential failed verification.

        - `ip_address: optional string or null`

        - `subject: optional string or null`

          The provider's verified identifier for the caller; its form depends on the provider.

        - `user_agent: optional string or null`

      - `AttestedDeviceActor object`

        An attested mobile device authenticated via Apple App Attest.

        - `type: optional "attested_device_actor"`

          default: attested_device_actor

        - `external_client_id: string`

        - `kid_hash: string`

        - `ip_address: optional string or null`

        - `user_agent: optional string or null`

    - `service_account_id: string`

      Tagged ID of the archived service account.

    - `id: optional string`

      Unique identifier for the activity, e.g. "activity_abcd1234".

    - `created_at: optional string`

      When this activity occurred.

      format: date-time

    - `organization_id: optional string or null`

      ID of the organization this activity is associated with.

    - `organization_uuid: optional string or null`

      Organization UUID where the activity occurred. Null when the activity is not tied to an organization (for example, login and logout events or calls to the Compliance API).
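
    An activity's `type` value can be passed to the `activity_types[]` query parameter to narrow the feed, for example to service account archival. This sketch builds only the request path and assumes that array parameters are sent by repeating the key once per value; the `activitiesPath` helper is hypothetical.

    ```typescript
    // Hypothetical helper: builds the path and query string for a filtered request.
    function activitiesPath(activityTypes: string[], limit?: number): string {
      const key = encodeURIComponent("activity_types[]");
      // Assumption: the array parameter is repeated once per value.
      const parts = activityTypes.map((t) => `${key}=${encodeURIComponent(t)}`);
      if (limit !== undefined) parts.push(`limit=${limit}`);
      const query = parts.join("&");
      return "/v1/compliance/activities" + (query ? `?${query}` : "");
    }

    // Path that requests only service account archival activities.
    const archivedPath = activitiesPath(["platform_service_account_archived"]);
    ```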

  - `PlatformServiceAccountCreated object`

    A service account was created.

    - `type: optional "platform_service_account_created"`

      default: platform_service_account_created

    - `actor: APIActor or UserActor or UnauthenticatedUserActor or 9 more`

      - `APIActor object`

        - `type: optional "api_actor"`

          default: api_actor

        - `api_key_id: string`

        - `ip_address: string`

        - `user_agent: string`

      - `UserActor object`

        - `type: optional "user_actor"`

          default: user_actor

        - `email_address: string`

          format: email

        - `ip_address: string`

        - `user_agent: string`

        - `user_id: string`

      - `UnauthenticatedUserActor object`

        - `type: optional "unauthenticated_user_actor"`

          default: unauthenticated_user_actor

        - `ip_address: string`

        - `user_agent: string`

        - `unauthenticated_email_address: optional string or null`

          format: email

      - `AnthropicActor object`

        - `type: optional "anthropic_actor"`

          default: anthropic_actor

        - `email_address: optional string or null`

          format: email

      - `SystemActor object`

        Automated background processing performed by Anthropic systems, acting
        without a user or customer credential.

        - `type: optional "system_actor"`

          default: system_actor

        - `service: optional string or null`

          Name of the automated process that performed the action, when known.

      - `AgentActor object`

        An agent acting under its own identity rather than a user's.

        - `type: optional "agent_actor"`

          default: agent_actor

        - `agent_id: string`

          The agent's ID, such as "cagt_01HX...".

      - `AdminAPIKeyActor object`

        - `type: optional "admin_api_key_actor"`

          default: admin_api_key_actor

        - `admin_api_key_id: string`

        - `ip_address: string`

        - `user_agent: string`

      - `ServiceAccountActor object`

        - `type: optional "service_account_actor"`

          default: service_account_actor

        - `ip_address: string`

        - `service_account_id: string`

        - `user_agent: string`

      - `ScimDirectorySyncActor object`

        - `type: optional "scim_directory_sync_actor"`

          default: scim_directory_sync_actor

        - `directory_id: string`

        - `workos_event_id: string`

        - `idp_connection_type: optional string or null`

      - `FederatedIdentityActor object`

        A federated external workload authenticated via a verified OIDC token.

        Carries the verified issuer, subject, and audience claims from the
        presented JWT.

        - `type: optional "federated_identity_actor"`

          default: federated_identity_actor

        - `issuer: string`

        - `subject: string`

        - `audience: optional array of string`

        - `ip_address: optional string or null`

        - `user_agent: optional string or null`

      - `FederatedActor object`

        An external identity asserted by a trusted provider — a cloud-provider
        gateway or a customer-registered federation issuer — acting without an
        Anthropic-provisioned account or service account.

        - `type: optional "federated_actor"`

          default: federated_actor

        - `provider: Aws or Azure or Gcp or Oidc`

          - `Aws object`

            Asserting party: the AWS account the organization is bound to.

            - `type: optional "aws"`

              default: aws

            - `account_id: string`

            - `signed_principal: string`

              The AWS-signed ARN of the IAM principal that requested the token.

          - `Azure object`

            Asserting party: the Azure subscription the organization is bound to.

            - `type: optional "azure"`

              default: azure

            - `subscription_id: string`

          - `Gcp object`

            Asserting party: the GCP project the organization is bound to.

            - `type: optional "gcp"`

              default: gcp

            - `project_number: string`

          - `Oidc object`

            Asserting party: a customer-registered OIDC federation issuer.

            - `type: optional "oidc"`

              default: oidc

            - `issuer: optional string or null`

              The federation issuer's URL. Null when the presented credential failed verification.

        - `ip_address: optional string or null`

        - `subject: optional string or null`

          The provider's verified identifier for the caller; its form depends on the provider.

        - `user_agent: optional string or null`

      - `AttestedDeviceActor object`

        An attested mobile device authenticated via Apple App Attest.

        - `type: optional "attested_device_actor"`

          default: attested_device_actor

        - `external_client_id: string`

        - `kid_hash: string`

        - `ip_address: optional string or null`

        - `user_agent: optional string or null`

    - `organization_role: string`

      Organization role the service account was created with, typically "admin" or "developer". An unrecognized role is recorded verbatim.

    - `service_account_id: string`

      Tagged ID of the created service account, e.g. "svac_...".

    - `id: optional string`

      Unique identifier for the activity, e.g. "activity_abcd1234".

    - `created_at: optional string`

      When this activity occurred.

      format: date-time

    - `organization_id: optional string or null`

      ID of the organization this activity is associated with.

    - `organization_uuid: optional string or null`

      Organization UUID where the activity occurred. Null when the activity is not tied to an organization (for example, login and logout events or calls to the Compliance API).
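
    Since `organization_role` is an open string rather than a fixed enum, consumers should expect values other than "admin" and "developer". The sketch below shows one way to handle that; the review policy (flag admins and any unrecognized role) and the `accountsToReview` helper are assumptions for illustration.

    ```typescript
    // Hypothetical subset of the PlatformServiceAccountCreated fields.
    interface ServiceAccountCreated {
      service_account_id: string;
      organization_role: string; // open string, may hold unrecognized roles
    }

    // Hypothetical policy: only "developer" accounts skip review, so admins
    // and unrecognized roles are both returned.
    function accountsToReview(activities: ServiceAccountCreated[]): string[] {
      return activities
        .filter((a) => a.organization_role !== "developer")
        .map((a) => a.service_account_id);
    }
    ```

    Allow-listing the known low-privilege role, rather than matching on "admin", keeps an unexpected role from passing unnoticed.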

  - `PlatformServiceAccountUpdated object`

    A service account was updated.

    - `type: optional "platform_service_account_updated"`

      default: platform_service_account_updated

    - `actor: APIActor or UserActor or UnauthenticatedUserActor or 9 more`

      - `APIActor object`

        - `type: optional "api_actor"`

          default: api_actor

        - `api_key_id: string`

        - `ip_address: string`

        - `user_agent: string`

      - `UserActor object`

        - `type: optional "user_actor"`

          default: user_actor

        - `email_address: string`

          format: email

        - `ip_address: string`

        - `user_agent: string`

        - `user_id: string`

      - `UnauthenticatedUserActor object`

        - `type: optional "unauthenticated_user_actor"`

          default: unauthenticated_user_actor

        - `ip_address: string`

        - `user_agent: string`

        - `unauthenticated_email_address: optional string or null`

          format: email

      - `AnthropicActor object`

        - `type: optional "anthropic_actor"`

          default: anthropic_actor

        - `email_address: optional string or null`

          format: email

      - `SystemActor object`

        Automated background processing performed by Anthropic systems, acting
        without a user or customer credential.

        - `type: optional "system_actor"`

          default: system_actor

        - `service: optional string or null`

          Name of the automated process that performed the action, when known.

      - `AgentActor object`

        An agent acting under its own identity rather than a user's.

        - `type: optional "agent_actor"`

          default: agent_actor

        - `agent_id: string`

          The agent's ID, such as "cagt_01HX...".

      - `AdminAPIKeyActor object`

        - `type: optional "admin_api_key_actor"`

          default: admin_api_key_actor

        - `admin_api_key_id: string`

        - `ip_address: string`

        - `user_agent: string`

      - `ServiceAccountActor object`

        - `type: optional "service_account_actor"`

          default: service_account_actor

        - `ip_address: string`

        - `service_account_id: string`

        - `user_agent: string`

      - `ScimDirectorySyncActor object`

        - `type: optional "scim_directory_sync_actor"`

          default: scim_directory_sync_actor

        - `directory_id: string`

        - `workos_event_id: string`

        - `idp_connection_type: optional string or null`

      - `FederatedIdentityActor object`

        A federated external workload authenticated via a verified OIDC token.

        Carries the verified issuer, subject, and audience claims from the
        presented JWT.

        - `type: optional "federated_identity_actor"`

          default: federated_identity_actor

        - `issuer: string`

        - `subject: string`

        - `audience: optional array of string`

        - `ip_address: optional string or null`

        - `user_agent: optional string or null`

      - `FederatedActor object`

        An external identity asserted by a trusted provider (a cloud-provider
        gateway or a customer-registered federation issuer) that acts without
        an Anthropic-provisioned account or service account.

        - `type: optional "federated_actor"`

          default: federated_actor

        - `provider: Aws or Azure or Gcp or Oidc`

          - `Aws object`

            Asserting party: the AWS account the organization is bound to.

            - `type: optional "aws"`

              default: aws

            - `account_id: string`

            - `signed_principal: string`

              The AWS-signed ARN of the IAM principal that requested the token.

          - `Azure object`

            Asserting party: the Azure subscription the organization is bound to.

            - `type: optional "azure"`

              default: azure

            - `subscription_id: string`

          - `Gcp object`

            Asserting party: the GCP project the organization is bound to.

            - `type: optional "gcp"`

              default: gcp

            - `project_number: string`

          - `Oidc object`

            Asserting party: a customer-registered OIDC federation issuer.

            - `type: optional "oidc"`

              default: oidc

            - `issuer: optional string or null`

              The federation issuer's URL. Null when the presented credential failed verification.

        - `ip_address: optional string or null`

        - `subject: optional string or null`

          The provider's verified identifier for the caller; its form depends on the provider.

        - `user_agent: optional string or null`

      - `AttestedDeviceActor object`

        An attested mobile device authenticated via Apple App Attest.

        - `type: optional "attested_device_actor"`

          default: attested_device_actor

        - `external_client_id: string`

        - `kid_hash: string`

        - `ip_address: optional string or null`

        - `user_agent: optional string or null`

    - `service_account_id: string`

      Tagged ID of the updated service account.

    - `id: optional string`

      Unique identifier for the activity, e.g. "activity_abcd1234".

    - `created_at: optional string`

      When this activity occurred.

      format: date-time

    - `organization_id: optional string or null`

      ID of the organization this activity is associated with.

    - `organization_uuid: optional string or null`

      UUID of the organization where the activity occurred. Null when the activity is not tied to an organization (for example, login and logout events or calls to the Compliance API).

    - `updates: optional array of object`

      The field-level changes applied in this update.

      - `type: "description" or "organization_role" or "unspecified"`

        The service account field that changed.

        - `"description"`

        - `"organization_role"`

        - `"unspecified"`

      - `current_value: string`

        Field value immediately after this change.

      - `previous_value: string`

        Field value immediately before this change.
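
Each entry in `updates` pairs a changed field with its previous and current values, which lends itself to a one-line-per-change audit summary. This is a minimal sketch, assuming a decoded activity `dict`; the `describe_updates` helper, the output format, and the sample values are hypothetical.

```python
def describe_updates(activity: dict) -> list:
    """Hypothetical helper: render each field-level change as one line."""
    lines = []
    # `updates` is optional, so fall back to an empty list when it is absent.
    for change in activity.get("updates") or []:
        field = change["type"]
        before = change["previous_value"]
        after = change["current_value"]
        lines.append(f"{field}: {before!r} -> {after!r}")
    return lines


# Placeholder activity containing only the fields this sketch needs.
sample = {
    "type": "platform_service_account_updated",
    "service_account_id": "svac_example",
    "updates": [
        {
            "type": "organization_role",
            "previous_value": "developer",
            "current_value": "admin",
        }
    ],
}
print(describe_updates(sample))
# ["organization_role: 'developer' -> 'admin'"]
```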

  - `PlatformServiceAccountWorkspaceMemberAdded object`

    A service account was added as a member of a workspace.

    - `type: optional "platform_service_account_workspace_member_added"`

      default: platform_service_account_workspace_member_added

    - `actor: APIActor or UserActor or UnauthenticatedUserActor or 9 more`

      - `APIActor object`

        - `type: optional "api_actor"`

          default: api_actor

        - `api_key_id: string`

        - `ip_address: string`

        - `user_agent: string`

      - `UserActor object`

        - `type: optional "user_actor"`

          default: user_actor

        - `email_address: string`

          format: email

        - `ip_address: string`

        - `user_agent: string`

        - `user_id: string`

      - `UnauthenticatedUserActor object`

        - `type: optional "unauthenticated_user_actor"`

          default: unauthenticated_user_actor

        - `ip_address: string`

        - `user_agent: string`

        - `unauthenticated_email_address: optional string or null`

          format: email

      - `AnthropicActor object`

        - `type: optional "anthropic_actor"`

          default: anthropic_actor

        - `email_address: optional string or null`

          format: email

      - `SystemActor object`

        Automated background processing performed by Anthropic systems, acting
        without a user or customer credential.

        - `type: optional "system_actor"`

          default: system_actor

        - `service: optional string or null`

          Name of the automated process that performed the action, when known.

      - `AgentActor object`

        An agent acting under its own identity rather than a user's.

        - `type: optional "agent_actor"`

          default: agent_actor

        - `agent_id: string`

          The agent's ID, such as "cagt_01HX...".

      - `AdminAPIKeyActor object`

        - `type: optional "admin_api_key_actor"`

          default: admin_api_key_actor

        - `admin_api_key_id: string`

        - `ip_address: string`

        - `user_agent: string`

      - `ServiceAccountActor object`

        - `type: optional "service_account_actor"`

          default: service_account_actor

        - `ip_address: string`

        - `service_account_id: string`

        - `user_agent: string`

      - `ScimDirectorySyncActor object`

        - `type: optional "scim_directory_sync_actor"`

          default: scim_directory_sync_actor

        - `directory_id: string`

        - `workos_event_id: string`

        - `idp_connection_type: optional string or null`

      - `FederatedIdentityActor object`

        A federated external workload authenticated via a verified OIDC token.

        Carries the verified issuer, subject, and audience claims from the
        presented JWT.

        - `type: optional "federated_identity_actor"`

          default: federated_identity_actor

        - `issuer: string`

        - `subject: string`

        - `audience: optional array of string`

        - `ip_address: optional string or null`

        - `user_agent: optional string or null`

      - `FederatedActor object`

        An external identity asserted by a trusted provider (a cloud-provider
        gateway or a customer-registered federation issuer) that acts without
        an Anthropic-provisioned account or service account.

        - `type: optional "federated_actor"`

          default: federated_actor

        - `provider: Aws or Azure or Gcp or Oidc`

          - `Aws object`

            Asserting party: the AWS account the organization is bound to.

            - `type: optional "aws"`

              default: aws

            - `account_id: string`

            - `signed_principal: string`

              The AWS-signed ARN of the IAM principal that requested the token.

          - `Azure object`

            Asserting party: the Azure subscription the organization is bound to.

            - `type: optional "azure"`

              default: azure

            - `subscription_id: string`

          - `Gcp object`

            Asserting party: the GCP project the organization is bound to.

            - `type: optional "gcp"`

              default: gcp

            - `project_number: string`

          - `Oidc object`

            Asserting party: a customer-registered OIDC federation issuer.

            - `type: optional "oidc"`

              default: oidc

            - `issuer: optional string or null`

              The federation issuer's URL. Null when the presented credential failed verification.

        - `ip_address: optional string or null`

        - `subject: optional string or null`

          The provider's verified identifier for the caller; its form depends on the provider.

        - `user_agent: optional string or null`

      - `AttestedDeviceActor object`

        An attested mobile device authenticated via Apple App Attest.

        - `type: optional "attested_device_actor"`

          default: attested_device_actor

        - `external_client_id: string`

        - `kid_hash: string`

        - `ip_address: optional string or null`

        - `user_agent: optional string or null`

    - `service_account_id: string`

      Tagged ID of the service account.

    - `workspace_id: string`

      Tagged ID of the workspace.

    - `id: optional string`

      Unique identifier for the activity, e.g. "activity_abcd1234".

    - `created_at: optional string`

      When this activity occurred.

      format: date-time

    - `organization_id: optional string or null`

      ID of the organization this activity is associated with.

    - `organization_uuid: optional string or null`

      UUID of the organization where the activity occurred. Null when the activity is not tied to an organization (for example, login and logout events or calls to the Compliance API).

    - `workspace_role: optional string or null`

      Role the service account was given in the workspace, for example "workspace_developer".
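
The `actor` field is a union of twelve object types, each identified by its `type` value and carrying different fields. One way to get a uniform label is to dispatch on `type`, as in this minimal sketch. The `actor_label` helper, the choice of which field best identifies each actor, and the label format are assumptions; the type and field names come from the schema above.

```python
# Assumption: the field chosen here is a reasonable identifier for each actor type.
ACTOR_ID_FIELDS = {
    "api_actor": "api_key_id",
    "user_actor": "user_id",
    "unauthenticated_user_actor": "unauthenticated_email_address",
    "anthropic_actor": "email_address",
    "system_actor": "service",
    "agent_actor": "agent_id",
    "admin_api_key_actor": "admin_api_key_id",
    "service_account_actor": "service_account_id",
    "scim_directory_sync_actor": "directory_id",
    "federated_identity_actor": "subject",
    "federated_actor": "subject",
    "attested_device_actor": "external_client_id",
}

# Assumption: the field chosen here identifies each FederatedActor provider.
PROVIDER_ID_FIELDS = {
    "aws": "account_id",
    "azure": "subscription_id",
    "gcp": "project_number",
    "oidc": "issuer",
}


def actor_label(actor: dict) -> str:
    """Hypothetical helper: build a short label for any actor variant."""
    # `type` is optional in the schema, so guard against it being absent.
    kind = actor.get("type", "unknown")
    field = ACTOR_ID_FIELDS.get(kind)
    identity = actor.get(field) if field else None
    # Several identifier fields are nullable; "?" marks a missing value.
    label = f"{kind}:{identity or '?'}"
    if kind == "federated_actor":
        provider = actor["provider"]
        name = provider.get("type", "unknown")
        provider_field = PROVIDER_ID_FIELDS.get(name)
        reference = provider.get(provider_field) if provider_field else None
        label += f" via {name}:{reference or '?'}"
    return label


print(actor_label({"type": "system_actor", "service": None}))
# system_actor:?
```

Falling back to a placeholder rather than raising keeps the sketch usable when a nullable field is null or an unfamiliar `type` appears.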

  - `PlatformServiceAccountWorkspaceMemberRemoved object`

    A service account was removed from a workspace.

    - `type: optional "platform_service_account_workspace_member_removed"`

      default: platform_service_account_workspace_member_removed

    - `actor: APIActor or UserActor or UnauthenticatedUserActor or 9 more`

      - `APIActor object`

        - `type: optional "api_actor"`

          default: api_actor

        - `api_key_id: string`

        - `ip_address: string`

        - `user_agent: string`

      - `UserActor object`

        - `type: optional "user_actor"`

          default: user_actor

        - `email_address: string`

          format: email

        - `ip_address: string`

        - `user_agent: string`

        - `user_id: string`

      - `UnauthenticatedUserActor object`

        - `type: optional "unauthenticated_user_actor"`

          default: unauthenticated_user_actor

        - `ip_address: string`

        - `user_agent: string`

        - `unauthenticated_email_address: optional string or null`

          format: email

      - `AnthropicActor object`

        - `type: optional "anthropic_actor"`

          default: anthropic_actor

        - `email_address: optional string or null`

          format: email

      - `SystemActor object`

        Automated background processing performed by Anthropic systems, acting
        without a user or customer credential.

        - `type: optional "system_actor"`

          default: system_actor

        - `service: optional string or null`

          Name of the automated process that performed the action, when known.

      - `AgentActor object`

        An agent acting under its own identity rather than a user's.

        - `type: optional "agent_actor"`

          default: agent_actor

        - `agent_id: string`

          The agent's ID, such as "cagt_01HX...".

      - `AdminAPIKeyActor object`

        - `type: optional "admin_api_key_actor"`

          default: admin_api_key_actor

        - `admin_api_key_id: string`

        - `ip_address: string`

        - `user_agent: string`

      - `ServiceAccountActor object`

        - `type: optional "service_account_actor"`

          default: service_account_actor

        - `ip_address: string`

        - `service_account_id: string`

        - `user_agent: string`

      - `ScimDirectorySyncActor object`

        - `type: optional "scim_directory_sync_actor"`

          default: scim_directory_sync_actor

        - `directory_id: string`

        - `workos_event_id: string`

        - `idp_connection_type: optional string or null`

      - `FederatedIdentityActor object`

        A federated external workload authenticated via a verified OIDC token.

        Carries the verified issuer, subject, and audience claims from the
        presented JWT.

        - `type: optional "federated_identity_actor"`

          default: federated_identity_actor

        - `issuer: string`

        - `subject: string`

        - `audience: optional array of string`

        - `ip_address: optional string or null`

        - `user_agent: optional string or null`

      - `FederatedActor object`

        An external identity asserted by a trusted provider (a cloud-provider
        gateway or a customer-registered federation issuer) that acts without
        an Anthropic-provisioned account or service account.

        - `type: optional "federated_actor"`

          default: federated_actor

        - `provider: Aws or Azure or Gcp or Oidc`

          - `Aws object`

            Asserting party: the AWS account the organization is bound to.

            - `type: optional "aws"`

              default: aws

            - `account_id: string`

            - `signed_principal: string`

              The AWS-signed ARN of the IAM principal that requested the token.

          - `Azure object`

            Asserting party: the Azure subscription the organization is bound to.

            - `type: optional "azure"`

              default: azure

            - `subscription_id: string`

          - `Gcp object`

            Asserting party: the GCP project the organization is bound to.

            - `type: optional "gcp"`

              default: gcp

            - `project_number: string`

          - `Oidc object`

            Asserting party: a customer-registered OIDC federation issuer.

            - `type: optional "oidc"`

              default: oidc

            - `issuer: optional string or null`

              The federation issuer's URL. Null when the presented credential failed verification.

        - `ip_address: optional string or null`

        - `subject: optional string or null`

          The provider's verified identifier for the caller; its form depends on the provider.

        - `user_agent: optional string or null`

      - `AttestedDeviceActor object`

        An attested mobile device authenticated via Apple App Attest.

        - `type: optional "attested_device_actor"`

          default: attested_device_actor

        - `external_client_id: string`

        - `kid_hash: string`

        - `ip_address: optional string or null`

        - `user_agent: optional string or null`

    - `service_account_id: string`

      Tagged ID of the service account.

    - `workspace_id: string`

      Tagged ID of the workspace.

    - `id: optional string`

      Unique identifier for the activity, e.g. "activity_abcd1234".

    - `created_at: optional string`

      When this activity occurred.

      format: date-time

    - `organization_id: optional string or null`

      ID of the organization this activity is associated with.

    - `organization_uuid: optional string or null`

      UUID of the organization where the activity occurred. Null when the activity is not tied to an organization (for example, login and logout events or calls to the Compliance API).
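
The member-added and member-removed activities share `workspace_id` and `service_account_id`, so replaying them in time order gives an approximate view of workspace membership. This minimal sketch assumes `created_at` is an ISO 8601 timestamp with a UTC offset or a trailing `Z`; the `replay_memberships` and `parse_time` helpers and the sample IDs are hypothetical.

```python
from datetime import datetime

ADDED = "platform_service_account_workspace_member_added"
REMOVED = "platform_service_account_workspace_member_removed"


def parse_time(value: str) -> datetime:
    """Hypothetical helper; assumes an ISO 8601 string with an offset or "Z"."""
    return datetime.fromisoformat(value.replace("Z", "+00:00"))


def replay_memberships(activities: list) -> dict:
    """Hypothetical helper: map (workspace, service account) to its role."""
    # `created_at` is optional; undated activities cannot be ordered, so skip them.
    relevant = [
        a for a in activities
        if a.get("type") in (ADDED, REMOVED) and a.get("created_at")
    ]
    members = {}
    for activity in sorted(relevant, key=lambda a: parse_time(a["created_at"])):
        key = (activity["workspace_id"], activity["service_account_id"])
        if activity["type"] == ADDED:
            # `workspace_role` may be null or absent.
            members[key] = activity.get("workspace_role")
        else:
            members.pop(key, None)
    return members


# Placeholder activities, deliberately listed out of order.
sample = [
    {"type": REMOVED, "workspace_id": "ws_a", "service_account_id": "svac_1",
     "created_at": "2025-01-02T00:00:00Z"},
    {"type": ADDED, "workspace_id": "ws_a", "service_account_id": "svac_1",
     "created_at": "2025-01-01T00:00:00Z"},
    {"type": ADDED, "workspace_id": "ws_a", "service_account_id": "svac_2",
     "workspace_role": "workspace_developer", "created_at": "2025-01-03T00:00:00Z"},
]
print(replay_memberships(sample))
# {('ws_a', 'svac_2'): 'workspace_developer'}
```

The result only reflects the activities passed in, so memberships added before the fetched range would be missing.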

  - `PlatformServiceAccountWorkspaceMemberUpdated object`

    A service account's workspace membership role was updated.

    - `type: optional "platform_service_account_workspace_member_updated"`

      default: platform_service_account_workspace_member_updated

    - `actor: APIActor or UserActor or UnauthenticatedUserActor or 9 more`

      - `APIActor object`

        - `type: optional "api_actor"`

          default: api_actor

        - `api_key_id: string`

        - `ip_address: string`

        - `user_agent: string`

      - `UserActor object`

        - `type: optional "user_actor"`

          default: user_actor

        - `email_address: string`

          format: email

        - `ip_address: string`

        - `user_agent: string`

        - `user_id: string`

      - `UnauthenticatedUserActor object`

        - `type: optional "unauthenticated_user_actor"`

          default: unauthenticated_user_actor

        - `ip_address: string`

        - `user_agent: string`

        - `unauthenticated_email_address: optional string or null`

          format: email

      - `AnthropicActor object`

        - `type: optional "anthropic_actor"`

          default: anthropic_actor

        - `email_address: optional string or null`

          format: email

      - `SystemActor object`

        Automated background processing performed by Anthropic systems, acting
        without a user or customer credential.

        - `type: optional "system_actor"`

          default: system_actor

        - `service: optional string or null`

          Name of the automated process that performed the action, when known.

      - `AgentActor object`

        An agent acting under its own identity rather than a user's.

        - `type: optional "agent_actor"`

          default: agent_actor

        - `agent_id: string`

          The agent's ID, such as "cagt_01HX...".

      - `AdminAPIKeyActor object`

        - `type: optional "admin_api_key_actor"`

          default: admin_api_key_actor

        - `admin_api_key_id: string`

        - `ip_address: string`

        - `user_agent: string`

      - `ServiceAccountActor object`

        - `type: optional "service_account_actor"`

          default: service_account_actor

        - `ip_address: string`

        - `service_account_id: string`

        - `user_agent: string`

      - `ScimDirectorySyncActor object`

        - `type: optional "scim_directory_sync_actor"`

          default: scim_directory_sync_actor

        - `directory_id: string`

        - `workos_event_id: string`

        - `idp_connection_type: optional string or null`

      - `FederatedIdentityActor object`

        A federated external workload authenticated via a verified OIDC token.

        Carries the verified issuer, subject, and audience claims from the
        presented JWT.

        - `type: optional "federated_identity_actor"`

          default: federated_identity_actor

        - `issuer: string`

        - `subject: string`

        - `audience: optional array of string`

        - `ip_address: optional string or null`

        - `user_agent: optional string or null`

      - `FederatedActor object`

        An external identity asserted by a trusted provider (a cloud-provider
        gateway or a customer-registered federation issuer) that acts without
        an Anthropic-provisioned account or service account.

        - `type: optional "federated_actor"`

          default: federated_actor

        - `provider: Aws or Azure or Gcp or Oidc`

          - `Aws object`

            Asserting party: the AWS account the organization is bound to.

            - `type: optional "aws"`

              default: aws

            - `account_id: string`

            - `signed_principal: string`

              The AWS-signed ARN of the IAM principal that requested the token.

          - `Azure object`

            Asserting party: the Azure subscription the organization is bound to.

            - `type: optional "azure"`

              default: azure

            - `subscription_id: string`

          - `Gcp object`

            Asserting party: the GCP project the organization is bound to.

            - `type: optional "gcp"`

              default: gcp

            - `project_number: string`

          - `Oidc object`

            Asserting party: a customer-registered OIDC federation issuer.

            - `type: optional "oidc"`

              default: oidc

            - `issuer: optional string or null`

              The federation issuer's URL. Null when the presented credential failed verification.

        - `ip_address: optional string or null`

        - `subject: optional string or null`

          The provider's verified identifier for the caller; its form depends on the provider.

        - `user_agent: optional string or null`

      - `AttestedDeviceActor object`

        An attested mobile device authenticated via Apple App Attest.

        - `type: optional "attested_device_actor"`

          default: attested_device_actor

        - `external_client_id: string`

        - `kid_hash: string`

        - `ip_address: optional string or null`

        - `user_agent: optional string or null`

    - `service_account_id: string`

      Tagged ID of the service account.

    - `workspace_id: string`

      Tagged ID of the workspace.

    - `id: optional string`

      Unique identifier for the activity, e.g. "activity_abcd1234".

    - `created_at: optional string`

      When this activity occurred.

      format: date-time

    - `organization_id: optional string or null`

      ID of the organization this activity is associated with.

    - `organization_uuid: optional string or null`

      UUID of the organization where the activity occurred. Null when the activity is not tied to an organization (for example, login and logout events or calls to the Compliance API).

    - `updates: optional array of object`

      The field-level changes applied in this update.

      - `type: "unspecified" or "workspace_role"`

        The field of the service account's workspace membership that changed.

        - `"unspecified"`

        - `"workspace_role"`

      - `current_value: string`

        Field value immediately after this change.

      - `previous_value: string`

        Field value immediately before this change.
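
Since each change records `previous_value`, a client that tracks roles locally can compare it with its stored role to notice a change it may have missed. A minimal sketch, assuming roles are kept in a `dict` keyed by workspace and service account; the `apply_role_update` helper and the sample IDs are hypothetical.

```python
def apply_role_update(roles: dict, activity: dict) -> bool:
    """Hypothetical helper: apply role changes in place.

    Returns False if a stored role disagreed with `previous_value`.
    """
    key = (activity["workspace_id"], activity["service_account_id"])
    consistent = True
    for change in activity.get("updates") or []:
        # Ignore "unspecified" entries; only role changes are tracked here.
        if change["type"] != "workspace_role":
            continue
        if key in roles and roles[key] != change["previous_value"]:
            consistent = False
        roles[key] = change["current_value"]
    return consistent


# Placeholder state and activity.
roles = {("wrkspc_a", "svac_1"): "workspace_developer"}
activity = {
    "workspace_id": "wrkspc_a",
    "service_account_id": "svac_1",
    "updates": [
        {
            "type": "workspace_role",
            "previous_value": "workspace_developer",
            "current_value": "workspace_admin",
        }
    ],
}
print(apply_role_update(roles, activity))
# True
```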

  - `PlatformSigningKeyCreated object`

    A new request-signing key was registered for the organization.

    - `type: optional "platform_signing_key_created"`

      default: platform_signing_key_created

    - `actor: APIActor or UserActor or UnauthenticatedUserActor or 9 more`

      - `APIActor object`

        - `type: optional "api_actor"`

          default: api_actor

        - `api_key_id: string`

        - `ip_address: string`

        - `user_agent: string`

      - `UserActor object`

        - `type: optional "user_actor"`

          default: user_actor

        - `email_address: string`

          format: email

        - `ip_address: string`

        - `user_agent: string`

        - `user_id: string`

      - `UnauthenticatedUserActor object`

        - `type: optional "unauthenticated_user_actor"`

          default: unauthenticated_user_actor

        - `ip_address: string`

        - `user_agent: string`

        - `unauthenticated_email_address: optional string or null`

          format: email

      - `AnthropicActor object`

        - `type: optional "anthropic_actor"`

          default: anthropic_actor

        - `email_address: optional string or null`

          format: email

      - `SystemActor object`

        Automated background processing performed by Anthropic systems, acting
        without a user or customer credential.

        - `type: optional "system_actor"`

          default: system_actor

        - `service: optional string or null`

          Name of the automated process that performed the action, when known.

      - `AgentActor object`

        An agent acting under its own identity rather than a user's.

        - `type: optional "agent_actor"`

          default: agent_actor

        - `agent_id: string`

          The agent's ID, such as "cagt_01HX...".

      - `AdminAPIKeyActor object`

        - `type: optional "admin_api_key_actor"`

          default: admin_api_key_actor

        - `admin_api_key_id: string`

        - `ip_address: string`

        - `user_agent: string`

      - `ServiceAccountActor object`

        - `type: optional "service_account_actor"`

          default: service_account_actor

        - `ip_address: string`

        - `service_account_id: string`

        - `user_agent: string`

      - `ScimDirectorySyncActor object`

        - `type: optional "scim_directory_sync_actor"`

          default: scim_directory_sync_actor

        - `directory_id: string`

        - `workos_event_id: string`

        - `idp_connection_type: optional string or null`

      - `FederatedIdentityActor object`

        A federated external workload authenticated via a verified OIDC token.

        Carries the verified issuer, subject, and audience claims from the
        presented JWT.

        - `type: optional "federated_identity_actor"`

          default: federated_identity_actor

        - `issuer: string`

        - `subject: string`

        - `audience: optional array of string`

        - `ip_address: optional string or null`

        - `user_agent: optional string or null`

      - `FederatedActor object`

        An external identity asserted by a trusted provider (a cloud-provider
        gateway or a customer-registered federation issuer) that acts without
        an Anthropic-provisioned account or service account.

        - `type: optional "federated_actor"`

          default: federated_actor

        - `provider: Aws or Azure or Gcp or Oidc`

          - `Aws object`

            Asserting party: the AWS account the organization is bound to.

            - `type: optional "aws"`

              default: aws

            - `account_id: string`

            - `signed_principal: string`

              The AWS-signed ARN of the IAM principal that requested the token.

          - `Azure object`

            Asserting party: the Azure subscription the organization is bound to.

            - `type: optional "azure"`

              default: azure

            - `subscription_id: string`

          - `Gcp object`

            Asserting party: the GCP project the organization is bound to.

            - `type: optional "gcp"`

              default: gcp

            - `project_number: string`

          - `Oidc object`

            Asserting party: a customer-registered OIDC federation issuer.

            - `type: optional "oidc"`

              default: oidc

            - `issuer: optional string or null`

              The federation issuer's URL. Null when the presented credential failed verification.

        - `ip_address: optional string or null`

        - `subject: optional string or null`

          The provider's verified identifier for the caller; its form depends on the provider.

        - `user_agent: optional string or null`

      - `AttestedDeviceActor object`

        An attested mobile device authenticated via Apple App Attest.

        - `type: optional "attested_device_actor"`

          default: attested_device_actor

        - `external_client_id: string`

        - `kid_hash: string`

        - `ip_address: optional string or null`

        - `user_agent: optional string or null`

    - `algorithm: string`

      The signing algorithm, e.g. "ecdsa-p256-sha256".

    - `key_backing_type: string`

      The backing type of the key ("IN_MEMORY" or "CLOUD_KMS").

    - `signing_key_id: string`

      Tagged ID of the created signing key.

    - `status: string`

      The initial status of the key ("ACTIVE" or "PENDING").

    - `id: optional string`

      Unique identifier for the activity, e.g. "activity_abcd1234".

    - `created_at: optional string`

      When this activity occurred.

      format: date-time

    - `organization_id: optional string or null`

      ID of the organization this activity is associated with.

    - `organization_uuid: optional string or null`

      UUID of the organization where the activity occurred. Null when the activity is not tied to an organization (for example, login and logout events or calls to the Compliance API).
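
The `key_backing_type` and `status` fields can drive simple checks on newly registered keys. This is a minimal sketch under an assumed policy that prefers `CLOUD_KMS` backing and tracks keys created as `PENDING`; the `signing_key_notes` helper, the policy, and the sample ID are hypothetical.

```python
def signing_key_notes(activity: dict) -> list:
    """Hypothetical helper: list follow-up notes for a newly created key."""
    key_id = activity["signing_key_id"]
    notes = []
    # Assumed policy: flag any key that is not backed by CLOUD_KMS.
    backing = activity["key_backing_type"]
    if backing != "CLOUD_KMS":
        notes.append(f"{key_id} is backed by {backing}")
    # `status` is the initial status only, not the key's current state.
    if activity["status"] == "PENDING":
        notes.append(f"{key_id} was created as PENDING")
    return notes


# Placeholder activity; "key_example" is not a real ID.
sample = {
    "type": "platform_signing_key_created",
    "algorithm": "ecdsa-p256-sha256",
    "key_backing_type": "IN_MEMORY",
    "signing_key_id": "key_example",
    "status": "PENDING",
}
print(signing_key_notes(sample))
# ['key_example is backed by IN_MEMORY', 'key_example was created as PENDING']
```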

  - `PlatformSigningKeyDeleted object`

    A signing key was permanently deleted.

    - `type: optional "platform_signing_key_deleted"`

      default: platform_signing_key_deleted

    - `actor: APIActor or UserActor or UnauthenticatedUserActor or 9 more`

      - `APIActor object`

        - `type: optional "api_actor"`

          default: api_actor

        - `api_key_id: string`

        - `ip_address: string`

        - `user_agent: string`

      - `UserActor object`

        - `type: optional "user_actor"`

          default: user_actor

        - `email_address: string`

          format: email

        - `ip_address: string`

        - `user_agent: string`

        - `user_id: string`

      - `UnauthenticatedUserActor object`

        - `type: optional "unauthenticated_user_actor"`

          default: unauthenticated_user_actor

        - `ip_address: string`

        - `user_agent: string`

        - `unauthenticated_email_address: optional string or null`

          format: email

      - `AnthropicActor object`

        - `type: optional "anthropic_actor"`

          default: anthropic_actor

        - `email_address: optional string or null`

          format: email

      - `SystemActor object`

        Automated background processing performed by Anthropic systems, acting
        without a user or customer credential.

        - `type: optional "system_actor"`

          default: system_actor

        - `service: optional string or null`

          Name of the automated process that performed the action, when known.

      - `AgentActor object`

        An agent acting under its own identity rather than a user's.

        - `type: optional "agent_actor"`

          default: agent_actor

        - `agent_id: string`

          The agent's ID, such as "cagt_01HX...".

      - `AdminAPIKeyActor object`

        - `type: optional "admin_api_key_actor"`

          default: admin_api_key_actor

        - `admin_api_key_id: string`

        - `ip_address: string`

        - `user_agent: string`

      - `ServiceAccountActor object`

        - `type: optional "service_account_actor"`

          default: service_account_actor

        - `ip_address: string`

        - `service_account_id: string`

        - `user_agent: string`

      - `ScimDirectorySyncActor object`

        - `type: optional "scim_directory_sync_actor"`

          default: scim_directory_sync_actor

        - `directory_id: string`

        - `workos_event_id: string`

        - `idp_connection_type: optional string or null`

      - `FederatedIdentityActor object`

        A federated external workload authenticated via a verified OIDC token.

        Carries the verified issuer, subject, and audience claims from the
        presented JWT.

        - `type: optional "federated_identity_actor"`

          default: federated_identity_actor

        - `issuer: string`

        - `subject: string`

        - `audience: optional array of string`

        - `ip_address: optional string or null`

        - `user_agent: optional string or null`

      - `FederatedActor object`

        An external identity asserted by a trusted provider — a cloud-provider
        gateway or a customer-registered federation issuer — acting without an
        Anthropic-provisioned account or service account.

        - `type: optional "federated_actor"`

          default: federated_actor

        - `provider: Aws or Azure or Gcp or Oidc`

          - `Aws object`

            Asserting party: the AWS account the organization is bound to.

            - `type: optional "aws"`

              default: aws

            - `account_id: string`

            - `signed_principal: string`

              The AWS-signed ARN of the IAM principal that requested the token.

          - `Azure object`

            Asserting party: the Azure subscription the organization is bound to.

            - `type: optional "azure"`

              default: azure

            - `subscription_id: string`

          - `Gcp object`

            Asserting party: the GCP project the organization is bound to.

            - `type: optional "gcp"`

              default: gcp

            - `project_number: string`

          - `Oidc object`

            Asserting party: a customer-registered OIDC federation issuer.

            - `type: optional "oidc"`

              default: oidc

            - `issuer: optional string or null`

              The federation issuer's URL. Null when the presented credential failed verification.

        - `ip_address: optional string or null`

        - `subject: optional string or null`

          The provider's verified identifier for the caller; its form depends on the provider.

        - `user_agent: optional string or null`

      - `AttestedDeviceActor object`

        An attested mobile device authenticated via Apple App Attest.

        - `type: optional "attested_device_actor"`

          default: attested_device_actor

        - `external_client_id: string`

        - `kid_hash: string`

        - `ip_address: optional string or null`

        - `user_agent: optional string or null`

    - `algorithm: string`

      The algorithm of the deleted key.

    - `key_backing_type: string`

      The backing type of the deleted key (`IN_MEMORY` or `CLOUD_KMS`).

    - `key_name: string`

      The name of the deleted key.

    - `signing_key_id: string`

      The tagged ID of the deleted signing key.

    - `id: optional string`

      Unique identifier for the activity, e.g. `activity_abcd1234`.

    - `created_at: optional string`

      When this activity occurred.

      format: date-time

    - `organization_id: optional string or null`

      ID of the organization this activity is associated with.

    - `organization_uuid: optional string or null`

      Organization UUID where the activity occurred. Null when the activity is not tied to an organization (for example, login and logout events or calls to the Compliance API).
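
    The `actor` field is a union keyed by `type`, and each variant carries a different identifying field. The following is a minimal sketch of turning any of the 12 variants into a readable audit label. The schema marks `type` optional with a default, so the sketch also handles a missing `type`. The helpers `describeProvider` and `describeActor`, the label formats, and the sample values are hypothetical.

    ```typescript
    // `type` is optional in the schema. Only the fields used below are typed.
    type Provider =
      | { type?: "aws"; account_id: string; signed_principal: string }
      | { type?: "azure"; subscription_id: string }
      | { type?: "gcp"; project_number: string }
      | { type?: "oidc"; issuer?: string | null };

    type Actor =
      | { type?: "api_actor"; api_key_id: string }
      | { type?: "user_actor"; email_address: string }
      | { type?: "unauthenticated_user_actor"; ip_address: string }
      | { type?: "anthropic_actor"; email_address?: string | null }
      | { type?: "system_actor"; service?: string | null }
      | { type?: "agent_actor"; agent_id: string }
      | { type?: "admin_api_key_actor"; admin_api_key_id: string }
      | { type?: "service_account_actor"; service_account_id: string }
      | { type?: "scim_directory_sync_actor"; directory_id: string }
      | { type?: "federated_identity_actor"; issuer: string; subject: string }
      | { type?: "federated_actor"; provider: Provider }
      | { type?: "attested_device_actor"; external_client_id: string };

    // Hypothetical helper: names the party that asserted a federated identity.
    function describeProvider(p: Provider): string {
      switch (p.type) {
        case "aws":
          return `aws:${p.signed_principal}`;
        case "azure":
          return `azure:${p.subscription_id}`;
        case "gcp":
          return `gcp:${p.project_number}`;
        case "oidc":
          // A null issuer means the presented credential failed verification.
          return `oidc:${p.issuer ?? "unverified"}`;
        default:
          return "unknown provider";
      }
    }

    // Hypothetical helper: picks one identifying field per actor variant.
    function describeActor(a: Actor): string {
      switch (a.type) {
        case "api_actor":
          return `API key ${a.api_key_id}`;
        case "user_actor":
          return `user ${a.email_address}`;
        case "unauthenticated_user_actor":
          return `unauthenticated user at ${a.ip_address}`;
        case "anthropic_actor":
          return `Anthropic ${a.email_address ?? "(no email)"}`;
        case "system_actor":
          return `system ${a.service ?? "(unknown service)"}`;
        case "agent_actor":
          return `agent ${a.agent_id}`;
        case "admin_api_key_actor":
          return `admin API key ${a.admin_api_key_id}`;
        case "service_account_actor":
          return `service account ${a.service_account_id}`;
        case "scim_directory_sync_actor":
          return `SCIM directory ${a.directory_id}`;
        case "federated_identity_actor":
          return `workload ${a.subject} from ${a.issuer}`;
        case "federated_actor":
          return `federated ${describeProvider(a.provider)}`;
        case "attested_device_actor":
          return `device ${a.external_client_id}`;
        default:
          // Reached for a missing `type` or one not listed above.
          return "unknown actor";
      }
    }

    // Sample value is a placeholder.
    console.log(describeActor({ type: "user_actor", email_address: "user@example.com" }));
    ```

    The `default` branch keeps the formatter from failing on an actor type it does not recognize.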

  - `PlatformSigningKeyRotated object`

    Activity logged when an in-memory signing key is rotated.

    - `type: optional "platform_signing_key_rotated"`

      default: platform_signing_key_rotated

    - `actor: APIActor or UserActor or UnauthenticatedUserActor or 9 more`

      - `APIActor object`

        - `type: optional "api_actor"`

          default: api_actor

        - `api_key_id: string`

        - `ip_address: string`

        - `user_agent: string`

      - `UserActor object`

        - `type: optional "user_actor"`

          default: user_actor

        - `email_address: string`

          format: email

        - `ip_address: string`

        - `user_agent: string`

        - `user_id: string`

      - `UnauthenticatedUserActor object`

        - `type: optional "unauthenticated_user_actor"`

          default: unauthenticated_user_actor

        - `ip_address: string`

        - `user_agent: string`

        - `unauthenticated_email_address: optional string or null`

          format: email

      - `AnthropicActor object`

        - `type: optional "anthropic_actor"`

          default: anthropic_actor

        - `email_address: optional string or null`

          format: email

      - `SystemActor object`

        Automated background processing performed by Anthropic systems, acting
        without a user or customer credential.

        - `type: optional "system_actor"`

          default: system_actor

        - `service: optional string or null`

          Name of the automated process that performed the action, when known.

      - `AgentActor object`

        An agent acting under its own identity rather than a user's.

        - `type: optional "agent_actor"`

          default: agent_actor

        - `agent_id: string`

          The agent's ID, such as "cagt_01HX...".

      - `AdminAPIKeyActor object`

        - `type: optional "admin_api_key_actor"`

          default: admin_api_key_actor

        - `admin_api_key_id: string`

        - `ip_address: string`

        - `user_agent: string`

      - `ServiceAccountActor object`

        - `type: optional "service_account_actor"`

          default: service_account_actor

        - `ip_address: string`

        - `service_account_id: string`

        - `user_agent: string`

      - `ScimDirectorySyncActor object`

        - `type: optional "scim_directory_sync_actor"`

          default: scim_directory_sync_actor

        - `directory_id: string`

        - `workos_event_id: string`

        - `idp_connection_type: optional string or null`

      - `FederatedIdentityActor object`

        A federated external workload authenticated via a verified OIDC token.

        Carries the verified issuer, subject, and audience claims from the
        presented JWT.

        - `type: optional "federated_identity_actor"`

          default: federated_identity_actor

        - `issuer: string`

        - `subject: string`

        - `audience: optional array of string`

        - `ip_address: optional string or null`

        - `user_agent: optional string or null`

      - `FederatedActor object`

        An external identity asserted by a trusted provider — a cloud-provider
        gateway or a customer-registered federation issuer — acting without an
        Anthropic-provisioned account or service account.

        - `type: optional "federated_actor"`

          default: federated_actor

        - `provider: Aws or Azure or Gcp or Oidc`

          - `Aws object`

            Asserting party: the AWS account the organization is bound to.

            - `type: optional "aws"`

              default: aws

            - `account_id: string`

            - `signed_principal: string`

              The AWS-signed ARN of the IAM principal that requested the token.

          - `Azure object`

            Asserting party: the Azure subscription the organization is bound to.

            - `type: optional "azure"`

              default: azure

            - `subscription_id: string`

          - `Gcp object`

            Asserting party: the GCP project the organization is bound to.

            - `type: optional "gcp"`

              default: gcp

            - `project_number: string`

          - `Oidc object`

            Asserting party: a customer-registered OIDC federation issuer.

            - `type: optional "oidc"`

              default: oidc

            - `issuer: optional string or null`

              The federation issuer's URL. Null when the presented credential failed verification.

        - `ip_address: optional string or null`

        - `subject: optional string or null`

          The provider's verified identifier for the caller; its form depends on the provider.

        - `user_agent: optional string or null`

      - `AttestedDeviceActor object`

        An attested mobile device authenticated via Apple App Attest.

        - `type: optional "attested_device_actor"`

          default: attested_device_actor

        - `external_client_id: string`

        - `kid_hash: string`

        - `ip_address: optional string or null`

        - `user_agent: optional string or null`

    - `algorithm: string`

      The algorithm of the new key.

    - `key_group_identifier: string`

      The key group identifier that links the old and new keys.

    - `new_signing_key_id: string`

      The tagged ID of the newly created key.

    - `old_signing_key_id: string`

      The tagged ID of the old, now expired key.

    - `id: optional string`

      Unique identifier for the activity, e.g. `activity_abcd1234`.

    - `created_at: optional string`

      When this activity occurred.

      format: date-time

    - `organization_id: optional string or null`

      ID of the organization this activity is associated with.

    - `organization_uuid: optional string or null`

      Organization UUID where the activity occurred. Null when the activity is not tied to an organization (for example, login and logout events or calls to the Compliance API).
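
    Each rotation links `old_signing_key_id` to `new_signing_key_id` within a `key_group_identifier`, so a set of rotation activities can be chained into a key's history. This is a minimal sketch, assuming each group forms a single unbroken chain. The helper `keyLineage` and the sample IDs are hypothetical.

    ```typescript
    // Only the fields needed to chain rotations are typed.
    interface SigningKeyRotation {
      key_group_identifier: string;
      old_signing_key_id: string;
      new_signing_key_id: string;
    }

    // Hypothetical helper: returns key IDs from oldest to newest for one group.
    function keyLineage(rotations: SigningKeyRotation[], group: string): string[] {
      const successor: Record<string, string> = {};
      const isReplacement: Record<string, boolean> = {};
      rotations
        .filter((r) => r.key_group_identifier === group)
        .forEach((r) => {
          successor[r.old_signing_key_id] = r.new_signing_key_id;
          isReplacement[r.new_signing_key_id] = true;
        });

      // The oldest key was rotated out but never appears as a new key.
      const roots = Object.keys(successor).filter((id) => !isReplacement[id]);
      // Assumption: one chain per group. Return nothing if that does not hold.
      if (roots.length !== 1) return [];

      const lineage = [roots[0]];
      let next = successor[roots[0]];
      // The indexOf check stops the walk if the data contains a cycle.
      while (next !== undefined && lineage.indexOf(next) === -1) {
        lineage.push(next);
        next = successor[next];
      }
      return lineage;
    }

    // Placeholder IDs, deliberately out of order.
    const sampleRotations: SigningKeyRotation[] = [
      { key_group_identifier: "group_1", old_signing_key_id: "key_b", new_signing_key_id: "key_c" },
      { key_group_identifier: "group_1", old_signing_key_id: "key_a", new_signing_key_id: "key_b" },
    ];
    console.log(keyLineage(sampleRotations, "group_1").join(" > ")); // key_a > key_b > key_c
    ```

    Following the ID links instead of timestamps means the result does not depend on `created_at`, which is optional.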

  - `PlatformSkillVersionContentDownloaded object`

    The content of a skill version was downloaded through the Skills API.

    - `type: optional "platform_skill_version_content_downloaded"`

      default: platform_skill_version_content_downloaded

    - `actor: APIActor or UserActor or UnauthenticatedUserActor or 9 more`

      - `APIActor object`

        - `type: optional "api_actor"`

          default: api_actor

        - `api_key_id: string`

        - `ip_address: string`

        - `user_agent: string`

      - `UserActor object`

        - `type: optional "user_actor"`

          default: user_actor

        - `email_address: string`

          format: email

        - `ip_address: string`

        - `user_agent: string`

        - `user_id: string`

      - `UnauthenticatedUserActor object`

        - `type: optional "unauthenticated_user_actor"`

          default: unauthenticated_user_actor

        - `ip_address: string`

        - `user_agent: string`

        - `unauthenticated_email_address: optional string or null`

          format: email

      - `AnthropicActor object`

        - `type: optional "anthropic_actor"`

          default: anthropic_actor

        - `email_address: optional string or null`

          format: email

      - `SystemActor object`

        Automated background processing performed by Anthropic systems, acting
        without a user or customer credential.

        - `type: optional "system_actor"`

          default: system_actor

        - `service: optional string or null`

          Name of the automated process that performed the action, when known.

      - `AgentActor object`

        An agent acting under its own identity rather than a user's.

        - `type: optional "agent_actor"`

          default: agent_actor

        - `agent_id: string`

          The agent's ID, such as "cagt_01HX...".

      - `AdminAPIKeyActor object`

        - `type: optional "admin_api_key_actor"`

          default: admin_api_key_actor

        - `admin_api_key_id: string`

        - `ip_address: string`

        - `user_agent: string`

      - `ServiceAccountActor object`

        - `type: optional "service_account_actor"`

          default: service_account_actor

        - `ip_address: string`

        - `service_account_id: string`

        - `user_agent: string`

      - `ScimDirectorySyncActor object`

        - `type: optional "scim_directory_sync_actor"`

          default: scim_directory_sync_actor

        - `directory_id: string`

        - `workos_event_id: string`

        - `idp_connection_type: optional string or null`

      - `FederatedIdentityActor object`

        A federated external workload authenticated via a verified OIDC token.

        Carries the verified issuer, subject, and audience claims from the
        presented JWT.

        - `type: optional "federated_identity_actor"`

          default: federated_identity_actor

        - `issuer: string`

        - `subject: string`

        - `audience: optional array of string`

        - `ip_address: optional string or null`

        - `user_agent: optional string or null`

      - `FederatedActor object`

        An external identity asserted by a trusted provider — a cloud-provider
        gateway or a customer-registered federation issuer — acting without an
        Anthropic-provisioned account or service account.

        - `type: optional "federated_actor"`

          default: federated_actor

        - `provider: Aws or Azure or Gcp or Oidc`

          - `Aws object`

            Asserting party: the AWS account the organization is bound to.

            - `type: optional "aws"`

              default: aws

            - `account_id: string`

            - `signed_principal: string`

              The AWS-signed ARN of the IAM principal that requested the token.

          - `Azure object`

            Asserting party: the Azure subscription the organization is bound to.

            - `type: optional "azure"`

              default: azure

            - `subscription_id: string`

          - `Gcp object`

            Asserting party: the GCP project the organization is bound to.

            - `type: optional "gcp"`

              default: gcp

            - `project_number: string`

          - `Oidc object`

            Asserting party: a customer-registered OIDC federation issuer.

            - `type: optional "oidc"`

              default: oidc

            - `issuer: optional string or null`

              The federation issuer's URL. Null when the presented credential failed verification.

        - `ip_address: optional string or null`

        - `subject: optional string or null`

          The provider's verified identifier for the caller; its form depends on the provider.

        - `user_agent: optional string or null`

      - `AttestedDeviceActor object`

        An attested mobile device authenticated via Apple App Attest.

        - `type: optional "attested_device_actor"`

          default: attested_device_actor

        - `external_client_id: string`

        - `kid_hash: string`

        - `ip_address: optional string or null`

        - `user_agent: optional string or null`

    - `skill_id: string`

      The tagged ID of the skill.

    - `version: string`

      The version of the skill whose content was downloaded.

    - `id: optional string`

      Unique identifier for the activity, e.g. `activity_abcd1234`.

    - `created_at: optional string`

      When this activity occurred.

      format: date-time

    - `organization_id: optional string or null`

      ID of the organization this activity is associated with.

    - `organization_uuid: optional string or null`

      Organization UUID where the activity occurred. Null when the activity is not tied to an organization (for example, login and logout events or calls to the Compliance API).
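
    The downloaded skill version is identified by the pair of `skill_id` and `version`. The following is a minimal sketch that tallies downloads per skill version from a mixed list of activities, skipping any activity without a `type`. The helper `countDownloads`, the `skill@version` key format, and the sample values are hypothetical.

    ```typescript
    // Loose shape: activities of other types may not carry skill fields.
    interface ActivityRecord {
      type?: string;
      skill_id?: string;
      version?: string;
    }

    // Hypothetical helper: counts content downloads per skill version.
    function countDownloads(activities: ActivityRecord[]): Record<string, number> {
      const counts: Record<string, number> = {};
      activities
        // `type` is optional; activities without it are skipped.
        .filter((a) => a.type === "platform_skill_version_content_downloaded")
        .forEach((a) => {
          const key = `${a.skill_id}@${a.version}`;
          counts[key] = (counts[key] ?? 0) + 1;
        });
      return counts;
    }

    // Placeholder activities; the third is a different type and is ignored.
    const sampleActivities: ActivityRecord[] = [
      { type: "platform_skill_version_content_downloaded", skill_id: "skill_a", version: "1" },
      { type: "platform_skill_version_content_downloaded", skill_id: "skill_a", version: "1" },
      { type: "platform_skill_version_created", skill_id: "skill_a", version: "2" },
    ];
    console.log(countDownloads(sampleActivities));
    ```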

  - `PlatformSkillVersionCreated object`

    Activity logged when a skill version is created via `POST /v1/skills/{skill_id}/versions`.

    - `type: optional "platform_skill_version_created"`

      default: platform_skill_version_created

    - `actor: APIActor or UserActor or UnauthenticatedUserActor or 9 more`

      - `APIActor object`

        - `type: optional "api_actor"`

          default: api_actor

        - `api_key_id: string`

        - `ip_address: string`

        - `user_agent: string`

      - `UserActor object`

        - `type: optional "user_actor"`

          default: user_actor

        - `email_address: string`

          format: email

        - `ip_address: string`

        - `user_agent: string`

        - `user_id: string`

      - `UnauthenticatedUserActor object`

        - `type: optional "unauthenticated_user_actor"`

          default: unauthenticated_user_actor

        - `ip_address: string`

        - `user_agent: string`

        - `unauthenticated_email_address: optional string or null`

          format: email

      - `AnthropicActor object`

        - `type: optional "anthropic_actor"`

          default: anthropic_actor

        - `email_address: optional string or null`

          format: email

      - `SystemActor object`

        Automated background processing performed by Anthropic systems, acting
        without a user or customer credential.

        - `type: optional "system_actor"`

          default: system_actor

        - `service: optional string or null`

          Name of the automated process that performed the action, when known.

      - `AgentActor object`

        An agent acting under its own identity rather than a user's.

        - `type: optional "agent_actor"`

          default: agent_actor

        - `agent_id: string`

          The agent's ID, such as "cagt_01HX...".

      - `AdminAPIKeyActor object`

        - `type: optional "admin_api_key_actor"`

          default: admin_api_key_actor

        - `admin_api_key_id: string`

        - `ip_address: string`

        - `user_agent: string`

      - `ServiceAccountActor object`

        - `type: optional "service_account_actor"`

          default: service_account_actor

        - `ip_address: string`

        - `service_account_id: string`

        - `user_agent: string`

      - `ScimDirectorySyncActor object`

        - `type: optional "scim_directory_sync_actor"`

          default: scim_directory_sync_actor

        - `directory_id: string`

        - `workos_event_id: string`

        - `idp_connection_type: optional string or null`

      - `FederatedIdentityActor object`

        A federated external workload authenticated via a verified OIDC token.

        Carries the verified issuer, subject, and audience claims from the
        presented JWT.

        - `type: optional "federated_identity_actor"`

          default: federated_identity_actor

        - `issuer: string`

        - `subject: string`

        - `audience: optional array of string`

        - `ip_address: optional string or null`

        - `user_agent: optional string or null`

      - `FederatedActor object`

        An external identity asserted by a trusted provider — a cloud-provider
        gateway or a customer-registered federation issuer — acting without an
        Anthropic-provisioned account or service account.

        - `type: optional "federated_actor"`

          default: federated_actor

        - `provider: Aws or Azure or Gcp or Oidc`

          - `Aws object`

            Asserting party: the AWS account the organization is bound to.

            - `type: optional "aws"`

              default: aws

            - `account_id: string`

            - `signed_principal: string`

              The AWS-signed ARN of the IAM principal that requested the token.

          - `Azure object`

            Asserting party: the Azure subscription the organization is bound to.

            - `type: optional "azure"`

              default: azure

            - `subscription_id: string`

          - `Gcp object`

            Asserting party: the GCP project the organization is bound to.

            - `type: optional "gcp"`

              default: gcp

            - `project_number: string`

          - `Oidc object`

            Asserting party: a customer-registered OIDC federation issuer.

            - `type: optional "oidc"`

              default: oidc

            - `issuer: optional string or null`

              The federation issuer's URL. Null when the presented credential failed verification.

        - `ip_address: optional string or null`

        - `subject: optional string or null`

          The provider's verified identifier for the caller; its form depends on the provider.

        - `user_agent: optional string or null`

      - `AttestedDeviceActor object`

        An attested mobile device authenticated via Apple App Attest.

        - `type: optional "attested_device_actor"`

          default: attested_device_actor

        - `external_client_id: string`

        - `kid_hash: string`

        - `ip_address: optional string or null`

        - `user_agent: optional string or null`

    - `skill_id: string`

      The tagged ID of the skill.

    - `version: string`

      The version number that was created.

    - `id: optional string`

      Unique identifier for the activity, e.g. `activity_abcd1234`.

    - `created_at: optional string`

      When this activity occurred.

      format: date-time

    - `organization_id: optional string or null`

      ID of the organization this activity is associated with.

    - `organization_uuid: optional string or null`

      Organization UUID where the activity occurred. Null when the activity is not tied to an organization (for example, login and logout events or calls to the Compliance API).
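
    To retrieve only skill version activities, pass their `type` values in the `activity_types[]` query parameter. This is a minimal sketch that builds the request path, assuming the array is sent by repeating the parameter once per value. The helper `activitiesPath` is hypothetical, and the base URL and authentication are left out.

    ```typescript
    // Hypothetical helper: builds the path and query string for a type filter.
    function activitiesPath(activityTypes: string[]): string {
      const params = new URLSearchParams();
      // Assumption: array values are encoded as a repeated `activity_types[]` key.
      activityTypes.forEach((t) => params.append("activity_types[]", t));
      // URLSearchParams percent-encodes the brackets as %5B and %5D.
      return `/v1/compliance/activities?${params.toString()}`;
    }

    const skillVersionPath = activitiesPath([
      "platform_skill_version_created",
      "platform_skill_version_deleted",
    ]);
    console.log(skillVersionPath);
    ```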

  - `PlatformSkillVersionDeleted object`

    Activity logged when a skill version is deleted via `DELETE /v1/skills/{skill_id}/versions/{version}`.

    - `type: optional "platform_skill_version_deleted"`

      default: platform_skill_version_deleted

    - `actor: APIActor or UserActor or UnauthenticatedUserActor or 9 more`

      - `APIActor object`

        - `type: optional "api_actor"`

          default: api_actor

        - `api_key_id: string`

        - `ip_address: string`

        - `user_agent: string`

      - `UserActor object`

        - `type: optional "user_actor"`

          default: user_actor

        - `email_address: string`

          format: email

        - `ip_address: string`

        - `user_agent: string`

        - `user_id: string`

      - `UnauthenticatedUserActor object`

        - `type: optional "unauthenticated_user_actor"`

          default: unauthenticated_user_actor

        - `ip_address: string`

        - `user_agent: string`

        - `unauthenticated_email_address: optional string or null`

          format: email

      - `AnthropicActor object`

        - `type: optional "anthropic_actor"`

          default: anthropic_actor

        - `email_address: optional string or null`

          format: email

      - `SystemActor object`

        Automated background processing performed by Anthropic systems, acting
        without a user or customer credential.

        - `type: optional "system_actor"`

          default: system_actor

        - `service: optional string or null`

          Name of the automated process that performed the action, when known.

      - `AgentActor object`

        An agent acting under its own identity rather than a user's.

        - `type: optional "agent_actor"`

          default: agent_actor

        - `agent_id: string`

          The agent's ID, such as "cagt_01HX...".

      - `AdminAPIKeyActor object`

        - `type: optional "admin_api_key_actor"`

          default: admin_api_key_actor

        - `admin_api_key_id: string`

        - `ip_address: string`

        - `user_agent: string`

      - `ServiceAccountActor object`

        - `type: optional "service_account_actor"`

          default: service_account_actor

        - `ip_address: string`

        - `service_account_id: string`

        - `user_agent: string`

      - `ScimDirectorySyncActor object`

        - `type: optional "scim_directory_sync_actor"`

          default: scim_directory_sync_actor

        - `directory_id: string`

        - `workos_event_id: string`

        - `idp_connection_type: optional string or null`

      - `FederatedIdentityActor object`

        A federated external workload authenticated via a verified OIDC token.

        Carries the verified issuer, subject, and audience claims from the
        presented JWT.

        - `type: optional "federated_identity_actor"`

          default: federated_identity_actor

        - `issuer: string`

        - `subject: string`

        - `audience: optional array of string`

        - `ip_address: optional string or null`

        - `user_agent: optional string or null`

      - `FederatedActor object`

        An external identity asserted by a trusted provider — a cloud-provider
        gateway or a customer-registered federation issuer — acting without an
        Anthropic-provisioned account or service account.

        - `type: optional "federated_actor"`

          default: federated_actor

        - `provider: Aws or Azure or Gcp or Oidc`

          - `Aws object`

            Asserting party: the AWS account the organization is bound to.

            - `type: optional "aws"`

              default: aws

            - `account_id: string`

            - `signed_principal: string`

              The AWS-signed ARN of the IAM principal that requested the token.

          - `Azure object`

            Asserting party: the Azure subscription the organization is bound to.

            - `type: optional "azure"`

              default: azure

            - `subscription_id: string`

          - `Gcp object`

            Asserting party: the GCP project the organization is bound to.

            - `type: optional "gcp"`

              default: gcp

            - `project_number: string`

          - `Oidc object`

            Asserting party: a customer-registered OIDC federation issuer.

            - `type: optional "oidc"`

              default: oidc

            - `issuer: optional string or null`

              The federation issuer's URL. Null when the presented credential failed verification.

        - `ip_address: optional string or null`

        - `subject: optional string or null`

          The provider's verified identifier for the caller; its form depends on the provider.

        - `user_agent: optional string or null`

      - `AttestedDeviceActor object`

        An attested mobile device authenticated via Apple App Attest.

        - `type: optional "attested_device_actor"`

          default: attested_device_actor

        - `external_client_id: string`

        - `kid_hash: string`

        - `ip_address: optional string or null`

        - `user_agent: optional string or null`

    - `skill_id: string`

      The tagged ID of the skill.

    - `version: string`

      The version number that was deleted.

    - `id: optional string`

      Unique identifier for the activity, e.g. `activity_abcd1234`.

    - `created_at: optional string`

      When this activity occurred.

      format: date-time

    - `organization_id: optional string or null`

      ID of the organization this activity is associated with.

    - `organization_uuid: optional string or null`

      Organization UUID where the activity occurred. Null when the activity is not tied to an organization (for example, login and logout events or calls to the Compliance API).
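
    Created and deleted activities share `skill_id` and `version`, so replaying them in time order shows which versions remain. This is a minimal sketch, assuming `type` and `created_at` are present and that the input covers the skill's full history. The helper `remainingVersions` and the sample values are hypothetical.

    ```typescript
    // Assumption: `type` and `created_at` are present (both are optional in the schema).
    interface SkillVersionEvent {
      type: "platform_skill_version_created" | "platform_skill_version_deleted";
      skill_id: string;
      version: string;
      created_at: string;
    }

    // Hypothetical helper: versions that were created and not later deleted.
    function remainingVersions(events: SkillVersionEvent[], skillId: string): string[] {
      const live: Record<string, boolean> = {};
      events
        // filter() returns a new array, so sorting leaves the input untouched.
        .filter((e) => e.skill_id === skillId)
        .sort((a, b) => Date.parse(a.created_at) - Date.parse(b.created_at))
        .forEach((e) => {
          if (e.type === "platform_skill_version_created") {
            live[e.version] = true;
          } else {
            delete live[e.version];
          }
        });
      return Object.keys(live);
    }

    // Placeholder events, listed newest first to exercise the sort.
    const sampleEvents: SkillVersionEvent[] = [
      { type: "platform_skill_version_deleted", skill_id: "skill_a", version: "1", created_at: "2025-01-03T00:00:00Z" },
      { type: "platform_skill_version_created", skill_id: "skill_a", version: "2", created_at: "2025-01-02T00:00:00Z" },
      { type: "platform_skill_version_created", skill_id: "skill_a", version: "1", created_at: "2025-01-01T00:00:00Z" },
    ];
    console.log(remainingVersions(sampleEvents, "skill_a").join(", ")); // 2
    ```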

  - `PlatformSpendLimitAlertEmailsUpdated object`

    Spend limit alert email addresses and role targets were updated for an organization.

    - `type: optional "platform_spend_limit_alert_emails_updated"`

      default: platform_spend_limit_alert_emails_updated

    - `actor: APIActor or UserActor or UnauthenticatedUserActor or 9 more`

      - `APIActor object`

        - `type: optional "api_actor"`

          default: api_actor

        - `api_key_id: string`

        - `ip_address: string`

        - `user_agent: string`

      - `UserActor object`

        - `type: optional "user_actor"`

          default: user_actor

        - `email_address: string`

          format: email

        - `ip_address: string`

        - `user_agent: string`

        - `user_id: string`

      - `UnauthenticatedUserActor object`

        - `type: optional "unauthenticated_user_actor"`

          default: unauthenticated_user_actor

        - `ip_address: string`

        - `user_agent: string`

        - `unauthenticated_email_address: optional string or null`

          format: email

      - `AnthropicActor object`

        - `type: optional "anthropic_actor"`

          default: anthropic_actor

        - `email_address: optional string or null`

          format: email

      - `SystemActor object`

        Automated background processing performed by Anthropic systems, acting
        without a user or customer credential.

        - `type: optional "system_actor"`

          default: system_actor

        - `service: optional string or null`

          Name of the automated process that performed the action, when known.

      - `AgentActor object`

        An agent acting under its own identity rather than a user's.

        - `type: optional "agent_actor"`

          default: agent_actor

        - `agent_id: string`

          The agent's ID, such as "cagt_01HX...".

      - `AdminAPIKeyActor object`

        - `type: optional "admin_api_key_actor"`

          default: admin_api_key_actor

        - `admin_api_key_id: string`

        - `ip_address: string`

        - `user_agent: string`

      - `ServiceAccountActor object`

        - `type: optional "service_account_actor"`

          default: service_account_actor

        - `ip_address: string`

        - `service_account_id: string`

        - `user_agent: string`

      - `ScimDirectorySyncActor object`

        - `type: optional "scim_directory_sync_actor"`

          default: scim_directory_sync_actor

        - `directory_id: string`

        - `workos_event_id: string`

        - `idp_connection_type: optional string or null`

      - `FederatedIdentityActor object`

        A federated external workload authenticated via a verified OIDC token.

        Carries the verified issuer, subject, and audience claims from the
        presented JWT.

        - `type: optional "federated_identity_actor"`

          default: federated_identity_actor

        - `issuer: string`

        - `subject: string`

        - `audience: optional array of string`

        - `ip_address: optional string or null`

        - `user_agent: optional string or null`

      - `FederatedActor object`

        An external identity asserted by a trusted provider — a cloud-provider
        gateway or a customer-registered federation issuer — acting without an
        Anthropic-provisioned account or service account.

        - `type: optional "federated_actor"`

          default: federated_actor

        - `provider: Aws or Azure or Gcp or Oidc`

          - `Aws object`

            Asserting party: the AWS account the organization is bound to.

            - `type: optional "aws"`

              default: aws

            - `account_id: string`

            - `signed_principal: string`

              The AWS-signed ARN of the IAM principal that requested the token.

          - `Azure object`

            Asserting party: the Azure subscription the organization is bound to.

            - `type: optional "azure"`

              default: azure

            - `subscription_id: string`

          - `Gcp object`

            Asserting party: the GCP project the organization is bound to.

            - `type: optional "gcp"`

              default: gcp

            - `project_number: string`

          - `Oidc object`

            Asserting party: a customer-registered OIDC federation issuer.

            - `type: optional "oidc"`

              default: oidc

            - `issuer: optional string or null`

              The federation issuer's URL. Null when the presented credential failed verification.

        - `ip_address: optional string or null`

        - `subject: optional string or null`

          The provider's verified identifier for the caller; its form depends on the provider.

        - `user_agent: optional string or null`

      - `AttestedDeviceActor object`

        An attested mobile device authenticated via Apple App Attest.

        - `type: optional "attested_device_actor"`

          default: attested_device_actor

        - `external_client_id: string`

        - `kid_hash: string`

        - `ip_address: optional string or null`

        - `user_agent: optional string or null`

    - `id: optional string`

      Unique identifier for the activity, e.g. "activity_abcd1234".

    - `alert_emails: optional array of string or null`

      Updated list of alert email addresses.

    - `alerted_roles: optional array of string or null`

      Updated list of alerted roles.

    - `created_at: optional string`

      When this activity occurred.

      format: date-time

    - `organization_id: optional string or null`

      ID of the organization this activity is associated with.

    - `organization_uuid: optional string or null`

      Organization UUID where the activity occurred. Null when the activity is not tied to an organization (for example, login and logout events or calls to the Compliance API).
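
    A `FederatedActor` carries different identifying fields depending on its `provider`. The minimal sketch that follows branches on `provider.type` to build a readable label. The schema marks `type` optional, so the sketch also handles a missing `type`. The helper names, label format, and sample values are hypothetical.

    ```typescript
    // `type` is optional in the schema, so the switch below has a default branch.
    type Provider =
      | { type?: "aws"; account_id: string; signed_principal: string }
      | { type?: "azure"; subscription_id: string }
      | { type?: "gcp"; project_number: string }
      | { type?: "oidc"; issuer?: string | null };

    // Only the fields this sketch reads.
    interface FederatedActor {
      type?: "federated_actor";
      provider: Provider;
      subject?: string | null;
    }

    // Hypothetical helper: names the party that asserted the identity.
    function describeProvider(provider: Provider): string {
      switch (provider.type) {
        case "aws":
          return `AWS account ${provider.account_id}`;
        case "azure":
          return `Azure subscription ${provider.subscription_id}`;
        case "gcp":
          return `GCP project ${provider.project_number}`;
        case "oidc":
          // `issuer` is null when the credential failed verification.
          return provider.issuer ? `OIDC issuer ${provider.issuer}` : "unknown OIDC issuer";
        default:
          return "unknown provider";
      }
    }

    // Hypothetical helper: combines the subject with the asserting party.
    function describeFederatedActor(actor: FederatedActor): string {
      return `${actor.subject ?? "unknown subject"} via ${describeProvider(actor.provider)}`;
    }

    // Hypothetical sample values.
    console.log(
      describeFederatedActor({
        type: "federated_actor",
        provider: { type: "gcp", project_number: "123456" },
        subject: "ci-runner",
      }),
    ); // ci-runner via GCP project 123456
    ```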

  - `PlatformSpendLimitCreated object`

    An org-level fixed-dollar spend limit was created.

    - `type: optional "platform_spend_limit_created"`

      default: platform_spend_limit_created

    - `actor: APIActor or UserActor or UnauthenticatedUserActor or 9 more`

      - `APIActor object`

        - `type: optional "api_actor"`

          default: api_actor

        - `api_key_id: string`

        - `ip_address: string`

        - `user_agent: string`

      - `UserActor object`

        - `type: optional "user_actor"`

          default: user_actor

        - `email_address: string`

          format: email

        - `ip_address: string`

        - `user_agent: string`

        - `user_id: string`

      - `UnauthenticatedUserActor object`

        - `type: optional "unauthenticated_user_actor"`

          default: unauthenticated_user_actor

        - `ip_address: string`

        - `user_agent: string`

        - `unauthenticated_email_address: optional string or null`

          format: email

      - `AnthropicActor object`

        - `type: optional "anthropic_actor"`

          default: anthropic_actor

        - `email_address: optional string or null`

          format: email

      - `SystemActor object`

        Automated background processing performed by Anthropic systems, acting
        without a user or customer credential.

        - `type: optional "system_actor"`

          default: system_actor

        - `service: optional string or null`

          Name of the automated process that performed the action, when known.

      - `AgentActor object`

        An agent acting under its own identity rather than a user's.

        - `type: optional "agent_actor"`

          default: agent_actor

        - `agent_id: string`

          The agent's ID, such as "cagt_01HX...".

      - `AdminAPIKeyActor object`

        - `type: optional "admin_api_key_actor"`

          default: admin_api_key_actor

        - `admin_api_key_id: string`

        - `ip_address: string`

        - `user_agent: string`

      - `ServiceAccountActor object`

        - `type: optional "service_account_actor"`

          default: service_account_actor

        - `ip_address: string`

        - `service_account_id: string`

        - `user_agent: string`

      - `ScimDirectorySyncActor object`

        - `type: optional "scim_directory_sync_actor"`

          default: scim_directory_sync_actor

        - `directory_id: string`

        - `workos_event_id: string`

        - `idp_connection_type: optional string or null`

      - `FederatedIdentityActor object`

        A federated external workload authenticated via a verified OIDC token.

        Carries the verified issuer, subject, and audience claims from the
        presented JWT.

        - `type: optional "federated_identity_actor"`

          default: federated_identity_actor

        - `issuer: string`

        - `subject: string`

        - `audience: optional array of string`

        - `ip_address: optional string or null`

        - `user_agent: optional string or null`

      - `FederatedActor object`

        An external identity asserted by a trusted provider — a cloud-provider
        gateway or a customer-registered federation issuer — acting without an
        Anthropic-provisioned account or service account.

        - `type: optional "federated_actor"`

          default: federated_actor

        - `provider: Aws or Azure or Gcp or Oidc`

          - `Aws object`

            Asserting party: the AWS account the organization is bound to.

            - `type: optional "aws"`

              default: aws

            - `account_id: string`

            - `signed_principal: string`

              The AWS-signed ARN of the IAM principal that requested the token.

          - `Azure object`

            Asserting party: the Azure subscription the organization is bound to.

            - `type: optional "azure"`

              default: azure

            - `subscription_id: string`

          - `Gcp object`

            Asserting party: the GCP project the organization is bound to.

            - `type: optional "gcp"`

              default: gcp

            - `project_number: string`

          - `Oidc object`

            Asserting party: a customer-registered OIDC federation issuer.

            - `type: optional "oidc"`

              default: oidc

            - `issuer: optional string or null`

              The federation issuer's URL. Null when the presented credential failed verification.

        - `ip_address: optional string or null`

        - `subject: optional string or null`

          The provider's verified identifier for the caller; its form depends on the provider.

        - `user_agent: optional string or null`

      - `AttestedDeviceActor object`

        An attested mobile device authenticated via Apple App Attest.

        - `type: optional "attested_device_actor"`

          default: attested_device_actor

        - `external_client_id: string`

        - `kid_hash: string`

        - `ip_address: optional string or null`

        - `user_agent: optional string or null`

    - `id: optional string`

      Unique identifier for the activity, e.g. "activity_abcd1234".

    - `created_at: optional string`

      When this activity occurred.

      format: date-time

    - `limit_action: optional string or null`

      The action taken when the limit is reached ("notify_only" or "notify_and_pause").

    - `limit_usd: optional number or null`

      The spend limit threshold in USD cents, not dollars (for example, 50000 is $500.00).

    - `organization_id: optional string or null`

      ID of the organization this activity is associated with.

    - `organization_uuid: optional string or null`

      Organization UUID where the activity occurred. Null when the activity is not tied to an organization (for example, login and logout events or calls to the Compliance API).

    - `request_source: optional "admin_api" or "console" or "unspecified" or null`

      Where the change was made: "console" (in the Claude Console) or "admin_api" (through the Admin API).

      - `"admin_api"`

      - `"console"`

      - `"unspecified"`

    - `tagged_spend_limit_id: optional string or null`

      Tagged ID of the spend limit (for example, "spl_01..."), as the Admin API returns it.
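
    Because `limit_usd` holds cents despite its name, it needs converting before display. One way to summarize this activity is sketched here; the helper names, output format, and sample values are hypothetical.

    ```typescript
    // Only the fields this sketch reads.
    interface SpendLimitCreated {
      limit_usd?: number | null; // USD cents
      limit_action?: string | null;
      request_source?: "admin_api" | "console" | "unspecified" | null;
    }

    // Hypothetical helper: renders cents as dollars, tolerating a missing value.
    function formatCents(cents: number | null | undefined): string {
      if (cents == null) return "unknown amount";
      return `$${(cents / 100).toFixed(2)}`;
    }

    // Hypothetical helper: one-line summary for an audit report.
    function summarizeCreated(activity: SpendLimitCreated): string {
      const action = activity.limit_action ?? "unknown action";
      const source = activity.request_source ?? "unspecified";
      return `${formatCents(activity.limit_usd)} limit, ${action}, via ${source}`;
    }

    // Hypothetical sample values.
    console.log(
      summarizeCreated({ limit_usd: 50000, limit_action: "notify_only", request_source: "console" }),
    ); // $500.00 limit, notify_only, via console
    ```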

  - `PlatformSpendLimitDeleted object`

    An org-level spend limit was removed.

    - `type: optional "platform_spend_limit_deleted"`

      default: platform_spend_limit_deleted

    - `actor: APIActor or UserActor or UnauthenticatedUserActor or 9 more`

      - `APIActor object`

        - `type: optional "api_actor"`

          default: api_actor

        - `api_key_id: string`

        - `ip_address: string`

        - `user_agent: string`

      - `UserActor object`

        - `type: optional "user_actor"`

          default: user_actor

        - `email_address: string`

          format: email

        - `ip_address: string`

        - `user_agent: string`

        - `user_id: string`

      - `UnauthenticatedUserActor object`

        - `type: optional "unauthenticated_user_actor"`

          default: unauthenticated_user_actor

        - `ip_address: string`

        - `user_agent: string`

        - `unauthenticated_email_address: optional string or null`

          format: email

      - `AnthropicActor object`

        - `type: optional "anthropic_actor"`

          default: anthropic_actor

        - `email_address: optional string or null`

          format: email

      - `SystemActor object`

        Automated background processing performed by Anthropic systems, acting
        without a user or customer credential.

        - `type: optional "system_actor"`

          default: system_actor

        - `service: optional string or null`

          Name of the automated process that performed the action, when known.

      - `AgentActor object`

        An agent acting under its own identity rather than a user's.

        - `type: optional "agent_actor"`

          default: agent_actor

        - `agent_id: string`

          The agent's ID, such as "cagt_01HX...".

      - `AdminAPIKeyActor object`

        - `type: optional "admin_api_key_actor"`

          default: admin_api_key_actor

        - `admin_api_key_id: string`

        - `ip_address: string`

        - `user_agent: string`

      - `ServiceAccountActor object`

        - `type: optional "service_account_actor"`

          default: service_account_actor

        - `ip_address: string`

        - `service_account_id: string`

        - `user_agent: string`

      - `ScimDirectorySyncActor object`

        - `type: optional "scim_directory_sync_actor"`

          default: scim_directory_sync_actor

        - `directory_id: string`

        - `workos_event_id: string`

        - `idp_connection_type: optional string or null`

      - `FederatedIdentityActor object`

        A federated external workload authenticated via a verified OIDC token.

        Carries the verified issuer, subject, and audience claims from the
        presented JWT.

        - `type: optional "federated_identity_actor"`

          default: federated_identity_actor

        - `issuer: string`

        - `subject: string`

        - `audience: optional array of string`

        - `ip_address: optional string or null`

        - `user_agent: optional string or null`

      - `FederatedActor object`

        An external identity asserted by a trusted provider — a cloud-provider
        gateway or a customer-registered federation issuer — acting without an
        Anthropic-provisioned account or service account.

        - `type: optional "federated_actor"`

          default: federated_actor

        - `provider: Aws or Azure or Gcp or Oidc`

          - `Aws object`

            Asserting party: the AWS account the organization is bound to.

            - `type: optional "aws"`

              default: aws

            - `account_id: string`

            - `signed_principal: string`

              The AWS-signed ARN of the IAM principal that requested the token.

          - `Azure object`

            Asserting party: the Azure subscription the organization is bound to.

            - `type: optional "azure"`

              default: azure

            - `subscription_id: string`

          - `Gcp object`

            Asserting party: the GCP project the organization is bound to.

            - `type: optional "gcp"`

              default: gcp

            - `project_number: string`

          - `Oidc object`

            Asserting party: a customer-registered OIDC federation issuer.

            - `type: optional "oidc"`

              default: oidc

            - `issuer: optional string or null`

              The federation issuer's URL. Null when the presented credential failed verification.

        - `ip_address: optional string or null`

        - `subject: optional string or null`

          The provider's verified identifier for the caller; its form depends on the provider.

        - `user_agent: optional string or null`

      - `AttestedDeviceActor object`

        An attested mobile device authenticated via Apple App Attest.

        - `type: optional "attested_device_actor"`

          default: attested_device_actor

        - `external_client_id: string`

        - `kid_hash: string`

        - `ip_address: optional string or null`

        - `user_agent: optional string or null`

    - `id: optional string`

      Unique identifier for the activity, e.g. "activity_abcd1234".

    - `created_at: optional string`

      When this activity occurred.

      format: date-time

    - `organization_id: optional string or null`

      ID of the organization this activity is associated with.

    - `organization_uuid: optional string or null`

      Organization UUID where the activity occurred. Null when the activity is not tied to an organization (for example, login and logout events or calls to the Compliance API).

    - `request_source: optional "admin_api" or "console" or "unspecified" or null`

      Where the change was made: "console" (in the Claude Console) or "admin_api" (through the Admin API).

      - `"admin_api"`

      - `"console"`

      - `"unspecified"`

    - `spend_limit_id: optional string or null`

      UUID of the deleted spend limit.

    - `tagged_spend_limit_id: optional string or null`

      Tagged ID of the spend limit (for example, "spl_01..."), as the Admin API returns it.
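
    The created activity lists no `spend_limit_id`, so `tagged_spend_limit_id` is the identifier it shares with the deleted activity. The sketch that follows pairs the two to find limits with no recorded deletion. The helper name and sample IDs are hypothetical.

    ```typescript
    // Only the fields this sketch reads.
    interface SpendLimitLifecycle {
      type: "platform_spend_limit_created" | "platform_spend_limit_deleted";
      tagged_spend_limit_id?: string | null;
    }

    // Hypothetical helper.
    function limitsWithoutDeletion(activities: SpendLimitLifecycle[]): string[] {
      const createdIds = new Set<string>();
      const deletedIds = new Set<string>();
      for (const activity of activities) {
        const id = activity.tagged_spend_limit_id;
        if (id == null) continue; // cannot be matched without an ID
        if (activity.type === "platform_spend_limit_created") createdIds.add(id);
        else deletedIds.add(id);
      }
      return Array.from(createdIds).filter((id) => !deletedIds.has(id));
    }

    // Hypothetical sample IDs.
    const remaining = limitsWithoutDeletion([
      { type: "platform_spend_limit_deleted", tagged_spend_limit_id: "spl_example_a" },
      { type: "platform_spend_limit_created", tagged_spend_limit_id: "spl_example_b" },
      { type: "platform_spend_limit_created", tagged_spend_limit_id: "spl_example_a" },
    ]);
    console.log(remaining.join(",")); // spl_example_b
    ```

    The result reflects only the activities passed in, so page until `has_more` is `false` before relying on it.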

  - `PlatformSpendLimitUpdated object`

    An org-level spend limit was updated: its amount changed, it was snoozed, or its snooze was removed.

    - `type: optional "platform_spend_limit_updated"`

      default: platform_spend_limit_updated

    - `actor: APIActor or UserActor or UnauthenticatedUserActor or 9 more`

      - `APIActor object`

        - `type: optional "api_actor"`

          default: api_actor

        - `api_key_id: string`

        - `ip_address: string`

        - `user_agent: string`

      - `UserActor object`

        - `type: optional "user_actor"`

          default: user_actor

        - `email_address: string`

          format: email

        - `ip_address: string`

        - `user_agent: string`

        - `user_id: string`

      - `UnauthenticatedUserActor object`

        - `type: optional "unauthenticated_user_actor"`

          default: unauthenticated_user_actor

        - `ip_address: string`

        - `user_agent: string`

        - `unauthenticated_email_address: optional string or null`

          format: email

      - `AnthropicActor object`

        - `type: optional "anthropic_actor"`

          default: anthropic_actor

        - `email_address: optional string or null`

          format: email

      - `SystemActor object`

        Automated background processing performed by Anthropic systems, acting
        without a user or customer credential.

        - `type: optional "system_actor"`

          default: system_actor

        - `service: optional string or null`

          Name of the automated process that performed the action, when known.

      - `AgentActor object`

        An agent acting under its own identity rather than a user's.

        - `type: optional "agent_actor"`

          default: agent_actor

        - `agent_id: string`

          The agent's ID, such as "cagt_01HX...".

      - `AdminAPIKeyActor object`

        - `type: optional "admin_api_key_actor"`

          default: admin_api_key_actor

        - `admin_api_key_id: string`

        - `ip_address: string`

        - `user_agent: string`

      - `ServiceAccountActor object`

        - `type: optional "service_account_actor"`

          default: service_account_actor

        - `ip_address: string`

        - `service_account_id: string`

        - `user_agent: string`

      - `ScimDirectorySyncActor object`

        - `type: optional "scim_directory_sync_actor"`

          default: scim_directory_sync_actor

        - `directory_id: string`

        - `workos_event_id: string`

        - `idp_connection_type: optional string or null`

      - `FederatedIdentityActor object`

        A federated external workload authenticated via a verified OIDC token.

        Carries the verified issuer, subject, and audience claims from the
        presented JWT.

        - `type: optional "federated_identity_actor"`

          default: federated_identity_actor

        - `issuer: string`

        - `subject: string`

        - `audience: optional array of string`

        - `ip_address: optional string or null`

        - `user_agent: optional string or null`

      - `FederatedActor object`

        An external identity asserted by a trusted provider — a cloud-provider
        gateway or a customer-registered federation issuer — acting without an
        Anthropic-provisioned account or service account.

        - `type: optional "federated_actor"`

          default: federated_actor

        - `provider: Aws or Azure or Gcp or Oidc`

          - `Aws object`

            Asserting party: the AWS account the organization is bound to.

            - `type: optional "aws"`

              default: aws

            - `account_id: string`

            - `signed_principal: string`

              The AWS-signed ARN of the IAM principal that requested the token.

          - `Azure object`

            Asserting party: the Azure subscription the organization is bound to.

            - `type: optional "azure"`

              default: azure

            - `subscription_id: string`

          - `Gcp object`

            Asserting party: the GCP project the organization is bound to.

            - `type: optional "gcp"`

              default: gcp

            - `project_number: string`

          - `Oidc object`

            Asserting party: a customer-registered OIDC federation issuer.

            - `type: optional "oidc"`

              default: oidc

            - `issuer: optional string or null`

              The federation issuer's URL. Null when the presented credential failed verification.

        - `ip_address: optional string or null`

        - `subject: optional string or null`

          The provider's verified identifier for the caller; its form depends on the provider.

        - `user_agent: optional string or null`

      - `AttestedDeviceActor object`

        An attested mobile device authenticated via Apple App Attest.

        - `type: optional "attested_device_actor"`

          default: attested_device_actor

        - `external_client_id: string`

        - `kid_hash: string`

        - `ip_address: optional string or null`

        - `user_agent: optional string or null`

    - `id: optional string`

      Unique identifier for the activity, e.g. "activity_abcd1234".

    - `created_at: optional string`

      When this activity occurred.

      format: date-time

    - `ignore: optional boolean or null`

      Whether the limit is being snoozed (ignored). Unset when the amount changed.

    - `limit_action: optional string or null`

      The action taken when the limit is reached ("notify_only" or "notify_and_pause"). Set only when the amount changed.

    - `limit_usd: optional number or null`

      The spend limit threshold in USD cents after the change. Set only when the amount changed.

    - `organization_id: optional string or null`

      ID of the organization this activity is associated with.

    - `organization_uuid: optional string or null`

      Organization UUID where the activity occurred. Null when the activity is not tied to an organization (for example, login and logout events or calls to the Compliance API).

    - `previous_limit_usd: optional number or null`

      The spend limit threshold in USD cents before the change. Set only when the amount changed.

    - `request_source: optional "admin_api" or "console" or "unspecified" or null`

      Where the change was made: "console" (in the Claude Console) or "admin_api" (through the Admin API).

      - `"admin_api"`

      - `"console"`

      - `"unspecified"`

    - `spend_limit_id: optional string or null`

      UUID of the spend limit.

    - `tagged_spend_limit_id: optional string or null`

      Tagged ID of the spend limit (for example, "spl_01..."), as the Admin API returns it.
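
    This activity covers three kinds of change, which can be told apart by which fields are set. A minimal sketch follows, assuming `ignore` is `true` when the limit is snoozed and `false` when the snooze is removed. The helper name, result shape, and sample values are hypothetical.

    ```typescript
    // Only the fields this sketch reads. Amounts are in USD cents.
    interface SpendLimitUpdated {
      ignore?: boolean | null;
      limit_usd?: number | null;
      previous_limit_usd?: number | null;
    }

    // Hypothetical result shape.
    type SpendLimitChange =
      | { kind: "amount_changed"; deltaCents: number | null }
      | { kind: "snoozed" | "snooze_removed" | "unknown" };

    // Hypothetical helper: infers the kind of change from the populated fields.
    function classifyUpdate(activity: SpendLimitUpdated): SpendLimitChange {
      // `ignore` is unset when the amount changed.
      // Assumption: false means the snooze was removed.
      if (activity.ignore != null) {
        return { kind: activity.ignore ? "snoozed" : "snooze_removed" };
      }
      if (activity.limit_usd != null) {
        const previous = activity.previous_limit_usd;
        return {
          kind: "amount_changed",
          deltaCents: previous == null ? null : activity.limit_usd - previous,
        };
      }
      return { kind: "unknown" };
    }

    // Hypothetical sample values: a raise from $500.00 to $750.00.
    console.log(JSON.stringify(classifyUpdate({ limit_usd: 75000, previous_limit_usd: 50000 })));
    // {"kind":"amount_changed","deltaCents":25000}
    ```

    Comparing with `!= null` rather than testing truthiness keeps `ignore: false` and `limit_usd: 0` from being read as unset.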

  - `PlatformTelemetryDestinationAutoDisabled object`

    A telemetry destination was disabled automatically after deliveries to it failed. No telemetry is sent to it until an administrator enables it again.

    - `type: optional "platform_telemetry_destination_auto_disabled"`

      default: platform_telemetry_destination_auto_disabled

    - `actor: APIActor or UserActor or UnauthenticatedUserActor or 9 more`

      - `APIActor object`

        - `type: optional "api_actor"`

          default: api_actor

        - `api_key_id: string`

        - `ip_address: string`

        - `user_agent: string`

      - `UserActor object`

        - `type: optional "user_actor"`

          default: user_actor

        - `email_address: string`

          format: email

        - `ip_address: string`

        - `user_agent: string`

        - `user_id: string`

      - `UnauthenticatedUserActor object`

        - `type: optional "unauthenticated_user_actor"`

          default: unauthenticated_user_actor

        - `ip_address: string`

        - `user_agent: string`

        - `unauthenticated_email_address: optional string or null`

          format: email

      - `AnthropicActor object`

        - `type: optional "anthropic_actor"`

          default: anthropic_actor

        - `email_address: optional string or null`

          format: email

      - `SystemActor object`

        Automated background processing performed by Anthropic systems, acting
        without a user or customer credential.

        - `type: optional "system_actor"`

          default: system_actor

        - `service: optional string or null`

          Name of the automated process that performed the action, when known.

      - `AgentActor object`

        An agent acting under its own identity rather than a user's.

        - `type: optional "agent_actor"`

          default: agent_actor

        - `agent_id: string`

          The agent's ID, such as "cagt_01HX...".

      - `AdminAPIKeyActor object`

        - `type: optional "admin_api_key_actor"`

          default: admin_api_key_actor

        - `admin_api_key_id: string`

        - `ip_address: string`

        - `user_agent: string`

      - `ServiceAccountActor object`

        - `type: optional "service_account_actor"`

          default: service_account_actor

        - `ip_address: string`

        - `service_account_id: string`

        - `user_agent: string`

      - `ScimDirectorySyncActor object`

        - `type: optional "scim_directory_sync_actor"`

          default: scim_directory_sync_actor

        - `directory_id: string`

        - `workos_event_id: string`

        - `idp_connection_type: optional string or null`

      - `FederatedIdentityActor object`

        A federated external workload authenticated via a verified OIDC token.

        Carries the verified issuer, subject, and audience claims from the
        presented JWT.

        - `type: optional "federated_identity_actor"`

          default: federated_identity_actor

        - `issuer: string`

        - `subject: string`

        - `audience: optional array of string`

        - `ip_address: optional string or null`

        - `user_agent: optional string or null`

      - `FederatedActor object`

        An external identity asserted by a trusted provider — a cloud-provider
        gateway or a customer-registered federation issuer — acting without an
        Anthropic-provisioned account or service account.

        - `type: optional "federated_actor"`

          default: federated_actor

        - `provider: Aws or Azure or Gcp or Oidc`

          - `Aws object`

            Asserting party: the AWS account the organization is bound to.

            - `type: optional "aws"`

              default: aws

            - `account_id: string`

            - `signed_principal: string`

              The AWS-signed ARN of the IAM principal that requested the token.

          - `Azure object`

            Asserting party: the Azure subscription the organization is bound to.

            - `type: optional "azure"`

              default: azure

            - `subscription_id: string`

          - `Gcp object`

            Asserting party: the GCP project the organization is bound to.

            - `type: optional "gcp"`

              default: gcp

            - `project_number: string`

          - `Oidc object`

            Asserting party: a customer-registered OIDC federation issuer.

            - `type: optional "oidc"`

              default: oidc

            - `issuer: optional string or null`

              The federation issuer's URL. Null when the presented credential failed verification.

        - `ip_address: optional string or null`

        - `subject: optional string or null`

          The provider's verified identifier for the caller; its form depends on the provider.

        - `user_agent: optional string or null`

      - `AttestedDeviceActor object`

        An attested mobile device authenticated via Apple App Attest.

        - `type: optional "attested_device_actor"`

          default: attested_device_actor

        - `external_client_id: string`

        - `kid_hash: string`

        - `ip_address: optional string or null`

        - `user_agent: optional string or null`

    - `telemetry_destination_id: string`

      Tagged telemetry destination ID, e.g. "tdst_01HX...".

    - `trigger: "invalid_address" or "redirect" or "sustained_failure" or "unspecified"`

      Why the destination was disabled: "sustained_failure" when deliveries failed for longer than Anthropic allows, "invalid_address" when they failed for that long and the hostname does not resolve to a public address, or "redirect" when the endpoint answered with an HTTP redirect.

      - `"invalid_address"`

      - `"redirect"`

      - `"sustained_failure"`

      - `"unspecified"`

    - `id: optional string`

      Unique identifier for the activity, e.g. "activity_abcd1234".

    - `created_at: optional string`

      When this activity occurred.

      format: date-time

    - `organization_id: optional string or null`

      ID of the organization this activity is associated with.

    - `organization_uuid: optional string or null`

      Organization UUID where the activity occurred. Null when the activity is not tied to an organization (for example, login and logout events or calls to the Compliance API).
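
    Since no telemetry is sent until an administrator enables the destination again, a consumer may want to turn this activity into an alert. The sketch that follows maps each `trigger` value to a short reason. The helper name, message wording, sample ID, and the fallback for unlisted values are assumptions.

    ```typescript
    // Reasons paraphrased from the `trigger` field description.
    const DISABLE_REASONS: Record<string, string> = {
      sustained_failure: "deliveries failed for too long",
      invalid_address: "deliveries failed for too long and the hostname has no public address",
      redirect: "the endpoint answered with an HTTP redirect",
    };

    // Only the fields this sketch reads.
    interface DestinationAutoDisabled {
      telemetry_destination_id: string;
      trigger: string;
    }

    // Hypothetical helper. "unspecified" and any unlisted value share a fallback.
    function disableAlert(activity: DestinationAutoDisabled): string {
      const reason = DISABLE_REASONS[activity.trigger] ?? "reason not specified";
      return `${activity.telemetry_destination_id} disabled: ${reason}`;
    }

    // Hypothetical sample ID.
    console.log(disableAlert({ telemetry_destination_id: "tdst_example", trigger: "redirect" }));
    // tdst_example disabled: the endpoint answered with an HTTP redirect
    ```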

  - `PlatformTelemetryDestinationCreated object`

    A telemetry destination was registered for the organization.

    - `type: optional "platform_telemetry_destination_created"`

      default: platform_telemetry_destination_created

    - `actor: APIActor or UserActor or UnauthenticatedUserActor or 9 more`

      - `APIActor object`

        - `type: optional "api_actor"`

          default: api_actor

        - `api_key_id: string`

        - `ip_address: string`

        - `user_agent: string`

      - `UserActor object`

        - `type: optional "user_actor"`

          default: user_actor

        - `email_address: string`

          format: email

        - `ip_address: string`

        - `user_agent: string`

        - `user_id: string`

      - `UnauthenticatedUserActor object`

        - `type: optional "unauthenticated_user_actor"`

          default: unauthenticated_user_actor

        - `ip_address: string`

        - `user_agent: string`

        - `unauthenticated_email_address: optional string or null`

          format: email

      - `AnthropicActor object`

        - `type: optional "anthropic_actor"`

          default: anthropic_actor

        - `email_address: optional string or null`

          format: email

      - `SystemActor object`

        Automated background processing performed by Anthropic systems, acting
        without a user or customer credential.

        - `type: optional "system_actor"`

          default: system_actor

        - `service: optional string or null`

          Name of the automated process that performed the action, when known.

      - `AgentActor object`

        An agent acting under its own identity rather than a user's.

        - `type: optional "agent_actor"`

          default: agent_actor

        - `agent_id: string`

          The agent's ID, such as "cagt_01HX...".

      - `AdminAPIKeyActor object`

        - `type: optional "admin_api_key_actor"`

          default: admin_api_key_actor

        - `admin_api_key_id: string`

        - `ip_address: string`

        - `user_agent: string`

      - `ServiceAccountActor object`

        - `type: optional "service_account_actor"`

          default: service_account_actor

        - `ip_address: string`

        - `service_account_id: string`

        - `user_agent: string`

      - `ScimDirectorySyncActor object`

        - `type: optional "scim_directory_sync_actor"`

          default: scim_directory_sync_actor

        - `directory_id: string`

        - `workos_event_id: string`

        - `idp_connection_type: optional string or null`

      - `FederatedIdentityActor object`

        A federated external workload authenticated via a verified OIDC token.

        Carries the verified issuer, subject, and audience claims from the
        presented JWT.

        - `type: optional "federated_identity_actor"`

          default: federated_identity_actor

        - `issuer: string`

        - `subject: string`

        - `audience: optional array of string`

        - `ip_address: optional string or null`

        - `user_agent: optional string or null`

      - `FederatedActor object`

        An external identity asserted by a trusted provider — a cloud-provider
        gateway or a customer-registered federation issuer — acting without an
        Anthropic-provisioned account or service account.

        - `type: optional "federated_actor"`

          default: federated_actor

        - `provider: Aws or Azure or Gcp or Oidc`

          - `Aws object`

            Asserting party: the AWS account the organization is bound to.

            - `type: optional "aws"`

              default: aws

            - `account_id: string`

            - `signed_principal: string`

              The AWS-signed ARN of the IAM principal that requested the token.

          - `Azure object`

            Asserting party: the Azure subscription the organization is bound to.

            - `type: optional "azure"`

              default: azure

            - `subscription_id: string`

          - `Gcp object`

            Asserting party: the GCP project the organization is bound to.

            - `type: optional "gcp"`

              default: gcp

            - `project_number: string`

          - `Oidc object`

            Asserting party: a customer-registered OIDC federation issuer.

            - `type: optional "oidc"`

              default: oidc

            - `issuer: optional string or null`

              The federation issuer's URL. Null when the presented credential failed verification.

        - `ip_address: optional string or null`

        - `subject: optional string or null`

          The provider's verified identifier for the caller; its form depends on the provider.

        - `user_agent: optional string or null`

      - `AttestedDeviceActor object`

        An attested mobile device authenticated via Apple App Attest.

        - `type: optional "attested_device_actor"`

          default: attested_device_actor

        - `external_client_id: string`

        - `kid_hash: string`

        - `ip_address: optional string or null`

        - `user_agent: optional string or null`

    - `telemetry_destination_id: string`

      Tagged telemetry destination ID, e.g. "tdst_01HX...".

    - `id: optional string`

      Unique identifier for the activity, e.g. "activity_abcd1234".

    - `created_at: optional string`

      When this activity occurred.

      format: date-time

    - `endpoint_url: optional string or null`

      The scheme, host, and port of the destination's endpoint URL, with no path, e.g. "https://collector.example.com". Older events can carry the full URL as it was stored.

    - `organization_id: optional string or null`

      ID of the organization this activity is associated with.

    - `organization_uuid: optional string or null`

      Organization UUID where the activity occurred. Null when the activity is not tied to an organization (for example, login and logout events or calls to the Compliance API).

    - `traces: optional object or null`

      The destination's settings for traces.

      - `content_mode: string`

        What the exported spans contain: "metadata_only" when they carry only metadata, or "content" when they also carry message and tool content.

      - `enabled: boolean`

        Whether the destination receives traces.

      - `endpoint_url: optional string or null`

        The scheme, host, and port of the destination's separate traces URL, with no path, e.g. "https://collector.example.com". Older events can carry the full URL as it was stored. Omitted when the destination has no separate traces URL; traces then go to the full endpoint URL with "/v1/traces" appended.

      - `max_content_bytes: optional number or null`

        The maximum number of content bytes that a single exported span keeps. Omitted when the destination sets no limit and only Anthropic's maximum applies.

    - `workspaces: optional object or null`

      Which workspaces the destination covers, as the API returns it. Only the type is recorded: "all", "include", or "exclude". Workspaces added to the destination's list by the same request are recorded as workspace_added activities.

      - `type: string`

        "all": every workspace of the organization; "include": the workspaces on the destination's list; "exclude": every workspace but those on its list.

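    The trace-routing and workspace-scope rules above can be sketched as follows. This is a minimal sketch, not an official SDK: `traceOrigin` and `covers` are hypothetical helpers, and it assumes the caller already tracks the destination's workspace list, since this activity records only the list type.

    ```typescript
    type WorkspaceScope = "all" | "include" | "exclude";

    // Subset of the fields documented for this activity.
    interface DestinationFields {
      endpoint_url?: string | null;
      traces?: {
        enabled: boolean;
        content_mode: string;
        endpoint_url?: string | null;
      } | null;
    }

    // Hypothetical helper: the scheme, host, and port that traces go to,
    // or null when traces are disabled or no URL was recorded.
    function traceOrigin(activity: DestinationFields): string | null {
      if (!activity.traces || !activity.traces.enabled) return null;
      // Fall back to the main endpoint when there is no separate traces URL.
      const url = activity.traces.endpoint_url || activity.endpoint_url;
      // URL.origin drops any path or query that older events may carry.
      return url ? new URL(url).origin : null;
    }

    // Hypothetical helper: whether the destination covers a workspace.
    // Assumption: `listed` is the destination's list, tracked by the caller.
    function covers(scope: WorkspaceScope, listed: string[], workspaceId: string): boolean {
      if (scope === "all") return true;
      const onList = listed.indexOf(workspaceId) !== -1;
      return scope === "include" ? onList : !onList;
    }
    ```

    The helper returns only the origin because newer events omit the path, so the exact traces URL cannot be rebuilt from the activity alone.
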
  - `PlatformTelemetryDestinationDeleted object`

    A telemetry destination was deleted.

    - `type: optional "platform_telemetry_destination_deleted"`

      default: platform_telemetry_destination_deleted

    - `actor: APIActor or UserActor or UnauthenticatedUserActor or 9 more`

      - `APIActor object`

        - `type: optional "api_actor"`

          default: api_actor

        - `api_key_id: string`

        - `ip_address: string`

        - `user_agent: string`

      - `UserActor object`

        - `type: optional "user_actor"`

          default: user_actor

        - `email_address: string`

          format: email

        - `ip_address: string`

        - `user_agent: string`

        - `user_id: string`

      - `UnauthenticatedUserActor object`

        - `type: optional "unauthenticated_user_actor"`

          default: unauthenticated_user_actor

        - `ip_address: string`

        - `user_agent: string`

        - `unauthenticated_email_address: optional string or null`

          format: email

      - `AnthropicActor object`

        - `type: optional "anthropic_actor"`

          default: anthropic_actor

        - `email_address: optional string or null`

          format: email

      - `SystemActor object`

        Automated background processing performed by Anthropic systems, acting
        without a user or customer credential.

        - `type: optional "system_actor"`

          default: system_actor

        - `service: optional string or null`

          Name of the automated process that performed the action, when known.

      - `AgentActor object`

        An agent acting under its own identity rather than a user's.

        - `type: optional "agent_actor"`

          default: agent_actor

        - `agent_id: string`

          The agent's ID, such as "cagt_01HX...".

      - `AdminAPIKeyActor object`

        - `type: optional "admin_api_key_actor"`

          default: admin_api_key_actor

        - `admin_api_key_id: string`

        - `ip_address: string`

        - `user_agent: string`

      - `ServiceAccountActor object`

        - `type: optional "service_account_actor"`

          default: service_account_actor

        - `ip_address: string`

        - `service_account_id: string`

        - `user_agent: string`

      - `ScimDirectorySyncActor object`

        - `type: optional "scim_directory_sync_actor"`

          default: scim_directory_sync_actor

        - `directory_id: string`

        - `workos_event_id: string`

        - `idp_connection_type: optional string or null`

      - `FederatedIdentityActor object`

        A federated external workload authenticated via a verified OIDC token.

        Carries the verified issuer, subject, and audience claims from the
        presented JWT.

        - `type: optional "federated_identity_actor"`

          default: federated_identity_actor

        - `issuer: string`

        - `subject: string`

        - `audience: optional array of string`

        - `ip_address: optional string or null`

        - `user_agent: optional string or null`

      - `FederatedActor object`

        An external identity asserted by a trusted provider — a cloud-provider
        gateway or a customer-registered federation issuer — acting without an
        Anthropic-provisioned account or service account.

        - `type: optional "federated_actor"`

          default: federated_actor

        - `provider: Aws or Azure or Gcp or Oidc`

          - `Aws object`

            Asserting party: the AWS account the organization is bound to.

            - `type: optional "aws"`

              default: aws

            - `account_id: string`

            - `signed_principal: string`

              The AWS-signed ARN of the IAM principal that requested the token.

          - `Azure object`

            Asserting party: the Azure subscription the organization is bound to.

            - `type: optional "azure"`

              default: azure

            - `subscription_id: string`

          - `Gcp object`

            Asserting party: the GCP project the organization is bound to.

            - `type: optional "gcp"`

              default: gcp

            - `project_number: string`

          - `Oidc object`

            Asserting party: a customer-registered OIDC federation issuer.

            - `type: optional "oidc"`

              default: oidc

            - `issuer: optional string or null`

              The federation issuer's URL. Null when the presented credential failed verification.

        - `ip_address: optional string or null`

        - `subject: optional string or null`

          The provider's verified identifier for the caller; its form depends on the provider.

        - `user_agent: optional string or null`

      - `AttestedDeviceActor object`

        An attested mobile device authenticated via Apple App Attest.

        - `type: optional "attested_device_actor"`

          default: attested_device_actor

        - `external_client_id: string`

        - `kid_hash: string`

        - `ip_address: optional string or null`

        - `user_agent: optional string or null`

    - `telemetry_destination_id: string`

      Tagged telemetry destination ID, e.g. "tdst_01HX...".

    - `id: optional string`

      Unique identifier for the activity, e.g. "activity_abcd1234".

    - `created_at: optional string`

      When this activity occurred.

      format: date-time

    - `organization_id: optional string or null`

      ID of the organization this activity is associated with.

    - `organization_uuid: optional string or null`

      Organization UUID where the activity occurred. Null when the activity is not tied to an organization (for example, login and logout events or calls to the Compliance API).
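
    Both `actor` and its nested `provider` are unions distinguished by `type`. One way to report who deleted a destination is sketched here, covering four of the actor variants. `describeActor` and `describeProvider` are hypothetical names, and because the schema marks `type` optional, both fall back to a generic label when it is missing.

    ```typescript
    // `type` is optional in the schema.
    type Provider =
      | { type?: "aws"; account_id: string; signed_principal: string }
      | { type?: "azure"; subscription_id: string }
      | { type?: "gcp"; project_number: string }
      | { type?: "oidc"; issuer?: string | null };

    // Only a subset of the documented actor variants and fields.
    type KnownActor =
      | { type?: "user_actor"; user_id: string; email_address: string }
      | { type?: "api_actor"; api_key_id: string }
      | { type?: "system_actor"; service?: string | null }
      | { type?: "federated_actor"; provider: Provider; subject?: string | null };

    // Hypothetical helper: names the party that asserted a federated identity.
    function describeProvider(provider: Provider): string {
      switch (provider.type) {
        case "aws":
          return `AWS account ${provider.account_id}`;
        case "azure":
          return `Azure subscription ${provider.subscription_id}`;
        case "gcp":
          return `GCP project ${provider.project_number}`;
        case "oidc":
          // A null issuer means the credential failed verification.
          return `OIDC issuer ${provider.issuer || "(unverified)"}`;
        default:
          return "other provider";
      }
    }

    // Hypothetical helper: a one-line label for an audit log.
    function describeActor(actor: KnownActor): string {
      switch (actor.type) {
        case "user_actor":
          return `user ${actor.email_address}`;
        case "api_actor":
          return `API key ${actor.api_key_id}`;
        case "system_actor":
          return `system process ${actor.service || "(unknown)"}`;
        case "federated_actor":
          return `${actor.subject || "(no subject)"} via ${describeProvider(actor.provider)}`;
        default:
          // Variants not modeled here still arrive at runtime.
          return "other actor";
      }
    }
    ```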

  - `PlatformTelemetryDestinationUpdated object`

    A telemetry destination's configuration was updated. This includes state changes and changes to its workspace scope (the type, or the list through an update's workspace_ids). Workspaces that an update removed from or added to the list are also recorded as workspace_removed and workspace_added activities. Previous and current values are recorded only for the endpoint URL, the traces URL, the content mode, and the workspaces type.

    - `type: optional "platform_telemetry_destination_updated"`

      default: platform_telemetry_destination_updated

    - `actor: APIActor or UserActor or UnauthenticatedUserActor or 9 more`

      - `APIActor object`

        - `type: optional "api_actor"`

          default: api_actor

        - `api_key_id: string`

        - `ip_address: string`

        - `user_agent: string`

      - `UserActor object`

        - `type: optional "user_actor"`

          default: user_actor

        - `email_address: string`

          format: email

        - `ip_address: string`

        - `user_agent: string`

        - `user_id: string`

      - `UnauthenticatedUserActor object`

        - `type: optional "unauthenticated_user_actor"`

          default: unauthenticated_user_actor

        - `ip_address: string`

        - `user_agent: string`

        - `unauthenticated_email_address: optional string or null`

          format: email

      - `AnthropicActor object`

        - `type: optional "anthropic_actor"`

          default: anthropic_actor

        - `email_address: optional string or null`

          format: email

      - `SystemActor object`

        Automated background processing performed by Anthropic systems, acting
        without a user or customer credential.

        - `type: optional "system_actor"`

          default: system_actor

        - `service: optional string or null`

          Name of the automated process that performed the action, when known.

      - `AgentActor object`

        An agent acting under its own identity rather than a user's.

        - `type: optional "agent_actor"`

          default: agent_actor

        - `agent_id: string`

          The agent's ID, such as "cagt_01HX...".

      - `AdminAPIKeyActor object`

        - `type: optional "admin_api_key_actor"`

          default: admin_api_key_actor

        - `admin_api_key_id: string`

        - `ip_address: string`

        - `user_agent: string`

      - `ServiceAccountActor object`

        - `type: optional "service_account_actor"`

          default: service_account_actor

        - `ip_address: string`

        - `service_account_id: string`

        - `user_agent: string`

      - `ScimDirectorySyncActor object`

        - `type: optional "scim_directory_sync_actor"`

          default: scim_directory_sync_actor

        - `directory_id: string`

        - `workos_event_id: string`

        - `idp_connection_type: optional string or null`

      - `FederatedIdentityActor object`

        A federated external workload authenticated via a verified OIDC token.

        Carries the verified issuer, subject, and audience claims from the
        presented JWT.

        - `type: optional "federated_identity_actor"`

          default: federated_identity_actor

        - `issuer: string`

        - `subject: string`

        - `audience: optional array of string`

        - `ip_address: optional string or null`

        - `user_agent: optional string or null`

      - `FederatedActor object`

        An external identity asserted by a trusted provider — a cloud-provider
        gateway or a customer-registered federation issuer — acting without an
        Anthropic-provisioned account or service account.

        - `type: optional "federated_actor"`

          default: federated_actor

        - `provider: Aws or Azure or Gcp or Oidc`

          - `Aws object`

            Asserting party: the AWS account the organization is bound to.

            - `type: optional "aws"`

              default: aws

            - `account_id: string`

            - `signed_principal: string`

              The AWS-signed ARN of the IAM principal that requested the token.

          - `Azure object`

            Asserting party: the Azure subscription the organization is bound to.

            - `type: optional "azure"`

              default: azure

            - `subscription_id: string`

          - `Gcp object`

            Asserting party: the GCP project the organization is bound to.

            - `type: optional "gcp"`

              default: gcp

            - `project_number: string`

          - `Oidc object`

            Asserting party: a customer-registered OIDC federation issuer.

            - `type: optional "oidc"`

              default: oidc

            - `issuer: optional string or null`

              The federation issuer's URL. Null when the presented credential failed verification.

        - `ip_address: optional string or null`

        - `subject: optional string or null`

          The provider's verified identifier for the caller; its form depends on the provider.

        - `user_agent: optional string or null`

      - `AttestedDeviceActor object`

        An attested mobile device authenticated via Apple App Attest.

        - `type: optional "attested_device_actor"`

          default: attested_device_actor

        - `external_client_id: string`

        - `kid_hash: string`

        - `ip_address: optional string or null`

        - `user_agent: optional string or null`

    - `telemetry_destination_id: string`

      Tagged telemetry destination ID, e.g. "tdst_01HX...".

    - `id: optional string`

      Unique identifier for the activity, e.g. "activity_abcd1234".

    - `created_at: optional string`

      When this activity occurred.

      format: date-time

    - `organization_id: optional string or null`

      ID of the organization this activity is associated with.

    - `organization_uuid: optional string or null`

      Organization UUID where the activity occurred. Null when the activity is not tied to an organization (for example, login and logout events or calls to the Compliance API).

    - `updated_fields: optional array of string`

      Names of the configuration fields whose values changed, e.g. "endpoint_url", "headers", or "state". Includes "traces" when any traces setting changed. Header names and values are never included.

    - `updates: optional array of object`

      The field-level value changes in this update, in this order: an "endpoint_url" entry when the endpoint URL changed, a "traces_endpoint_url" entry when the traces URL changed, a "traces_content_mode" entry when the content mode changed, and a "workspaces" entry ("all", "include", or "exclude") when the workspaces type changed. Empty when none of these changed.

      - `type: "endpoint_url" or "traces_content_mode" or "traces_endpoint_url" or 2 more`

        The destination field that changed.

        - `"endpoint_url"`

        - `"traces_content_mode"`

        - `"traces_endpoint_url"`

        - `"unspecified"`

        - `"workspaces"`

      - `current_value: string`

        Field value immediately after this change.

      - `previous_value: string`

        Field value immediately before this change.
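
    A minimal sketch of turning this activity into readable log lines, using `updated_fields` for what changed and `updates` for the values that were recorded. `summarizeUpdate` and the output format are assumptions for illustration.

    ```typescript
    interface FieldUpdate {
      type: string; // e.g. "endpoint_url", "traces_content_mode", "workspaces"
      previous_value: string;
      current_value: string;
    }

    // Subset of the fields documented for this activity.
    interface DestinationUpdated {
      telemetry_destination_id: string;
      updated_fields?: string[];
      updates?: FieldUpdate[];
    }

    // Hypothetical helper: a summary line of changed field names (if any),
    // followed by one line per recorded before/after pair.
    function summarizeUpdate(activity: DestinationUpdated): string[] {
      const lines = (activity.updates || []).map(
        (u) => `${u.type}: ${u.previous_value} -> ${u.current_value}`
      );
      const fields = activity.updated_fields || [];
      if (fields.length > 0) {
        lines.unshift(`changed: ${fields.join(", ")}`);
      }
      return lines;
    }
    ```

    The two arrays are reported separately rather than matched by name: they use different names ("traces" versus "traces_content_mode"), and fields such as "headers" have no recorded values.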

  - `PlatformTelemetryDestinationWorkspaceAdded object`

    A workspace was added to a telemetry destination's workspace list. When the list type is "include", the destination starts receiving that workspace's spans; when it is "exclude", the destination stops receiving them.

    - `type: optional "platform_telemetry_destination_workspace_added"`

      default: platform_telemetry_destination_workspace_added

    - `actor: APIActor or UserActor or UnauthenticatedUserActor or 9 more`

      - `APIActor object`

        - `type: optional "api_actor"`

          default: api_actor

        - `api_key_id: string`

        - `ip_address: string`

        - `user_agent: string`

      - `UserActor object`

        - `type: optional "user_actor"`

          default: user_actor

        - `email_address: string`

          format: email

        - `ip_address: string`

        - `user_agent: string`

        - `user_id: string`

      - `UnauthenticatedUserActor object`

        - `type: optional "unauthenticated_user_actor"`

          default: unauthenticated_user_actor

        - `ip_address: string`

        - `user_agent: string`

        - `unauthenticated_email_address: optional string or null`

          format: email

      - `AnthropicActor object`

        - `type: optional "anthropic_actor"`

          default: anthropic_actor

        - `email_address: optional string or null`

          format: email

      - `SystemActor object`

        Automated background processing performed by Anthropic systems, acting
        without a user or customer credential.

        - `type: optional "system_actor"`

          default: system_actor

        - `service: optional string or null`

          Name of the automated process that performed the action, when known.

      - `AgentActor object`

        An agent acting under its own identity rather than a user's.

        - `type: optional "agent_actor"`

          default: agent_actor

        - `agent_id: string`

          The agent's ID, such as "cagt_01HX...".

      - `AdminAPIKeyActor object`

        - `type: optional "admin_api_key_actor"`

          default: admin_api_key_actor

        - `admin_api_key_id: string`

        - `ip_address: string`

        - `user_agent: string`

      - `ServiceAccountActor object`

        - `type: optional "service_account_actor"`

          default: service_account_actor

        - `ip_address: string`

        - `service_account_id: string`

        - `user_agent: string`

      - `ScimDirectorySyncActor object`

        - `type: optional "scim_directory_sync_actor"`

          default: scim_directory_sync_actor

        - `directory_id: string`

        - `workos_event_id: string`

        - `idp_connection_type: optional string or null`

      - `FederatedIdentityActor object`

        A federated external workload authenticated via a verified OIDC token.

        Carries the verified issuer, subject, and audience claims from the
        presented JWT.

        - `type: optional "federated_identity_actor"`

          default: federated_identity_actor

        - `issuer: string`

        - `subject: string`

        - `audience: optional array of string`

        - `ip_address: optional string or null`

        - `user_agent: optional string or null`

      - `FederatedActor object`

        An external identity asserted by a trusted provider — a cloud-provider
        gateway or a customer-registered federation issuer — acting without an
        Anthropic-provisioned account or service account.

        - `type: optional "federated_actor"`

          default: federated_actor

        - `provider: Aws or Azure or Gcp or Oidc`

          - `Aws object`

            Asserting party: the AWS account the organization is bound to.

            - `type: optional "aws"`

              default: aws

            - `account_id: string`

            - `signed_principal: string`

              The AWS-signed ARN of the IAM principal that requested the token.

          - `Azure object`

            Asserting party: the Azure subscription the organization is bound to.

            - `type: optional "azure"`

              default: azure

            - `subscription_id: string`

          - `Gcp object`

            Asserting party: the GCP project the organization is bound to.

            - `type: optional "gcp"`

              default: gcp

            - `project_number: string`

          - `Oidc object`

            Asserting party: a customer-registered OIDC federation issuer.

            - `type: optional "oidc"`

              default: oidc

            - `issuer: optional string or null`

              The federation issuer's URL. Null when the presented credential failed verification.

        - `ip_address: optional string or null`

        - `subject: optional string or null`

          The provider's verified identifier for the caller; its form depends on the provider.

        - `user_agent: optional string or null`

      - `AttestedDeviceActor object`

        An attested mobile device authenticated via Apple App Attest.

        - `type: optional "attested_device_actor"`

          default: attested_device_actor

        - `external_client_id: string`

        - `kid_hash: string`

        - `ip_address: optional string or null`

        - `user_agent: optional string or null`

    - `telemetry_destination_id: string`

      Tagged telemetry destination ID, e.g. "tdst_01HX...".

    - `workspace_id: string`

      Tagged ID of the workspace added to the list, e.g. "wrkspc_01HX...".

    - `id: optional string`

      Unique identifier for the activity, e.g. "activity_abcd1234".

    - `created_at: optional string`

      When this activity occurred.

      format: date-time

    - `organization_id: optional string or null`

      ID of the organization this activity is associated with.

    - `organization_uuid: optional string or null`

      Organization UUID where the activity occurred. Null when the activity is not tied to an organization (for example, login and logout events or calls to the Compliance API).
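
    The effect of an addition depends on the list type, which this activity does not carry. A minimal sketch, assuming the caller keeps a map from destination ID to list type (for example, from earlier activities that record the workspaces type); `effectOfAdd` and `listTypes` are hypothetical names.

    ```typescript
    // Subset of the fields documented for this activity.
    interface WorkspaceAdded {
      telemetry_destination_id: string;
      workspace_id: string;
    }

    type SpanEffect = "starts receiving" | "stops receiving" | "unknown";

    // Hypothetical helper. Assumption: `listTypes` maps each destination ID
    // to its list type at the time of the activity.
    function effectOfAdd(
      activity: WorkspaceAdded,
      listTypes: Record<string, string>
    ): SpanEffect {
      const listType = listTypes[activity.telemetry_destination_id];
      if (listType === "include") return "starts receiving";
      if (listType === "exclude") return "stops receiving";
      // Untracked destination, or a type this activity does not describe.
      return "unknown";
    }
    ```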

  - `PlatformTelemetryDestinationWorkspaceRemoved object`

    A workspace was removed from a telemetry destination's workspace list, either by a change to the list or because the destination was deleted. When the list type is "include", the destination stops receiving that workspace's spans; when it is "exclude", the destination resumes receiving them unless it was deleted.

    - `type: optional "platform_telemetry_destination_workspace_removed"`

      default: platform_telemetry_destination_workspace_removed

    - `actor: APIActor or UserActor or UnauthenticatedUserActor or 9 more`

      - `APIActor object`

        - `type: optional "api_actor"`

          default: api_actor

        - `api_key_id: string`

        - `ip_address: string`

        - `user_agent: string`

      - `UserActor object`

        - `type: optional "user_actor"`

          default: user_actor

        - `email_address: string`

          format: email

        - `ip_address: string`

        - `user_agent: string`

        - `user_id: string`

      - `UnauthenticatedUserActor object`

        - `type: optional "unauthenticated_user_actor"`

          default: unauthenticated_user_actor

        - `ip_address: string`

        - `user_agent: string`

        - `unauthenticated_email_address: optional string or null`

          format: email

      - `AnthropicActor object`

        - `type: optional "anthropic_actor"`

          default: anthropic_actor

        - `email_address: optional string or null`

          format: email

      - `SystemActor object`

        Automated background processing performed by Anthropic systems, acting
        without a user or customer credential.

        - `type: optional "system_actor"`

          default: system_actor

        - `service: optional string or null`

          Name of the automated process that performed the action, when known.

      - `AgentActor object`

        An agent acting under its own identity rather than a user's.

        - `type: optional "agent_actor"`

          default: agent_actor

        - `agent_id: string`

          The agent's ID, such as "cagt_01HX...".

      - `AdminAPIKeyActor object`

        - `type: optional "admin_api_key_actor"`

          default: admin_api_key_actor

        - `admin_api_key_id: string`

        - `ip_address: string`

        - `user_agent: string`

      - `ServiceAccountActor object`

        - `type: optional "service_account_actor"`

          default: service_account_actor

        - `ip_address: string`

        - `service_account_id: string`

        - `user_agent: string`

      - `ScimDirectorySyncActor object`

        - `type: optional "scim_directory_sync_actor"`

          default: scim_directory_sync_actor

        - `directory_id: string`

        - `workos_event_id: string`

        - `idp_connection_type: optional string or null`

      - `FederatedIdentityActor object`

        A federated external workload authenticated via a verified OIDC token.

        Carries the verified issuer, subject, and audience claims from the
        presented JWT.

        - `type: optional "federated_identity_actor"`

          default: federated_identity_actor

        - `issuer: string`

        - `subject: string`

        - `audience: optional array of string`

        - `ip_address: optional string or null`

        - `user_agent: optional string or null`

      - `FederatedActor object`

        An external identity asserted by a trusted provider — a cloud-provider
        gateway or a customer-registered federation issuer — acting without an
        Anthropic-provisioned account or service account.

        - `type: optional "federated_actor"`

          default: federated_actor

        - `provider: Aws or Azure or Gcp or Oidc`

          - `Aws object`

            Asserting party: the AWS account the organization is bound to.

            - `type: optional "aws"`

              default: aws

            - `account_id: string`

            - `signed_principal: string`

              The AWS-signed ARN of the IAM principal that requested the token.

          - `Azure object`

            Asserting party: the Azure subscription the organization is bound to.

            - `type: optional "azure"`

              default: azure

            - `subscription_id: string`

          - `Gcp object`

            Asserting party: the GCP project the organization is bound to.

            - `type: optional "gcp"`

              default: gcp

            - `project_number: string`

          - `Oidc object`

            Asserting party: a customer-registered OIDC federation issuer.

            - `type: optional "oidc"`

              default: oidc

            - `issuer: optional string or null`

              The federation issuer's URL. Null when the presented credential failed verification.

        - `ip_address: optional string or null`

        - `subject: optional string or null`

          The provider's verified identifier for the caller; its form depends on the provider.

        - `user_agent: optional string or null`

      - `AttestedDeviceActor object`

        An attested mobile device authenticated via Apple App Attest.

        - `type: optional "attested_device_actor"`

          default: attested_device_actor

        - `external_client_id: string`

        - `kid_hash: string`

        - `ip_address: optional string or null`

        - `user_agent: optional string or null`

    - `telemetry_destination_id: string`

      Tagged telemetry destination ID, e.g. "tdst_01HX...".

    - `workspace_id: string`

      Tagged ID of the workspace removed from the list, e.g. "wrkspc_01HX...".

    - `id: optional string`

      Unique identifier for the activity, e.g. "activity_abcd1234".

    - `created_at: optional string`

      When this activity occurred.

      format: date-time

    - `organization_id: optional string or null`

      ID of the organization this activity is associated with.

    - `organization_uuid: optional string or null`

      Organization UUID where the activity occurred. Null when the activity is not tied to an organization (for example, login and logout events or calls to the Compliance API).
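
    Because additions and removals are recorded per workspace, a destination's list can in principle be rebuilt by replaying them in time order. This sketch assumes the input holds the complete history for each destination and that `type` and `created_at` are present; `replayWorkspaceLists` is a hypothetical helper.

    ```typescript
    // Assumption: `type` and `created_at` are populated (both are optional in the schema).
    interface WorkspaceListActivity {
      type:
        | "platform_telemetry_destination_workspace_added"
        | "platform_telemetry_destination_workspace_removed";
      telemetry_destination_id: string;
      workspace_id: string;
      created_at: string;
    }

    // Hypothetical helper: maps each destination ID to its final workspace list.
    function replayWorkspaceLists(
      activities: WorkspaceListActivity[]
    ): Record<string, string[]> {
      // Sort a copy oldest-first instead of relying on feed order.
      const ordered = activities
        .slice()
        .sort((a, b) => Date.parse(a.created_at) - Date.parse(b.created_at));

      const lists: Record<string, string[]> = {};
      for (const a of ordered) {
        const id = a.telemetry_destination_id;
        // Drop the workspace first so a repeated addition cannot duplicate it.
        const others = (lists[id] || []).filter((w) => w !== a.workspace_id);
        lists[id] =
          a.type === "platform_telemetry_destination_workspace_added"
            ? others.concat(a.workspace_id)
            : others;
      }
      return lists;
    }
    ```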

  - `PlatformUsageReportClaudeCodeViewed object`

    The Claude Code usage report was viewed.

    - `type: optional "platform_usage_report_claude_code_viewed"`

      default: platform_usage_report_claude_code_viewed

    - `actor: APIActor or UserActor or UnauthenticatedUserActor or 9 more`

      - `APIActor object`

        - `type: optional "api_actor"`

          default: api_actor

        - `api_key_id: string`

        - `ip_address: string`

        - `user_agent: string`

      - `UserActor object`

        - `type: optional "user_actor"`

          default: user_actor

        - `email_address: string`

          format: email

        - `ip_address: string`

        - `user_agent: string`

        - `user_id: string`

      - `UnauthenticatedUserActor object`

        - `type: optional "unauthenticated_user_actor"`

          default: unauthenticated_user_actor

        - `ip_address: string`

        - `user_agent: string`

        - `unauthenticated_email_address: optional string or null`

          format: email

      - `AnthropicActor object`

        - `type: optional "anthropic_actor"`

          default: anthropic_actor

        - `email_address: optional string or null`

          format: email

      - `SystemActor object`

        Automated background processing performed by Anthropic systems, acting
        without a user or customer credential.

        - `type: optional "system_actor"`

          default: system_actor

        - `service: optional string or null`

          Name of the automated process that performed the action, when known.

      - `AgentActor object`

        An agent acting under its own identity rather than a user's.

        - `type: optional "agent_actor"`

          default: agent_actor

        - `agent_id: string`

          The agent's ID, such as "cagt_01HX...".

      - `AdminAPIKeyActor object`

        - `type: optional "admin_api_key_actor"`

          default: admin_api_key_actor

        - `admin_api_key_id: string`

        - `ip_address: string`

        - `user_agent: string`

      - `ServiceAccountActor object`

        - `type: optional "service_account_actor"`

          default: service_account_actor

        - `ip_address: string`

        - `service_account_id: string`

        - `user_agent: string`

      - `ScimDirectorySyncActor object`

        - `type: optional "scim_directory_sync_actor"`

          default: scim_directory_sync_actor

        - `directory_id: string`

        - `workos_event_id: string`

        - `idp_connection_type: optional string or null`

      - `FederatedIdentityActor object`

        A federated external workload authenticated via a verified OIDC token.

        Carries the verified issuer, subject, and audience claims from the
        presented JWT.

        - `type: optional "federated_identity_actor"`

          default: federated_identity_actor

        - `issuer: string`

        - `subject: string`

        - `audience: optional array of string`

        - `ip_address: optional string or null`

        - `user_agent: optional string or null`

      - `FederatedActor object`

        An external identity asserted by a trusted provider — a cloud-provider
        gateway or a customer-registered federation issuer — acting without an
        Anthropic-provisioned account or service account.

        - `type: optional "federated_actor"`

          default: federated_actor

        - `provider: Aws or Azure or Gcp or Oidc`

          - `Aws object`

            Asserting party: the AWS account the organization is bound to.

            - `type: optional "aws"`

              default: aws

            - `account_id: string`

            - `signed_principal: string`

              The AWS-signed ARN of the IAM principal that requested the token.

          - `Azure object`

            Asserting party: the Azure subscription the organization is bound to.

            - `type: optional "azure"`

              default: azure

            - `subscription_id: string`

          - `Gcp object`

            Asserting party: the GCP project the organization is bound to.

            - `type: optional "gcp"`

              default: gcp

            - `project_number: string`

          - `Oidc object`

            Asserting party: a customer-registered OIDC federation issuer.

            - `type: optional "oidc"`

              default: oidc

            - `issuer: optional string or null`

              The federation issuer's URL. Null when the presented credential failed verification.

        - `ip_address: optional string or null`

        - `subject: optional string or null`

          The provider's verified identifier for the caller; its form depends on the provider.

        - `user_agent: optional string or null`

      - `AttestedDeviceActor object`

        An attested mobile device authenticated via Apple App Attest.

        - `type: optional "attested_device_actor"`

          default: attested_device_actor

        - `external_client_id: string`

        - `kid_hash: string`

        - `ip_address: optional string or null`

        - `user_agent: optional string or null`

    - `id: optional string`

      Unique identifier for the activity, e.g. "activity_abcd1234".

    - `created_at: optional string`

      When this activity occurred.

      format: date-time

    - `organization_id: optional string or null`

      ID of the organization this activity is associated with.

    - `organization_uuid: optional string or null`

      UUID of the organization where the activity occurred. Null when the activity is not tied to an organization (for example, login and logout events or calls to the Compliance API).
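
    A `FederatedActor` carries a different identifying field for each `provider` variant. The following minimal sketch reduces those variants to one label for the asserting party. The field names come from the schema; the `assertingParty` helper, the label format, and the sample values are hypothetical.

    ```typescript
    // Provider variants of FederatedActor, transcribed from the schema.
    type FederatedProvider =
      | { type?: "aws"; account_id: string; signed_principal: string }
      | { type?: "azure"; subscription_id: string }
      | { type?: "gcp"; project_number: string }
      | { type?: "oidc"; issuer?: string | null };

    // Hypothetical helper; the "provider:id" label format is an assumption.
    function assertingParty(provider: FederatedProvider): string {
      // `type` is optional, so branch on each variant's required field instead.
      if ("account_id" in provider) return `aws:${provider.account_id}`;
      if ("subscription_id" in provider) return `azure:${provider.subscription_id}`;
      if ("project_number" in provider) return `gcp:${provider.project_number}`;
      // Only Oidc remains. A null issuer means the credential failed verification.
      if (provider.issuer === null) return "oidc:unverified";
      return `oidc:${provider.issuer ?? "unknown"}`;
    }

    // Placeholder values for illustration only.
    console.log(assertingParty({ type: "gcp", project_number: "123456789012" })); // gcp:123456789012
    console.log(assertingParty({ type: "oidc", issuer: null })); // oidc:unverified
    ```

    Keeping a null `issuer` separate from an omitted one preserves the failed-verification signal.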

  - `PlatformUsageReportMessagesViewed object`

    The messages usage report was viewed.

    - `type: optional "platform_usage_report_messages_viewed"`

      default: platform_usage_report_messages_viewed

    - `actor: APIActor or UserActor or UnauthenticatedUserActor or 9 more`

      - `APIActor object`

        - `type: optional "api_actor"`

          default: api_actor

        - `api_key_id: string`

        - `ip_address: string`

        - `user_agent: string`

      - `UserActor object`

        - `type: optional "user_actor"`

          default: user_actor

        - `email_address: string`

          format: email

        - `ip_address: string`

        - `user_agent: string`

        - `user_id: string`

      - `UnauthenticatedUserActor object`

        - `type: optional "unauthenticated_user_actor"`

          default: unauthenticated_user_actor

        - `ip_address: string`

        - `user_agent: string`

        - `unauthenticated_email_address: optional string or null`

          format: email

      - `AnthropicActor object`

        - `type: optional "anthropic_actor"`

          default: anthropic_actor

        - `email_address: optional string or null`

          format: email

      - `SystemActor object`

        Automated background processing performed by Anthropic systems, acting
        without a user or customer credential.

        - `type: optional "system_actor"`

          default: system_actor

        - `service: optional string or null`

          Name of the automated process that performed the action, when known.

      - `AgentActor object`

        An agent acting under its own identity rather than a user's.

        - `type: optional "agent_actor"`

          default: agent_actor

        - `agent_id: string`

          The agent's ID, such as "cagt_01HX...".

      - `AdminAPIKeyActor object`

        - `type: optional "admin_api_key_actor"`

          default: admin_api_key_actor

        - `admin_api_key_id: string`

        - `ip_address: string`

        - `user_agent: string`

      - `ServiceAccountActor object`

        - `type: optional "service_account_actor"`

          default: service_account_actor

        - `ip_address: string`

        - `service_account_id: string`

        - `user_agent: string`

      - `ScimDirectorySyncActor object`

        - `type: optional "scim_directory_sync_actor"`

          default: scim_directory_sync_actor

        - `directory_id: string`

        - `workos_event_id: string`

        - `idp_connection_type: optional string or null`

      - `FederatedIdentityActor object`

        A federated external workload authenticated via a verified OIDC token.

        Carries the verified issuer, subject, and audience claims from the
        presented JWT.

        - `type: optional "federated_identity_actor"`

          default: federated_identity_actor

        - `issuer: string`

        - `subject: string`

        - `audience: optional array of string`

        - `ip_address: optional string or null`

        - `user_agent: optional string or null`

      - `FederatedActor object`

        An external identity asserted by a trusted provider (a cloud-provider
        gateway or a customer-registered federation issuer), acting without an
        Anthropic-provisioned account or service account.

        - `type: optional "federated_actor"`

          default: federated_actor

        - `provider: Aws or Azure or Gcp or Oidc`

          - `Aws object`

            Asserting party: the AWS account the organization is bound to.

            - `type: optional "aws"`

              default: aws

            - `account_id: string`

            - `signed_principal: string`

              The AWS-signed ARN of the IAM principal that requested the token.

          - `Azure object`

            Asserting party: the Azure subscription the organization is bound to.

            - `type: optional "azure"`

              default: azure

            - `subscription_id: string`

          - `Gcp object`

            Asserting party: the GCP project the organization is bound to.

            - `type: optional "gcp"`

              default: gcp

            - `project_number: string`

          - `Oidc object`

            Asserting party: a customer-registered OIDC federation issuer.

            - `type: optional "oidc"`

              default: oidc

            - `issuer: optional string or null`

              The federation issuer's URL. Null when the presented credential failed verification.

        - `ip_address: optional string or null`

        - `subject: optional string or null`

          The provider's verified identifier for the caller; its form depends on the provider.

        - `user_agent: optional string or null`

      - `AttestedDeviceActor object`

        An attested mobile device authenticated via Apple App Attest.

        - `type: optional "attested_device_actor"`

          default: attested_device_actor

        - `external_client_id: string`

        - `kid_hash: string`

        - `ip_address: optional string or null`

        - `user_agent: optional string or null`

    - `id: optional string`

      Unique identifier for the activity, e.g. "activity_abcd1234".

    - `created_at: optional string`

      When this activity occurred.

      format: date-time

    - `organization_id: optional string or null`

      ID of the organization this activity is associated with.

    - `organization_uuid: optional string or null`

      UUID of the organization where the activity occurred. Null when the activity is not tied to an organization (for example, login and logout events or calls to the Compliance API).
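
    Reporting who viewed the usage report means reading a different field for each of the 12 `actor` variants. This sketch looks that field up by `type`. The type and field names come from the schema, but the choice of identifying field for each variant is an assumption, and `ID_FIELD`, `actorIdentifier`, and the sample values are hypothetical.

    ```typescript
    // Loose view of an actor: an optional discriminator plus variant-specific fields.
    interface Actor {
      type?: string;
      [field: string]: unknown;
    }

    // Assumed mapping from actor type to its most useful identifying field.
    const ID_FIELD: { [actorType: string]: string } = {
      api_actor: "api_key_id",
      user_actor: "user_id",
      unauthenticated_user_actor: "unauthenticated_email_address",
      anthropic_actor: "email_address",
      system_actor: "service",
      agent_actor: "agent_id",
      admin_api_key_actor: "admin_api_key_id",
      service_account_actor: "service_account_id",
      scim_directory_sync_actor: "directory_id",
      federated_identity_actor: "subject",
      federated_actor: "subject",
      attested_device_actor: "external_client_id",
    };

    // Hypothetical helper: returns null for a missing or unrecognized type,
    // or when the chosen field is absent or null.
    function actorIdentifier(actor: Actor): string | null {
      const field = actor.type !== undefined ? ID_FIELD[actor.type] : undefined;
      if (field === undefined) return null;
      const value = actor[field];
      return typeof value === "string" ? value : null;
    }

    // Placeholder values for illustration only.
    console.log(actorIdentifier({ type: "agent_actor", agent_id: "agent-1" })); // agent-1
    console.log(actorIdentifier({ type: "system_actor", service: null })); // null
    ```

    An OIDC `subject` is unique only within its issuer, so federated actors are usually best keyed on the issuer or provider together with `subject`.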

  - `PlatformUserProfileDeleted object`

    A user profile was deleted.

    - `type: optional "platform_user_profile_deleted"`

      default: platform_user_profile_deleted

    - `actor: APIActor or UserActor or UnauthenticatedUserActor or 9 more`

      - `APIActor object`

        - `type: optional "api_actor"`

          default: api_actor

        - `api_key_id: string`

        - `ip_address: string`

        - `user_agent: string`

      - `UserActor object`

        - `type: optional "user_actor"`

          default: user_actor

        - `email_address: string`

          format: email

        - `ip_address: string`

        - `user_agent: string`

        - `user_id: string`

      - `UnauthenticatedUserActor object`

        - `type: optional "unauthenticated_user_actor"`

          default: unauthenticated_user_actor

        - `ip_address: string`

        - `user_agent: string`

        - `unauthenticated_email_address: optional string or null`

          format: email

      - `AnthropicActor object`

        - `type: optional "anthropic_actor"`

          default: anthropic_actor

        - `email_address: optional string or null`

          format: email

      - `SystemActor object`

        Automated background processing performed by Anthropic systems, acting
        without a user or customer credential.

        - `type: optional "system_actor"`

          default: system_actor

        - `service: optional string or null`

          Name of the automated process that performed the action, when known.

      - `AgentActor object`

        An agent acting under its own identity rather than a user's.

        - `type: optional "agent_actor"`

          default: agent_actor

        - `agent_id: string`

          The agent's ID, such as "cagt_01HX...".

      - `AdminAPIKeyActor object`

        - `type: optional "admin_api_key_actor"`

          default: admin_api_key_actor

        - `admin_api_key_id: string`

        - `ip_address: string`

        - `user_agent: string`

      - `ServiceAccountActor object`

        - `type: optional "service_account_actor"`

          default: service_account_actor

        - `ip_address: string`

        - `service_account_id: string`

        - `user_agent: string`

      - `ScimDirectorySyncActor object`

        - `type: optional "scim_directory_sync_actor"`

          default: scim_directory_sync_actor

        - `directory_id: string`

        - `workos_event_id: string`

        - `idp_connection_type: optional string or null`

      - `FederatedIdentityActor object`

        A federated external workload authenticated via a verified OIDC token.

        Carries the verified issuer, subject, and audience claims from the
        presented JWT.

        - `type: optional "federated_identity_actor"`

          default: federated_identity_actor

        - `issuer: string`

        - `subject: string`

        - `audience: optional array of string`

        - `ip_address: optional string or null`

        - `user_agent: optional string or null`

      - `FederatedActor object`

        An external identity asserted by a trusted provider (a cloud-provider
        gateway or a customer-registered federation issuer), acting without an
        Anthropic-provisioned account or service account.

        - `type: optional "federated_actor"`

          default: federated_actor

        - `provider: Aws or Azure or Gcp or Oidc`

          - `Aws object`

            Asserting party: the AWS account the organization is bound to.

            - `type: optional "aws"`

              default: aws

            - `account_id: string`

            - `signed_principal: string`

              The AWS-signed ARN of the IAM principal that requested the token.

          - `Azure object`

            Asserting party: the Azure subscription the organization is bound to.

            - `type: optional "azure"`

              default: azure

            - `subscription_id: string`

          - `Gcp object`

            Asserting party: the GCP project the organization is bound to.

            - `type: optional "gcp"`

              default: gcp

            - `project_number: string`

          - `Oidc object`

            Asserting party: a customer-registered OIDC federation issuer.

            - `type: optional "oidc"`

              default: oidc

            - `issuer: optional string or null`

              The federation issuer's URL. Null when the presented credential failed verification.

        - `ip_address: optional string or null`

        - `subject: optional string or null`

          The provider's verified identifier for the caller; its form depends on the provider.

        - `user_agent: optional string or null`

      - `AttestedDeviceActor object`

        An attested mobile device authenticated via Apple App Attest.

        - `type: optional "attested_device_actor"`

          default: attested_device_actor

        - `external_client_id: string`

        - `kid_hash: string`

        - `ip_address: optional string or null`

        - `user_agent: optional string or null`

    - `user_profile_id: string`

      Tagged ID of the deleted user profile.

    - `id: optional string`

      Unique identifier for the activity, e.g. "activity_abcd1234".

    - `created_at: optional string`

      When this activity occurred.

      format: date-time

    - `organization_id: optional string or null`

      ID of the organization this activity is associated with.

    - `organization_uuid: optional string or null`

      UUID of the organization where the activity occurred. Null when the activity is not tied to an organization (for example, login and logout events or calls to the Compliance API).
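
    Because `organization_uuid` can be null or omitted, code that groups deletions by organization needs a fallback bucket. A minimal sketch, assuming the input holds only `platform_user_profile_deleted` activities; `groupDeletedProfiles`, the `NO_ORG` label, and the sample IDs are hypothetical.

    ```typescript
    // The subset of PlatformUserProfileDeleted fields used here.
    interface ProfileDeleted {
      user_profile_id: string;
      organization_uuid?: string | null;
    }

    // Hypothetical bucket for activities not tied to an organization.
    const NO_ORG = "(no organization)";

    // Hypothetical helper: maps each organization UUID to its deleted profile IDs.
    function groupDeletedProfiles(activities: ProfileDeleted[]): { [org: string]: string[] } {
      const groups: { [org: string]: string[] } = {};
      for (const activity of activities) {
        // `??` covers both a null value and an omitted field.
        const key = activity.organization_uuid ?? NO_ORG;
        if (groups[key] === undefined) groups[key] = [];
        groups[key].push(activity.user_profile_id);
      }
      return groups;
    }

    // Placeholder values for illustration only.
    console.log(
      groupDeletedProfiles([
        { user_profile_id: "profile-a", organization_uuid: "org-1" },
        { user_profile_id: "profile-b", organization_uuid: null },
      ])
    );
    ```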

  - `PlatformUserProfileGoogleManagedDataControlsUpdated object`

    The Google-managed data controls of a user profile were updated.

    - `type: optional "platform_user_profile_google_managed_data_controls_updated"`

      default: platform_user_profile_google_managed_data_controls_updated

    - `actor: APIActor or UserActor or UnauthenticatedUserActor or 9 more`

      - `APIActor object`

        - `type: optional "api_actor"`

          default: api_actor

        - `api_key_id: string`

        - `ip_address: string`

        - `user_agent: string`

      - `UserActor object`

        - `type: optional "user_actor"`

          default: user_actor

        - `email_address: string`

          format: email

        - `ip_address: string`

        - `user_agent: string`

        - `user_id: string`

      - `UnauthenticatedUserActor object`

        - `type: optional "unauthenticated_user_actor"`

          default: unauthenticated_user_actor

        - `ip_address: string`

        - `user_agent: string`

        - `unauthenticated_email_address: optional string or null`

          format: email

      - `AnthropicActor object`

        - `type: optional "anthropic_actor"`

          default: anthropic_actor

        - `email_address: optional string or null`

          format: email

      - `SystemActor object`

        Automated background processing performed by Anthropic systems, acting
        without a user or customer credential.

        - `type: optional "system_actor"`

          default: system_actor

        - `service: optional string or null`

          Name of the automated process that performed the action, when known.

      - `AgentActor object`

        An agent acting under its own identity rather than a user's.

        - `type: optional "agent_actor"`

          default: agent_actor

        - `agent_id: string`

          The agent's ID, such as "cagt_01HX...".

      - `AdminAPIKeyActor object`

        - `type: optional "admin_api_key_actor"`

          default: admin_api_key_actor

        - `admin_api_key_id: string`

        - `ip_address: string`

        - `user_agent: string`

      - `ServiceAccountActor object`

        - `type: optional "service_account_actor"`

          default: service_account_actor

        - `ip_address: string`

        - `service_account_id: string`

        - `user_agent: string`

      - `ScimDirectorySyncActor object`

        - `type: optional "scim_directory_sync_actor"`

          default: scim_directory_sync_actor

        - `directory_id: string`

        - `workos_event_id: string`

        - `idp_connection_type: optional string or null`

      - `FederatedIdentityActor object`

        A federated external workload authenticated via a verified OIDC token.

        Carries the verified issuer, subject, and audience claims from the
        presented JWT.

        - `type: optional "federated_identity_actor"`

          default: federated_identity_actor

        - `issuer: string`

        - `subject: string`

        - `audience: optional array of string`

        - `ip_address: optional string or null`

        - `user_agent: optional string or null`

      - `FederatedActor object`

        An external identity asserted by a trusted provider (a cloud-provider
        gateway or a customer-registered federation issuer), acting without an
        Anthropic-provisioned account or service account.

        - `type: optional "federated_actor"`

          default: federated_actor

        - `provider: Aws or Azure or Gcp or Oidc`

          - `Aws object`

            Asserting party: the AWS account the organization is bound to.

            - `type: optional "aws"`

              default: aws

            - `account_id: string`

            - `signed_principal: string`

              The AWS-signed ARN of the IAM principal that requested the token.

          - `Azure object`

            Asserting party: the Azure subscription the organization is bound to.

            - `type: optional "azure"`

              default: azure

            - `subscription_id: string`

          - `Gcp object`

            Asserting party: the GCP project the organization is bound to.

            - `type: optional "gcp"`

              default: gcp

            - `project_number: string`

          - `Oidc object`

            Asserting party: a customer-registered OIDC federation issuer.

            - `type: optional "oidc"`

              default: oidc

            - `issuer: optional string or null`

              The federation issuer's URL. Null when the presented credential failed verification.

        - `ip_address: optional string or null`

        - `subject: optional string or null`

          The provider's verified identifier for the caller; its form depends on the provider.

        - `user_agent: optional string or null`

      - `AttestedDeviceActor object`

        An attested mobile device authenticated via Apple App Attest.

        - `type: optional "attested_device_actor"`

          default: attested_device_actor

        - `external_client_id: string`

        - `kid_hash: string`

        - `ip_address: optional string or null`

        - `user_agent: optional string or null`

    - `user_profile_id: string`

      Tagged ID of the user profile.

    - `id: optional string`

      Unique identifier for the activity, e.g. "activity_abcd1234".

    - `created_at: optional string`

      When this activity occurred.

      format: date-time

    - `organization_id: optional string or null`

      ID of the organization this activity is associated with.

    - `organization_uuid: optional string or null`

      UUID of the organization where the activity occurred. Null when the activity is not tied to an organization (for example, login and logout events or calls to the Compliance API).

    - `updates: optional array of object`

      The changes applied in this update.

      - `type: "cmek_external_key_id" or "storage_bucket" or "unspecified"`

        The setting that changed.

        - `"cmek_external_key_id"`

          The customer-managed encryption key configured for the region changed. `previous_value` and `current_value` are the IDs of the old and new External Keys.

        - `"storage_bucket"`

          The Cloud Storage bucket configured for the region changed. `previous_value` and `current_value` are the numbers of the Google Cloud projects that hold the old and new buckets, and are equal when both buckets are in one project.

        - `"unspecified"`

          Not used. No activity is recorded with this value.

      - `region: string`

        Code of the region the setting applies to, for example `us`.

      - `current_value: optional string or null`

        Setting value immediately after this change; absent when the region has no value.

      - `previous_value: optional string or null`

        Setting value immediately before this change; absent when the region had no value.
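
    Equal `previous_value` and `current_value` do not mean nothing changed: for `storage_bucket` the values are project numbers, so they match when both buckets are in one project. The sketch here classifies one entry of `updates` on that basis. It treats null and absent values alike; `classifyUpdate`, the result labels, and the sample values are hypothetical.

    ```typescript
    // One entry of `updates`, transcribed from the schema.
    interface DataControlUpdate {
      type: "cmek_external_key_id" | "storage_bucket" | "unspecified";
      region: string;
      current_value?: string | null;
      previous_value?: string | null;
    }

    // Hypothetical labels, not values returned by the API.
    type ChangeKind = "set" | "cleared" | "replaced" | "bucket_changed_within_project" | "no_values";

    function classifyUpdate(update: DataControlUpdate): ChangeKind {
      // Absent means the region had or has no value; this helper handles null the same way.
      const before = update.previous_value ?? null;
      const after = update.current_value ?? null;
      if (before === null && after === null) return "no_values";
      if (before === null) return "set";
      if (after === null) return "cleared";
      // Matching project numbers: the bucket changed but stayed in one project.
      if (update.type === "storage_bucket" && before === after) {
        return "bucket_changed_within_project";
      }
      return "replaced";
    }

    // Placeholder values for illustration only.
    console.log(
      classifyUpdate({ type: "storage_bucket", region: "us", previous_value: "111", current_value: "111" })
    ); // bucket_changed_within_project
    ```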

  - `PlatformVaultArchived object`

    A vault was archived on the API platform. Credentials stored in the vault were archived with it.

    - `type: optional "platform_vault_archived"`

      default: platform_vault_archived

    - `actor: APIActor or UserActor or UnauthenticatedUserActor or 9 more`

      - `APIActor object`

        - `type: optional "api_actor"`

          default: api_actor

        - `api_key_id: string`

        - `ip_address: string`

        - `user_agent: string`

      - `UserActor object`

        - `type: optional "user_actor"`

          default: user_actor

        - `email_address: string`

          format: email

        - `ip_address: string`

        - `user_agent: string`

        - `user_id: string`

      - `UnauthenticatedUserActor object`

        - `type: optional "unauthenticated_user_actor"`

          default: unauthenticated_user_actor

        - `ip_address: string`

        - `user_agent: string`

        - `unauthenticated_email_address: optional string or null`

          format: email

      - `AnthropicActor object`

        - `type: optional "anthropic_actor"`

          default: anthropic_actor

        - `email_address: optional string or null`

          format: email

      - `SystemActor object`

        Automated background processing performed by Anthropic systems, acting
        without a user or customer credential.

        - `type: optional "system_actor"`

          default: system_actor

        - `service: optional string or null`

          Name of the automated process that performed the action, when known.

      - `AgentActor object`

        An agent acting under its own identity rather than a user's.

        - `type: optional "agent_actor"`

          default: agent_actor

        - `agent_id: string`

          The agent's ID, such as "cagt_01HX...".

      - `AdminAPIKeyActor object`

        - `type: optional "admin_api_key_actor"`

          default: admin_api_key_actor

        - `admin_api_key_id: string`

        - `ip_address: string`

        - `user_agent: string`

      - `ServiceAccountActor object`

        - `type: optional "service_account_actor"`

          default: service_account_actor

        - `ip_address: string`

        - `service_account_id: string`

        - `user_agent: string`

      - `ScimDirectorySyncActor object`

        - `type: optional "scim_directory_sync_actor"`

          default: scim_directory_sync_actor

        - `directory_id: string`

        - `workos_event_id: string`

        - `idp_connection_type: optional string or null`

      - `FederatedIdentityActor object`

        A federated external workload authenticated via a verified OIDC token.

        Carries the verified issuer, subject, and audience claims from the
        presented JWT.

        - `type: optional "federated_identity_actor"`

          default: federated_identity_actor

        - `issuer: string`

        - `subject: string`

        - `audience: optional array of string`

        - `ip_address: optional string or null`

        - `user_agent: optional string or null`

      - `FederatedActor object`

        An external identity asserted by a trusted provider (a cloud-provider
        gateway or a customer-registered federation issuer), acting without an
        Anthropic-provisioned account or service account.

        - `type: optional "federated_actor"`

          default: federated_actor

        - `provider: Aws or Azure or Gcp or Oidc`

          - `Aws object`

            Asserting party: the AWS account the organization is bound to.

            - `type: optional "aws"`

              default: aws

            - `account_id: string`

            - `signed_principal: string`

              The AWS-signed ARN of the IAM principal that requested the token.

          - `Azure object`

            Asserting party: the Azure subscription the organization is bound to.

            - `type: optional "azure"`

              default: azure

            - `subscription_id: string`

          - `Gcp object`

            Asserting party: the GCP project the organization is bound to.

            - `type: optional "gcp"`

              default: gcp

            - `project_number: string`

          - `Oidc object`

            Asserting party: a customer-registered OIDC federation issuer.

            - `type: optional "oidc"`

              default: oidc

            - `issuer: optional string or null`

              The federation issuer's URL. Null when the presented credential failed verification.

        - `ip_address: optional string or null`

        - `subject: optional string or null`

          The provider's verified identifier for the caller; its form depends on the provider.

        - `user_agent: optional string or null`

      - `AttestedDeviceActor object`

        An attested mobile device authenticated via Apple App Attest.

        - `type: optional "attested_device_actor"`

          default: attested_device_actor

        - `external_client_id: string`

        - `kid_hash: string`

        - `ip_address: optional string or null`

        - `user_agent: optional string or null`

    - `vault_id: string`

      The vault that was archived, e.g. "vlt_01HX...".

    - `id: optional string`

      Unique identifier for the activity, e.g. "activity_abcd1234".

    - `created_at: optional string`

      When this activity occurred.

      format: date-time

    - `organization_id: optional string or null`

      ID of the organization this activity is associated with.

    - `organization_uuid: optional string or null`

      UUID of the organization where the activity occurred. Null when the activity is not tied to an organization (for example, login and logout events or calls to the Compliance API).

    - `workspace_id: optional string or null`

      Tagged ID of the workspace the vault belongs to, e.g. "wrkspc_01HX...".
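
    Archiving a vault also archives its credentials, so an audit of archived credentials may want both `platform_vault_archived` and `platform_vault_credential_archived` activities. This sketch builds a request path that filters on both types. Repeating `activity_types[]` once per value is an assumed encoding, and `buildActivitiesPath` and the `limit` value are hypothetical.

    ```typescript
    // Hypothetical helper: builds the path and query string for the list endpoint.
    function buildActivitiesPath(activityTypes: string[], limit: number): string {
      const params = new URLSearchParams();
      // Assumption: the array parameter is sent as one repeated key per value.
      for (const activityType of activityTypes) {
        params.append("activity_types[]", activityType);
      }
      params.append("limit", String(limit));
      // URLSearchParams percent-encodes the brackets as %5B and %5D.
      return `/v1/compliance/activities?${params.toString()}`;
    }

    console.log(
      buildActivitiesPath(["platform_vault_archived", "platform_vault_credential_archived"], 50)
    );
    ```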

  - `PlatformVaultCreated object`

    A vault was created on the API platform. Vaults are workspace-scoped containers for the credentials that agents use to access external tools.

    - `type: optional "platform_vault_created"`

      default: platform_vault_created

    - `actor: APIActor or UserActor or UnauthenticatedUserActor or 9 more`

      - `APIActor object`

        - `type: optional "api_actor"`

          default: api_actor

        - `api_key_id: string`

        - `ip_address: string`

        - `user_agent: string`

      - `UserActor object`

        - `type: optional "user_actor"`

          default: user_actor

        - `email_address: string`

          format: email

        - `ip_address: string`

        - `user_agent: string`

        - `user_id: string`

      - `UnauthenticatedUserActor object`

        - `type: optional "unauthenticated_user_actor"`

          default: unauthenticated_user_actor

        - `ip_address: string`

        - `user_agent: string`

        - `unauthenticated_email_address: optional string or null`

          format: email

      - `AnthropicActor object`

        - `type: optional "anthropic_actor"`

          default: anthropic_actor

        - `email_address: optional string or null`

          format: email

      - `SystemActor object`

        Automated background processing performed by Anthropic systems, acting
        without a user or customer credential.

        - `type: optional "system_actor"`

          default: system_actor

        - `service: optional string or null`

          Name of the automated process that performed the action, when known.

      - `AgentActor object`

        An agent acting under its own identity rather than a user's.

        - `type: optional "agent_actor"`

          default: agent_actor

        - `agent_id: string`

          The agent's ID, such as "cagt_01HX...".

      - `AdminAPIKeyActor object`

        - `type: optional "admin_api_key_actor"`

          default: admin_api_key_actor

        - `admin_api_key_id: string`

        - `ip_address: string`

        - `user_agent: string`

      - `ServiceAccountActor object`

        - `type: optional "service_account_actor"`

          default: service_account_actor

        - `ip_address: string`

        - `service_account_id: string`

        - `user_agent: string`

      - `ScimDirectorySyncActor object`

        - `type: optional "scim_directory_sync_actor"`

          default: scim_directory_sync_actor

        - `directory_id: string`

        - `workos_event_id: string`

        - `idp_connection_type: optional string or null`

      - `FederatedIdentityActor object`

        A federated external workload authenticated via a verified OIDC token.

        Carries the verified issuer, subject, and audience claims from the
        presented JWT.

        - `type: optional "federated_identity_actor"`

          default: federated_identity_actor

        - `issuer: string`

        - `subject: string`

        - `audience: optional array of string`

        - `ip_address: optional string or null`

        - `user_agent: optional string or null`

      - `FederatedActor object`

        An external identity asserted by a trusted provider (a cloud-provider
        gateway or a customer-registered federation issuer), acting without an
        Anthropic-provisioned account or service account.

        - `type: optional "federated_actor"`

          default: federated_actor

        - `provider: Aws or Azure or Gcp or Oidc`

          - `Aws object`

            Asserting party: the AWS account the organization is bound to.

            - `type: optional "aws"`

              default: aws

            - `account_id: string`

            - `signed_principal: string`

              The AWS-signed ARN of the IAM principal that requested the token.

          - `Azure object`

            Asserting party: the Azure subscription the organization is bound to.

            - `type: optional "azure"`

              default: azure

            - `subscription_id: string`

          - `Gcp object`

            Asserting party: the GCP project the organization is bound to.

            - `type: optional "gcp"`

              default: gcp

            - `project_number: string`

          - `Oidc object`

            Asserting party: a customer-registered OIDC federation issuer.

            - `type: optional "oidc"`

              default: oidc

            - `issuer: optional string or null`

              The federation issuer's URL. Null when the presented credential failed verification.

        - `ip_address: optional string or null`

        - `subject: optional string or null`

          The provider's verified identifier for the caller; its form depends on the provider.

        - `user_agent: optional string or null`

      - `AttestedDeviceActor object`

        An attested mobile device authenticated via Apple App Attest.

        - `type: optional "attested_device_actor"`

          default: attested_device_actor

        - `external_client_id: string`

        - `kid_hash: string`

        - `ip_address: optional string or null`

        - `user_agent: optional string or null`

    - `vault_id: string`

      The vault that was created, e.g. "vlt_01HX...".

    - `id: optional string`

      Unique identifier for the activity, e.g. "activity_abcd1234".

    - `created_at: optional string`

      When this activity occurred.

      format: date-time

    - `organization_id: optional string or null`

      ID of the organization this activity is associated with.

    - `organization_uuid: optional string or null`

      UUID of the organization where the activity occurred. Null when the activity is not tied to an organization (for example, login and logout events or calls to the Compliance API).

    - `workspace_id: optional string or null`

      Tagged ID of the workspace the vault belongs to, e.g. "wrkspc_01HX...".
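
    Created and archived activities share `vault_id`, so they can be joined to list a workspace's vaults that have no recorded archive. A minimal sketch, whose input must cover every page of results; `unarchivedVaults` and the sample IDs are hypothetical.

    ```typescript
    // The subset of vault activity fields used here (`type` is optional in the schema).
    interface VaultActivity {
      type?: "platform_vault_created" | "platform_vault_archived";
      vault_id: string;
      workspace_id?: string | null;
    }

    // Hypothetical helper: vaults created in the workspace with no archive activity.
    function unarchivedVaults(activities: VaultActivity[], workspaceId: string): string[] {
      // First pass: record archived vaults, so input order does not matter.
      const archived: { [vaultId: string]: boolean } = {};
      for (const activity of activities) {
        if (activity.type === "platform_vault_archived") archived[activity.vault_id] = true;
      }
      // Second pass: keep creations in this workspace that were never archived.
      return activities
        .filter(
          (a) =>
            a.type === "platform_vault_created" &&
            a.workspace_id === workspaceId &&
            !archived[a.vault_id]
        )
        .map((a) => a.vault_id);
    }

    // Placeholder values for illustration only.
    const sampleActivities: VaultActivity[] = [
      { type: "platform_vault_archived", vault_id: "vault-a", workspace_id: "ws-1" },
      { type: "platform_vault_created", vault_id: "vault-a", workspace_id: "ws-1" },
      { type: "platform_vault_created", vault_id: "vault-b", workspace_id: "ws-1" },
    ];
    console.log(unarchivedVaults(sampleActivities, "ws-1").join(", ")); // vault-b
    ```

    Creation activities with a null or omitted `workspace_id` never match the filter and would need separate handling.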

  - `PlatformVaultCredentialArchived object`

    A vault credential was archived on the API platform.

    - `type: optional "platform_vault_credential_archived"`

      default: platform_vault_credential_archived

    - `actor: APIActor or UserActor or UnauthenticatedUserActor or 9 more`

      - `APIActor object`

        - `type: optional "api_actor"`

          default: api_actor

        - `api_key_id: string`

        - `ip_address: string`

        - `user_agent: string`

      - `UserActor object`

        - `type: optional "user_actor"`

          default: user_actor

        - `email_address: string`

          format: email

        - `ip_address: string`

        - `user_agent: string`

        - `user_id: string`

      - `UnauthenticatedUserActor object`

        - `type: optional "unauthenticated_user_actor"`

          default: unauthenticated_user_actor

        - `ip_address: string`

        - `user_agent: string`

        - `unauthenticated_email_address: optional string or null`

          format: email

      - `AnthropicActor object`

        - `type: optional "anthropic_actor"`

          default: anthropic_actor

        - `email_address: optional string or null`

          format: email

      - `SystemActor object`

        Automated background processing performed by Anthropic systems, acting
        without a user or customer credential.

        - `type: optional "system_actor"`

          default: system_actor

        - `service: optional string or null`

          Name of the automated process that performed the action, when known.

      - `AgentActor object`

        An agent acting under its own identity rather than a user's.

        - `type: optional "agent_actor"`

          default: agent_actor

        - `agent_id: string`

          The agent's ID, such as "cagt_01HX...".

      - `AdminAPIKeyActor object`

        - `type: optional "admin_api_key_actor"`

          default: admin_api_key_actor

        - `admin_api_key_id: string`

        - `ip_address: string`

        - `user_agent: string`

      - `ServiceAccountActor object`

        - `type: optional "service_account_actor"`

          default: service_account_actor

        - `ip_address: string`

        - `service_account_id: string`

        - `user_agent: string`

      - `ScimDirectorySyncActor object`

        - `type: optional "scim_directory_sync_actor"`

          default: scim_directory_sync_actor

        - `directory_id: string`

        - `workos_event_id: string`

        - `idp_connection_type: optional string or null`

      - `FederatedIdentityActor object`

        A federated external workload authenticated via a verified OIDC token.

        Carries the verified issuer, subject, and audience claims from the
        presented JWT.

        - `type: optional "federated_identity_actor"`

          default: federated_identity_actor

        - `issuer: string`

        - `subject: string`

        - `audience: optional array of string`

        - `ip_address: optional string or null`

        - `user_agent: optional string or null`

      - `FederatedActor object`

        An external identity asserted by a trusted provider (a cloud-provider
        gateway or a customer-registered federation issuer), acting without an
        Anthropic-provisioned account or service account.

        - `type: optional "federated_actor"`

          default: federated_actor

        - `provider: Aws or Azure or Gcp or Oidc`

          - `Aws object`

            Asserting party: the AWS account the organization is bound to.

            - `type: optional "aws"`

              default: aws

            - `account_id: string`

            - `signed_principal: string`

              The AWS-signed ARN of the IAM principal that requested the token.

          - `Azure object`

            Asserting party: the Azure subscription the organization is bound to.

            - `type: optional "azure"`

              default: azure

            - `subscription_id: string`

          - `Gcp object`

            Asserting party: the GCP project the organization is bound to.

            - `type: optional "gcp"`

              default: gcp

            - `project_number: string`

          - `Oidc object`

            Asserting party: a customer-registered OIDC federation issuer.

            - `type: optional "oidc"`

              default: oidc

            - `issuer: optional string or null`

              The federation issuer's URL. Null when the presented credential failed verification.

        - `ip_address: optional string or null`

        - `subject: optional string or null`

          The provider's verified identifier for the caller; its form depends on the provider.

        - `user_agent: optional string or null`

      - `AttestedDeviceActor object`

        An attested mobile device authenticated via Apple App Attest.

        - `type: optional "attested_device_actor"`

          default: attested_device_actor

        - `external_client_id: string`

        - `kid_hash: string`

        - `ip_address: optional string or null`

        - `user_agent: optional string or null`

    - `credential_id: string`

      The credential that was archived, e.g. "vcrd_01HX...".

    - `vault_id: string`

      The vault the credential belongs to, e.g. "vlt_01HX...".

    - `id: optional string`

      Unique identifier for the activity, e.g. "activity_abcd1234".

    - `created_at: optional string`

      When this activity occurred.

      format: date-time

    - `organization_id: optional string or null`

      ID of the organization this activity is associated with.

    - `organization_uuid: optional string or null`

      UUID of the organization where the activity occurred. Null when the activity is not tied to an organization (for example, login and logout events or calls to the Compliance API).

    - `workspace_id: optional string or null`

      Tagged ID of the workspace the vault belongs to, e.g. "wrkspc_01HX...".
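
    The twelve `actor` variants carry different fields. A minimal sketch of reducing any actor to one label for an audit report. The type values and field names come from the schema; the choice of identifying field per variant, the name `actorLabel`, and the label format are assumptions.

    ```typescript
    // Loose view of an actor: `type` plus whatever fields the variant carries.
    interface ActorFields {
      type?: string;
      [field: string]: unknown;
    }

    // One reasonable identifying field per listed variant. `anthropic_actor`
    // is left out because its `email_address` is always null.
    const ID_FIELD: Record<string, string> = {
      api_actor: "api_key_id",
      user_actor: "user_id",
      unauthenticated_user_actor: "unauthenticated_email_address",
      system_actor: "service",
      agent_actor: "agent_id",
      admin_api_key_actor: "admin_api_key_id",
      service_account_actor: "service_account_id",
      scim_directory_sync_actor: "directory_id",
      federated_identity_actor: "subject",
      federated_actor: "subject",
      attested_device_actor: "external_client_id",
    };

    // Hypothetical helper: returns "type:id", or only the type when the
    // identifying field is absent or null, or the variant is not listed.
    function actorLabel(actor: ActorFields): string {
      const actorType = actor.type ?? "unknown_actor";
      const field: string | undefined = ID_FIELD[actorType];
      const value = field === undefined ? undefined : actor[field];
      return typeof value === "string" ? `${actorType}:${value}` : actorType;
    }
    ```

    The fallback matters because several of these fields (`service`, for example) are optional or nullable.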

  - `PlatformVaultCredentialCreated object`

    A credential was added to a vault on the API platform.

    - `type: optional "platform_vault_credential_created"`

      default: platform_vault_credential_created

    - `actor: APIActor or UserActor or UnauthenticatedUserActor or 9 more`

      - `APIActor object`

        - `type: optional "api_actor"`

          default: api_actor

        - `api_key_id: string`

        - `ip_address: string`

        - `user_agent: string`

      - `UserActor object`

        - `type: optional "user_actor"`

          default: user_actor

        - `email_address: string`

          format: email

        - `ip_address: string`

        - `user_agent: string`

        - `user_id: string`

      - `UnauthenticatedUserActor object`

        - `type: optional "unauthenticated_user_actor"`

          default: unauthenticated_user_actor

        - `ip_address: string`

        - `user_agent: string`

        - `unauthenticated_email_address: optional string or null`

          format: email

      - `AnthropicActor object`

        - `type: optional "anthropic_actor"`

          default: anthropic_actor

        - `email_address: optional string or null`

          format: email

      - `SystemActor object`

        Automated background processing performed by Anthropic systems, acting
        without a user or customer credential.

        - `type: optional "system_actor"`

          default: system_actor

        - `service: optional string or null`

          Name of the automated process that performed the action, when known.

      - `AgentActor object`

        An agent acting under its own identity rather than a user's.

        - `type: optional "agent_actor"`

          default: agent_actor

        - `agent_id: string`

          The agent's ID, such as "cagt_01HX...".

      - `AdminAPIKeyActor object`

        - `type: optional "admin_api_key_actor"`

          default: admin_api_key_actor

        - `admin_api_key_id: string`

        - `ip_address: string`

        - `user_agent: string`

      - `ServiceAccountActor object`

        - `type: optional "service_account_actor"`

          default: service_account_actor

        - `ip_address: string`

        - `service_account_id: string`

        - `user_agent: string`

      - `ScimDirectorySyncActor object`

        - `type: optional "scim_directory_sync_actor"`

          default: scim_directory_sync_actor

        - `directory_id: string`

        - `workos_event_id: string`

        - `idp_connection_type: optional string or null`

      - `FederatedIdentityActor object`

        A federated external workload authenticated via a verified OIDC token.

        Carries the verified issuer, subject, and audience claims from the
        presented JWT.

        - `type: optional "federated_identity_actor"`

          default: federated_identity_actor

        - `issuer: string`

        - `subject: string`

        - `audience: optional array of string`

        - `ip_address: optional string or null`

        - `user_agent: optional string or null`

      - `FederatedActor object`

        An external identity asserted by a trusted provider (a cloud-provider
        gateway or a customer-registered federation issuer), acting without an
        Anthropic-provisioned account or service account.

        - `type: optional "federated_actor"`

          default: federated_actor

        - `provider: Aws or Azure or Gcp or Oidc`

          - `Aws object`

            Asserting party: the AWS account the organization is bound to.

            - `type: optional "aws"`

              default: aws

            - `account_id: string`

            - `signed_principal: string`

              The AWS-signed ARN of the IAM principal that requested the token.

          - `Azure object`

            Asserting party: the Azure subscription the organization is bound to.

            - `type: optional "azure"`

              default: azure

            - `subscription_id: string`

          - `Gcp object`

            Asserting party: the GCP project the organization is bound to.

            - `type: optional "gcp"`

              default: gcp

            - `project_number: string`

          - `Oidc object`

            Asserting party: a customer-registered OIDC federation issuer.

            - `type: optional "oidc"`

              default: oidc

            - `issuer: optional string or null`

              The federation issuer's URL. Null when the presented credential failed verification.

        - `ip_address: optional string or null`

        - `subject: optional string or null`

          The provider's verified identifier for the caller; its form depends on the provider.

        - `user_agent: optional string or null`

      - `AttestedDeviceActor object`

        An attested mobile device authenticated via Apple App Attest.

        - `type: optional "attested_device_actor"`

          default: attested_device_actor

        - `external_client_id: string`

        - `kid_hash: string`

        - `ip_address: optional string or null`

        - `user_agent: optional string or null`

    - `credential_id: string`

      The credential that was created, e.g. "vcrd_01HX...".

    - `vault_id: string`

      The vault the credential belongs to, e.g. "vlt_01HX...".

    - `id: optional string`

      Unique identifier for the activity, e.g. "activity_abcd1234".

    - `created_at: optional string`

      When this activity occurred.

      format: date-time

    - `organization_id: optional string or null`

      ID of the organization this activity is associated with.

    - `organization_uuid: optional string or null`

      UUID of the organization where the activity occurred. Null when the activity is not tied to an organization (for example, login and logout events or calls to the Compliance API).

    - `workspace_id: optional string or null`

      Tagged ID of the workspace the vault belongs to, e.g. "wrkspc_01HX...".
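
    To fetch only activities of this type, its `type` value can likely be passed in `activity_types[]`. A minimal sketch that builds the request URL, assuming the host is `https://api.anthropic.com` and that array filters are sent as repeated query parameters. The function name `activitiesUrl` is hypothetical, and authentication is omitted.

    ```typescript
    // Assumption: the API host. Replace it if your deployment differs.
    const BASE_URL = "https://api.anthropic.com";

    // Hypothetical helper: builds the list URL for the given activity types.
    function activitiesUrl(types: string[], limit?: number): string {
      const url = new URL("/v1/compliance/activities", BASE_URL);
      for (const activityType of types) {
        // Assumption: one repeated parameter per value.
        url.searchParams.append("activity_types[]", activityType);
      }
      if (limit !== undefined) {
        url.searchParams.set("limit", String(limit));
      }
      return url.toString();
    }

    const createdUrl = activitiesUrl(["platform_vault_credential_created"], 100);
    ```

    `URLSearchParams` percent-encodes the brackets in the parameter name, so the query string contains `activity_types%5B%5D`.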

  - `PlatformVaultCredentialDeleted object`

    A vault credential was permanently deleted on the API platform.

    - `type: optional "platform_vault_credential_deleted"`

      default: platform_vault_credential_deleted

    - `actor: APIActor or UserActor or UnauthenticatedUserActor or 9 more`

      - `APIActor object`

        - `type: optional "api_actor"`

          default: api_actor

        - `api_key_id: string`

        - `ip_address: string`

        - `user_agent: string`

      - `UserActor object`

        - `type: optional "user_actor"`

          default: user_actor

        - `email_address: string`

          format: email

        - `ip_address: string`

        - `user_agent: string`

        - `user_id: string`

      - `UnauthenticatedUserActor object`

        - `type: optional "unauthenticated_user_actor"`

          default: unauthenticated_user_actor

        - `ip_address: string`

        - `user_agent: string`

        - `unauthenticated_email_address: optional string or null`

          format: email

      - `AnthropicActor object`

        - `type: optional "anthropic_actor"`

          default: anthropic_actor

        - `email_address: optional string or null`

          format: email

      - `SystemActor object`

        Automated background processing performed by Anthropic systems, acting
        without a user or customer credential.

        - `type: optional "system_actor"`

          default: system_actor

        - `service: optional string or null`

          Name of the automated process that performed the action, when known.

      - `AgentActor object`

        An agent acting under its own identity rather than a user's.

        - `type: optional "agent_actor"`

          default: agent_actor

        - `agent_id: string`

          The agent's ID, such as "cagt_01HX...".

      - `AdminAPIKeyActor object`

        - `type: optional "admin_api_key_actor"`

          default: admin_api_key_actor

        - `admin_api_key_id: string`

        - `ip_address: string`

        - `user_agent: string`

      - `ServiceAccountActor object`

        - `type: optional "service_account_actor"`

          default: service_account_actor

        - `ip_address: string`

        - `service_account_id: string`

        - `user_agent: string`

      - `ScimDirectorySyncActor object`

        - `type: optional "scim_directory_sync_actor"`

          default: scim_directory_sync_actor

        - `directory_id: string`

        - `workos_event_id: string`

        - `idp_connection_type: optional string or null`

      - `FederatedIdentityActor object`

        A federated external workload authenticated via a verified OIDC token.

        Carries the verified issuer, subject, and audience claims from the
        presented JWT.

        - `type: optional "federated_identity_actor"`

          default: federated_identity_actor

        - `issuer: string`

        - `subject: string`

        - `audience: optional array of string`

        - `ip_address: optional string or null`

        - `user_agent: optional string or null`

      - `FederatedActor object`

        An external identity asserted by a trusted provider (a cloud-provider
        gateway or a customer-registered federation issuer), acting without an
        Anthropic-provisioned account or service account.

        - `type: optional "federated_actor"`

          default: federated_actor

        - `provider: Aws or Azure or Gcp or Oidc`

          - `Aws object`

            Asserting party: the AWS account the organization is bound to.

            - `type: optional "aws"`

              default: aws

            - `account_id: string`

            - `signed_principal: string`

              The AWS-signed ARN of the IAM principal that requested the token.

          - `Azure object`

            Asserting party: the Azure subscription the organization is bound to.

            - `type: optional "azure"`

              default: azure

            - `subscription_id: string`

          - `Gcp object`

            Asserting party: the GCP project the organization is bound to.

            - `type: optional "gcp"`

              default: gcp

            - `project_number: string`

          - `Oidc object`

            Asserting party: a customer-registered OIDC federation issuer.

            - `type: optional "oidc"`

              default: oidc

            - `issuer: optional string or null`

              The federation issuer's URL. Null when the presented credential failed verification.

        - `ip_address: optional string or null`

        - `subject: optional string or null`

          The provider's verified identifier for the caller; its form depends on the provider.

        - `user_agent: optional string or null`

      - `AttestedDeviceActor object`

        An attested mobile device authenticated via Apple App Attest.

        - `type: optional "attested_device_actor"`

          default: attested_device_actor

        - `external_client_id: string`

        - `kid_hash: string`

        - `ip_address: optional string or null`

        - `user_agent: optional string or null`

    - `credential_id: string`

      The credential that was deleted, e.g. "vcrd_01HX...".

    - `vault_id: string`

      The vault the credential belonged to, e.g. "vlt_01HX...".

    - `id: optional string`

      Unique identifier for the activity, e.g. "activity_abcd1234".

    - `created_at: optional string`

      When this activity occurred.

      format: date-time

    - `organization_id: optional string or null`

      ID of the organization this activity is associated with.

    - `organization_uuid: optional string or null`

      UUID of the organization where the activity occurred. Null when the activity is not tied to an organization (for example, login and logout events or calls to the Compliance API).

    - `workspace_id: optional string or null`

      Tagged ID of the workspace the vault belongs to, e.g. "wrkspc_01HX...".
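
    The created, archived, and deleted activities all carry `credential_id`, so replaying them in time order gives one way to estimate each credential's last known state. A minimal sketch, assuming `type` is present and `created_at` parses with `Date.parse`. The state names and the function `latestStates` are hypothetical.

    ```typescript
    type LifecycleType =
      | "platform_vault_credential_created"
      | "platform_vault_credential_archived"
      | "platform_vault_credential_deleted";

    // Hypothetical state names, not values returned by the API.
    type CredentialState = "active" | "archived" | "deleted";

    interface LifecycleActivity {
      type: LifecycleType; // Assumption: present, although marked optional.
      credential_id: string;
      created_at?: string;
    }

    const STATE_AFTER: Record<LifecycleType, CredentialState> = {
      platform_vault_credential_created: "active",
      platform_vault_credential_archived: "archived",
      platform_vault_credential_deleted: "deleted",
    };

    // Hypothetical helper: maps each credential ID to its most recent state.
    function latestStates(
      activities: LifecycleActivity[],
    ): Record<string, CredentialState> {
      // Activities without a timestamp cannot be ordered, so they are skipped.
      const dated = activities.filter(
        (a): a is LifecycleActivity & { created_at: string } =>
          a.created_at !== undefined,
      );
      // Oldest first, so later activities overwrite earlier ones.
      dated.sort((a, b) => Date.parse(a.created_at) - Date.parse(b.created_at));

      const states: Record<string, CredentialState> = {};
      for (const activity of dated) {
        states[activity.credential_id] = STATE_AFTER[activity.type];
      }
      return states;
    }
    ```

    Sorting locally avoids depending on the order in which pages are returned.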

  - `PlatformVaultCredentialUpdated object`

    A vault credential's settings were updated on the API platform.

    - `type: optional "platform_vault_credential_updated"`

      default: platform_vault_credential_updated

    - `actor: APIActor or UserActor or UnauthenticatedUserActor or 9 more`

      - `APIActor object`

        - `type: optional "api_actor"`

          default: api_actor

        - `api_key_id: string`

        - `ip_address: string`

        - `user_agent: string`

      - `UserActor object`

        - `type: optional "user_actor"`

          default: user_actor

        - `email_address: string`

          format: email

        - `ip_address: string`

        - `user_agent: string`

        - `user_id: string`

      - `UnauthenticatedUserActor object`

        - `type: optional "unauthenticated_user_actor"`

          default: unauthenticated_user_actor

        - `ip_address: string`

        - `user_agent: string`

        - `unauthenticated_email_address: optional string or null`

          format: email

      - `AnthropicActor object`

        - `type: optional "anthropic_actor"`

          default: anthropic_actor

        - `email_address: optional string or null`

          format: email

      - `SystemActor object`

        Automated background processing performed by Anthropic systems, acting
        without a user or customer credential.

        - `type: optional "system_actor"`

          default: system_actor

        - `service: optional string or null`

          Name of the automated process that performed the action, when known.

      - `AgentActor object`

        An agent acting under its own identity rather than a user's.

        - `type: optional "agent_actor"`

          default: agent_actor

        - `agent_id: string`

          The agent's ID, such as "cagt_01HX...".

      - `AdminAPIKeyActor object`

        - `type: optional "admin_api_key_actor"`

          default: admin_api_key_actor

        - `admin_api_key_id: string`

        - `ip_address: string`

        - `user_agent: string`

      - `ServiceAccountActor object`

        - `type: optional "service_account_actor"`

          default: service_account_actor

        - `ip_address: string`

        - `service_account_id: string`

        - `user_agent: string`

      - `ScimDirectorySyncActor object`

        - `type: optional "scim_directory_sync_actor"`

          default: scim_directory_sync_actor

        - `directory_id: string`

        - `workos_event_id: string`

        - `idp_connection_type: optional string or null`

      - `FederatedIdentityActor object`

        A federated external workload authenticated via a verified OIDC token.

        Carries the verified issuer, subject, and audience claims from the
        presented JWT.

        - `type: optional "federated_identity_actor"`

          default: federated_identity_actor

        - `issuer: string`

        - `subject: string`

        - `audience: optional array of string`

        - `ip_address: optional string or null`

        - `user_agent: optional string or null`

      - `FederatedActor object`

        An external identity asserted by a trusted provider (a cloud-provider
        gateway or a customer-registered federation issuer), acting without an
        Anthropic-provisioned account or service account.

        - `type: optional "federated_actor"`

          default: federated_actor

        - `provider: Aws or Azure or Gcp or Oidc`

          - `Aws object`

            Asserting party: the AWS account the organization is bound to.

            - `type: optional "aws"`

              default: aws

            - `account_id: string`

            - `signed_principal: string`

              The AWS-signed ARN of the IAM principal that requested the token.

          - `Azure object`

            Asserting party: the Azure subscription the organization is bound to.

            - `type: optional "azure"`

              default: azure

            - `subscription_id: string`

          - `Gcp object`

            Asserting party: the GCP project the organization is bound to.

            - `type: optional "gcp"`

              default: gcp

            - `project_number: string`

          - `Oidc object`

            Asserting party: a customer-registered OIDC federation issuer.

            - `type: optional "oidc"`

              default: oidc

            - `issuer: optional string or null`

              The federation issuer's URL. Null when the presented credential failed verification.

        - `ip_address: optional string or null`

        - `subject: optional string or null`

          The provider's verified identifier for the caller; its form depends on the provider.

        - `user_agent: optional string or null`

      - `AttestedDeviceActor object`

        An attested mobile device authenticated via Apple App Attest.

        - `type: optional "attested_device_actor"`

          default: attested_device_actor

        - `external_client_id: string`

        - `kid_hash: string`

        - `ip_address: optional string or null`

        - `user_agent: optional string or null`

    - `credential_id: string`

      The credential that was updated, e.g. "vcrd_01HX...".

    - `vault_id: string`

      The vault the credential belongs to, e.g. "vlt_01HX...".

    - `id: optional string`

      Unique identifier for the activity, e.g. "activity_abcd1234".

    - `created_at: optional string`

      When this activity occurred.

      format: date-time

    - `organization_id: optional string or null`

      ID of the organization this activity is associated with.

    - `organization_uuid: optional string or null`

      UUID of the organization where the activity occurred. Null when the activity is not tied to an organization (for example, login and logout events or calls to the Compliance API).

    - `updated_fields: optional array of string`

      Names of the settings included in the update, e.g. "display_name", "metadata", "auth". Values are not recorded.

    - `workspace_id: optional string or null`

      Tagged ID of the workspace the vault belongs to, e.g. "wrkspc_01HX...".
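
    Because `updated_fields` lists setting names without values, it can show which updates included a setting but not what the setting became. A minimal sketch that finds credentials whose updates included a given setting such as "auth", assuming a missing `updated_fields` should count as no match. The function name `credentialsUpdating` is hypothetical.

    ```typescript
    interface CredentialUpdate {
      credential_id: string;
      vault_id: string;
      updated_fields?: string[];
    }

    // Hypothetical helper: returns the distinct IDs of credentials with at
    // least one update that included `setting`, in first-seen order.
    function credentialsUpdating(
      updates: CredentialUpdate[],
      setting: string,
    ): string[] {
      const ids: string[] = [];
      for (const update of updates) {
        // Assumption: an absent list is treated as an empty one.
        const fields = update.updated_fields ?? [];
        const matches = fields.indexOf(setting) !== -1;
        if (matches && ids.indexOf(update.credential_id) === -1) {
          ids.push(update.credential_id);
        }
      }
      return ids;
    }
    ```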

  - `PlatformVaultDeleted object`

    A vault was permanently deleted on the API platform. Credentials stored in the vault were deleted with it.

    - `type: optional "platform_vault_deleted"`

      default: platform_vault_deleted

    - `actor: APIActor or UserActor or UnauthenticatedUserActor or 9 more`

      - `APIActor object`

        - `type: optional "api_actor"`

          default: api_actor

        - `api_key_id: string`

        - `ip_address: string`

        - `user_agent: string`

      - `UserActor object`

        - `type: optional "user_actor"`

          default: user_actor

        - `email_address: string`

          format: email

        - `ip_address: string`

        - `user_agent: string`

        - `user_id: string`

      - `UnauthenticatedUserActor object`

        - `type: optional "unauthenticated_user_actor"`

          default: unauthenticated_user_actor

        - `ip_address: string`

        - `user_agent: string`

        - `unauthenticated_email_address: optional string or null`

          format: email

      - `AnthropicActor object`

        - `type: optional "anthropic_actor"`

          default: anthropic_actor

        - `email_address: optional string or null`

          format: email

      - `SystemActor object`

        Automated background processing performed by Anthropic systems, acting
        without a user or customer credential.

        - `type: optional "system_actor"`

          default: system_actor

        - `service: optional string or null`

          Name of the automated process that performed the action, when known.

      - `AgentActor object`

        An agent acting under its own identity rather than a user's.

        - `type: optional "agent_actor"`

          default: agent_actor

        - `agent_id: string`

          The agent's ID, such as "cagt_01HX...".

      - `AdminAPIKeyActor object`

        - `type: optional "admin_api_key_actor"`

          default: admin_api_key_actor

        - `admin_api_key_id: string`

        - `ip_address: string`

        - `user_agent: string`

      - `ServiceAccountActor object`

        - `type: optional "service_account_actor"`

          default: service_account_actor

        - `ip_address: string`

        - `service_account_id: string`

        - `user_agent: string`

      - `ScimDirectorySyncActor object`

        - `type: optional "scim_directory_sync_actor"`

          default: scim_directory_sync_actor

        - `directory_id: string`

        - `workos_event_id: string`

        - `idp_connection_type: optional string or null`

      - `FederatedIdentityActor object`

        A federated external workload authenticated via a verified OIDC token.

        Carries the verified issuer, subject, and audience claims from the
        presented JWT.

        - `type: optional "federated_identity_actor"`

          default: federated_identity_actor

        - `issuer: string`

        - `subject: string`

        - `audience: optional array of string`

        - `ip_address: optional string or null`

        - `user_agent: optional string or null`

      - `FederatedActor object`

        An external identity asserted by a trusted provider (a cloud-provider
        gateway or a customer-registered federation issuer), acting without an
        Anthropic-provisioned account or service account.

        - `type: optional "federated_actor"`

          default: federated_actor

        - `provider: Aws or Azure or Gcp or Oidc`

          - `Aws object`

            Asserting party: the AWS account the organization is bound to.

            - `type: optional "aws"`

              default: aws

            - `account_id: string`

            - `signed_principal: string`

              The AWS-signed ARN of the IAM principal that requested the token.

          - `Azure object`

            Asserting party: the Azure subscription the organization is bound to.

            - `type: optional "azure"`

              default: azure

            - `subscription_id: string`

          - `Gcp object`

            Asserting party: the GCP project the organization is bound to.

            - `type: optional "gcp"`

              default: gcp

            - `project_number: string`

          - `Oidc object`

            Asserting party: a customer-registered OIDC federation issuer.

            - `type: optional "oidc"`

              default: oidc

            - `issuer: optional string or null`

              The federation issuer's URL. Null when the presented credential failed verification.

        - `ip_address: optional string or null`

        - `subject: optional string or null`

          The provider's verified identifier for the caller; its form depends on the provider.

        - `user_agent: optional string or null`

      - `AttestedDeviceActor object`

        An attested mobile device authenticated via Apple App Attest.

        - `type: optional "attested_device_actor"`

          default: attested_device_actor

        - `external_client_id: string`

        - `kid_hash: string`

        - `ip_address: optional string or null`

        - `user_agent: optional string or null`

    - `vault_id: string`

      The vault that was deleted, e.g. "vlt_01HX...".

    - `id: optional string`

      Unique identifier for the activity, e.g. "activity_abcd1234".

    - `created_at: optional string`

      When this activity occurred.

      format: date-time

    - `organization_id: optional string or null`

      ID of the organization this activity is associated with.

    - `organization_uuid: optional string or null`

      UUID of the organization where the activity occurred. Null when the activity is not tied to an organization (for example, login and logout events or calls to the Compliance API).

    - `workspace_id: optional string or null`

      Tagged ID of the workspace the vault belonged to, e.g. "wrkspc_01HX...".
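
    Deleting a vault also deletes its credentials, but this activity names only the `vault_id`. A minimal sketch of applying that cascade to a local inventory, assuming the inventory records each credential's `vault_id`. The inventory shape and the function `applyVaultDeleted` are hypothetical.

    ```typescript
    // Hypothetical local record, for example built from creation activities.
    interface InventoryEntry {
      credential_id: string;
      vault_id: string;
    }

    interface VaultDeletedActivity {
      type?: "platform_vault_deleted";
      vault_id: string;
    }

    // Hypothetical helper: returns a new inventory without the deleted
    // vault's credentials.
    function applyVaultDeleted(
      inventory: InventoryEntry[],
      activity: VaultDeletedActivity,
    ): InventoryEntry[] {
      return inventory.filter((entry) => entry.vault_id !== activity.vault_id);
    }
    ```

    The filter is idempotent, so processing the same activity twice leaves the inventory unchanged after the first pass.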

  - `PlatformVaultUpdated object`

    A vault's settings were updated on the API platform.

    - `type: optional "platform_vault_updated"`

      default: platform_vault_updated

    - `actor: APIActor or UserActor or UnauthenticatedUserActor or 9 more`

      - `APIActor object`

        - `type: optional "api_actor"`

          default: api_actor

        - `api_key_id: string`

        - `ip_address: string`

        - `user_agent: string`

      - `UserActor object`

        - `type: optional "user_actor"`

          default: user_actor

        - `email_address: string`

          format: email

        - `ip_address: string`

        - `user_agent: string`

        - `user_id: string`

      - `UnauthenticatedUserActor object`

        - `type: optional "unauthenticated_user_actor"`

          default: unauthenticated_user_actor

        - `ip_address: string`

        - `user_agent: string`

        - `unauthenticated_email_address: optional string or null`

          format: email

      - `AnthropicActor object`

        - `type: optional "anthropic_actor"`

          default: anthropic_actor

        - `email_address: optional string or null`

          format: email

      - `SystemActor object`

        Automated background processing performed by Anthropic systems, acting
        without a user or customer credential.

        - `type: optional "system_actor"`

          default: system_actor

        - `service: optional string or null`

          Name of the automated process that performed the action, when known.

      - `AgentActor object`

        An agent acting under its own identity rather than a user's.

        - `type: optional "agent_actor"`

          default: agent_actor

        - `agent_id: string`

          The agent's ID, such as "cagt_01HX...".

      - `AdminAPIKeyActor object`

        - `type: optional "admin_api_key_actor"`

          default: admin_api_key_actor

        - `admin_api_key_id: string`

        - `ip_address: string`

        - `user_agent: string`

      - `ServiceAccountActor object`

        - `type: optional "service_account_actor"`

          default: service_account_actor

        - `ip_address: string`

        - `service_account_id: string`

        - `user_agent: string`

      - `ScimDirectorySyncActor object`

        - `type: optional "scim_directory_sync_actor"`

          default: scim_directory_sync_actor

        - `directory_id: string`

        - `workos_event_id: string`

        - `idp_connection_type: optional string or null`

      - `FederatedIdentityActor object`

        A federated external workload authenticated via a verified OIDC token.

        Carries the verified issuer, subject, and audience claims from the
        presented JWT.

        - `type: optional "federated_identity_actor"`

          default: federated_identity_actor

        - `issuer: string`

        - `subject: string`

        - `audience: optional array of string`

        - `ip_address: optional string or null`

        - `user_agent: optional string or null`

      - `FederatedActor object`

        An external identity asserted by a trusted provider — a cloud-provider
        gateway or a customer-registered federation issuer — acting without an
        Anthropic-provisioned account or service account.

        - `type: optional "federated_actor"`

          default: federated_actor

        - `provider: Aws or Azure or Gcp or Oidc`

          - `Aws object`

            Asserting party: the AWS account the organization is bound to.

            - `type: optional "aws"`

              default: aws

            - `account_id: string`

            - `signed_principal: string`

              The AWS-signed ARN of the IAM principal that requested the token.

          - `Azure object`

            Asserting party: the Azure subscription the organization is bound to.

            - `type: optional "azure"`

              default: azure

            - `subscription_id: string`

          - `Gcp object`

            Asserting party: the GCP project the organization is bound to.

            - `type: optional "gcp"`

              default: gcp

            - `project_number: string`

          - `Oidc object`

            Asserting party: a customer-registered OIDC federation issuer.

            - `type: optional "oidc"`

              default: oidc

            - `issuer: optional string or null`

              The federation issuer's URL. Null when the presented credential failed verification.

        - `ip_address: optional string or null`

        - `subject: optional string or null`

          The provider's verified identifier for the caller; its form depends on the provider.

        - `user_agent: optional string or null`

      - `AttestedDeviceActor object`

        An attested mobile device authenticated via Apple App Attest.

        - `type: optional "attested_device_actor"`

          default: attested_device_actor

        - `external_client_id: string`

        - `kid_hash: string`

        - `ip_address: optional string or null`

        - `user_agent: optional string or null`
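
      Because `actor` is a union, a client has to branch on `type` before it can read the identifying field. The following is a minimal sketch that turns any actor into a one-line label. The field names come from the schema, but only the fields used here are modeled; the type names, the `describeActor` and `describeProvider` helpers, and the label wording are hypothetical.

      ```typescript
      // Hypothetical, partial types: only the fields needed for a label.
      type Provider =
        | { type?: "aws"; account_id: string; signed_principal: string }
        | { type?: "azure"; subscription_id: string }
        | { type?: "gcp"; project_number: string }
        | { type?: "oidc"; issuer?: string | null };

      type Actor =
        | { type?: "api_actor"; api_key_id: string }
        | { type?: "user_actor"; email_address: string }
        | { type?: "unauthenticated_user_actor"; unauthenticated_email_address?: string | null }
        | { type?: "anthropic_actor"; email_address?: string | null }
        | { type?: "system_actor"; service?: string | null }
        | { type?: "agent_actor"; agent_id: string }
        | { type?: "admin_api_key_actor"; admin_api_key_id: string }
        | { type?: "service_account_actor"; service_account_id: string }
        | { type?: "scim_directory_sync_actor"; directory_id: string }
        | { type?: "federated_identity_actor"; issuer: string; subject: string }
        | { type?: "federated_actor"; provider: Provider; subject?: string | null }
        | { type?: "attested_device_actor"; external_client_id: string };

      // Hypothetical helper: names the party that asserted a federated identity.
      function describeProvider(p: Provider): string {
        switch (p.type) {
          case "aws": return `AWS account ${p.account_id}`;
          case "azure": return `Azure subscription ${p.subscription_id}`;
          case "gcp": return `GCP project ${p.project_number}`;
          // issuer is null when the presented credential failed verification.
          case "oidc": return `OIDC issuer ${p.issuer ?? "(unknown)"}`;
          default: return "unknown provider";
        }
      }

      // Hypothetical helper: picks the most identifying field for each actor type.
      function describeActor(a: Actor): string {
        switch (a.type) {
          case "api_actor": return `API key ${a.api_key_id}`;
          case "user_actor": return `user ${a.email_address}`;
          case "unauthenticated_user_actor":
            return `unauthenticated user ${a.unauthenticated_email_address ?? "(no email)"}`;
          case "anthropic_actor": return `Anthropic ${a.email_address ?? "(no email)"}`;
          case "system_actor": return `system process ${a.service ?? "(unknown)"}`;
          case "agent_actor": return `agent ${a.agent_id}`;
          case "admin_api_key_actor": return `admin API key ${a.admin_api_key_id}`;
          case "service_account_actor": return `service account ${a.service_account_id}`;
          case "scim_directory_sync_actor": return `SCIM directory ${a.directory_id}`;
          case "federated_identity_actor": return `${a.subject} issued by ${a.issuer}`;
          case "federated_actor":
            return `${a.subject ?? "(unknown subject)"} via ${describeProvider(a.provider)}`;
          case "attested_device_actor": return `attested device ${a.external_client_id}`;
          // type is optional in the schema, so it may be missing.
          default: return "unknown actor";
        }
      }
      ```

      The `default` branches cover a missing `type` and any value this sketch does not model, so an unfamiliar record still produces a label instead of an error.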

    - `vault_id: string`

      ID of the vault that was updated, e.g. "vlt_01HX...".

    - `id: optional string`

      Unique identifier for the activity, e.g. "activity_abcd1234".

    - `created_at: optional string`

      When this activity occurred.

      format: date-time

    - `organization_id: optional string or null`

      ID of the organization this activity is associated with.

    - `organization_uuid: optional string or null`

      Organization UUID where the activity occurred. Null when the activity is not tied to an organization (for example, login and logout events or calls to the Compliance API).

    - `updated_fields: optional array of string`

      Names of the settings included in the update, e.g. "display_name", "metadata". Values are not recorded.

    - `workspace_id: optional string or null`

      Tagged ID of the workspace the vault belongs to, e.g. "wrkspc_01HX...".
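
    A vault update records which settings were included but not their values, so an audit summary can only list setting names. A minimal sketch, assuming a hypothetical `summarizeVaultUpdate` helper, hypothetical output wording, and placeholder IDs:

    ```typescript
    // Hypothetical, partial type: only the fields used in the summary.
    interface VaultUpdated {
      vault_id: string;
      updated_fields?: string[];
      workspace_id?: string | null;
    }

    // Hypothetical helper: lists setting names; their values are not in the feed.
    function summarizeVaultUpdate(activity: VaultUpdated): string {
      const fields = activity.updated_fields ?? [];
      const included = fields.length > 0 ? fields.join(", ") : "no fields listed";
      // workspace_id may be absent or null, so the scope is added only when set.
      const scope = activity.workspace_id ? ` in ${activity.workspace_id}` : "";
      return `vault ${activity.vault_id}${scope} updated (${included})`;
    }

    // Placeholder IDs, for illustration only.
    console.log(
      summarizeVaultUpdate({
        vault_id: "vlt_example",
        updated_fields: ["display_name", "metadata"],
        workspace_id: "wrkspc_example",
      }),
    );
    // prints "vault vlt_example in wrkspc_example updated (display_name, metadata)"
    ```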

  - `PlatformWebhookEndpointCreated object`

    A webhook endpoint was created.

    - `type: optional "platform_webhook_endpoint_created"`

      default: platform_webhook_endpoint_created

    - `actor: APIActor or UserActor or UnauthenticatedUserActor or 9 more`

      - `APIActor object`

        - `type: optional "api_actor"`

          default: api_actor

        - `api_key_id: string`

        - `ip_address: string`

        - `user_agent: string`

      - `UserActor object`

        - `type: optional "user_actor"`

          default: user_actor

        - `email_address: string`

          format: email

        - `ip_address: string`

        - `user_agent: string`

        - `user_id: string`

      - `UnauthenticatedUserActor object`

        - `type: optional "unauthenticated_user_actor"`

          default: unauthenticated_user_actor

        - `ip_address: string`

        - `user_agent: string`

        - `unauthenticated_email_address: optional string or null`

          format: email

      - `AnthropicActor object`

        - `type: optional "anthropic_actor"`

          default: anthropic_actor

        - `email_address: optional string or null`

          format: email

      - `SystemActor object`

        Automated background processing performed by Anthropic systems, acting
        without a user or customer credential.

        - `type: optional "system_actor"`

          default: system_actor

        - `service: optional string or null`

          Name of the automated process that performed the action, when known.

      - `AgentActor object`

        An agent acting under its own identity rather than a user's.

        - `type: optional "agent_actor"`

          default: agent_actor

        - `agent_id: string`

          The agent's ID, such as "cagt_01HX...".

      - `AdminAPIKeyActor object`

        - `type: optional "admin_api_key_actor"`

          default: admin_api_key_actor

        - `admin_api_key_id: string`

        - `ip_address: string`

        - `user_agent: string`

      - `ServiceAccountActor object`

        - `type: optional "service_account_actor"`

          default: service_account_actor

        - `ip_address: string`

        - `service_account_id: string`

        - `user_agent: string`

      - `ScimDirectorySyncActor object`

        - `type: optional "scim_directory_sync_actor"`

          default: scim_directory_sync_actor

        - `directory_id: string`

        - `workos_event_id: string`

        - `idp_connection_type: optional string or null`

      - `FederatedIdentityActor object`

        A federated external workload authenticated via a verified OIDC token.

        Carries the verified issuer, subject, and audience claims from the
        presented JWT.

        - `type: optional "federated_identity_actor"`

          default: federated_identity_actor

        - `issuer: string`

        - `subject: string`

        - `audience: optional array of string`

        - `ip_address: optional string or null`

        - `user_agent: optional string or null`

      - `FederatedActor object`

        An external identity asserted by a trusted provider — a cloud-provider
        gateway or a customer-registered federation issuer — acting without an
        Anthropic-provisioned account or service account.

        - `type: optional "federated_actor"`

          default: federated_actor

        - `provider: Aws or Azure or Gcp or Oidc`

          - `Aws object`

            Asserting party: the AWS account the organization is bound to.

            - `type: optional "aws"`

              default: aws

            - `account_id: string`

            - `signed_principal: string`

              The AWS-signed ARN of the IAM principal that requested the token.

          - `Azure object`

            Asserting party: the Azure subscription the organization is bound to.

            - `type: optional "azure"`

              default: azure

            - `subscription_id: string`

          - `Gcp object`

            Asserting party: the GCP project the organization is bound to.

            - `type: optional "gcp"`

              default: gcp

            - `project_number: string`

          - `Oidc object`

            Asserting party: a customer-registered OIDC federation issuer.

            - `type: optional "oidc"`

              default: oidc

            - `issuer: optional string or null`

              The federation issuer's URL. Null when the presented credential failed verification.

        - `ip_address: optional string or null`

        - `subject: optional string or null`

          The provider's verified identifier for the caller; its form depends on the provider.

        - `user_agent: optional string or null`

      - `AttestedDeviceActor object`

        An attested mobile device authenticated via Apple App Attest.

        - `type: optional "attested_device_actor"`

          default: attested_device_actor

        - `external_client_id: string`

        - `kid_hash: string`

        - `ip_address: optional string or null`

        - `user_agent: optional string or null`

    - `url: string`

      Always empty: the endpoint's destination URL is not recorded. Use `webhook_endpoint_id` to identify the endpoint.

    - `webhook_endpoint_id: string`

      Tagged webhook endpoint ID, e.g. "wep_01HX...".

    - `id: optional string`

      Unique identifier for the activity, e.g. "activity_abcd1234".

    - `created_at: optional string`

      When this activity occurred.

      format: date-time

    - `organization_id: optional string or null`

      ID of the organization this activity is associated with.

    - `organization_uuid: optional string or null`

      Organization UUID where the activity occurred. Null when the activity is not tied to an organization (for example, login and logout events or calls to the Compliance API).

    - `workspace_id: optional string or null`

      Tagged ID of the workspace the endpoint belongs to, e.g. "wrkspc_01HX...". Omitted when no workspace was recorded. For example, an organization webhook endpoint belongs to the organization rather than to a workspace, so it has no workspace ID.
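
    Since `url` is always empty, `webhook_endpoint_id` is the field that identifies the endpoint, and `workspace_id` gives its scope when one was recorded. A minimal sketch of normalizing the record; the `toEndpointRef` helper, the `EndpointRef` shape, and the sample ID are hypothetical.

    ```typescript
    // Hypothetical, partial type: only the fields used here.
    interface WebhookEndpointCreated {
      url: string; // always empty, so it is ignored below
      webhook_endpoint_id: string;
      workspace_id?: string | null;
    }

    // Hypothetical output shape for an audit store.
    interface EndpointRef {
      endpointId: string;
      workspaceId: string | null; // null means no workspace was recorded
    }

    // Hypothetical helper: keys on the endpoint ID and folds "omitted" into null.
    function toEndpointRef(activity: WebhookEndpointCreated): EndpointRef {
      return {
        endpointId: activity.webhook_endpoint_id,
        workspaceId: activity.workspace_id ?? null,
      };
    }

    // Placeholder ID, for illustration only.
    console.log(toEndpointRef({ url: "", webhook_endpoint_id: "wep_example" }));
    ```

    The sketch does not label a missing `workspace_id` as "organization-level", because an organization endpoint is only one example of a record without a workspace.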

  - `PlatformWebhookEndpointDeleted object`

    A webhook endpoint was deleted.

    - `type: optional "platform_webhook_endpoint_deleted"`

      default: platform_webhook_endpoint_deleted

    - `actor: APIActor or UserActor or UnauthenticatedUserActor or 9 more`

      - `APIActor object`

        - `type: optional "api_actor"`

          default: api_actor

        - `api_key_id: string`

        - `ip_address: string`

        - `user_agent: string`

      - `UserActor object`

        - `type: optional "user_actor"`

          default: user_actor

        - `email_address: string`

          format: email

        - `ip_address: string`

        - `user_agent: string`

        - `user_id: string`

      - `UnauthenticatedUserActor object`

        - `type: optional "unauthenticated_user_actor"`

          default: unauthenticated_user_actor

        - `ip_address: string`

        - `user_agent: string`

        - `unauthenticated_email_address: optional string or null`

          format: email

      - `AnthropicActor object`

        - `type: optional "anthropic_actor"`

          default: anthropic_actor

        - `email_address: optional string or null`

          format: email

      - `SystemActor object`

        Automated background processing performed by Anthropic systems, acting
        without a user or customer credential.

        - `type: optional "system_actor"`

          default: system_actor

        - `service: optional string or null`

          Name of the automated process that performed the action, when known.

      - `AgentActor object`

        An agent acting under its own identity rather than a user's.

        - `type: optional "agent_actor"`

          default: agent_actor

        - `agent_id: string`

          The agent's ID, such as "cagt_01HX...".

      - `AdminAPIKeyActor object`

        - `type: optional "admin_api_key_actor"`

          default: admin_api_key_actor

        - `admin_api_key_id: string`

        - `ip_address: string`

        - `user_agent: string`

      - `ServiceAccountActor object`

        - `type: optional "service_account_actor"`

          default: service_account_actor

        - `ip_address: string`

        - `service_account_id: string`

        - `user_agent: string`

      - `ScimDirectorySyncActor object`

        - `type: optional "scim_directory_sync_actor"`

          default: scim_directory_sync_actor

        - `directory_id: string`

        - `workos_event_id: string`

        - `idp_connection_type: optional string or null`

      - `FederatedIdentityActor object`

        A federated external workload authenticated via a verified OIDC token.

        Carries the verified issuer, subject, and audience claims from the
        presented JWT.

        - `type: optional "federated_identity_actor"`

          default: federated_identity_actor

        - `issuer: string`

        - `subject: string`

        - `audience: optional array of string`

        - `ip_address: optional string or null`

        - `user_agent: optional string or null`

      - `FederatedActor object`

        An external identity asserted by a trusted provider — a cloud-provider
        gateway or a customer-registered federation issuer — acting without an
        Anthropic-provisioned account or service account.

        - `type: optional "federated_actor"`

          default: federated_actor

        - `provider: Aws or Azure or Gcp or Oidc`

          - `Aws object`

            Asserting party: the AWS account the organization is bound to.

            - `type: optional "aws"`

              default: aws

            - `account_id: string`

            - `signed_principal: string`

              The AWS-signed ARN of the IAM principal that requested the token.

          - `Azure object`

            Asserting party: the Azure subscription the organization is bound to.

            - `type: optional "azure"`

              default: azure

            - `subscription_id: string`

          - `Gcp object`

            Asserting party: the GCP project the organization is bound to.

            - `type: optional "gcp"`

              default: gcp

            - `project_number: string`

          - `Oidc object`

            Asserting party: a customer-registered OIDC federation issuer.

            - `type: optional "oidc"`

              default: oidc

            - `issuer: optional string or null`

              The federation issuer's URL. Null when the presented credential failed verification.

        - `ip_address: optional string or null`

        - `subject: optional string or null`

          The provider's verified identifier for the caller; its form depends on the provider.

        - `user_agent: optional string or null`

      - `AttestedDeviceActor object`

        An attested mobile device authenticated via Apple App Attest.

        - `type: optional "attested_device_actor"`

          default: attested_device_actor

        - `external_client_id: string`

        - `kid_hash: string`

        - `ip_address: optional string or null`

        - `user_agent: optional string or null`

    - `webhook_endpoint_id: string`

      Tagged webhook endpoint ID, e.g. "wep_01HX...".

    - `id: optional string`

      Unique identifier for the activity, e.g. "activity_abcd1234".

    - `created_at: optional string`

      When this activity occurred.

      format: date-time

    - `organization_id: optional string or null`

      ID of the organization this activity is associated with.

    - `organization_uuid: optional string or null`

      Organization UUID where the activity occurred. Null when the activity is not tied to an organization (for example, login and logout events or calls to the Compliance API).

    - `workspace_id: optional string or null`

      Tagged ID of the workspace the endpoint belongs to, e.g. "wrkspc_01HX...". Omitted when no workspace was recorded. For example, an organization webhook endpoint belongs to the organization rather than to a workspace, so it has no workspace ID.
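
    Creation and deletion activities share `webhook_endpoint_id`, so they can be matched to find endpoints that were created and not yet deleted. A minimal sketch, using a hypothetical `undeletedEndpointIds` helper:

    ```typescript
    // Hypothetical, partial type: only the fields used here.
    interface WebhookActivity {
      type?: string;
      webhook_endpoint_id: string;
    }

    // Hypothetical helper.
    function undeletedEndpointIds(activities: WebhookActivity[]): string[] {
      const created = new Set<string>();
      const deleted = new Set<string>();
      for (const activity of activities) {
        if (activity.type === "platform_webhook_endpoint_created") {
          created.add(activity.webhook_endpoint_id);
        } else if (activity.type === "platform_webhook_endpoint_deleted") {
          deleted.add(activity.webhook_endpoint_id);
        }
      }
      // Keep IDs that have a creation record and no deletion record.
      return Array.from(created).filter((id) => !deleted.has(id));
    }
    ```

    The result reflects only the activities passed in: an endpoint whose creation falls outside the retrieved pages does not appear.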

  - `PlatformWebhookEndpointSecretUpdated object`

    A webhook endpoint's signing secret was rotated. The previous secret was invalidated immediately.

    - `type: optional "platform_webhook_endpoint_secret_updated"`

      default: platform_webhook_endpoint_secret_updated

    - `actor: APIActor or UserActor or UnauthenticatedUserActor or 9 more`

      - `APIActor object`

        - `type: optional "api_actor"`

          default: api_actor

        - `api_key_id: string`

        - `ip_address: string`

        - `user_agent: string`

      - `UserActor object`

        - `type: optional "user_actor"`

          default: user_actor

        - `email_address: string`

          format: email

        - `ip_address: string`

        - `user_agent: string`

        - `user_id: string`

      - `UnauthenticatedUserActor object`

        - `type: optional "unauthenticated_user_actor"`

          default: unauthenticated_user_actor

        - `ip_address: string`

        - `user_agent: string`

        - `unauthenticated_email_address: optional string or null`

          format: email

      - `AnthropicActor object`

        - `type: optional "anthropic_actor"`

          default: anthropic_actor

        - `email_address: optional string or null`

          format: email

      - `SystemActor object`

        Automated background processing performed by Anthropic systems, acting
        without a user or customer credential.

        - `type: optional "system_actor"`

          default: system_actor

        - `service: optional string or null`

          Name of the automated process that performed the action, when known.

      - `AgentActor object`

        An agent acting under its own identity rather than a user's.

        - `type: optional "agent_actor"`

          default: agent_actor

        - `agent_id: string`

          The agent's ID, such as "cagt_01HX...".

      - `AdminAPIKeyActor object`

        - `type: optional "admin_api_key_actor"`

          default: admin_api_key_actor

        - `admin_api_key_id: string`

        - `ip_address: string`

        - `user_agent: string`

      - `ServiceAccountActor object`

        - `type: optional "service_account_actor"`

          default: service_account_actor

        - `ip_address: string`

        - `service_account_id: string`

        - `user_agent: string`

      - `ScimDirectorySyncActor object`

        - `type: optional "scim_directory_sync_actor"`

          default: scim_directory_sync_actor

        - `directory_id: string`

        - `workos_event_id: string`

        - `idp_connection_type: optional string or null`

      - `FederatedIdentityActor object`

        A federated external workload authenticated via a verified OIDC token.

        Carries the verified issuer, subject, and audience claims from the
        presented JWT.

        - `type: optional "federated_identity_actor"`

          default: federated_identity_actor

        - `issuer: string`

        - `subject: string`

        - `audience: optional array of string`

        - `ip_address: optional string or null`

        - `user_agent: optional string or null`

      - `FederatedActor object`

        An external identity asserted by a trusted provider — a cloud-provider
        gateway or a customer-registered federation issuer — acting without an
        Anthropic-provisioned account or service account.

        - `type: optional "federated_actor"`

          default: federated_actor

        - `provider: Aws or Azure or Gcp or Oidc`

          - `Aws object`

            Asserting party: the AWS account the organization is bound to.

            - `type: optional "aws"`

              default: aws

            - `account_id: string`

            - `signed_principal: string`

              The AWS-signed ARN of the IAM principal that requested the token.

          - `Azure object`

            Asserting party: the Azure subscription the organization is bound to.

            - `type: optional "azure"`

              default: azure

            - `subscription_id: string`

          - `Gcp object`

            Asserting party: the GCP project the organization is bound to.

            - `type: optional "gcp"`

              default: gcp

            - `project_number: string`

          - `Oidc object`

            Asserting party: a customer-registered OIDC federation issuer.

            - `type: optional "oidc"`

              default: oidc

            - `issuer: optional string or null`

              The federation issuer's URL. Null when the presented credential failed verification.

        - `ip_address: optional string or null`

        - `subject: optional string or null`

          The provider's verified identifier for the caller; its form depends on the provider.

        - `user_agent: optional string or null`

      - `AttestedDeviceActor object`

        An attested mobile device authenticated via Apple App Attest.

        - `type: optional "attested_device_actor"`

          default: attested_device_actor

        - `external_client_id: string`

        - `kid_hash: string`

        - `ip_address: optional string or null`

        - `user_agent: optional string or null`

    - `webhook_endpoint_id: string`

      Tagged webhook endpoint ID, e.g. "wep_01HX...".

    - `id: optional string`

      Unique identifier for the activity, e.g. "activity_abcd1234".

    - `created_at: optional string`

      When this activity occurred.

      format: date-time

    - `organization_id: optional string or null`

      ID of the organization this activity is associated with.

    - `organization_uuid: optional string or null`

      Organization UUID where the activity occurred. Null when the activity is not tied to an organization (for example, login and logout events or calls to the Compliance API).

    - `workspace_id: optional string or null`

      Tagged ID of the workspace the endpoint belongs to, e.g. "wrkspc_01HX...". Omitted when no workspace was recorded. For example, an organization webhook endpoint belongs to the organization rather than to a workspace, so it has no workspace ID.
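
    Because a rotation invalidates the previous secret immediately, the latest rotation time for an endpoint marks when its previous secret stopped being valid. A minimal sketch that finds that time per endpoint; the `latestRotations` helper is hypothetical.

    ```typescript
    // Hypothetical, partial type: only the fields used here.
    interface SecretUpdated {
      webhook_endpoint_id: string;
      created_at?: string; // date-time
    }

    // Hypothetical helper: maps each endpoint ID to its newest rotation timestamp.
    function latestRotations(activities: SecretUpdated[]): Map<string, string> {
      const latest = new Map<string, string>();
      for (const { webhook_endpoint_id, created_at } of activities) {
        // created_at is optional; undated records cannot be ordered.
        if (created_at === undefined) continue;
        const current = latest.get(webhook_endpoint_id);
        // Compare parsed instants so differing UTC offsets order correctly.
        if (current === undefined || Date.parse(created_at) > Date.parse(current)) {
          latest.set(webhook_endpoint_id, created_at);
        }
      }
      return latest;
    }
    ```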

  - `PlatformWebhookEndpointUpdated object`

    A webhook endpoint's configuration was updated.

    - `type: optional "platform_webhook_endpoint_updated"`

      default: platform_webhook_endpoint_updated

    - `actor: APIActor or UserActor or UnauthenticatedUserActor or 9 more`

      - `APIActor object`

        - `type: optional "api_actor"`

          default: api_actor

        - `api_key_id: string`

        - `ip_address: string`

        - `user_agent: string`

      - `UserActor object`

        - `type: optional "user_actor"`

          default: user_actor

        - `email_address: string`

          format: email

        - `ip_address: string`

        - `user_agent: string`

        - `user_id: string`

      - `UnauthenticatedUserActor object`

        - `type: optional "unauthenticated_user_actor"`

          default: unauthenticated_user_actor

        - `ip_address: string`

        - `user_agent: string`

        - `unauthenticated_email_address: optional string or null`

          format: email

      - `AnthropicActor object`

        - `type: optional "anthropic_actor"`

          default: anthropic_actor

        - `email_address: optional string or null`

          format: email

      - `SystemActor object`

        Automated background processing performed by Anthropic systems, acting
        without a user or customer credential.

        - `type: optional "system_actor"`

          default: system_actor

        - `service: optional string or null`

          Name of the automated process that performed the action, when known.

      - `AgentActor object`

        An agent acting under its own identity rather than a user's.

        - `type: optional "agent_actor"`

          default: agent_actor

        - `agent_id: string`

          The agent's ID, such as "cagt_01HX...".

      - `AdminAPIKeyActor object`

        - `type: optional "admin_api_key_actor"`

          default: admin_api_key_actor

        - `admin_api_key_id: string`

        - `ip_address: string`

        - `user_agent: string`

      - `ServiceAccountActor object`

        - `type: optional "service_account_actor"`

          default: service_account_actor

        - `ip_address: string`

        - `service_account_id: string`

        - `user_agent: string`

      - `ScimDirectorySyncActor object`

        - `type: optional "scim_directory_sync_actor"`

          default: scim_directory_sync_actor

        - `directory_id: string`

        - `workos_event_id: string`

        - `idp_connection_type: optional string or null`

      - `FederatedIdentityActor object`

        A federated external workload authenticated via a verified OIDC token.

        Carries the verified issuer, subject, and audience claims from the
        presented JWT.

        - `type: optional "federated_identity_actor"`

          default: federated_identity_actor

        - `issuer: string`

        - `subject: string`

        - `audience: optional array of string`

        - `ip_address: optional string or null`

        - `user_agent: optional string or null`

      - `FederatedActor object`

        An external identity asserted by a trusted provider — a cloud-provider
        gateway or a customer-registered federation issuer — acting without an
        Anthropic-provisioned account or service account.

        - `type: optional "federated_actor"`

          default: federated_actor

        - `provider: Aws or Azure or Gcp or Oidc`

          - `Aws object`

            Asserting party: the AWS account the organization is bound to.

            - `type: optional "aws"`

              default: aws

            - `account_id: string`

            - `signed_principal: string`

              The AWS-signed ARN of the IAM principal that requested the token.

          - `Azure object`

            Asserting party: the Azure subscription the organization is bound to.

            - `type: optional "azure"`

              default: azure

            - `subscription_id: string`

          - `Gcp object`

            Asserting party: the GCP project the organization is bound to.

            - `type: optional "gcp"`

              default: gcp

            - `project_number: string`

          - `Oidc object`

            Asserting party: a customer-registered OIDC federation issuer.

            - `type: optional "oidc"`

              default: oidc

            - `issuer: optional string or null`

              The federation issuer's URL. Null when the presented credential failed verification.

        - `ip_address: optional string or null`

        - `subject: optional string or null`

          The provider's verified identifier for the caller; its form depends on the provider.

        - `user_agent: optional string or null`

      - `AttestedDeviceActor object`

        An attested mobile device authenticated via Apple App Attest.

        - `type: optional "attested_device_actor"`

          default: attested_device_actor

        - `external_client_id: string`

        - `kid_hash: string`

        - `ip_address: optional string or null`

        - `user_agent: optional string or null`

    - `webhook_endpoint_id: string`

      Tagged webhook endpoint ID, e.g. "wep_01HX...".

    - `id: optional string`

      Unique identifier for the activity, e.g. "activity_abcd1234".

    - `created_at: optional string`

      When this activity occurred.

      format: date-time

    - `organization_id: optional string or null`

      ID of the organization this activity is associated with.

    - `organization_uuid: optional string or null`

      Organization UUID where the activity occurred. Null when the activity is not tied to an organization (for example, login and logout events or calls to the Compliance API).

    - `workspace_id: optional string or null`

      Tagged ID of the workspace the endpoint belongs to, e.g. "wrkspc_01HX...". Omitted when no workspace was recorded. For example, an organization webhook endpoint belongs to the organization rather than to a workspace, so it has no workspace ID.
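
    To retrieve only webhook endpoint activity, the four webhook endpoint types can be passed to the `activity_types[]` filter. A minimal sketch that builds the request path, assuming array parameters are sent as repeated keys; the `activitiesPath` helper is hypothetical, and the host and authentication are left out.

    ```typescript
    // The four webhook endpoint activity types in the response schema.
    const WEBHOOK_ACTIVITY_TYPES = [
      "platform_webhook_endpoint_created",
      "platform_webhook_endpoint_deleted",
      "platform_webhook_endpoint_secret_updated",
      "platform_webhook_endpoint_updated",
    ];

    // Hypothetical helper. Assumes one `activity_types[]` key per value.
    function activitiesPath(types: string[]): string {
      const params = new URLSearchParams();
      for (const type of types) {
        // URLSearchParams percent-encodes the brackets in the key.
        params.append("activity_types[]", type);
      }
      return `/v1/compliance/activities?${params.toString()}`;
    }

    console.log(activitiesPath(WEBHOOK_ACTIVITY_TYPES));
    ```

    `activity_types[]` cannot be combined with `exclude_activity_types[]`, so the helper sets only the former.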

  - `PlatformWorkspaceAnthropicHumanReviewUpdated object`

    A workspace's Anthropic human review setting was enabled or disabled.

    - `type: optional "platform_workspace_anthropic_human_review_updated"`

      default: platform_workspace_anthropic_human_review_updated

    - `actor: APIActor or UserActor or UnauthenticatedUserActor or 9 more`

      - `APIActor object`

        - `type: optional "api_actor"`

          default: api_actor

        - `api_key_id: string`

        - `ip_address: string`

        - `user_agent: string`

      - `UserActor object`

        - `type: optional "user_actor"`

          default: user_actor

        - `email_address: string`

          format: email

        - `ip_address: string`

        - `user_agent: string`

        - `user_id: string`

      - `UnauthenticatedUserActor object`

        - `type: optional "unauthenticated_user_actor"`

          default: unauthenticated_user_actor

        - `ip_address: string`

        - `user_agent: string`

        - `unauthenticated_email_address: optional string or null`

          format: email

      - `AnthropicActor object`

        - `type: optional "anthropic_actor"`

          default: anthropic_actor

        - `email_address: optional string or null`

          format: email

      - `SystemActor object`

        Automated background processing performed by Anthropic systems, acting
        without a user or customer credential.

        - `type: optional "system_actor"`

          default: system_actor

        - `service: optional string or null`

          Name of the automated process that performed the action, when known.

      - `AgentActor object`

        An agent acting under its own identity rather than a user's.

        - `type: optional "agent_actor"`

          default: agent_actor

        - `agent_id: string`

          The agent's ID, such as "cagt_01HX...".

      - `AdminAPIKeyActor object`

        - `type: optional "admin_api_key_actor"`

          default: admin_api_key_actor

        - `admin_api_key_id: string`

        - `ip_address: string`

        - `user_agent: string`

      - `ServiceAccountActor object`

        - `type: optional "service_account_actor"`

          default: service_account_actor

        - `ip_address: string`

        - `service_account_id: string`

        - `user_agent: string`

      - `ScimDirectorySyncActor object`

        - `type: optional "scim_directory_sync_actor"`

          default: scim_directory_sync_actor

        - `directory_id: string`

        - `workos_event_id: string`

        - `idp_connection_type: optional string or null`

      - `FederatedIdentityActor object`

        A federated external workload authenticated via a verified OIDC token.

        Carries the verified issuer, subject, and audience claims from the
        presented JWT.

        - `type: optional "federated_identity_actor"`

          default: federated_identity_actor

        - `issuer: string`

        - `subject: string`

        - `audience: optional array of string`

        - `ip_address: optional string or null`

        - `user_agent: optional string or null`

      - `FederatedActor object`

        An external identity asserted by a trusted provider — a cloud-provider
        gateway or a customer-registered federation issuer — acting without an
        Anthropic-provisioned account or service account.

        - `type: optional "federated_actor"`

          default: federated_actor

        - `provider: Aws or Azure or Gcp or Oidc`

          - `Aws object`

            Asserting party: the AWS account the organization is bound to.

            - `type: optional "aws"`

              default: aws

            - `account_id: string`

            - `signed_principal: string`

              The AWS-signed ARN of the IAM principal that requested the token.

          - `Azure object`

            Asserting party: the Azure subscription the organization is bound to.

            - `type: optional "azure"`

              default: azure

            - `subscription_id: string`

          - `Gcp object`

            Asserting party: the GCP project the organization is bound to.

            - `type: optional "gcp"`

              default: gcp

            - `project_number: string`

          - `Oidc object`

            Asserting party: a customer-registered OIDC federation issuer.

            - `type: optional "oidc"`

              default: oidc

            - `issuer: optional string or null`

              The federation issuer's URL. Null when the presented credential failed verification.

        - `ip_address: optional string or null`

        - `subject: optional string or null`

          The provider's verified identifier for the caller; its form depends on the provider.

        - `user_agent: optional string or null`

      - `AttestedDeviceActor object`

        An attested mobile device authenticated via Apple App Attest.

        - `type: optional "attested_device_actor"`

          default: attested_device_actor

        - `external_client_id: string`

        - `kid_hash: string`

        - `ip_address: optional string or null`

        - `user_agent: optional string or null`

    - `workspace_id: string`

      Tagged ID of the workspace.

    - `id: optional string`

      Unique identifier for the activity, e.g. `activity_abcd1234`.

    - `created_at: optional string`

      When this activity occurred.

      format: date-time

    - `current_value: optional boolean or null`

      Whether the workspace's Anthropic human review setting is enabled immediately after this change.

    - `organization_id: optional string or null`

      ID of the organization this activity is associated with.

    - `organization_uuid: optional string or null`

      Organization UUID where the activity occurred. Null when the activity is not tied to an organization (for example, login and logout events or calls to the Compliance API).

    - `previous_value: optional boolean or null`

      Whether the workspace's Anthropic human review setting was enabled immediately before this change.
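
Because `previous_value` and `current_value` are both optional and nullable, a consumer has three states to handle for each, not two. A minimal sketch, assuming the activity is already decoded from JSON into a dict; the helper name `describe_review_change` and the workspace ID are hypothetical:

```python
def describe_review_change(activity: dict) -> str:
    """Summarize a human review setting change (hypothetical helper)."""
    # dict.get returns None for both an absent field and an explicit null.
    labels = {True: "enabled", False: "disabled", None: "null"}
    before = labels[activity.get("previous_value")]
    after = labels[activity.get("current_value")]
    return f"{activity['workspace_id']}: {before} -> {after}"


# "example_workspace" is a placeholder, not a real tagged ID.
change = {
    "workspace_id": "example_workspace",
    "previous_value": None,
    "current_value": True,
}
print(describe_review_change(change))  # example_workspace: null -> enabled
```

Mapping `null` to its own label keeps it separate from "disabled".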

  - `PlatformWorkspaceArchived object`

    A workspace was archived.

    - `type: optional "platform_workspace_archived"`

      default: platform_workspace_archived

    - `actor: APIActor or UserActor or UnauthenticatedUserActor or 9 more`

      - `APIActor object`

        - `type: optional "api_actor"`

          default: api_actor

        - `api_key_id: string`

        - `ip_address: string`

        - `user_agent: string`

      - `UserActor object`

        - `type: optional "user_actor"`

          default: user_actor

        - `email_address: string`

          format: email

        - `ip_address: string`

        - `user_agent: string`

        - `user_id: string`

      - `UnauthenticatedUserActor object`

        - `type: optional "unauthenticated_user_actor"`

          default: unauthenticated_user_actor

        - `ip_address: string`

        - `user_agent: string`

        - `unauthenticated_email_address: optional string or null`

          format: email

      - `AnthropicActor object`

        - `type: optional "anthropic_actor"`

          default: anthropic_actor

        - `email_address: optional string or null`

          format: email

      - `SystemActor object`

        Automated background processing performed by Anthropic systems, acting
        without a user or customer credential.

        - `type: optional "system_actor"`

          default: system_actor

        - `service: optional string or null`

          Name of the automated process that performed the action, when known.

      - `AgentActor object`

        An agent acting under its own identity rather than a user's.

        - `type: optional "agent_actor"`

          default: agent_actor

        - `agent_id: string`

          The agent's ID, such as "cagt_01HX...".

      - `AdminAPIKeyActor object`

        - `type: optional "admin_api_key_actor"`

          default: admin_api_key_actor

        - `admin_api_key_id: string`

        - `ip_address: string`

        - `user_agent: string`

      - `ServiceAccountActor object`

        - `type: optional "service_account_actor"`

          default: service_account_actor

        - `ip_address: string`

        - `service_account_id: string`

        - `user_agent: string`

      - `ScimDirectorySyncActor object`

        - `type: optional "scim_directory_sync_actor"`

          default: scim_directory_sync_actor

        - `directory_id: string`

        - `workos_event_id: string`

        - `idp_connection_type: optional string or null`

      - `FederatedIdentityActor object`

        A federated external workload authenticated via a verified OIDC token.

        Carries the verified issuer, subject, and audience claims from the
        presented JWT.

        - `type: optional "federated_identity_actor"`

          default: federated_identity_actor

        - `issuer: string`

        - `subject: string`

        - `audience: optional array of string`

        - `ip_address: optional string or null`

        - `user_agent: optional string or null`

      - `FederatedActor object`

        An external identity asserted by a trusted provider (a cloud-provider
        gateway or a customer-registered federation issuer) that acts without
        an Anthropic-provisioned account or service account.

        - `type: optional "federated_actor"`

          default: federated_actor

        - `provider: Aws or Azure or Gcp or Oidc`

          - `Aws object`

            Asserting party: the AWS account the organization is bound to.

            - `type: optional "aws"`

              default: aws

            - `account_id: string`

            - `signed_principal: string`

              The AWS-signed ARN of the IAM principal that requested the token.

          - `Azure object`

            Asserting party: the Azure subscription the organization is bound to.

            - `type: optional "azure"`

              default: azure

            - `subscription_id: string`

          - `Gcp object`

            Asserting party: the GCP project the organization is bound to.

            - `type: optional "gcp"`

              default: gcp

            - `project_number: string`

          - `Oidc object`

            Asserting party: a customer-registered OIDC federation issuer.

            - `type: optional "oidc"`

              default: oidc

            - `issuer: optional string or null`

              The federation issuer's URL. Null when the presented credential failed verification.

        - `ip_address: optional string or null`

        - `subject: optional string or null`

          The provider's verified identifier for the caller; its form depends on the provider.

        - `user_agent: optional string or null`

      - `AttestedDeviceActor object`

        An attested mobile device authenticated via Apple App Attest.

        - `type: optional "attested_device_actor"`

          default: attested_device_actor

        - `external_client_id: string`

        - `kid_hash: string`

        - `ip_address: optional string or null`

        - `user_agent: optional string or null`

    - `workspace_id: string`

      Tagged ID of the archived workspace.

    - `id: optional string`

      Unique identifier for the activity, e.g. `activity_abcd1234`.

    - `created_at: optional string`

      When this activity occurred.

      format: date-time

    - `organization_id: optional string or null`

      ID of the organization this activity is associated with.

    - `organization_uuid: optional string or null`

      Organization UUID where the activity occurred. Null when the activity is not tied to an organization (for example, login and logout events or calls to the Compliance API).
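
The `actor` field is a union discriminated by `type`, and each variant carries its identifier under a different field name. The sketch below shows one way to reduce any actor to a short label, for example to report who archived a workspace. The choice of identifying field per variant is an assumption made for illustration, and `ACTOR_ID_FIELDS`, `actor_label`, and the sample values are hypothetical:

```python
# Assumption: which field best identifies each variant is an illustrative choice.
ACTOR_ID_FIELDS = {
    "api_actor": "api_key_id",
    "user_actor": "user_id",
    "unauthenticated_user_actor": "unauthenticated_email_address",
    "anthropic_actor": "email_address",
    "system_actor": "service",
    "agent_actor": "agent_id",
    "admin_api_key_actor": "admin_api_key_id",
    "service_account_actor": "service_account_id",
    "scim_directory_sync_actor": "directory_id",
    "federated_identity_actor": "subject",
    "federated_actor": "subject",
    "attested_device_actor": "external_client_id",
}


def actor_label(actor: dict) -> str:
    """Return "type:identifier" for an actor (hypothetical helper)."""
    actor_type = actor.get("type") or "unknown"
    field = ACTOR_ID_FIELDS.get(actor_type)
    # Some identifying fields are nullable, and unlisted types have no mapping.
    identifier = actor.get(field) if field else None
    return f"{actor_type}:{identifier}" if identifier else actor_type


# "example_user" is a placeholder value.
print(actor_label({"type": "user_actor", "user_id": "example_user"}))  # user_actor:example_user
print(actor_label({"type": "system_actor", "service": None}))  # system_actor
```

Falling back to the bare type keeps the helper working when the identifier is null or the `type` is not in the table.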

  - `PlatformWorkspaceCreated object`

    A workspace was created.

    - `type: optional "platform_workspace_created"`

      default: platform_workspace_created

    - `actor: APIActor or UserActor or UnauthenticatedUserActor or 9 more`

      - `APIActor object`

        - `type: optional "api_actor"`

          default: api_actor

        - `api_key_id: string`

        - `ip_address: string`

        - `user_agent: string`

      - `UserActor object`

        - `type: optional "user_actor"`

          default: user_actor

        - `email_address: string`

          format: email

        - `ip_address: string`

        - `user_agent: string`

        - `user_id: string`

      - `UnauthenticatedUserActor object`

        - `type: optional "unauthenticated_user_actor"`

          default: unauthenticated_user_actor

        - `ip_address: string`

        - `user_agent: string`

        - `unauthenticated_email_address: optional string or null`

          format: email

      - `AnthropicActor object`

        - `type: optional "anthropic_actor"`

          default: anthropic_actor

        - `email_address: optional string or null`

          format: email

      - `SystemActor object`

        Automated background processing performed by Anthropic systems, acting
        without a user or customer credential.

        - `type: optional "system_actor"`

          default: system_actor

        - `service: optional string or null`

          Name of the automated process that performed the action, when known.

      - `AgentActor object`

        An agent acting under its own identity rather than a user's.

        - `type: optional "agent_actor"`

          default: agent_actor

        - `agent_id: string`

          The agent's ID, such as "cagt_01HX...".

      - `AdminAPIKeyActor object`

        - `type: optional "admin_api_key_actor"`

          default: admin_api_key_actor

        - `admin_api_key_id: string`

        - `ip_address: string`

        - `user_agent: string`

      - `ServiceAccountActor object`

        - `type: optional "service_account_actor"`

          default: service_account_actor

        - `ip_address: string`

        - `service_account_id: string`

        - `user_agent: string`

      - `ScimDirectorySyncActor object`

        - `type: optional "scim_directory_sync_actor"`

          default: scim_directory_sync_actor

        - `directory_id: string`

        - `workos_event_id: string`

        - `idp_connection_type: optional string or null`

      - `FederatedIdentityActor object`

        A federated external workload authenticated via a verified OIDC token.

        Carries the verified issuer, subject, and audience claims from the
        presented JWT.

        - `type: optional "federated_identity_actor"`

          default: federated_identity_actor

        - `issuer: string`

        - `subject: string`

        - `audience: optional array of string`

        - `ip_address: optional string or null`

        - `user_agent: optional string or null`

      - `FederatedActor object`

        An external identity asserted by a trusted provider (a cloud-provider
        gateway or a customer-registered federation issuer) that acts without
        an Anthropic-provisioned account or service account.

        - `type: optional "federated_actor"`

          default: federated_actor

        - `provider: Aws or Azure or Gcp or Oidc`

          - `Aws object`

            Asserting party: the AWS account the organization is bound to.

            - `type: optional "aws"`

              default: aws

            - `account_id: string`

            - `signed_principal: string`

              The AWS-signed ARN of the IAM principal that requested the token.

          - `Azure object`

            Asserting party: the Azure subscription the organization is bound to.

            - `type: optional "azure"`

              default: azure

            - `subscription_id: string`

          - `Gcp object`

            Asserting party: the GCP project the organization is bound to.

            - `type: optional "gcp"`

              default: gcp

            - `project_number: string`

          - `Oidc object`

            Asserting party: a customer-registered OIDC federation issuer.

            - `type: optional "oidc"`

              default: oidc

            - `issuer: optional string or null`

              The federation issuer's URL. Null when the presented credential failed verification.

        - `ip_address: optional string or null`

        - `subject: optional string or null`

          The provider's verified identifier for the caller; its form depends on the provider.

        - `user_agent: optional string or null`

      - `AttestedDeviceActor object`

        An attested mobile device authenticated via Apple App Attest.

        - `type: optional "attested_device_actor"`

          default: attested_device_actor

        - `external_client_id: string`

        - `kid_hash: string`

        - `ip_address: optional string or null`

        - `user_agent: optional string or null`

    - `workspace_id: string`

      Tagged ID of the created workspace.

    - `id: optional string`

      Unique identifier for the activity, e.g. `activity_abcd1234`.

    - `allowed_inference_geos: optional string or null`

      Inference geos the workspace allows: either a comma-separated list such as "global,us", or "unrestricted" when every geo is allowed.

    - `created_at: optional string`

      When this activity occurred.

      format: date-time

    - `default_inference_geo: optional string or null`

      Inference geo the workspace uses when a request does not specify one.

    - `display_color: optional string or null`

      Display color of the workspace, as a hex code such as "#ACA1CC".

    - `external_key_id: optional string or null`

      Tagged ID of the customer-managed encryption key the workspace uses. Absent when the workspace has none.

    - `name: optional string or null`

      Name of the workspace.

    - `organization_id: optional string or null`

      ID of the organization this activity is associated with.

    - `organization_uuid: optional string or null`

      Organization UUID where the activity occurred. Null when the activity is not tied to an organization (for example, login and logout events or calls to the Compliance API).

    - `source: optional "claude_code_sign_in" or "unspecified" or null`

      Set to `claude_code_sign_in` when the workspace was created automatically because the actor signed in to Claude Code. Absent otherwise.

      - `"claude_code_sign_in"`

      - `"unspecified"`

    - `tag_count: optional number or null`

      Number of tags the workspace was created with. Tag keys and values are never recorded.
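
`allowed_inference_geos` is a single string that holds either a list or the sentinel "unrestricted", so it needs parsing before use. A minimal sketch of checking whether a newly created workspace allowed a given geo; `geo_allowed` is a hypothetical helper and "other" is a placeholder geo:

```python
from typing import Optional


def geo_allowed(activity: dict, geo: str) -> Optional[bool]:
    """Check a geo against allowed_inference_geos (hypothetical helper)."""
    allowed = activity.get("allowed_inference_geos")
    if allowed is None:
        # The field is optional and nullable, so there may be nothing to parse.
        return None
    if allowed == "unrestricted":
        return True
    # Split into exact entries so "us" cannot match as a substring of another geo.
    return geo in {entry.strip() for entry in allowed.split(",")}


created = {"allowed_inference_geos": "global,us"}
print(geo_allowed(created, "us"))  # True
print(geo_allowed(created, "other"))  # False
```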

  - `PlatformWorkspaceExternalStorageAttached object`

    External Storage was attached to a workspace. Once the attachment takes effect, the prompts and completions that Anthropic retains from the workspace are sent to that storage's bucket.

    - `type: optional "platform_workspace_external_storage_attached"`

      default: platform_workspace_external_storage_attached

    - `actor: APIActor or UserActor or UnauthenticatedUserActor or 9 more`

      - `APIActor object`

        - `type: optional "api_actor"`

          default: api_actor

        - `api_key_id: string`

        - `ip_address: string`

        - `user_agent: string`

      - `UserActor object`

        - `type: optional "user_actor"`

          default: user_actor

        - `email_address: string`

          format: email

        - `ip_address: string`

        - `user_agent: string`

        - `user_id: string`

      - `UnauthenticatedUserActor object`

        - `type: optional "unauthenticated_user_actor"`

          default: unauthenticated_user_actor

        - `ip_address: string`

        - `user_agent: string`

        - `unauthenticated_email_address: optional string or null`

          format: email

      - `AnthropicActor object`

        - `type: optional "anthropic_actor"`

          default: anthropic_actor

        - `email_address: optional string or null`

          format: email

      - `SystemActor object`

        Automated background processing performed by Anthropic systems, acting
        without a user or customer credential.

        - `type: optional "system_actor"`

          default: system_actor

        - `service: optional string or null`

          Name of the automated process that performed the action, when known.

      - `AgentActor object`

        An agent acting under its own identity rather than a user's.

        - `type: optional "agent_actor"`

          default: agent_actor

        - `agent_id: string`

          The agent's ID, such as "cagt_01HX...".

      - `AdminAPIKeyActor object`

        - `type: optional "admin_api_key_actor"`

          default: admin_api_key_actor

        - `admin_api_key_id: string`

        - `ip_address: string`

        - `user_agent: string`

      - `ServiceAccountActor object`

        - `type: optional "service_account_actor"`

          default: service_account_actor

        - `ip_address: string`

        - `service_account_id: string`

        - `user_agent: string`

      - `ScimDirectorySyncActor object`

        - `type: optional "scim_directory_sync_actor"`

          default: scim_directory_sync_actor

        - `directory_id: string`

        - `workos_event_id: string`

        - `idp_connection_type: optional string or null`

      - `FederatedIdentityActor object`

        A federated external workload authenticated via a verified OIDC token.

        Carries the verified issuer, subject, and audience claims from the
        presented JWT.

        - `type: optional "federated_identity_actor"`

          default: federated_identity_actor

        - `issuer: string`

        - `subject: string`

        - `audience: optional array of string`

        - `ip_address: optional string or null`

        - `user_agent: optional string or null`

      - `FederatedActor object`

        An external identity asserted by a trusted provider (a cloud-provider
        gateway or a customer-registered federation issuer) that acts without
        an Anthropic-provisioned account or service account.

        - `type: optional "federated_actor"`

          default: federated_actor

        - `provider: Aws or Azure or Gcp or Oidc`

          - `Aws object`

            Asserting party: the AWS account the organization is bound to.

            - `type: optional "aws"`

              default: aws

            - `account_id: string`

            - `signed_principal: string`

              The AWS-signed ARN of the IAM principal that requested the token.

          - `Azure object`

            Asserting party: the Azure subscription the organization is bound to.

            - `type: optional "azure"`

              default: azure

            - `subscription_id: string`

          - `Gcp object`

            Asserting party: the GCP project the organization is bound to.

            - `type: optional "gcp"`

              default: gcp

            - `project_number: string`

          - `Oidc object`

            Asserting party: a customer-registered OIDC federation issuer.

            - `type: optional "oidc"`

              default: oidc

            - `issuer: optional string or null`

              The federation issuer's URL. Null when the presented credential failed verification.

        - `ip_address: optional string or null`

        - `subject: optional string or null`

          The provider's verified identifier for the caller; its form depends on the provider.

        - `user_agent: optional string or null`

      - `AttestedDeviceActor object`

        An attested mobile device authenticated via Apple App Attest.

        - `type: optional "attested_device_actor"`

          default: attested_device_actor

        - `external_client_id: string`

        - `kid_hash: string`

        - `ip_address: optional string or null`

        - `user_agent: optional string or null`

    - `external_storage_id: string`

      Tagged ID of the attached External Storage.

    - `workspace_id: string`

      Tagged ID of the workspace.

    - `id: optional string`

      Unique identifier for the activity, e.g. `activity_abcd1234`.

    - `created_at: optional string`

      When this activity occurred.

      format: date-time

    - `organization_id: optional string or null`

      ID of the organization this activity is associated with.

    - `organization_uuid: optional string or null`

      Organization UUID where the activity occurred. Null when the activity is not tied to an organization (for example, login and logout events or calls to the Compliance API).
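
To retrieve only these activities, a request can filter on their `type` through `activity_types[]`. The sketch below builds the request path only, leaving out the host and authentication. It assumes that this `type` value is accepted by the filter and that the parameter is repeated once per value; `activities_path` is a hypothetical helper:

```python
from urllib.parse import urlencode


def activities_path(activity_types: list) -> str:
    """Build a filtered request path (hypothetical helper)."""
    # Assumption: array values are sent by repeating the parameter name.
    params = [("activity_types[]", value) for value in activity_types]
    # urlencode percent-encodes the brackets as %5B and %5D.
    return "/v1/compliance/activities?" + urlencode(params)


path = activities_path(["platform_workspace_external_storage_attached"])
print(path)
```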

  - `PlatformWorkspaceExternalStorageDetached object`

    External Storage was detached from a workspace, either by an update that cleared or changed the workspace's storage or by archiving the workspace.

    - `type: optional "platform_workspace_external_storage_detached"`

      default: platform_workspace_external_storage_detached

    - `actor: APIActor or UserActor or UnauthenticatedUserActor or 9 more`

      - `APIActor object`

        - `type: optional "api_actor"`

          default: api_actor

        - `api_key_id: string`

        - `ip_address: string`

        - `user_agent: string`

      - `UserActor object`

        - `type: optional "user_actor"`

          default: user_actor

        - `email_address: string`

          format: email

        - `ip_address: string`

        - `user_agent: string`

        - `user_id: string`

      - `UnauthenticatedUserActor object`

        - `type: optional "unauthenticated_user_actor"`

          default: unauthenticated_user_actor

        - `ip_address: string`

        - `user_agent: string`

        - `unauthenticated_email_address: optional string or null`

          format: email

      - `AnthropicActor object`

        - `type: optional "anthropic_actor"`

          default: anthropic_actor

        - `email_address: optional string or null`

          format: email

      - `SystemActor object`

        Automated background processing performed by Anthropic systems, acting
        without a user or customer credential.

        - `type: optional "system_actor"`

          default: system_actor

        - `service: optional string or null`

          Name of the automated process that performed the action, when known.

      - `AgentActor object`

        An agent acting under its own identity rather than a user's.

        - `type: optional "agent_actor"`

          default: agent_actor

        - `agent_id: string`

          The agent's ID, such as "cagt_01HX...".

      - `AdminAPIKeyActor object`

        - `type: optional "admin_api_key_actor"`

          default: admin_api_key_actor

        - `admin_api_key_id: string`

        - `ip_address: string`

        - `user_agent: string`

      - `ServiceAccountActor object`

        - `type: optional "service_account_actor"`

          default: service_account_actor

        - `ip_address: string`

        - `service_account_id: string`

        - `user_agent: string`

      - `ScimDirectorySyncActor object`

        - `type: optional "scim_directory_sync_actor"`

          default: scim_directory_sync_actor

        - `directory_id: string`

        - `workos_event_id: string`

        - `idp_connection_type: optional string or null`

      - `FederatedIdentityActor object`

        A federated external workload authenticated via a verified OIDC token.

        Carries the verified issuer, subject, and audience claims from the
        presented JWT.

        - `type: optional "federated_identity_actor"`

          default: federated_identity_actor

        - `issuer: string`

        - `subject: string`

        - `audience: optional array of string`

        - `ip_address: optional string or null`

        - `user_agent: optional string or null`

      - `FederatedActor object`

        An external identity asserted by a trusted provider (a cloud-provider
        gateway or a customer-registered federation issuer) that acts without
        an Anthropic-provisioned account or service account.

        - `type: optional "federated_actor"`

          default: federated_actor

        - `provider: Aws or Azure or Gcp or Oidc`

          - `Aws object`

            Asserting party: the AWS account the organization is bound to.

            - `type: optional "aws"`

              default: aws

            - `account_id: string`

            - `signed_principal: string`

              The AWS-signed ARN of the IAM principal that requested the token.

          - `Azure object`

            Asserting party: the Azure subscription the organization is bound to.

            - `type: optional "azure"`

              default: azure

            - `subscription_id: string`

          - `Gcp object`

            Asserting party: the GCP project the organization is bound to.

            - `type: optional "gcp"`

              default: gcp

            - `project_number: string`

          - `Oidc object`

            Asserting party: a customer-registered OIDC federation issuer.

            - `type: optional "oidc"`

              default: oidc

            - `issuer: optional string or null`

              The federation issuer's URL. Null when the presented credential failed verification.

        - `ip_address: optional string or null`

        - `subject: optional string or null`

          The provider's verified identifier for the caller; its form depends on the provider.

        - `user_agent: optional string or null`

      - `AttestedDeviceActor object`

        An attested mobile device authenticated via Apple App Attest.

        - `type: optional "attested_device_actor"`

          default: attested_device_actor

        - `external_client_id: string`

        - `kid_hash: string`

        - `ip_address: optional string or null`

        - `user_agent: optional string or null`

    - `external_storage_id: string`

      Tagged ID of the detached External Storage.

    - `workspace_id: string`

      Tagged ID of the workspace.

    - `id: optional string`

      Unique identifier for the activity, e.g. `activity_abcd1234`.

    - `created_at: optional string`

      When this activity occurred.

      format: date-time

    - `organization_id: optional string or null`

      ID of the organization this activity is associated with.

    - `organization_uuid: optional string or null`

      Organization UUID where the activity occurred. Null when the activity is not tied to an organization (for example, login and logout events or calls to the Compliance API).
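
Replaying attach and detach activities in time order can approximate which External Storage each workspace ended up with. A minimal sketch, assuming every activity includes `type` and `created_at`, a workspace has at most one External Storage at a time, and the input covers the full history; `replay_storage` and all sample IDs and timestamps are hypothetical:

```python
from datetime import datetime

ATTACHED = "platform_workspace_external_storage_attached"
DETACHED = "platform_workspace_external_storage_detached"


def replay_storage(activities: list) -> dict:
    """Map workspace_id to its last attached storage (hypothetical helper)."""

    def occurred_at(activity: dict) -> datetime:
        # Assumption: created_at is present. "Z" is rewritten for Python < 3.11.
        return datetime.fromisoformat(activity["created_at"].replace("Z", "+00:00"))

    current = {}
    for activity in sorted(activities, key=occurred_at):
        workspace = activity["workspace_id"]
        storage = activity["external_storage_id"]
        if activity["type"] == ATTACHED:
            # Assumption: a workspace has at most one External Storage.
            current[workspace] = storage
        elif activity["type"] == DETACHED and current.get(workspace) == storage:
            # Clear the entry only if the detached storage is the current one.
            del current[workspace]
    return current


# Placeholder data: storage_a is replaced by storage_b.
history = [
    {"type": ATTACHED, "workspace_id": "ws", "external_storage_id": "storage_a",
     "created_at": "2025-01-01T00:00:00Z"},
    {"type": ATTACHED, "workspace_id": "ws", "external_storage_id": "storage_b",
     "created_at": "2025-02-01T00:00:00Z"},
    {"type": DETACHED, "workspace_id": "ws", "external_storage_id": "storage_a",
     "created_at": "2025-02-01T00:00:00Z"},
]
print(replay_storage(history))  # {'ws': 'storage_b'}
```

Comparing `external_storage_id` before clearing means a storage change gives the same result whether the detach of the old storage sorts before or after the attach of the new one.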

  - `PlatformWorkspaceInferenceDataRetentionDisabled object`

    The zero data retention override was disabled for a workspace.

    - `type: optional "platform_workspace_inference_data_retention_disabled"`

      default: platform_workspace_inference_data_retention_disabled

    - `actor: APIActor or UserActor or UnauthenticatedUserActor or 9 more`

      - `APIActor object`

        - `type: optional "api_actor"`

          default: api_actor

        - `api_key_id: string`

        - `ip_address: string`

        - `user_agent: string`

      - `UserActor object`

        - `type: optional "user_actor"`

          default: user_actor

        - `email_address: string`

          format: email

        - `ip_address: string`

        - `user_agent: string`

        - `user_id: string`

      - `UnauthenticatedUserActor object`

        - `type: optional "unauthenticated_user_actor"`

          default: unauthenticated_user_actor

        - `ip_address: string`

        - `user_agent: string`

        - `unauthenticated_email_address: optional string or null`

          format: email

      - `AnthropicActor object`

        - `type: optional "anthropic_actor"`

          default: anthropic_actor

        - `email_address: optional string or null`

          format: email

      - `SystemActor object`

        Automated background processing performed by Anthropic systems, acting
        without a user or customer credential.

        - `type: optional "system_actor"`

          default: system_actor

        - `service: optional string or null`

          Name of the automated process that performed the action, when known.

      - `AgentActor object`

        An agent acting under its own identity rather than a user's.

        - `type: optional "agent_actor"`

          default: agent_actor

        - `agent_id: string`

          The agent's ID, such as "cagt_01HX...".

      - `AdminAPIKeyActor object`

        - `type: optional "admin_api_key_actor"`

          default: admin_api_key_actor

        - `admin_api_key_id: string`

        - `ip_address: string`

        - `user_agent: string`

      - `ServiceAccountActor object`

        - `type: optional "service_account_actor"`

          default: service_account_actor

        - `ip_address: string`

        - `service_account_id: string`

        - `user_agent: string`

      - `ScimDirectorySyncActor object`

        - `type: optional "scim_directory_sync_actor"`

          default: scim_directory_sync_actor

        - `directory_id: string`

        - `workos_event_id: string`

        - `idp_connection_type: optional string or null`

      - `FederatedIdentityActor object`

        A federated external workload authenticated via a verified OIDC token.

        Carries the verified issuer, subject, and audience claims from the
        presented JWT.

        - `type: optional "federated_identity_actor"`

          default: federated_identity_actor

        - `issuer: string`

        - `subject: string`

        - `audience: optional array of string`

        - `ip_address: optional string or null`

        - `user_agent: optional string or null`

      - `FederatedActor object`

        An external identity asserted by a trusted provider (a cloud-provider
        gateway or a customer-registered federation issuer) that acts without
        an Anthropic-provisioned account or service account.

        - `type: optional "federated_actor"`

          default: federated_actor

        - `provider: Aws or Azure or Gcp or Oidc`

          - `Aws object`

            Asserting party: the AWS account the organization is bound to.

            - `type: optional "aws"`

              default: aws

            - `account_id: string`

            - `signed_principal: string`

              The AWS-signed ARN of the IAM principal that requested the token.

          - `Azure object`

            Asserting party: the Azure subscription the organization is bound to.

            - `type: optional "azure"`

              default: azure

            - `subscription_id: string`

          - `Gcp object`

            Asserting party: the GCP project the organization is bound to.

            - `type: optional "gcp"`

              default: gcp

            - `project_number: string`

          - `Oidc object`

            Asserting party: a customer-registered OIDC federation issuer.

            - `type: optional "oidc"`

              default: oidc

            - `issuer: optional string or null`

              The federation issuer's URL. Null when the presented credential failed verification.

        - `ip_address: optional string or null`

        - `subject: optional string or null`

          The provider's verified identifier for the caller; its form depends on the provider.

        - `user_agent: optional string or null`

      - `AttestedDeviceActor object`

        An attested mobile device authenticated via Apple App Attest.

        - `type: optional "attested_device_actor"`

          default: attested_device_actor

        - `external_client_id: string`

        - `kid_hash: string`

        - `ip_address: optional string or null`

        - `user_agent: optional string or null`

    - `workspace_id: string`

      Tagged ID of the workspace.

    - `id: optional string`

      Unique identifier for the activity, e.g. `activity_abcd1234`.

    - `created_at: optional string`

      When this activity occurred.

      format: date-time

    - `organization_id: optional string or null`

      ID of the organization this activity is associated with.

    - `organization_uuid: optional string or null`

      UUID of the organization where the activity occurred. Null when the activity is not tied to an organization (for example, login and logout events or calls to the Compliance API).

    - `previous_value: optional boolean or null`

      Override state immediately before this change.
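
    The `provider` field of `FederatedActor` is a union whose identifying field differs by provider. The minimal sketch below branches on `type` to name the asserting party. It assumes `type` is always present in responses (the schema marks it optional with a default); `assertingParty` and its label wording are hypothetical.

    ```typescript
    // Field names follow the `provider` schema.
    // Assumption: `type` is always present on returned objects.
    type Provider =
      | { type: "aws"; account_id: string; signed_principal: string }
      | { type: "azure"; subscription_id: string }
      | { type: "gcp"; project_number: string }
      | { type: "oidc"; issuer?: string | null };

    // Hypothetical helper: returns a readable label for the asserting party.
    function assertingParty(provider: Provider): string {
      switch (provider.type) {
        case "aws":
          return `AWS account ${provider.account_id} (${provider.signed_principal})`;
        case "azure":
          return `Azure subscription ${provider.subscription_id}`;
        case "gcp":
          return `GCP project ${provider.project_number}`;
        case "oidc":
          // `issuer` is null when the credential failed verification, and may be absent.
          return provider.issuer
            ? `OIDC issuer ${provider.issuer}`
            : "OIDC issuer (unverified or unknown)";
      }
    }
    ```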

  - `PlatformWorkspaceInferenceDataRetentionEnabled object`

    The zero data retention override was enabled for a workspace.

    - `type: optional "platform_workspace_inference_data_retention_enabled"`

      default: platform_workspace_inference_data_retention_enabled

    - `actor: APIActor or UserActor or UnauthenticatedUserActor or 9 more`

      - `APIActor object`

        - `type: optional "api_actor"`

          default: api_actor

        - `api_key_id: string`

        - `ip_address: string`

        - `user_agent: string`

      - `UserActor object`

        - `type: optional "user_actor"`

          default: user_actor

        - `email_address: string`

          format: email

        - `ip_address: string`

        - `user_agent: string`

        - `user_id: string`

      - `UnauthenticatedUserActor object`

        - `type: optional "unauthenticated_user_actor"`

          default: unauthenticated_user_actor

        - `ip_address: string`

        - `user_agent: string`

        - `unauthenticated_email_address: optional string or null`

          format: email

      - `AnthropicActor object`

        - `type: optional "anthropic_actor"`

          default: anthropic_actor

        - `email_address: optional string or null`

          format: email

      - `SystemActor object`

        Automated background processing performed by Anthropic systems, acting
        without a user or customer credential.

        - `type: optional "system_actor"`

          default: system_actor

        - `service: optional string or null`

          Name of the automated process that performed the action, when known.

      - `AgentActor object`

        An agent acting under its own identity rather than a user's.

        - `type: optional "agent_actor"`

          default: agent_actor

        - `agent_id: string`

          The agent's ID, such as "cagt_01HX...".

      - `AdminAPIKeyActor object`

        - `type: optional "admin_api_key_actor"`

          default: admin_api_key_actor

        - `admin_api_key_id: string`

        - `ip_address: string`

        - `user_agent: string`

      - `ServiceAccountActor object`

        - `type: optional "service_account_actor"`

          default: service_account_actor

        - `ip_address: string`

        - `service_account_id: string`

        - `user_agent: string`

      - `ScimDirectorySyncActor object`

        - `type: optional "scim_directory_sync_actor"`

          default: scim_directory_sync_actor

        - `directory_id: string`

        - `workos_event_id: string`

        - `idp_connection_type: optional string or null`

      - `FederatedIdentityActor object`

        A federated external workload authenticated via a verified OIDC token.

        Carries the verified issuer, subject, and audience claims from the
        presented JWT.

        - `type: optional "federated_identity_actor"`

          default: federated_identity_actor

        - `issuer: string`

        - `subject: string`

        - `audience: optional array of string`

        - `ip_address: optional string or null`

        - `user_agent: optional string or null`

      - `FederatedActor object`

        An external identity asserted by a trusted provider — a cloud-provider
        gateway or a customer-registered federation issuer — acting without an
        Anthropic-provisioned account or service account.

        - `type: optional "federated_actor"`

          default: federated_actor

        - `provider: Aws or Azure or Gcp or Oidc`

          - `Aws object`

            Asserting party: the AWS account the organization is bound to.

            - `type: optional "aws"`

              default: aws

            - `account_id: string`

            - `signed_principal: string`

              The AWS-signed ARN of the IAM principal that requested the token.

          - `Azure object`

            Asserting party: the Azure subscription the organization is bound to.

            - `type: optional "azure"`

              default: azure

            - `subscription_id: string`

          - `Gcp object`

            Asserting party: the GCP project the organization is bound to.

            - `type: optional "gcp"`

              default: gcp

            - `project_number: string`

          - `Oidc object`

            Asserting party: a customer-registered OIDC federation issuer.

            - `type: optional "oidc"`

              default: oidc

            - `issuer: optional string or null`

              The federation issuer's URL. Null when the presented credential failed verification.

        - `ip_address: optional string or null`

        - `subject: optional string or null`

          The provider's verified identifier for the caller; its form depends on the provider.

        - `user_agent: optional string or null`

      - `AttestedDeviceActor object`

        An attested mobile device authenticated via Apple App Attest.

        - `type: optional "attested_device_actor"`

          default: attested_device_actor

        - `external_client_id: string`

        - `kid_hash: string`

        - `ip_address: optional string or null`

        - `user_agent: optional string or null`

    - `workspace_id: string`

      Tagged ID of the workspace.

    - `id: optional string`

      Unique identifier for the activity, e.g. `activity_abcd1234`.

    - `created_at: optional string`

      When this activity occurred.

      format: date-time

    - `organization_id: optional string or null`

      ID of the organization this activity is associated with.

    - `organization_uuid: optional string or null`

      UUID of the organization where the activity occurred. Null when the activity is not tied to an organization (for example, login and logout events or calls to the Compliance API).

    - `previous_value: optional boolean or null`

      Override state immediately before this change.
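
    Because `previous_value` can be `true`, `false`, null, or absent, a truthiness check would treat "unknown" the same as "previously off". The sketch below keeps those cases apart, assuming `true` means the override was already enabled and treating null or absent as unknown. `classifyEnable` and its return labels are hypothetical.

    ```typescript
    // Only the fields used here; names follow the schema.
    interface RetentionEnabledActivity {
      workspace_id: string;
      previous_value?: boolean | null;
    }

    // Hypothetical labels for the possible outcomes.
    type EnableOutcome = "turned_on" | "already_on" | "unknown";

    // Hypothetical helper: compares the prior state with the new (enabled) state.
    function classifyEnable(activity: RetentionEnabledActivity): EnableOutcome {
      // Assumption: `false` means the override was off before this change.
      if (activity.previous_value === false) return "turned_on";
      // Assumption: `true` means the override was already on.
      if (activity.previous_value === true) return "already_on";
      // Null or absent: the prior state cannot be determined from this activity.
      return "unknown";
    }
    ```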

  - `PlatformWorkspaceMemberAdded object`

    A member was added to a workspace.

    - `type: optional "platform_workspace_member_added"`

      default: platform_workspace_member_added

    - `actor: APIActor or UserActor or UnauthenticatedUserActor or 9 more`

      - `APIActor object`

        - `type: optional "api_actor"`

          default: api_actor

        - `api_key_id: string`

        - `ip_address: string`

        - `user_agent: string`

      - `UserActor object`

        - `type: optional "user_actor"`

          default: user_actor

        - `email_address: string`

          format: email

        - `ip_address: string`

        - `user_agent: string`

        - `user_id: string`

      - `UnauthenticatedUserActor object`

        - `type: optional "unauthenticated_user_actor"`

          default: unauthenticated_user_actor

        - `ip_address: string`

        - `user_agent: string`

        - `unauthenticated_email_address: optional string or null`

          format: email

      - `AnthropicActor object`

        - `type: optional "anthropic_actor"`

          default: anthropic_actor

        - `email_address: optional string or null`

          format: email

      - `SystemActor object`

        Automated background processing performed by Anthropic systems, acting
        without a user or customer credential.

        - `type: optional "system_actor"`

          default: system_actor

        - `service: optional string or null`

          Name of the automated process that performed the action, when known.

      - `AgentActor object`

        An agent acting under its own identity rather than a user's.

        - `type: optional "agent_actor"`

          default: agent_actor

        - `agent_id: string`

          The agent's ID, such as "cagt_01HX...".

      - `AdminAPIKeyActor object`

        - `type: optional "admin_api_key_actor"`

          default: admin_api_key_actor

        - `admin_api_key_id: string`

        - `ip_address: string`

        - `user_agent: string`

      - `ServiceAccountActor object`

        - `type: optional "service_account_actor"`

          default: service_account_actor

        - `ip_address: string`

        - `service_account_id: string`

        - `user_agent: string`

      - `ScimDirectorySyncActor object`

        - `type: optional "scim_directory_sync_actor"`

          default: scim_directory_sync_actor

        - `directory_id: string`

        - `workos_event_id: string`

        - `idp_connection_type: optional string or null`

      - `FederatedIdentityActor object`

        A federated external workload authenticated via a verified OIDC token.

        Carries the verified issuer, subject, and audience claims from the
        presented JWT.

        - `type: optional "federated_identity_actor"`

          default: federated_identity_actor

        - `issuer: string`

        - `subject: string`

        - `audience: optional array of string`

        - `ip_address: optional string or null`

        - `user_agent: optional string or null`

      - `FederatedActor object`

        An external identity asserted by a trusted provider — a cloud-provider
        gateway or a customer-registered federation issuer — acting without an
        Anthropic-provisioned account or service account.

        - `type: optional "federated_actor"`

          default: federated_actor

        - `provider: Aws or Azure or Gcp or Oidc`

          - `Aws object`

            Asserting party: the AWS account the organization is bound to.

            - `type: optional "aws"`

              default: aws

            - `account_id: string`

            - `signed_principal: string`

              The AWS-signed ARN of the IAM principal that requested the token.

          - `Azure object`

            Asserting party: the Azure subscription the organization is bound to.

            - `type: optional "azure"`

              default: azure

            - `subscription_id: string`

          - `Gcp object`

            Asserting party: the GCP project the organization is bound to.

            - `type: optional "gcp"`

              default: gcp

            - `project_number: string`

          - `Oidc object`

            Asserting party: a customer-registered OIDC federation issuer.

            - `type: optional "oidc"`

              default: oidc

            - `issuer: optional string or null`

              The federation issuer's URL. Null when the presented credential failed verification.

        - `ip_address: optional string or null`

        - `subject: optional string or null`

          The provider's verified identifier for the caller; its form depends on the provider.

        - `user_agent: optional string or null`

      - `AttestedDeviceActor object`

        An attested mobile device authenticated via Apple App Attest.

        - `type: optional "attested_device_actor"`

          default: attested_device_actor

        - `external_client_id: string`

        - `kid_hash: string`

        - `ip_address: optional string or null`

        - `user_agent: optional string or null`

    - `user_id: string`

      Tagged ID of the added member.

    - `workspace_id: string`

      Tagged ID of the workspace.

    - `id: optional string`

      Unique identifier for the activity, e.g. `activity_abcd1234`.

    - `created_at: optional string`

      When this activity occurred.

      format: date-time

    - `organization_id: optional string or null`

      ID of the organization this activity is associated with.

    - `organization_uuid: optional string or null`

      UUID of the organization where the activity occurred. Null when the activity is not tied to an organization (for example, login and logout events or calls to the Compliance API).

    - `source: optional "claude_code_sign_in" or "unspecified" or null`

      Set to `claude_code_sign_in` when the member was added automatically because they signed in to Claude Code; absent otherwise.

      - `"claude_code_sign_in"`

      - `"unspecified"`
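
    One use of `source` is separating members added automatically by a Claude Code sign-in from all other additions. A minimal sketch, assuming `"unspecified"`, null, and an absent value can all be grouped as "other"; `splitBySource` is a hypothetical helper.

    ```typescript
    // Only the fields used here; names follow the schema.
    interface MemberAddedActivity {
      user_id: string;
      workspace_id: string;
      source?: "claude_code_sign_in" | "unspecified" | null;
    }

    // Hypothetical helper: partitions added user IDs by how they were added.
    function splitBySource(activities: MemberAddedActivity[]): {
      automatic: string[];
      other: string[];
    } {
      const automatic: string[] = [];
      const other: string[] = [];
      for (const activity of activities) {
        if (activity.source === "claude_code_sign_in") {
          automatic.push(activity.user_id);
        } else {
          // Assumption: "unspecified", null, and absent are treated alike.
          other.push(activity.user_id);
        }
      }
      return { automatic, other };
    }
    ```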

  - `PlatformWorkspaceMemberRemoved object`

    A member was removed from a workspace.

    - `type: optional "platform_workspace_member_removed"`

      default: platform_workspace_member_removed

    - `actor: APIActor or UserActor or UnauthenticatedUserActor or 9 more`

      - `APIActor object`

        - `type: optional "api_actor"`

          default: api_actor

        - `api_key_id: string`

        - `ip_address: string`

        - `user_agent: string`

      - `UserActor object`

        - `type: optional "user_actor"`

          default: user_actor

        - `email_address: string`

          format: email

        - `ip_address: string`

        - `user_agent: string`

        - `user_id: string`

      - `UnauthenticatedUserActor object`

        - `type: optional "unauthenticated_user_actor"`

          default: unauthenticated_user_actor

        - `ip_address: string`

        - `user_agent: string`

        - `unauthenticated_email_address: optional string or null`

          format: email

      - `AnthropicActor object`

        - `type: optional "anthropic_actor"`

          default: anthropic_actor

        - `email_address: optional string or null`

          format: email

      - `SystemActor object`

        Automated background processing performed by Anthropic systems, acting
        without a user or customer credential.

        - `type: optional "system_actor"`

          default: system_actor

        - `service: optional string or null`

          Name of the automated process that performed the action, when known.

      - `AgentActor object`

        An agent acting under its own identity rather than a user's.

        - `type: optional "agent_actor"`

          default: agent_actor

        - `agent_id: string`

          The agent's ID, such as "cagt_01HX...".

      - `AdminAPIKeyActor object`

        - `type: optional "admin_api_key_actor"`

          default: admin_api_key_actor

        - `admin_api_key_id: string`

        - `ip_address: string`

        - `user_agent: string`

      - `ServiceAccountActor object`

        - `type: optional "service_account_actor"`

          default: service_account_actor

        - `ip_address: string`

        - `service_account_id: string`

        - `user_agent: string`

      - `ScimDirectorySyncActor object`

        - `type: optional "scim_directory_sync_actor"`

          default: scim_directory_sync_actor

        - `directory_id: string`

        - `workos_event_id: string`

        - `idp_connection_type: optional string or null`

      - `FederatedIdentityActor object`

        A federated external workload authenticated via a verified OIDC token.

        Carries the verified issuer, subject, and audience claims from the
        presented JWT.

        - `type: optional "federated_identity_actor"`

          default: federated_identity_actor

        - `issuer: string`

        - `subject: string`

        - `audience: optional array of string`

        - `ip_address: optional string or null`

        - `user_agent: optional string or null`

      - `FederatedActor object`

        An external identity asserted by a trusted provider — a cloud-provider
        gateway or a customer-registered federation issuer — acting without an
        Anthropic-provisioned account or service account.

        - `type: optional "federated_actor"`

          default: federated_actor

        - `provider: Aws or Azure or Gcp or Oidc`

          - `Aws object`

            Asserting party: the AWS account the organization is bound to.

            - `type: optional "aws"`

              default: aws

            - `account_id: string`

            - `signed_principal: string`

              The AWS-signed ARN of the IAM principal that requested the token.

          - `Azure object`

            Asserting party: the Azure subscription the organization is bound to.

            - `type: optional "azure"`

              default: azure

            - `subscription_id: string`

          - `Gcp object`

            Asserting party: the GCP project the organization is bound to.

            - `type: optional "gcp"`

              default: gcp

            - `project_number: string`

          - `Oidc object`

            Asserting party: a customer-registered OIDC federation issuer.

            - `type: optional "oidc"`

              default: oidc

            - `issuer: optional string or null`

              The federation issuer's URL. Null when the presented credential failed verification.

        - `ip_address: optional string or null`

        - `subject: optional string or null`

          The provider's verified identifier for the caller; its form depends on the provider.

        - `user_agent: optional string or null`

      - `AttestedDeviceActor object`

        An attested mobile device authenticated via Apple App Attest.

        - `type: optional "attested_device_actor"`

          default: attested_device_actor

        - `external_client_id: string`

        - `kid_hash: string`

        - `ip_address: optional string or null`

        - `user_agent: optional string or null`

    - `user_id: string`

      Tagged ID of the removed member.

    - `workspace_id: string`

      Tagged ID of the workspace.

    - `id: optional string`

      Unique identifier for the activity, e.g. `activity_abcd1234`.

    - `created_at: optional string`

      When this activity occurred.

      format: date-time

    - `organization_id: optional string or null`

      ID of the organization this activity is associated with.

    - `organization_uuid: optional string or null`

      UUID of the organization where the activity occurred. Null when the activity is not tied to an organization (for example, login and logout events or calls to the Compliance API).
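
    Added and removed activities both carry `user_id` and `workspace_id`, so they can be replayed in time order to find whose most recent membership activity was an addition. This sketch assumes `type` and `created_at` are present on every activity; `netMembers` is a hypothetical helper.

    ```typescript
    // Assumption: `type` and `created_at` are present (the schema marks them optional).
    interface MembershipActivity {
      type: "platform_workspace_member_added" | "platform_workspace_member_removed";
      user_id: string;
      workspace_id: string;
      created_at: string;
    }

    // Hypothetical helper: user IDs whose latest activity in the workspace is an addition.
    function netMembers(activities: MembershipActivity[], workspaceId: string): string[] {
      // `filter` returns a new array, so sorting does not reorder the caller's input.
      const ordered = activities
        .filter((a) => a.workspace_id === workspaceId)
        .sort((a, b) => Date.parse(a.created_at) - Date.parse(b.created_at));

      // Later activities overwrite earlier ones for the same user.
      const present: Record<string, boolean> = {};
      for (const a of ordered) {
        present[a.user_id] = a.type === "platform_workspace_member_added";
      }
      return Object.keys(present).filter((id) => present[id]).sort();
    }
    ```

    The result covers only the activities passed in; a member added before the earliest one would not appear.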

  - `PlatformWorkspaceMemberUpdated object`

    A workspace member was updated.

    - `type: optional "platform_workspace_member_updated"`

      default: platform_workspace_member_updated

    - `actor: APIActor or UserActor or UnauthenticatedUserActor or 9 more`

      - `APIActor object`

        - `type: optional "api_actor"`

          default: api_actor

        - `api_key_id: string`

        - `ip_address: string`

        - `user_agent: string`

      - `UserActor object`

        - `type: optional "user_actor"`

          default: user_actor

        - `email_address: string`

          format: email

        - `ip_address: string`

        - `user_agent: string`

        - `user_id: string`

      - `UnauthenticatedUserActor object`

        - `type: optional "unauthenticated_user_actor"`

          default: unauthenticated_user_actor

        - `ip_address: string`

        - `user_agent: string`

        - `unauthenticated_email_address: optional string or null`

          format: email

      - `AnthropicActor object`

        - `type: optional "anthropic_actor"`

          default: anthropic_actor

        - `email_address: optional string or null`

          format: email

      - `SystemActor object`

        Automated background processing performed by Anthropic systems, acting
        without a user or customer credential.

        - `type: optional "system_actor"`

          default: system_actor

        - `service: optional string or null`

          Name of the automated process that performed the action, when known.

      - `AgentActor object`

        An agent acting under its own identity rather than a user's.

        - `type: optional "agent_actor"`

          default: agent_actor

        - `agent_id: string`

          The agent's ID, such as "cagt_01HX...".

      - `AdminAPIKeyActor object`

        - `type: optional "admin_api_key_actor"`

          default: admin_api_key_actor

        - `admin_api_key_id: string`

        - `ip_address: string`

        - `user_agent: string`

      - `ServiceAccountActor object`

        - `type: optional "service_account_actor"`

          default: service_account_actor

        - `ip_address: string`

        - `service_account_id: string`

        - `user_agent: string`

      - `ScimDirectorySyncActor object`

        - `type: optional "scim_directory_sync_actor"`

          default: scim_directory_sync_actor

        - `directory_id: string`

        - `workos_event_id: string`

        - `idp_connection_type: optional string or null`

      - `FederatedIdentityActor object`

        A federated external workload authenticated via a verified OIDC token.

        Carries the verified issuer, subject, and audience claims from the
        presented JWT.

        - `type: optional "federated_identity_actor"`

          default: federated_identity_actor

        - `issuer: string`

        - `subject: string`

        - `audience: optional array of string`

        - `ip_address: optional string or null`

        - `user_agent: optional string or null`

      - `FederatedActor object`

        An external identity asserted by a trusted provider — a cloud-provider
        gateway or a customer-registered federation issuer — acting without an
        Anthropic-provisioned account or service account.

        - `type: optional "federated_actor"`

          default: federated_actor

        - `provider: Aws or Azure or Gcp or Oidc`

          - `Aws object`

            Asserting party: the AWS account the organization is bound to.

            - `type: optional "aws"`

              default: aws

            - `account_id: string`

            - `signed_principal: string`

              The AWS-signed ARN of the IAM principal that requested the token.

          - `Azure object`

            Asserting party: the Azure subscription the organization is bound to.

            - `type: optional "azure"`

              default: azure

            - `subscription_id: string`

          - `Gcp object`

            Asserting party: the GCP project the organization is bound to.

            - `type: optional "gcp"`

              default: gcp

            - `project_number: string`

          - `Oidc object`

            Asserting party: a customer-registered OIDC federation issuer.

            - `type: optional "oidc"`

              default: oidc

            - `issuer: optional string or null`

              The federation issuer's URL. Null when the presented credential failed verification.

        - `ip_address: optional string or null`

        - `subject: optional string or null`

          The provider's verified identifier for the caller; its form depends on the provider.

        - `user_agent: optional string or null`

      - `AttestedDeviceActor object`

        An attested mobile device authenticated via Apple App Attest.

        - `type: optional "attested_device_actor"`

          default: attested_device_actor

        - `external_client_id: string`

        - `kid_hash: string`

        - `ip_address: optional string or null`

        - `user_agent: optional string or null`

    - `user_id: string`

      Tagged ID of the updated member.

    - `workspace_id: string`

      Tagged ID of the workspace.

    - `id: optional string`

      Unique identifier for the activity, e.g. `activity_abcd1234`.

    - `created_at: optional string`

      When this activity occurred.

      format: date-time

    - `organization_id: optional string or null`

      ID of the organization this activity is associated with.

    - `organization_uuid: optional string or null`

      UUID of the organization where the activity occurred. Null when the activity is not tied to an organization (for example, login and logout events or calls to the Compliance API).

    - `updates: optional array of object`

      The field-level changes applied in this update.

      - `type: "unspecified" or "workspace_role"`

        The workspace member field that changed.

        - `"unspecified"`

        - `"workspace_role"`

      - `current_value: string`

        Field value immediately after this change.

      - `previous_value: string`

        Field value immediately before this change.
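
    Each entry in `updates` records one field's value before and after the change. A minimal sketch that extracts role changes, assuming an absent `updates` array can be read as "no recorded changes"; `roleChanges` and its output format are hypothetical.

    ```typescript
    // Field names follow the schema.
    interface MemberUpdate {
      type: "unspecified" | "workspace_role";
      current_value: string;
      previous_value: string;
    }

    interface MemberUpdatedActivity {
      user_id: string;
      workspace_id: string;
      updates?: MemberUpdate[];
    }

    // Hypothetical helper: one line per role change, formatted "user: old -> new".
    function roleChanges(activity: MemberUpdatedActivity): string[] {
      // Assumption: an absent `updates` array is treated as empty.
      return (activity.updates ?? [])
        .filter((u) => u.type === "workspace_role")
        .map((u) => `${activity.user_id}: ${u.previous_value} -> ${u.current_value}`);
    }
    ```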

  - `PlatformWorkspaceMemberViewed object`

    A workspace member was viewed.

    - `type: optional "platform_workspace_member_viewed"`

      default: platform_workspace_member_viewed

    - `actor: APIActor or UserActor or UnauthenticatedUserActor or 9 more`

      - `APIActor object`

        - `type: optional "api_actor"`

          default: api_actor

        - `api_key_id: string`

        - `ip_address: string`

        - `user_agent: string`

      - `UserActor object`

        - `type: optional "user_actor"`

          default: user_actor

        - `email_address: string`

          format: email

        - `ip_address: string`

        - `user_agent: string`

        - `user_id: string`

      - `UnauthenticatedUserActor object`

        - `type: optional "unauthenticated_user_actor"`

          default: unauthenticated_user_actor

        - `ip_address: string`

        - `user_agent: string`

        - `unauthenticated_email_address: optional string or null`

          format: email

      - `AnthropicActor object`

        - `type: optional "anthropic_actor"`

          default: anthropic_actor

        - `email_address: optional string or null`

          format: email

      - `SystemActor object`

        Automated background processing performed by Anthropic systems, acting
        without a user or customer credential.

        - `type: optional "system_actor"`

          default: system_actor

        - `service: optional string or null`

          Name of the automated process that performed the action, when known.

      - `AgentActor object`

        An agent acting under its own identity rather than a user's.

        - `type: optional "agent_actor"`

          default: agent_actor

        - `agent_id: string`

          The agent's ID, such as "cagt_01HX...".

      - `AdminAPIKeyActor object`

        - `type: optional "admin_api_key_actor"`

          default: admin_api_key_actor

        - `admin_api_key_id: string`

        - `ip_address: string`

        - `user_agent: string`

      - `ServiceAccountActor object`

        - `type: optional "service_account_actor"`

          default: service_account_actor

        - `ip_address: string`

        - `service_account_id: string`

        - `user_agent: string`

      - `ScimDirectorySyncActor object`

        - `type: optional "scim_directory_sync_actor"`

          default: scim_directory_sync_actor

        - `directory_id: string`

        - `workos_event_id: string`

        - `idp_connection_type: optional string or null`

      - `FederatedIdentityActor object`

        A federated external workload authenticated via a verified OIDC token.

        Carries the verified issuer, subject, and audience claims from the
        presented JWT.

        - `type: optional "federated_identity_actor"`

          default: federated_identity_actor

        - `issuer: string`

        - `subject: string`

        - `audience: optional array of string`

        - `ip_address: optional string or null`

        - `user_agent: optional string or null`

      - `FederatedActor object`

        An external identity asserted by a trusted provider — a cloud-provider
        gateway or a customer-registered federation issuer — acting without an
        Anthropic-provisioned account or service account.

        - `type: optional "federated_actor"`

          default: federated_actor

        - `provider: Aws or Azure or Gcp or Oidc`

          - `Aws object`

            Asserting party: the AWS account the organization is bound to.

            - `type: optional "aws"`

              default: aws

            - `account_id: string`

            - `signed_principal: string`

              The AWS-signed ARN of the IAM principal that requested the token.

          - `Azure object`

            Asserting party: the Azure subscription the organization is bound to.

            - `type: optional "azure"`

              default: azure

            - `subscription_id: string`

          - `Gcp object`

            Asserting party: the GCP project the organization is bound to.

            - `type: optional "gcp"`

              default: gcp

            - `project_number: string`

          - `Oidc object`

            Asserting party: a customer-registered OIDC federation issuer.

            - `type: optional "oidc"`

              default: oidc

            - `issuer: optional string or null`

              The federation issuer's URL. Null when the presented credential failed verification.

        - `ip_address: optional string or null`

        - `subject: optional string or null`

          The provider's verified identifier for the caller; its form depends on the provider.

        - `user_agent: optional string or null`

      - `AttestedDeviceActor object`

        An attested mobile device authenticated via Apple App Attest.

        - `type: optional "attested_device_actor"`

          default: attested_device_actor

        - `external_client_id: string`

        - `kid_hash: string`

        - `ip_address: optional string or null`

        - `user_agent: optional string or null`

    - `user_id: string`

      Tagged ID of the viewed member.

    - `workspace_id: string`

      Tagged ID of the workspace.

    - `id: optional string`

      Unique identifier for the activity, e.g. `activity_abcd1234`.

    - `created_at: optional string`

      When this activity occurred.

      format: date-time

    - `organization_id: optional string or null`

      ID of the organization this activity is associated with.

    - `organization_uuid: optional string or null`

      UUID of the organization where the activity occurred. Null when the activity is not tied to an organization (for example, login and logout events or calls to the Compliance API).
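
    The top-level `user_id` identifies the member who was viewed, while `actor` identifies who did the viewing, and the actor variants carry different fields. The sketch below counts views per actor. `ID_FIELD`, `actorKey`, and `viewsByActor` are hypothetical.

    ```typescript
    // One field per actor variant. anthropic_actor is left out because its email_address is always null.
    const ID_FIELD: Record<string, string> = {
      api_actor: "api_key_id",
      user_actor: "user_id",
      unauthenticated_user_actor: "unauthenticated_email_address",
      system_actor: "service",
      agent_actor: "agent_id",
      admin_api_key_actor: "admin_api_key_id",
      service_account_actor: "service_account_id",
      scim_directory_sync_actor: "directory_id",
      federated_identity_actor: "subject",
      federated_actor: "subject",
      attested_device_actor: "external_client_id",
    };

    interface Actor {
      type?: string;
      [field: string]: unknown;
    }

    // Hypothetical helper: builds "type:identifier", using "unknown" for missing parts.
    function actorKey(actor: Actor): string {
      const type = actor.type ?? "unknown";
      const field: string | undefined = ID_FIELD[type];
      const value = field ? actor[field] : undefined;
      return `${type}:${typeof value === "string" ? value : "unknown"}`;
    }

    // Hypothetical helper: number of activities per actor key.
    function viewsByActor(activities: { actor: Actor }[]): Record<string, number> {
      const counts: Record<string, number> = {};
      for (const activity of activities) {
        const key = actorKey(activity.actor);
        counts[key] = (counts[key] ?? 0) + 1;
      }
      return counts;
    }
    ```

    Prefixing the key with the actor type keeps identifiers from different variants from colliding.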

  - `PlatformWorkspaceMembersListed object`

    Workspace members were listed.
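
    To fetch only this activity type and the related `platform_workspace_member_viewed` type, a request can filter with `activity_types[]`. A minimal sketch of building the request path, assuming these `type` values are accepted as filter values and that the parameter is repeated once per value; `activitiesPath` is a hypothetical helper.

    ```typescript
    // Hypothetical helper: builds the path and query string for the list endpoint.
    function activitiesPath(activityTypes: string[]): string {
      const base = "/v1/compliance/activities";
      // Assumption: array values are sent by repeating `activity_types[]`.
      const key = encodeURIComponent("activity_types[]");
      const query = activityTypes
        .map((t) => `${key}=${encodeURIComponent(t)}`)
        .join("&");
      return query ? `${base}?${query}` : base;
    }

    // Assumption: both values are valid for the `activity_types[]` filter.
    const memberReadsPath = activitiesPath([
      "platform_workspace_members_listed",
      "platform_workspace_member_viewed",
    ]);
    ```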

    - `type: optional "platform_workspace_members_listed"`

      default: platform_workspace_members_listed

    - `actor: APIActor or UserActor or UnauthenticatedUserActor or 9 more`

      - `APIActor object`

        - `type: optional "api_actor"`

          default: api_actor

        - `api_key_id: string`

        - `ip_address: string`

        - `user_agent: string`

      - `UserActor object`

        - `type: optional "user_actor"`

          default: user_actor

        - `email_address: string`

          format: email

        - `ip_address: string`

        - `user_agent: string`

        - `user_id: string`

      - `UnauthenticatedUserActor object`

        - `type: optional "unauthenticated_user_actor"`

          default: unauthenticated_user_actor

        - `ip_address: string`

        - `user_agent: string`

        - `unauthenticated_email_address: optional string or null`

          format: email

      - `AnthropicActor object`

        - `type: optional "anthropic_actor"`

          default: anthropic_actor

        - `email_address: optional string or null`

          format: email

      - `SystemActor object`

        Automated background processing performed by Anthropic systems, acting
        without a user or customer credential.

        - `type: optional "system_actor"`

          default: system_actor

        - `service: optional string or null`

          Name of the automated process that performed the action, when known.

      - `AgentActor object`

        An agent acting under its own identity rather than a user's.

        - `type: optional "agent_actor"`

          default: agent_actor

        - `agent_id: string`

          The agent's ID, such as "cagt_01HX...".

      - `AdminAPIKeyActor object`

        - `type: optional "admin_api_key_actor"`

          default: admin_api_key_actor

        - `admin_api_key_id: string`

        - `ip_address: string`

        - `user_agent: string`

      - `ServiceAccountActor object`

        - `type: optional "service_account_actor"`

          default: service_account_actor

        - `ip_address: string`

        - `service_account_id: string`

        - `user_agent: string`

      - `ScimDirectorySyncActor object`

        - `type: optional "scim_directory_sync_actor"`

          default: scim_directory_sync_actor

        - `directory_id: string`

        - `workos_event_id: string`

        - `idp_connection_type: optional string or null`

      - `FederatedIdentityActor object`

        A federated external workload authenticated via a verified OIDC token.

        Carries the verified issuer, subject, and audience claims from the
        presented JWT.

        - `type: optional "federated_identity_actor"`

          default: federated_identity_actor

        - `issuer: string`

        - `subject: string`

        - `audience: optional array of string`

        - `ip_address: optional string or null`

        - `user_agent: optional string or null`

      - `FederatedActor object`

        An external identity asserted by a trusted provider (a cloud-provider
        gateway or a customer-registered federation issuer), acting without an
        Anthropic-provisioned account or service account.

        - `type: optional "federated_actor"`

          default: federated_actor

        - `provider: Aws or Azure or Gcp or Oidc`

          - `Aws object`

            Asserting party: the AWS account the organization is bound to.

            - `type: optional "aws"`

              default: aws

            - `account_id: string`

            - `signed_principal: string`

              The AWS-signed ARN of the IAM principal that requested the token.

          - `Azure object`

            Asserting party: the Azure subscription the organization is bound to.

            - `type: optional "azure"`

              default: azure

            - `subscription_id: string`

          - `Gcp object`

            Asserting party: the GCP project the organization is bound to.

            - `type: optional "gcp"`

              default: gcp

            - `project_number: string`

          - `Oidc object`

            Asserting party: a customer-registered OIDC federation issuer.

            - `type: optional "oidc"`

              default: oidc

            - `issuer: optional string or null`

              The federation issuer's URL. Null when the presented credential failed verification.

        - `ip_address: optional string or null`

        - `subject: optional string or null`

          The provider's verified identifier for the caller; its form depends on the provider.

        - `user_agent: optional string or null`

      - `AttestedDeviceActor object`

        An attested mobile device authenticated via Apple App Attest.

        - `type: optional "attested_device_actor"`

          default: attested_device_actor

        - `external_client_id: string`

        - `kid_hash: string`

        - `ip_address: optional string or null`

        - `user_agent: optional string or null`

    - `workspace_id: string`

      Tagged ID of the workspace.

    - `id: optional string`

      Unique identifier for the activity, e.g. `activity_abcd1234`.

    - `created_at: optional string`

      When this activity occurred.

      format: date-time

    - `organization_id: optional string or null`

      ID of the organization this activity is associated with.

    - `organization_uuid: optional string or null`

      Organization UUID where the activity occurred. Null when the activity is not tied to an organization (for example, login and logout events or calls to the Compliance API).
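
    Each `actor` variant carries different identifying fields, so a consumer can switch on `type` to pick one. A minimal sketch, with `type` optional as the schema marks it; the `Actor` type keeps only the fields used here, and `actorIdentifier` and the choice of field per variant are hypothetical:

    ```typescript
    // Hypothetical, trimmed model of the actor union.
    // `type` is optional, as in the schema.
    type Actor =
      | { type?: "api_actor"; api_key_id: string }
      | { type?: "user_actor"; user_id: string }
      | { type?: "unauthenticated_user_actor"; unauthenticated_email_address?: string | null }
      | { type?: "anthropic_actor"; email_address?: string | null }
      | { type?: "system_actor"; service?: string | null }
      | { type?: "agent_actor"; agent_id: string }
      | { type?: "admin_api_key_actor"; admin_api_key_id: string }
      | { type?: "service_account_actor"; service_account_id: string }
      | { type?: "scim_directory_sync_actor"; directory_id: string }
      | { type?: "federated_identity_actor"; issuer: string; subject: string }
      | { type?: "federated_actor"; subject?: string | null }
      | { type?: "attested_device_actor"; external_client_id: string };

    // Hypothetical helper: returns one identifier, or null when none was recorded.
    function actorIdentifier(actor: Actor): string | null {
      switch (actor.type) {
        case "api_actor":
          return actor.api_key_id;
        case "user_actor":
          return actor.user_id;
        case "unauthenticated_user_actor":
          return actor.unauthenticated_email_address ?? null;
        case "anthropic_actor":
          return actor.email_address ?? null;
        case "system_actor":
          return actor.service ?? null;
        case "agent_actor":
          return actor.agent_id;
        case "admin_api_key_actor":
          return actor.admin_api_key_id;
        case "service_account_actor":
          return actor.service_account_id;
        case "scim_directory_sync_actor":
          return actor.directory_id;
        case "federated_identity_actor":
          // An OIDC subject is unique only within its issuer, so keep both.
          return `${actor.issuer}|${actor.subject}`;
        case "federated_actor":
          return actor.subject ?? null;
        case "attested_device_actor":
          return actor.external_client_id;
        default:
          // Reached when `type` is absent or is an actor type not modeled here.
          return null;
      }
    }
    ```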

  - `PlatformWorkspaceRateLimitDeleted object`

    A workspace rate limit was deleted.

    - `type: optional "platform_workspace_rate_limit_deleted"`

      default: platform_workspace_rate_limit_deleted

    - `actor: APIActor or UserActor or UnauthenticatedUserActor or 9 more`

      - `APIActor object`

        - `type: optional "api_actor"`

          default: api_actor

        - `api_key_id: string`

        - `ip_address: string`

        - `user_agent: string`

      - `UserActor object`

        - `type: optional "user_actor"`

          default: user_actor

        - `email_address: string`

          format: email

        - `ip_address: string`

        - `user_agent: string`

        - `user_id: string`

      - `UnauthenticatedUserActor object`

        - `type: optional "unauthenticated_user_actor"`

          default: unauthenticated_user_actor

        - `ip_address: string`

        - `user_agent: string`

        - `unauthenticated_email_address: optional string or null`

          format: email

      - `AnthropicActor object`

        - `type: optional "anthropic_actor"`

          default: anthropic_actor

        - `email_address: optional string or null`

          format: email

      - `SystemActor object`

        Automated background processing performed by Anthropic systems, acting
        without a user or customer credential.

        - `type: optional "system_actor"`

          default: system_actor

        - `service: optional string or null`

          Name of the automated process that performed the action, when known.

      - `AgentActor object`

        An agent acting under its own identity rather than a user's.

        - `type: optional "agent_actor"`

          default: agent_actor

        - `agent_id: string`

          The agent's ID, such as "cagt_01HX...".

      - `AdminAPIKeyActor object`

        - `type: optional "admin_api_key_actor"`

          default: admin_api_key_actor

        - `admin_api_key_id: string`

        - `ip_address: string`

        - `user_agent: string`

      - `ServiceAccountActor object`

        - `type: optional "service_account_actor"`

          default: service_account_actor

        - `ip_address: string`

        - `service_account_id: string`

        - `user_agent: string`

      - `ScimDirectorySyncActor object`

        - `type: optional "scim_directory_sync_actor"`

          default: scim_directory_sync_actor

        - `directory_id: string`

        - `workos_event_id: string`

        - `idp_connection_type: optional string or null`

      - `FederatedIdentityActor object`

        A federated external workload authenticated via a verified OIDC token.

        Carries the verified issuer, subject, and audience claims from the
        presented JWT.

        - `type: optional "federated_identity_actor"`

          default: federated_identity_actor

        - `issuer: string`

        - `subject: string`

        - `audience: optional array of string`

        - `ip_address: optional string or null`

        - `user_agent: optional string or null`

      - `FederatedActor object`

        An external identity asserted by a trusted provider (a cloud-provider
        gateway or a customer-registered federation issuer), acting without an
        Anthropic-provisioned account or service account.

        - `type: optional "federated_actor"`

          default: federated_actor

        - `provider: Aws or Azure or Gcp or Oidc`

          - `Aws object`

            Asserting party: the AWS account the organization is bound to.

            - `type: optional "aws"`

              default: aws

            - `account_id: string`

            - `signed_principal: string`

              The AWS-signed ARN of the IAM principal that requested the token.

          - `Azure object`

            Asserting party: the Azure subscription the organization is bound to.

            - `type: optional "azure"`

              default: azure

            - `subscription_id: string`

          - `Gcp object`

            Asserting party: the GCP project the organization is bound to.

            - `type: optional "gcp"`

              default: gcp

            - `project_number: string`

          - `Oidc object`

            Asserting party: a customer-registered OIDC federation issuer.

            - `type: optional "oidc"`

              default: oidc

            - `issuer: optional string or null`

              The federation issuer's URL. Null when the presented credential failed verification.

        - `ip_address: optional string or null`

        - `subject: optional string or null`

          The provider's verified identifier for the caller; its form depends on the provider.

        - `user_agent: optional string or null`

      - `AttestedDeviceActor object`

        An attested mobile device authenticated via Apple App Attest.

        - `type: optional "attested_device_actor"`

          default: attested_device_actor

        - `external_client_id: string`

        - `kid_hash: string`

        - `ip_address: optional string or null`

        - `user_agent: optional string or null`

    - `limiter_type: string`

      Type of rate limiter.

    - `model_group: string`

      Model group the rate limit applied to.

    - `workspace_id: string`

      Tagged ID of the workspace.

    - `id: optional string`

      Unique identifier for the activity, e.g. `activity_abcd1234`.

    - `created_at: optional string`

      When this activity occurred.

      format: date-time

    - `organization_id: optional string or null`

      ID of the organization this activity is associated with.

    - `organization_uuid: optional string or null`

      Organization UUID where the activity occurred. Null when the activity is not tied to an organization (for example, login and logout events or calls to the Compliance API).

  - `PlatformWorkspaceRateLimitUpdated object`

    A workspace rate limit was created or updated.

    - `type: optional "platform_workspace_rate_limit_updated"`

      default: platform_workspace_rate_limit_updated

    - `actor: APIActor or UserActor or UnauthenticatedUserActor or 9 more`

      - `APIActor object`

        - `type: optional "api_actor"`

          default: api_actor

        - `api_key_id: string`

        - `ip_address: string`

        - `user_agent: string`

      - `UserActor object`

        - `type: optional "user_actor"`

          default: user_actor

        - `email_address: string`

          format: email

        - `ip_address: string`

        - `user_agent: string`

        - `user_id: string`

      - `UnauthenticatedUserActor object`

        - `type: optional "unauthenticated_user_actor"`

          default: unauthenticated_user_actor

        - `ip_address: string`

        - `user_agent: string`

        - `unauthenticated_email_address: optional string or null`

          format: email

      - `AnthropicActor object`

        - `type: optional "anthropic_actor"`

          default: anthropic_actor

        - `email_address: optional string or null`

          format: email

      - `SystemActor object`

        Automated background processing performed by Anthropic systems, acting
        without a user or customer credential.

        - `type: optional "system_actor"`

          default: system_actor

        - `service: optional string or null`

          Name of the automated process that performed the action, when known.

      - `AgentActor object`

        An agent acting under its own identity rather than a user's.

        - `type: optional "agent_actor"`

          default: agent_actor

        - `agent_id: string`

          The agent's ID, such as "cagt_01HX...".

      - `AdminAPIKeyActor object`

        - `type: optional "admin_api_key_actor"`

          default: admin_api_key_actor

        - `admin_api_key_id: string`

        - `ip_address: string`

        - `user_agent: string`

      - `ServiceAccountActor object`

        - `type: optional "service_account_actor"`

          default: service_account_actor

        - `ip_address: string`

        - `service_account_id: string`

        - `user_agent: string`

      - `ScimDirectorySyncActor object`

        - `type: optional "scim_directory_sync_actor"`

          default: scim_directory_sync_actor

        - `directory_id: string`

        - `workos_event_id: string`

        - `idp_connection_type: optional string or null`

      - `FederatedIdentityActor object`

        A federated external workload authenticated via a verified OIDC token.

        Carries the verified issuer, subject, and audience claims from the
        presented JWT.

        - `type: optional "federated_identity_actor"`

          default: federated_identity_actor

        - `issuer: string`

        - `subject: string`

        - `audience: optional array of string`

        - `ip_address: optional string or null`

        - `user_agent: optional string or null`

      - `FederatedActor object`

        An external identity asserted by a trusted provider (a cloud-provider
        gateway or a customer-registered federation issuer), acting without an
        Anthropic-provisioned account or service account.

        - `type: optional "federated_actor"`

          default: federated_actor

        - `provider: Aws or Azure or Gcp or Oidc`

          - `Aws object`

            Asserting party: the AWS account the organization is bound to.

            - `type: optional "aws"`

              default: aws

            - `account_id: string`

            - `signed_principal: string`

              The AWS-signed ARN of the IAM principal that requested the token.

          - `Azure object`

            Asserting party: the Azure subscription the organization is bound to.

            - `type: optional "azure"`

              default: azure

            - `subscription_id: string`

          - `Gcp object`

            Asserting party: the GCP project the organization is bound to.

            - `type: optional "gcp"`

              default: gcp

            - `project_number: string`

          - `Oidc object`

            Asserting party: a customer-registered OIDC federation issuer.

            - `type: optional "oidc"`

              default: oidc

            - `issuer: optional string or null`

              The federation issuer's URL. Null when the presented credential failed verification.

        - `ip_address: optional string or null`

        - `subject: optional string or null`

          The provider's verified identifier for the caller; its form depends on the provider.

        - `user_agent: optional string or null`

      - `AttestedDeviceActor object`

        An attested mobile device authenticated via Apple App Attest.

        - `type: optional "attested_device_actor"`

          default: attested_device_actor

        - `external_client_id: string`

        - `kid_hash: string`

        - `ip_address: optional string or null`

        - `user_agent: optional string or null`

    - `limiter_type: string`

      Type of rate limiter.

    - `model_group: string`

      Model group the rate limit applies to.

    - `value: number`

      New rate limit value.

    - `workspace_id: string`

      Tagged ID of the workspace.

    - `id: optional string`

      Unique identifier for the activity, e.g. `activity_abcd1234`.

    - `created_at: optional string`

      When this activity occurred.

      format: date-time

    - `organization_id: optional string or null`

      ID of the organization this activity is associated with.

    - `organization_uuid: optional string or null`

      Organization UUID where the activity occurred. Null when the activity is not tied to an organization (for example, login and logout events or calls to the Compliance API).
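
    The updated and deleted rate-limit activities share `workspace_id`, `limiter_type`, and `model_group`, so replaying them in time order can approximate the limits left in place. A minimal sketch that keys each limit on those three fields and treats `type` and `created_at` as optional, as the schema does; `limitKey` and `replayRateLimits` are hypothetical helpers:

    ```typescript
    // created_at is optional in the schema.
    interface RateLimitFields {
      workspace_id: string;
      limiter_type: string;
      model_group: string;
      created_at?: string;
    }

    type RateLimitActivity =
      | (RateLimitFields & { type?: "platform_workspace_rate_limit_updated"; value: number })
      | (RateLimitFields & { type?: "platform_workspace_rate_limit_deleted" });

    // Hypothetical helper: keys a limit on workspace, limiter type, and model group.
    function limitKey(activity: RateLimitFields): string {
      return JSON.stringify([activity.workspace_id, activity.limiter_type, activity.model_group]);
    }

    // Hypothetical helper: applies activities oldest first and returns surviving limits.
    function replayRateLimits(activities: RateLimitActivity[]): Record<string, number> {
      const ordered = activities
        .filter((activity) => activity.created_at !== undefined)
        .sort((a, b) => Date.parse(a.created_at!) - Date.parse(b.created_at!));
      const limits: Record<string, number> = {};
      for (const activity of ordered) {
        if ("value" in activity) {
          // Only the updated activity carries value; it covers both creation and later updates.
          limits[limitKey(activity)] = activity.value;
        } else {
          delete limits[limitKey(activity)];
        }
      }
      return limits;
    }
    ```

    The result reflects only the activities passed in that have a `created_at`; a limit set before the fetched window would not appear.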

  - `PlatformWorkspaceUpdated object`

    A workspace was updated.

    - `type: optional "platform_workspace_updated"`

      default: platform_workspace_updated

    - `actor: APIActor or UserActor or UnauthenticatedUserActor or 9 more`

      - `APIActor object`

        - `type: optional "api_actor"`

          default: api_actor

        - `api_key_id: string`

        - `ip_address: string`

        - `user_agent: string`

      - `UserActor object`

        - `type: optional "user_actor"`

          default: user_actor

        - `email_address: string`

          format: email

        - `ip_address: string`

        - `user_agent: string`

        - `user_id: string`

      - `UnauthenticatedUserActor object`

        - `type: optional "unauthenticated_user_actor"`

          default: unauthenticated_user_actor

        - `ip_address: string`

        - `user_agent: string`

        - `unauthenticated_email_address: optional string or null`

          format: email

      - `AnthropicActor object`

        - `type: optional "anthropic_actor"`

          default: anthropic_actor

        - `email_address: optional string or null`

          format: email

      - `SystemActor object`

        Automated background processing performed by Anthropic systems, acting
        without a user or customer credential.

        - `type: optional "system_actor"`

          default: system_actor

        - `service: optional string or null`

          Name of the automated process that performed the action, when known.

      - `AgentActor object`

        An agent acting under its own identity rather than a user's.

        - `type: optional "agent_actor"`

          default: agent_actor

        - `agent_id: string`

          The agent's ID, such as "cagt_01HX...".

      - `AdminAPIKeyActor object`

        - `type: optional "admin_api_key_actor"`

          default: admin_api_key_actor

        - `admin_api_key_id: string`

        - `ip_address: string`

        - `user_agent: string`

      - `ServiceAccountActor object`

        - `type: optional "service_account_actor"`

          default: service_account_actor

        - `ip_address: string`

        - `service_account_id: string`

        - `user_agent: string`

      - `ScimDirectorySyncActor object`

        - `type: optional "scim_directory_sync_actor"`

          default: scim_directory_sync_actor

        - `directory_id: string`

        - `workos_event_id: string`

        - `idp_connection_type: optional string or null`

      - `FederatedIdentityActor object`

        A federated external workload authenticated via a verified OIDC token.

        Carries the verified issuer, subject, and audience claims from the
        presented JWT.

        - `type: optional "federated_identity_actor"`

          default: federated_identity_actor

        - `issuer: string`

        - `subject: string`

        - `audience: optional array of string`

        - `ip_address: optional string or null`

        - `user_agent: optional string or null`

      - `FederatedActor object`

        An external identity asserted by a trusted provider (a cloud-provider
        gateway or a customer-registered federation issuer), acting without an
        Anthropic-provisioned account or service account.

        - `type: optional "federated_actor"`

          default: federated_actor

        - `provider: Aws or Azure or Gcp or Oidc`

          - `Aws object`

            Asserting party: the AWS account the organization is bound to.

            - `type: optional "aws"`

              default: aws

            - `account_id: string`

            - `signed_principal: string`

              The AWS-signed ARN of the IAM principal that requested the token.

          - `Azure object`

            Asserting party: the Azure subscription the organization is bound to.

            - `type: optional "azure"`

              default: azure

            - `subscription_id: string`

          - `Gcp object`

            Asserting party: the GCP project the organization is bound to.

            - `type: optional "gcp"`

              default: gcp

            - `project_number: string`

          - `Oidc object`

            Asserting party: a customer-registered OIDC federation issuer.

            - `type: optional "oidc"`

              default: oidc

            - `issuer: optional string or null`

              The federation issuer's URL. Null when the presented credential failed verification.

        - `ip_address: optional string or null`

        - `subject: optional string or null`

          The provider's verified identifier for the caller; its form depends on the provider.

        - `user_agent: optional string or null`

      - `AttestedDeviceActor object`

        An attested mobile device authenticated via Apple App Attest.

        - `type: optional "attested_device_actor"`

          default: attested_device_actor

        - `external_client_id: string`

        - `kid_hash: string`

        - `ip_address: optional string or null`

        - `user_agent: optional string or null`

    - `workspace_id: string`

      Tagged ID of the updated workspace.

    - `id: optional string`

      Unique identifier for the activity, e.g. `activity_abcd1234`.

    - `created_at: optional string`

      When this activity occurred.

      format: date-time

    - `organization_id: optional string or null`

      ID of the organization this activity is associated with.

    - `organization_uuid: optional string or null`

      Organization UUID where the activity occurred. Null when the activity is not tied to an organization (for example, login and logout events or calls to the Compliance API).

    - `updates: optional array of object`

      The field-level changes applied in this update.

      - `type: "allowed_inference_geos" or "default_inference_geo" or "display_color" or 9 more`

        The workspace field that changed. Types that start with `max_` are limits; for these, an empty `current_value` or `previous_value` means the workspace has no such limit.

        - `"allowed_inference_geos"`

        - `"default_inference_geo"`

        - `"display_color"`

        - `"external_key_config_id"`

        - `"inference_data_retention"`

        - `"max_api_key_age_hours"`

        - `"max_api_keys"`

        - `"max_members"`

        - `"max_oauth_apps"`

        - `"name"`

        - `"tag_count"`

        - `"unspecified"`

      - `current_value: string`

        Field value immediately after this change. For `tag_count`, the number of tags as a decimal string; tag keys and values are never recorded.

      - `previous_value: string`

        Field value immediately before this change. For `tag_count`, the number of tags as a decimal string; tag keys and values are never recorded.
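
    Every value in `updates` arrives as a string, and two cases need interpretation: an empty value on a `max_` type and the decimal count in `tag_count`. A minimal sketch of rendering these changes for an audit log; `displayValue`, `summarizeUpdates`, the output format, and the sample values are hypothetical:

    ```typescript
    // One entry of the `updates` array.
    interface WorkspaceUpdate {
      type: string;
      previous_value: string;
      current_value: string;
    }

    // Hypothetical helper: turns a raw string value into readable text.
    function displayValue(type: string, value: string): string {
      if (/^max_/.test(type) && value === "") {
        return "no limit"; // An empty limit value means no such limit.
      }
      if (type === "tag_count") {
        return `${parseInt(value, 10)} tag(s)`; // Only the count is recorded.
      }
      return value;
    }

    // Hypothetical helper: `updates` is optional, so default to an empty list.
    function summarizeUpdates(updates: WorkspaceUpdate[] = []): string[] {
      return updates.map(
        (u) =>
          `${u.type}: ${displayValue(u.type, u.previous_value)} -> ${displayValue(u.type, u.current_value)}`,
      );
    }

    // Sample values are illustrative.
    const summary = summarizeUpdates([
      { type: "max_members", previous_value: "", current_value: "50" },
    ]);
    console.log(summary[0]); // prints "max_members: no limit -> 50"
    ```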

  - `PlatformWorkspaceUserProfileAttached object`

    A user profile was attached to a workspace; inference requests served by the workspace must now name that profile.

    - `type: optional "platform_workspace_user_profile_attached"`

      default: platform_workspace_user_profile_attached

    - `actor: APIActor or UserActor or UnauthenticatedUserActor or 9 more`

      - `APIActor object`

        - `type: optional "api_actor"`

          default: api_actor

        - `api_key_id: string`

        - `ip_address: string`

        - `user_agent: string`

      - `UserActor object`

        - `type: optional "user_actor"`

          default: user_actor

        - `email_address: string`

          format: email

        - `ip_address: string`

        - `user_agent: string`

        - `user_id: string`

      - `UnauthenticatedUserActor object`

        - `type: optional "unauthenticated_user_actor"`

          default: unauthenticated_user_actor

        - `ip_address: string`

        - `user_agent: string`

        - `unauthenticated_email_address: optional string or null`

          format: email

      - `AnthropicActor object`

        - `type: optional "anthropic_actor"`

          default: anthropic_actor

        - `email_address: optional string or null`

          format: email

      - `SystemActor object`

        Automated background processing performed by Anthropic systems, acting
        without a user or customer credential.

        - `type: optional "system_actor"`

          default: system_actor

        - `service: optional string or null`

          Name of the automated process that performed the action, when known.

      - `AgentActor object`

        An agent acting under its own identity rather than a user's.

        - `type: optional "agent_actor"`

          default: agent_actor

        - `agent_id: string`

          The agent's ID, such as "cagt_01HX...".

      - `AdminAPIKeyActor object`

        - `type: optional "admin_api_key_actor"`

          default: admin_api_key_actor

        - `admin_api_key_id: string`

        - `ip_address: string`

        - `user_agent: string`

      - `ServiceAccountActor object`

        - `type: optional "service_account_actor"`

          default: service_account_actor

        - `ip_address: string`

        - `service_account_id: string`

        - `user_agent: string`

      - `ScimDirectorySyncActor object`

        - `type: optional "scim_directory_sync_actor"`

          default: scim_directory_sync_actor

        - `directory_id: string`

        - `workos_event_id: string`

        - `idp_connection_type: optional string or null`

      - `FederatedIdentityActor object`

        A federated external workload authenticated via a verified OIDC token.

        Carries the verified issuer, subject, and audience claims from the
        presented JWT.

        - `type: optional "federated_identity_actor"`

          default: federated_identity_actor

        - `issuer: string`

        - `subject: string`

        - `audience: optional array of string`

        - `ip_address: optional string or null`

        - `user_agent: optional string or null`

      - `FederatedActor object`

        An external identity asserted by a trusted provider (a cloud-provider
        gateway or a customer-registered federation issuer), acting without an
        Anthropic-provisioned account or service account.

        - `type: optional "federated_actor"`

          default: federated_actor

        - `provider: Aws or Azure or Gcp or Oidc`

          - `Aws object`

            Asserting party: the AWS account the organization is bound to.

            - `type: optional "aws"`

              default: aws

            - `account_id: string`

            - `signed_principal: string`

              The AWS-signed ARN of the IAM principal that requested the token.

          - `Azure object`

            Asserting party: the Azure subscription the organization is bound to.

            - `type: optional "azure"`

              default: azure

            - `subscription_id: string`

          - `Gcp object`

            Asserting party: the GCP project the organization is bound to.

            - `type: optional "gcp"`

              default: gcp

            - `project_number: string`

          - `Oidc object`

            Asserting party: a customer-registered OIDC federation issuer.

            - `type: optional "oidc"`

              default: oidc

            - `issuer: optional string or null`

              The federation issuer's URL. Null when the presented credential failed verification.

        - `ip_address: optional string or null`

        - `subject: optional string or null`

          The provider's verified identifier for the caller; its form depends on the provider.

        - `user_agent: optional string or null`

      - `AttestedDeviceActor object`

        An attested mobile device authenticated via Apple App Attest.

        - `type: optional "attested_device_actor"`

          default: attested_device_actor

        - `external_client_id: string`

        - `kid_hash: string`

        - `ip_address: optional string or null`

        - `user_agent: optional string or null`

    - `user_profile_id: string`

      Tagged ID of the attached user profile.

    - `workspace_id: string`

      Tagged ID of the workspace.

    - `id: optional string`

      Unique identifier for the activity, e.g. `activity_abcd1234`.

    - `created_at: optional string`

      When this activity occurred.

      format: date-time

    - `organization_id: optional string or null`

      ID of the organization this activity is associated with.

    - `organization_uuid: optional string or null`

      Organization UUID where the activity occurred. Null when the activity is not tied to an organization (for example, login and logout events or calls to the Compliance API).
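
    To audit only profile attachments, a caller can filter the feed with `activity_types[]` and index the results by workspace. A minimal sketch, assuming this `type` string is an accepted filter value and that multiple types are sent as repeated query keys; `activitiesPath` and `attachedProfilesByWorkspace` are hypothetical helpers, and authentication and paging are left out:

    ```typescript
    // Fields of this activity used by the sketch.
    interface ProfileAttached {
      workspace_id: string;
      user_profile_id: string;
    }

    // Hypothetical helper. Assumption: array filters use repeated keys.
    function activitiesPath(types: string[]): string {
      const query = new URLSearchParams();
      for (const type of types) {
        query.append("activity_types[]", type); // Brackets are percent-encoded.
      }
      return `/v1/compliance/activities?${query.toString()}`;
    }

    // Hypothetical helper: lists the distinct profiles seen attached per workspace.
    function attachedProfilesByWorkspace(
      activities: ProfileAttached[],
    ): Record<string, string[]> {
      const result: Record<string, string[]> = {};
      for (const { workspace_id, user_profile_id } of activities) {
        const profiles = result[workspace_id] ?? [];
        if (profiles.indexOf(user_profile_id) === -1) {
          profiles.push(user_profile_id);
        }
        result[workspace_id] = profiles;
      }
      return result;
    }
    ```

    The result is a history of attachments rather than the current state, since this activity alone does not show later changes.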

  - `ClaudePluginCreated object`

    A plugin was created.

    - `type: optional "claude_plugin_created"`

      default: claude_plugin_created

    - `actor: APIActor or UserActor or UnauthenticatedUserActor or 9 more`

      - `APIActor object`

        - `type: optional "api_actor"`

          default: api_actor

        - `api_key_id: string`

        - `ip_address: string`

        - `user_agent: string`

      - `UserActor object`

        - `type: optional "user_actor"`

          default: user_actor

        - `email_address: string`

          format: email

        - `ip_address: string`

        - `user_agent: string`

        - `user_id: string`

      - `UnauthenticatedUserActor object`

        - `type: optional "unauthenticated_user_actor"`

          default: unauthenticated_user_actor

        - `ip_address: string`

        - `user_agent: string`

        - `unauthenticated_email_address: optional string or null`

          format: email

      - `AnthropicActor object`

        - `type: optional "anthropic_actor"`

          default: anthropic_actor

        - `email_address: optional string or null`

          format: email

      - `SystemActor object`

        Automated background processing performed by Anthropic systems, acting
        without a user or customer credential.

        - `type: optional "system_actor"`

          default: system_actor

        - `service: optional string or null`

          Name of the automated process that performed the action, when known.

      - `AgentActor object`

        An agent acting under its own identity rather than a user's.

        - `type: optional "agent_actor"`

          default: agent_actor

        - `agent_id: string`

          The agent's ID, such as "cagt_01HX...".

      - `AdminAPIKeyActor object`

        - `type: optional "admin_api_key_actor"`

          default: admin_api_key_actor

        - `admin_api_key_id: string`

        - `ip_address: string`

        - `user_agent: string`

      - `ServiceAccountActor object`

        - `type: optional "service_account_actor"`

          default: service_account_actor

        - `ip_address: string`

        - `service_account_id: string`

        - `user_agent: string`

      - `ScimDirectorySyncActor object`

        - `type: optional "scim_directory_sync_actor"`

          default: scim_directory_sync_actor

        - `directory_id: string`

        - `workos_event_id: string`

        - `idp_connection_type: optional string or null`

      - `FederatedIdentityActor object`

        A federated external workload authenticated via a verified OIDC token.

        Carries the verified issuer, subject, and audience claims from the
        presented JWT.

        - `type: optional "federated_identity_actor"`

          default: federated_identity_actor

        - `issuer: string`

        - `subject: string`

        - `audience: optional array of string`

        - `ip_address: optional string or null`

        - `user_agent: optional string or null`

      - `FederatedActor object`

        An external identity asserted by a trusted provider — a cloud-provider
        gateway or a customer-registered federation issuer — acting without an
        Anthropic-provisioned account or service account.

        - `type: optional "federated_actor"`

          default: federated_actor

        - `provider: Aws or Azure or Gcp or Oidc`

          - `Aws object`

            Asserting party: the AWS account the organization is bound to.

            - `type: optional "aws"`

              default: aws

            - `account_id: string`

            - `signed_principal: string`

              The AWS-signed ARN of the IAM principal that requested the token.

          - `Azure object`

            Asserting party: the Azure subscription the organization is bound to.

            - `type: optional "azure"`

              default: azure

            - `subscription_id: string`

          - `Gcp object`

            Asserting party: the GCP project the organization is bound to.

            - `type: optional "gcp"`

              default: gcp

            - `project_number: string`

          - `Oidc object`

            Asserting party: a customer-registered OIDC federation issuer.

            - `type: optional "oidc"`

              default: oidc

            - `issuer: optional string or null`

              The federation issuer's URL. Null when the presented credential failed verification.

        - `ip_address: optional string or null`

        - `subject: optional string or null`

          The provider's verified identifier for the caller; its form depends on the provider.

        - `user_agent: optional string or null`

      - `AttestedDeviceActor object`

        An attested mobile device authenticated via Apple App Attest.

        - `type: optional "attested_device_actor"`

          default: attested_device_actor

        - `external_client_id: string`

        - `kid_hash: string`

        - `ip_address: optional string or null`

        - `user_agent: optional string or null`

    - `id: optional string`

      Unique identifier for the activity, such as "activity_abcd1234".

    - `created_at: optional string`

      When this activity occurred.

      format: date-time

    - `organization_id: optional string or null`

      ID of the organization this activity is associated with.

    - `organization_uuid: optional string or null`

      Organization UUID where the activity occurred. Null when the activity is not tied to an organization (for example, login and logout events or calls to the Compliance API).

    - `plugin_id: optional string or null`

    - `plugin_name: optional string or null`
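
    The `actor` variants carry different fields, so a client usually branches on `type`. A minimal sketch follows, with `type` optional (the schema marks it optional with a default). The trimmed `Actor` type, the `actorIdentifier` helper, the choice of field per variant, and the sample values are hypothetical.

    ```typescript
    // Hypothetical type: each variant is trimmed to one identifying field.
    // `type` is optional, as in the schema.
    type Actor =
      | { type?: "api_actor"; api_key_id: string }
      | { type?: "user_actor"; user_id: string }
      | { type?: "unauthenticated_user_actor"; unauthenticated_email_address?: string | null }
      | { type?: "anthropic_actor"; email_address?: string | null }
      | { type?: "system_actor"; service?: string | null }
      | { type?: "agent_actor"; agent_id: string }
      | { type?: "admin_api_key_actor"; admin_api_key_id: string }
      | { type?: "service_account_actor"; service_account_id: string }
      | { type?: "scim_directory_sync_actor"; directory_id: string }
      | { type?: "federated_identity_actor"; subject: string }
      | { type?: "federated_actor"; subject?: string | null }
      | { type?: "attested_device_actor"; external_client_id: string };

    // Hypothetical helper: returns one identifier per actor,
    // or null when `type` or the optional field is null or absent.
    function actorIdentifier(actor: Actor): string | null {
      switch (actor.type) {
        case "api_actor": return actor.api_key_id;
        case "user_actor": return actor.user_id;
        case "unauthenticated_user_actor": return actor.unauthenticated_email_address ?? null;
        case "anthropic_actor": return actor.email_address ?? null;
        case "system_actor": return actor.service ?? null;
        case "agent_actor": return actor.agent_id;
        case "admin_api_key_actor": return actor.admin_api_key_id;
        case "service_account_actor": return actor.service_account_id;
        case "scim_directory_sync_actor": return actor.directory_id;
        case "federated_identity_actor": return actor.subject;
        case "federated_actor": return actor.subject ?? null;
        case "attested_device_actor": return actor.external_client_id;
        default: return null;
      }
    }

    // Placeholder values, not real identifiers.
    console.log(actorIdentifier({ type: "user_actor", user_id: "user_example" })); // user_example
    console.log(actorIdentifier({ type: "system_actor" })); // null
    ```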

  - `ClaudePluginDeleted object`

    A plugin was deleted.

    - `type: optional "claude_plugin_deleted"`

      default: claude_plugin_deleted

    - `actor: APIActor or UserActor or UnauthenticatedUserActor or 9 more`

      - `APIActor object`

        - `type: optional "api_actor"`

          default: api_actor

        - `api_key_id: string`

        - `ip_address: string`

        - `user_agent: string`

      - `UserActor object`

        - `type: optional "user_actor"`

          default: user_actor

        - `email_address: string`

          format: email

        - `ip_address: string`

        - `user_agent: string`

        - `user_id: string`

      - `UnauthenticatedUserActor object`

        - `type: optional "unauthenticated_user_actor"`

          default: unauthenticated_user_actor

        - `ip_address: string`

        - `user_agent: string`

        - `unauthenticated_email_address: optional string or null`

          format: email

      - `AnthropicActor object`

        - `type: optional "anthropic_actor"`

          default: anthropic_actor

        - `email_address: optional string or null`

          format: email

      - `SystemActor object`

        Automated background processing performed by Anthropic systems, acting
        without a user or customer credential.

        - `type: optional "system_actor"`

          default: system_actor

        - `service: optional string or null`

          Name of the automated process that performed the action, when known.

      - `AgentActor object`

        An agent acting under its own identity rather than a user's.

        - `type: optional "agent_actor"`

          default: agent_actor

        - `agent_id: string`

          The agent's ID, such as "cagt_01HX...".

      - `AdminAPIKeyActor object`

        - `type: optional "admin_api_key_actor"`

          default: admin_api_key_actor

        - `admin_api_key_id: string`

        - `ip_address: string`

        - `user_agent: string`

      - `ServiceAccountActor object`

        - `type: optional "service_account_actor"`

          default: service_account_actor

        - `ip_address: string`

        - `service_account_id: string`

        - `user_agent: string`

      - `ScimDirectorySyncActor object`

        - `type: optional "scim_directory_sync_actor"`

          default: scim_directory_sync_actor

        - `directory_id: string`

        - `workos_event_id: string`

        - `idp_connection_type: optional string or null`

      - `FederatedIdentityActor object`

        A federated external workload authenticated via a verified OIDC token.

        Carries the verified issuer, subject, and audience claims from the
        presented JWT.

        - `type: optional "federated_identity_actor"`

          default: federated_identity_actor

        - `issuer: string`

        - `subject: string`

        - `audience: optional array of string`

        - `ip_address: optional string or null`

        - `user_agent: optional string or null`

      - `FederatedActor object`

        An external identity asserted by a trusted provider — a cloud-provider
        gateway or a customer-registered federation issuer — acting without an
        Anthropic-provisioned account or service account.

        - `type: optional "federated_actor"`

          default: federated_actor

        - `provider: Aws or Azure or Gcp or Oidc`

          - `Aws object`

            Asserting party: the AWS account the organization is bound to.

            - `type: optional "aws"`

              default: aws

            - `account_id: string`

            - `signed_principal: string`

              The AWS-signed ARN of the IAM principal that requested the token.

          - `Azure object`

            Asserting party: the Azure subscription the organization is bound to.

            - `type: optional "azure"`

              default: azure

            - `subscription_id: string`

          - `Gcp object`

            Asserting party: the GCP project the organization is bound to.

            - `type: optional "gcp"`

              default: gcp

            - `project_number: string`

          - `Oidc object`

            Asserting party: a customer-registered OIDC federation issuer.

            - `type: optional "oidc"`

              default: oidc

            - `issuer: optional string or null`

              The federation issuer's URL. Null when the presented credential failed verification.

        - `ip_address: optional string or null`

        - `subject: optional string or null`

          The provider's verified identifier for the caller; its form depends on the provider.

        - `user_agent: optional string or null`

      - `AttestedDeviceActor object`

        An attested mobile device authenticated via Apple App Attest.

        - `type: optional "attested_device_actor"`

          default: attested_device_actor

        - `external_client_id: string`

        - `kid_hash: string`

        - `ip_address: optional string or null`

        - `user_agent: optional string or null`

    - `id: optional string`

      Unique identifier for the activity, such as "activity_abcd1234".

    - `created_at: optional string`

      When this activity occurred.

      format: date-time

    - `organization_id: optional string or null`

      ID of the organization this activity is associated with.

    - `organization_uuid: optional string or null`

      Organization UUID where the activity occurred. Null when the activity is not tied to an organization (for example, login and logout events or calls to the Compliance API).

    - `plugin_id: optional string or null`

    - `plugin_name: optional string or null`
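
    Both `plugin_id` and `plugin_name` can be null or absent, so a display label needs a fallback. One possible approach is sketched here; the `deletedPluginLabel` helper, its fallback order, the placeholder text, and the sample values are assumptions, not part of the API.

    ```typescript
    // Hypothetical type: only the fields this sketch reads.
    interface PluginDeletedActivity {
      plugin_id?: string | null;
      plugin_name?: string | null;
    }

    // Hypothetical helper: prefers the name, then the ID, then a fixed placeholder.
    // `??` treats an absent field and an explicit null the same way.
    function deletedPluginLabel(activity: PluginDeletedActivity): string {
      return activity.plugin_name ?? activity.plugin_id ?? "(unknown plugin)";
    }

    // Placeholder value, not a real identifier.
    console.log(deletedPluginLabel({ plugin_id: "plugin_example", plugin_name: null })); // plugin_example
    console.log(deletedPluginLabel({})); // (unknown plugin)
    ```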

  - `ClaudePluginDisabled object`

    A user disabled a plugin for their account.

    - `type: optional "claude_plugin_disabled"`

      default: claude_plugin_disabled

    - `actor: APIActor or UserActor or UnauthenticatedUserActor or 9 more`

      - `APIActor object`

        - `type: optional "api_actor"`

          default: api_actor

        - `api_key_id: string`

        - `ip_address: string`

        - `user_agent: string`

      - `UserActor object`

        - `type: optional "user_actor"`

          default: user_actor

        - `email_address: string`

          format: email

        - `ip_address: string`

        - `user_agent: string`

        - `user_id: string`

      - `UnauthenticatedUserActor object`

        - `type: optional "unauthenticated_user_actor"`

          default: unauthenticated_user_actor

        - `ip_address: string`

        - `user_agent: string`

        - `unauthenticated_email_address: optional string or null`

          format: email

      - `AnthropicActor object`

        - `type: optional "anthropic_actor"`

          default: anthropic_actor

        - `email_address: optional string or null`

          format: email

      - `SystemActor object`

        Automated background processing performed by Anthropic systems, acting
        without a user or customer credential.

        - `type: optional "system_actor"`

          default: system_actor

        - `service: optional string or null`

          Name of the automated process that performed the action, when known.

      - `AgentActor object`

        An agent acting under its own identity rather than a user's.

        - `type: optional "agent_actor"`

          default: agent_actor

        - `agent_id: string`

          The agent's ID, such as "cagt_01HX...".

      - `AdminAPIKeyActor object`

        - `type: optional "admin_api_key_actor"`

          default: admin_api_key_actor

        - `admin_api_key_id: string`

        - `ip_address: string`

        - `user_agent: string`

      - `ServiceAccountActor object`

        - `type: optional "service_account_actor"`

          default: service_account_actor

        - `ip_address: string`

        - `service_account_id: string`

        - `user_agent: string`

      - `ScimDirectorySyncActor object`

        - `type: optional "scim_directory_sync_actor"`

          default: scim_directory_sync_actor

        - `directory_id: string`

        - `workos_event_id: string`

        - `idp_connection_type: optional string or null`

      - `FederatedIdentityActor object`

        A federated external workload authenticated via a verified OIDC token.

        Carries the verified issuer, subject, and audience claims from the
        presented JWT.

        - `type: optional "federated_identity_actor"`

          default: federated_identity_actor

        - `issuer: string`

        - `subject: string`

        - `audience: optional array of string`

        - `ip_address: optional string or null`

        - `user_agent: optional string or null`

      - `FederatedActor object`

        An external identity asserted by a trusted provider — a cloud-provider
        gateway or a customer-registered federation issuer — acting without an
        Anthropic-provisioned account or service account.

        - `type: optional "federated_actor"`

          default: federated_actor

        - `provider: Aws or Azure or Gcp or Oidc`

          - `Aws object`

            Asserting party: the AWS account the organization is bound to.

            - `type: optional "aws"`

              default: aws

            - `account_id: string`

            - `signed_principal: string`

              The AWS-signed ARN of the IAM principal that requested the token.

          - `Azure object`

            Asserting party: the Azure subscription the organization is bound to.

            - `type: optional "azure"`

              default: azure

            - `subscription_id: string`

          - `Gcp object`

            Asserting party: the GCP project the organization is bound to.

            - `type: optional "gcp"`

              default: gcp

            - `project_number: string`

          - `Oidc object`

            Asserting party: a customer-registered OIDC federation issuer.

            - `type: optional "oidc"`

              default: oidc

            - `issuer: optional string or null`

              The federation issuer's URL. Null when the presented credential failed verification.

        - `ip_address: optional string or null`

        - `subject: optional string or null`

          The provider's verified identifier for the caller; its form depends on the provider.

        - `user_agent: optional string or null`

      - `AttestedDeviceActor object`

        An attested mobile device authenticated via Apple App Attest.

        - `type: optional "attested_device_actor"`

          default: attested_device_actor

        - `external_client_id: string`

        - `kid_hash: string`

        - `ip_address: optional string or null`

        - `user_agent: optional string or null`

    - `id: optional string`

      Unique identifier for the activity, such as "activity_abcd1234".

    - `created_at: optional string`

      When this activity occurred.

      format: date-time

    - `marketplace_id: optional string or null`

      Identifier of the marketplace the plugin was installed from.

    - `organization_id: optional string or null`

      ID of the organization this activity is associated with.

    - `organization_uuid: optional string or null`

      Organization UUID where the activity occurred. Null when the activity is not tied to an organization (for example, login and logout events or calls to the Compliance API).

    - `plugin_id: optional string or null`

      Identifier of the plugin that was disabled.

    - `plugin_name: optional string or null`

      Name of the plugin that was disabled.
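
    To retrieve only activities of this kind, a client can pass the type to the `activity_types[]` filter. This sketch builds the request path only, without the host or authentication. It assumes the filter accepts the `type` values shown in this schema and that several values are sent by repeating the parameter; `activitiesPath` is a hypothetical helper.

    ```typescript
    // Hypothetical helper: builds the path and query string for the list endpoint.
    // Assumption: multiple values are sent by repeating `activity_types[]`.
    function activitiesPath(activityTypes: string[]): string {
      const params = new URLSearchParams();
      for (const activityType of activityTypes) {
        params.append("activity_types[]", activityType);
      }
      // URLSearchParams percent-encodes the brackets as %5B%5D.
      return `/v1/compliance/activities?${params.toString()}`;
    }

    console.log(activitiesPath(["claude_plugin_disabled"]));
    // /v1/compliance/activities?activity_types%5B%5D=claude_plugin_disabled
    ```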

  - `ClaudePluginEnabled object`

    A user enabled a plugin for their account.

    - `type: optional "claude_plugin_enabled"`

      default: claude_plugin_enabled

    - `actor: APIActor or UserActor or UnauthenticatedUserActor or 9 more`

      - `APIActor object`

        - `type: optional "api_actor"`

          default: api_actor

        - `api_key_id: string`

        - `ip_address: string`

        - `user_agent: string`

      - `UserActor object`

        - `type: optional "user_actor"`

          default: user_actor

        - `email_address: string`

          format: email

        - `ip_address: string`

        - `user_agent: string`

        - `user_id: string`

      - `UnauthenticatedUserActor object`

        - `type: optional "unauthenticated_user_actor"`

          default: unauthenticated_user_actor

        - `ip_address: string`

        - `user_agent: string`

        - `unauthenticated_email_address: optional string or null`

          format: email

      - `AnthropicActor object`

        - `type: optional "anthropic_actor"`

          default: anthropic_actor

        - `email_address: optional string or null`

          format: email

      - `SystemActor object`

        Automated background processing performed by Anthropic systems, acting
        without a user or customer credential.

        - `type: optional "system_actor"`

          default: system_actor

        - `service: optional string or null`

          Name of the automated process that performed the action, when known.

      - `AgentActor object`

        An agent acting under its own identity rather than a user's.

        - `type: optional "agent_actor"`

          default: agent_actor

        - `agent_id: string`

          The agent's ID, such as "cagt_01HX...".

      - `AdminAPIKeyActor object`

        - `type: optional "admin_api_key_actor"`

          default: admin_api_key_actor

        - `admin_api_key_id: string`

        - `ip_address: string`

        - `user_agent: string`

      - `ServiceAccountActor object`

        - `type: optional "service_account_actor"`

          default: service_account_actor

        - `ip_address: string`

        - `service_account_id: string`

        - `user_agent: string`

      - `ScimDirectorySyncActor object`

        - `type: optional "scim_directory_sync_actor"`

          default: scim_directory_sync_actor

        - `directory_id: string`

        - `workos_event_id: string`

        - `idp_connection_type: optional string or null`

      - `FederatedIdentityActor object`

        A federated external workload authenticated via a verified OIDC token.

        Carries the verified issuer, subject, and audience claims from the
        presented JWT.

        - `type: optional "federated_identity_actor"`

          default: federated_identity_actor

        - `issuer: string`

        - `subject: string`

        - `audience: optional array of string`

        - `ip_address: optional string or null`

        - `user_agent: optional string or null`

      - `FederatedActor object`

        An external identity asserted by a trusted provider — a cloud-provider
        gateway or a customer-registered federation issuer — acting without an
        Anthropic-provisioned account or service account.

        - `type: optional "federated_actor"`

          default: federated_actor

        - `provider: Aws or Azure or Gcp or Oidc`

          - `Aws object`

            Asserting party: the AWS account the organization is bound to.

            - `type: optional "aws"`

              default: aws

            - `account_id: string`

            - `signed_principal: string`

              The AWS-signed ARN of the IAM principal that requested the token.

          - `Azure object`

            Asserting party: the Azure subscription the organization is bound to.

            - `type: optional "azure"`

              default: azure

            - `subscription_id: string`

          - `Gcp object`

            Asserting party: the GCP project the organization is bound to.

            - `type: optional "gcp"`

              default: gcp

            - `project_number: string`

          - `Oidc object`

            Asserting party: a customer-registered OIDC federation issuer.

            - `type: optional "oidc"`

              default: oidc

            - `issuer: optional string or null`

              The federation issuer's URL. Null when the presented credential failed verification.

        - `ip_address: optional string or null`

        - `subject: optional string or null`

          The provider's verified identifier for the caller; its form depends on the provider.

        - `user_agent: optional string or null`

      - `AttestedDeviceActor object`

        An attested mobile device authenticated via Apple App Attest.

        - `type: optional "attested_device_actor"`

          default: attested_device_actor

        - `external_client_id: string`

        - `kid_hash: string`

        - `ip_address: optional string or null`

        - `user_agent: optional string or null`

    - `id: optional string`

      Unique identifier for the activity, such as "activity_abcd1234".

    - `created_at: optional string`

      When this activity occurred.

      format: date-time

    - `marketplace_id: optional string or null`

      Identifier of the marketplace the plugin was installed from.

    - `organization_id: optional string or null`

      ID of the organization this activity is associated with.

    - `organization_uuid: optional string or null`

      Organization UUID where the activity occurred. Null when the activity is not tied to an organization (for example, login and logout events or calls to the Compliance API).

    - `plugin_id: optional string or null`

      Identifier of the plugin that was enabled.

    - `plugin_name: optional string or null`

      Name of the plugin that was enabled.
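
    Taken together, `claude_plugin_enabled` and `claude_plugin_disabled` activities can suggest the last recorded state of a plugin for each user. A rough sketch follows, assuming the most recent `created_at` wins and that activities without a user, plugin ID, or timestamp can be skipped. The `PluginToggle` type, the `latestPluginState` helper, the key format, and the sample values are hypothetical.

    ```typescript
    // Hypothetical type: only the fields this sketch reads.
    interface PluginToggle {
      type: "claude_plugin_enabled" | "claude_plugin_disabled";
      actor: { type: string; user_id?: string };
      created_at?: string;
      plugin_id?: string | null;
    }

    // Hypothetical helper: keeps the newest toggle per "user_id:plugin_id" key,
    // regardless of the order in which activities arrive.
    function latestPluginState(
      activities: PluginToggle[],
    ): Map<string, { at: number; enabled: boolean }> {
      const latest = new Map<string, { at: number; enabled: boolean }>();
      for (const a of activities) {
        // Assumption: skip records that cannot be tied to a user, plugin, and time.
        if (a.actor.type !== "user_actor" || !a.actor.user_id) continue;
        if (!a.plugin_id || !a.created_at) continue;
        const at = Date.parse(a.created_at);
        if (Number.isNaN(at)) continue;

        const key = `${a.actor.user_id}:${a.plugin_id}`;
        const seen = latest.get(key);
        if (!seen || at > seen.at) {
          latest.set(key, { at, enabled: a.type === "claude_plugin_enabled" });
        }
      }
      return latest;
    }

    // Placeholder values, not real records.
    const exampleActor = { type: "user_actor", user_id: "u1" };
    const pluginState = latestPluginState([
      { type: "claude_plugin_disabled", actor: exampleActor, plugin_id: "p1", created_at: "2025-01-02T00:00:00Z" },
      { type: "claude_plugin_enabled", actor: exampleActor, plugin_id: "p1", created_at: "2025-01-01T00:00:00Z" },
    ]);
    console.log(pluginState.get("u1:p1")?.enabled); // false
    ```

    The result reflects only the activities passed in, so it can differ from a user's current settings.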

  - `PluginInstallationPreferenceUpdated object`

    An organization admin changed the installation preference for a plugin.

    - `type: optional "plugin_installation_preference_updated"`

      default: plugin_installation_preference_updated

    - `actor: APIActor or UserActor or UnauthenticatedUserActor or 9 more`

      - `APIActor object`

        - `type: optional "api_actor"`

          default: api_actor

        - `api_key_id: string`

        - `ip_address: string`

        - `user_agent: string`

      - `UserActor object`

        - `type: optional "user_actor"`

          default: user_actor

        - `email_address: string`

          format: email

        - `ip_address: string`

        - `user_agent: string`

        - `user_id: string`

      - `UnauthenticatedUserActor object`

        - `type: optional "unauthenticated_user_actor"`

          default: unauthenticated_user_actor

        - `ip_address: string`

        - `user_agent: string`

        - `unauthenticated_email_address: optional string or null`

          format: email

      - `AnthropicActor object`

        - `type: optional "anthropic_actor"`

          default: anthropic_actor

        - `email_address: optional string or null`

          format: email

      - `SystemActor object`

        Automated background processing performed by Anthropic systems, acting
        without a user or customer credential.

        - `type: optional "system_actor"`

          default: system_actor

        - `service: optional string or null`

          Name of the automated process that performed the action, when known.

      - `AgentActor object`

        An agent acting under its own identity rather than a user's.

        - `type: optional "agent_actor"`

          default: agent_actor

        - `agent_id: string`

          The agent's ID, such as "cagt_01HX...".

      - `AdminAPIKeyActor object`

        - `type: optional "admin_api_key_actor"`

          default: admin_api_key_actor

        - `admin_api_key_id: string`

        - `ip_address: string`

        - `user_agent: string`

      - `ServiceAccountActor object`

        - `type: optional "service_account_actor"`

          default: service_account_actor

        - `ip_address: string`

        - `service_account_id: string`

        - `user_agent: string`

      - `ScimDirectorySyncActor object`

        - `type: optional "scim_directory_sync_actor"`

          default: scim_directory_sync_actor

        - `directory_id: string`

        - `workos_event_id: string`

        - `idp_connection_type: optional string or null`

      - `FederatedIdentityActor object`

        A federated external workload authenticated via a verified OIDC token.

        Carries the verified issuer, subject, and audience claims from the
        presented JWT.

        - `type: optional "federated_identity_actor"`

          default: federated_identity_actor

        - `issuer: string`

        - `subject: string`

        - `audience: optional array of string`

        - `ip_address: optional string or null`

        - `user_agent: optional string or null`

      - `FederatedActor object`

        An external identity asserted by a trusted provider — a cloud-provider
        gateway or a customer-registered federation issuer — acting without an
        Anthropic-provisioned account or service account.

        - `type: optional "federated_actor"`

          default: federated_actor

        - `provider: Aws or Azure or Gcp or Oidc`

          - `Aws object`

            Asserting party: the AWS account the organization is bound to.

            - `type: optional "aws"`

              default: aws

            - `account_id: string`

            - `signed_principal: string`

              The AWS-signed ARN of the IAM principal that requested the token.

          - `Azure object`

            Asserting party: the Azure subscription the organization is bound to.

            - `type: optional "azure"`

              default: azure

            - `subscription_id: string`

          - `Gcp object`

            Asserting party: the GCP project the organization is bound to.

            - `type: optional "gcp"`

              default: gcp

            - `project_number: string`

          - `Oidc object`

            Asserting party: a customer-registered OIDC federation issuer.

            - `type: optional "oidc"`

              default: oidc

            - `issuer: optional string or null`

              The federation issuer's URL. Null when the presented credential failed verification.

        - `ip_address: optional string or null`

        - `subject: optional string or null`

          The provider's verified identifier for the caller; its form depends on the provider.

        - `user_agent: optional string or null`

      - `AttestedDeviceActor object`

        An attested mobile device authenticated via Apple App Attest.

        - `type: optional "attested_device_actor"`

          default: attested_device_actor

        - `external_client_id: string`

        - `kid_hash: string`

        - `ip_address: optional string or null`

        - `user_agent: optional string or null`

    - `marketplace_id: string`

      Identifier of the marketplace the plugin belongs to.

    - `plugin_name: string`

      Name of the plugin whose installation preference changed.

    - `id: optional string`

      Unique identifier for the activity, such as "activity_abcd1234".

    - `action: optional string or null`

      Action taken, such as "deleted" when an override was cleared.

    - `attestations: optional array of object`

      Legal attestations given with this change, such as "safe_for_phi"; empty when the request carried none.

      - `type: string`

        Attestation type, such as "safe_for_phi" (acceptance of the HIPAA notice shown for the change).

      - `content_hash: string`

        Digest of the accepted legal text, which identifies its version. The value is reported by the actor's client and is not verified against a known document.

    - `created_at: optional string`

      When this activity occurred.

      format: date-time

    - `group_id: optional string or null`

      Tagged group ID for group-level overrides. Null for organization-level changes.

    - `group_name: optional string or null`

      Group name for group-level overrides.

    - `installation_preference: optional string or null`

      New installation preference value. Set only when `action` is an update; null for delete actions.

    - `organization_id: optional string or null`

      ID of the organization this activity is associated with.

    - `organization_uuid: optional string or null`

      Organization UUID where the activity occurred. Null when the activity is not tied to an organization (for example, login and logout events or calls to the Compliance API).

    - `plugin_id: optional string or null`

      Identifier of the plugin that had this name in this marketplace when the change was made. May be null or absent on activities recorded before this field was introduced, or when the plugin could not be found, for example because it had already been deleted.

    - `previous_installation_preference: optional string or null`

      Installation preference value before this change, at the same level (organization or group). Absent when no value was previously set.
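
    The scope, previous value, new value, and attestations can be combined into a one-line summary of the change. A minimal sketch follows, assuming `action` equals "deleted" whenever an override is cleared. The `summarizePreferenceChange` helper, its output format, and the sample values (including "value_a" and "value_b") are hypothetical placeholders.

    ```typescript
    // Hypothetical type: only the fields this sketch reads.
    interface PreferenceChange {
      plugin_name: string;
      action?: string | null;
      attestations?: { type: string; content_hash: string }[];
      group_id?: string | null;
      group_name?: string | null;
      installation_preference?: string | null;
      previous_installation_preference?: string | null;
    }

    // Hypothetical helper: formats the change as "name [scope]: before -> after".
    function summarizePreferenceChange(c: PreferenceChange): string {
      // A null or absent group_id means the change is organization-level.
      const scope = c.group_id ? `group ${c.group_name ?? c.group_id}` : "organization";
      const before = c.previous_installation_preference ?? "(unset)";
      // Assumption: "deleted" is the action value for a cleared override.
      const after = c.action === "deleted" ? "(cleared)" : (c.installation_preference ?? "(unknown)");
      // Checks only that the attestation is listed; content_hash is not inspected.
      const phi = (c.attestations ?? []).some((a) => a.type === "safe_for_phi");
      return `${c.plugin_name} [${scope}]: ${before} -> ${after}${phi ? " (safe_for_phi)" : ""}`;
    }

    // Placeholder values, not real preference names.
    console.log(summarizePreferenceChange({
      plugin_name: "example",
      installation_preference: "value_b",
      previous_installation_preference: "value_a",
    }));
    // example [organization]: value_a -> value_b
    ```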

  - `ClaudePluginReplaced object`

    A plugin was replaced.

    - `type: optional "claude_plugin_replaced"`

      default: claude_plugin_replaced

    - `actor: APIActor or UserActor or UnauthenticatedUserActor or 9 more`

      - `APIActor object`

        - `type: optional "api_actor"`

          default: api_actor

        - `api_key_id: string`

        - `ip_address: string`

        - `user_agent: string`

      - `UserActor object`

        - `type: optional "user_actor"`

          default: user_actor

        - `email_address: string`

          format: email

        - `ip_address: string`

        - `user_agent: string`

        - `user_id: string`

      - `UnauthenticatedUserActor object`

        - `type: optional "unauthenticated_user_actor"`

          default: unauthenticated_user_actor

        - `ip_address: string`

        - `user_agent: string`

        - `unauthenticated_email_address: optional string or null`

          format: email

      - `AnthropicActor object`

        - `type: optional "anthropic_actor"`

          default: anthropic_actor

        - `email_address: optional string or null`

          format: email

      - `SystemActor object`

        Automated background processing performed by Anthropic systems, acting
        without a user or customer credential.

        - `type: optional "system_actor"`

          default: system_actor

        - `service: optional string or null`

          Name of the automated process that performed the action, when known.

      - `AgentActor object`

        An agent acting under its own identity rather than a user's.

        - `type: optional "agent_actor"`

          default: agent_actor

        - `agent_id: string`

          The agent's ID, such as "cagt_01HX...".

      - `AdminAPIKeyActor object`

        - `type: optional "admin_api_key_actor"`

          default: admin_api_key_actor

        - `admin_api_key_id: string`

        - `ip_address: string`

        - `user_agent: string`

      - `ServiceAccountActor object`

        - `type: optional "service_account_actor"`

          default: service_account_actor

        - `ip_address: string`

        - `service_account_id: string`

        - `user_agent: string`

      - `ScimDirectorySyncActor object`

        - `type: optional "scim_directory_sync_actor"`

          default: scim_directory_sync_actor

        - `directory_id: string`

        - `workos_event_id: string`

        - `idp_connection_type: optional string or null`

      - `FederatedIdentityActor object`

        A federated external workload authenticated via a verified OIDC token.

        Carries the verified issuer, subject, and audience claims from the
        presented JWT.

        - `type: optional "federated_identity_actor"`

          default: federated_identity_actor

        - `issuer: string`

        - `subject: string`

        - `audience: optional array of string`

        - `ip_address: optional string or null`

        - `user_agent: optional string or null`

      - `FederatedActor object`

        An external identity asserted by a trusted provider — a cloud-provider
        gateway or a customer-registered federation issuer — acting without an
        Anthropic-provisioned account or service account.

        - `type: optional "federated_actor"`

          default: federated_actor

        - `provider: Aws or Azure or Gcp or Oidc`

          - `Aws object`

            Asserting party: the AWS account the organization is bound to.

            - `type: optional "aws"`

              default: aws

            - `account_id: string`

            - `signed_principal: string`

              The AWS-signed ARN of the IAM principal that requested the token.

          - `Azure object`

            Asserting party: the Azure subscription the organization is bound to.

            - `type: optional "azure"`

              default: azure

            - `subscription_id: string`

          - `Gcp object`

            Asserting party: the GCP project the organization is bound to.

            - `type: optional "gcp"`

              default: gcp

            - `project_number: string`

          - `Oidc object`

            Asserting party: a customer-registered OIDC federation issuer.

            - `type: optional "oidc"`

              default: oidc

            - `issuer: optional string or null`

              The federation issuer's URL. Null when the presented credential failed verification.

        - `ip_address: optional string or null`

        - `subject: optional string or null`

          The provider's verified identifier for the caller; its form depends on the provider.

        - `user_agent: optional string or null`

      - `AttestedDeviceActor object`

        An attested mobile device authenticated via Apple App Attest.

        - `type: optional "attested_device_actor"`

          default: attested_device_actor

        - `external_client_id: string`

        - `kid_hash: string`

        - `ip_address: optional string or null`

        - `user_agent: optional string or null`

    - `id: optional string`

      Unique identifier for the activity, e.g. `activity_abcd1234`.

    - `created_at: optional string`

      When this activity occurred.

      format: date-time

    - `organization_id: optional string or null`

      ID of the organization this activity is associated with.

    - `organization_uuid: optional string or null`

      Organization UUID where the activity occurred. Null when the activity is not tied to an organization (for example, login and logout events or calls to the Compliance API).

    - `plugin_id: optional string or null`

    - `plugin_name: optional string or null`
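
    The `provider` field of a `FederatedActor` takes one of four shapes, and
    its `type` is optional. The sketch below shows one way a client might tell
    the shapes apart by their required fields instead. The field names come
    from the schema above; the function name `assertingParty` and the label
    format are hypothetical.

    ```typescript
    // Shapes transcribed from the `FederatedActor` schema.
    type Provider =
      | { type?: "aws"; account_id: string; signed_principal: string }
      | { type?: "azure"; subscription_id: string }
      | { type?: "gcp"; project_number: string }
      | { type?: "oidc"; issuer?: string | null };

    interface FederatedActor {
      type?: "federated_actor";
      provider: Provider;
      ip_address?: string | null;
      subject?: string | null;
      user_agent?: string | null;
    }

    // Hypothetical helper: returns a short label for the asserting party.
    function assertingParty(actor: FederatedActor): string {
      const p = actor.provider;
      // Each cloud shape has a required field that the other shapes lack.
      if ("account_id" in p) return `aws:${p.account_id}`;
      if ("subscription_id" in p) return `azure:${p.subscription_id}`;
      if ("project_number" in p) return `gcp:${p.project_number}`;
      // A null issuer means the presented credential failed verification.
      if (p.issuer === null) return "oidc:unverified";
      return `oidc:${p.issuer ?? "unknown"}`;
    }
    ```

    The sketch keeps a null `issuer` separate from an absent one, because only
    null is documented as a failed verification.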

  - `ClaudePluginSecurityScanCompleted object`

    A security scan of a plugin completed and produced a verdict.

    - `type: optional "claude_plugin_security_scan_completed"`

      default: claude_plugin_security_scan_completed

    - `actor: APIActor or UserActor or UnauthenticatedUserActor or 9 more`

      - `APIActor object`

        - `type: optional "api_actor"`

          default: api_actor

        - `api_key_id: string`

        - `ip_address: string`

        - `user_agent: string`

      - `UserActor object`

        - `type: optional "user_actor"`

          default: user_actor

        - `email_address: string`

          format: email

        - `ip_address: string`

        - `user_agent: string`

        - `user_id: string`

      - `UnauthenticatedUserActor object`

        - `type: optional "unauthenticated_user_actor"`

          default: unauthenticated_user_actor

        - `ip_address: string`

        - `user_agent: string`

        - `unauthenticated_email_address: optional string or null`

          format: email

      - `AnthropicActor object`

        - `type: optional "anthropic_actor"`

          default: anthropic_actor

        - `email_address: optional string or null`

          format: email

      - `SystemActor object`

        Automated background processing performed by Anthropic systems, acting
        without a user or customer credential.

        - `type: optional "system_actor"`

          default: system_actor

        - `service: optional string or null`

          Name of the automated process that performed the action, when known.

      - `AgentActor object`

        An agent acting under its own identity rather than a user's.

        - `type: optional "agent_actor"`

          default: agent_actor

        - `agent_id: string`

          The agent's ID, such as "cagt_01HX...".

      - `AdminAPIKeyActor object`

        - `type: optional "admin_api_key_actor"`

          default: admin_api_key_actor

        - `admin_api_key_id: string`

        - `ip_address: string`

        - `user_agent: string`

      - `ServiceAccountActor object`

        - `type: optional "service_account_actor"`

          default: service_account_actor

        - `ip_address: string`

        - `service_account_id: string`

        - `user_agent: string`

      - `ScimDirectorySyncActor object`

        - `type: optional "scim_directory_sync_actor"`

          default: scim_directory_sync_actor

        - `directory_id: string`

        - `workos_event_id: string`

        - `idp_connection_type: optional string or null`

      - `FederatedIdentityActor object`

        A federated external workload authenticated via a verified OIDC token.

        Carries the verified issuer, subject, and audience claims from the
        presented JWT.

        - `type: optional "federated_identity_actor"`

          default: federated_identity_actor

        - `issuer: string`

        - `subject: string`

        - `audience: optional array of string`

        - `ip_address: optional string or null`

        - `user_agent: optional string or null`

      - `FederatedActor object`

        An external identity asserted by a trusted provider (a cloud-provider
        gateway or a customer-registered federation issuer), acting without an
        Anthropic-provisioned account or service account.

        - `type: optional "federated_actor"`

          default: federated_actor

        - `provider: Aws or Azure or Gcp or Oidc`

          - `Aws object`

            Asserting party: the AWS account the organization is bound to.

            - `type: optional "aws"`

              default: aws

            - `account_id: string`

            - `signed_principal: string`

              The AWS-signed ARN of the IAM principal that requested the token.

          - `Azure object`

            Asserting party: the Azure subscription the organization is bound to.

            - `type: optional "azure"`

              default: azure

            - `subscription_id: string`

          - `Gcp object`

            Asserting party: the GCP project the organization is bound to.

            - `type: optional "gcp"`

              default: gcp

            - `project_number: string`

          - `Oidc object`

            Asserting party: a customer-registered OIDC federation issuer.

            - `type: optional "oidc"`

              default: oidc

            - `issuer: optional string or null`

              The federation issuer's URL. Null when the presented credential failed verification.

        - `ip_address: optional string or null`

        - `subject: optional string or null`

          The provider's verified identifier for the caller; its form depends on the provider.

        - `user_agent: optional string or null`

      - `AttestedDeviceActor object`

        An attested mobile device authenticated via Apple App Attest.

        - `type: optional "attested_device_actor"`

          default: attested_device_actor

        - `external_client_id: string`

        - `kid_hash: string`

        - `ip_address: optional string or null`

        - `user_agent: optional string or null`

    - `scan_id: string`

      Identifier of the security scan.

    - `verdict: "fail" or "pass" or "unknown" or 2 more`

      Verdict the scan produced.

      - `"fail"`

      - `"pass"`

      - `"unknown"`

      - `"unspecified"`

      - `"warn"`

    - `id: optional string`

      Unique identifier for the activity, e.g. `activity_abcd1234`.

    - `created_at: optional string`

      When this activity occurred.

      format: date-time

    - `organization_id: optional string or null`

      ID of the organization this activity is associated with.

    - `organization_uuid: optional string or null`

      Organization UUID where the activity occurred. Null when the activity is not tied to an organization (for example, login and logout events or calls to the Compliance API).

    - `plugin_id: optional string or null`

      Identifier of the plugin that was scanned.

    - `plugin_name: optional string or null`

      Name of the plugin that was scanned.

    - `plugin_version: optional string or null`

      Version of the plugin that was scanned.
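
    As a minimal sketch of consuming `verdict`, the function below builds a
    review queue from scan activities. The five verdict values and the field
    names come from the schema above. The priority order follows the documented
    strictness of scan verdicts, from least to most strict: pass, warn, unknown,
    fail. The place of `unspecified` in that order, the choice to review
    `unknown` and `unspecified` verdicts, and the name `reviewQueue` are this
    example's own rather than behavior the API defines.

    ```typescript
    type Verdict = "fail" | "pass" | "unknown" | "unspecified" | "warn";

    // Subset of the `ClaudePluginSecurityScanCompleted` fields.
    interface ScanCompleted {
      scan_id: string;
      verdict: Verdict;
      plugin_id?: string | null;
      plugin_name?: string | null;
    }

    // Lower numbers are reviewed first; this example groups `unspecified` with `unknown`.
    const PRIORITY: Record<Verdict, number> = {
      fail: 0,
      unknown: 1,
      unspecified: 1,
      warn: 2,
      pass: 3,
    };

    // Hypothetical helper: lists every scan that did not pass, most severe first.
    function reviewQueue(scans: ScanCompleted[]): string[] {
      return scans
        .filter((s) => s.verdict !== "pass") // returns a copy, so sort leaves the input intact
        .sort((a, b) => PRIORITY[a.verdict] - PRIORITY[b.verdict])
        // The plugin fields can be null, so fall back to the required scan_id.
        .map((s) => `${s.verdict}: ${s.plugin_name ?? s.plugin_id ?? s.scan_id}`);
    }
    ```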

  - `ClaudePluginUpdated object`

    A plugin was updated.

    - `type: optional "claude_plugin_updated"`

      default: claude_plugin_updated

    - `actor: APIActor or UserActor or UnauthenticatedUserActor or 9 more`

      - `APIActor object`

        - `type: optional "api_actor"`

          default: api_actor

        - `api_key_id: string`

        - `ip_address: string`

        - `user_agent: string`

      - `UserActor object`

        - `type: optional "user_actor"`

          default: user_actor

        - `email_address: string`

          format: email

        - `ip_address: string`

        - `user_agent: string`

        - `user_id: string`

      - `UnauthenticatedUserActor object`

        - `type: optional "unauthenticated_user_actor"`

          default: unauthenticated_user_actor

        - `ip_address: string`

        - `user_agent: string`

        - `unauthenticated_email_address: optional string or null`

          format: email

      - `AnthropicActor object`

        - `type: optional "anthropic_actor"`

          default: anthropic_actor

        - `email_address: optional string or null`

          format: email

      - `SystemActor object`

        Automated background processing performed by Anthropic systems, acting
        without a user or customer credential.

        - `type: optional "system_actor"`

          default: system_actor

        - `service: optional string or null`

          Name of the automated process that performed the action, when known.

      - `AgentActor object`

        An agent acting under its own identity rather than a user's.

        - `type: optional "agent_actor"`

          default: agent_actor

        - `agent_id: string`

          The agent's ID, such as "cagt_01HX...".

      - `AdminAPIKeyActor object`

        - `type: optional "admin_api_key_actor"`

          default: admin_api_key_actor

        - `admin_api_key_id: string`

        - `ip_address: string`

        - `user_agent: string`

      - `ServiceAccountActor object`

        - `type: optional "service_account_actor"`

          default: service_account_actor

        - `ip_address: string`

        - `service_account_id: string`

        - `user_agent: string`

      - `ScimDirectorySyncActor object`

        - `type: optional "scim_directory_sync_actor"`

          default: scim_directory_sync_actor

        - `directory_id: string`

        - `workos_event_id: string`

        - `idp_connection_type: optional string or null`

      - `FederatedIdentityActor object`

        A federated external workload authenticated via a verified OIDC token.

        Carries the verified issuer, subject, and audience claims from the
        presented JWT.

        - `type: optional "federated_identity_actor"`

          default: federated_identity_actor

        - `issuer: string`

        - `subject: string`

        - `audience: optional array of string`

        - `ip_address: optional string or null`

        - `user_agent: optional string or null`

      - `FederatedActor object`

        An external identity asserted by a trusted provider (a cloud-provider
        gateway or a customer-registered federation issuer), acting without an
        Anthropic-provisioned account or service account.

        - `type: optional "federated_actor"`

          default: federated_actor

        - `provider: Aws or Azure or Gcp or Oidc`

          - `Aws object`

            Asserting party: the AWS account the organization is bound to.

            - `type: optional "aws"`

              default: aws

            - `account_id: string`

            - `signed_principal: string`

              The AWS-signed ARN of the IAM principal that requested the token.

          - `Azure object`

            Asserting party: the Azure subscription the organization is bound to.

            - `type: optional "azure"`

              default: azure

            - `subscription_id: string`

          - `Gcp object`

            Asserting party: the GCP project the organization is bound to.

            - `type: optional "gcp"`

              default: gcp

            - `project_number: string`

          - `Oidc object`

            Asserting party: a customer-registered OIDC federation issuer.

            - `type: optional "oidc"`

              default: oidc

            - `issuer: optional string or null`

              The federation issuer's URL. Null when the presented credential failed verification.

        - `ip_address: optional string or null`

        - `subject: optional string or null`

          The provider's verified identifier for the caller; its form depends on the provider.

        - `user_agent: optional string or null`

      - `AttestedDeviceActor object`

        An attested mobile device authenticated via Apple App Attest.

        - `type: optional "attested_device_actor"`

          default: attested_device_actor

        - `external_client_id: string`

        - `kid_hash: string`

        - `ip_address: optional string or null`

        - `user_agent: optional string or null`

    - `id: optional string`

      Unique identifier for the activity, e.g. `activity_abcd1234`.

    - `created_at: optional string`

      When this activity occurred.

      format: date-time

    - `organization_id: optional string or null`

      ID of the organization this activity is associated with.

    - `organization_uuid: optional string or null`

      Organization UUID where the activity occurred. Null when the activity is not tied to an organization (for example, login and logout events or calls to the Compliance API).

    - `plugin_id: optional string or null`

    - `plugin_name: optional string or null`
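
    The twelve `actor` shapes carry different sets of fields. The sketch below
    shows one way to reduce an actor to a single label
    for display. The `type` values and field names come from the schema above;
    the choice of identifying field per type and the name `actorLabel` are
    this example's own.

    ```typescript
    // This example's mapping from actor type to an identifying field.
    const ID_FIELD: Record<string, string | undefined> = {
      api_actor: "api_key_id",
      user_actor: "user_id",
      unauthenticated_user_actor: "unauthenticated_email_address",
      anthropic_actor: undefined, // email_address is always null for this type
      system_actor: "service",
      agent_actor: "agent_id",
      admin_api_key_actor: "admin_api_key_id",
      service_account_actor: "service_account_id",
      scim_directory_sync_actor: "directory_id",
      federated_identity_actor: "subject",
      federated_actor: "subject",
      attested_device_actor: "external_client_id",
    };

    type Actor = { type?: string; [field: string]: unknown };

    // Hypothetical helper: returns "type:identifier", or only the type when
    // the identifying field is null, absent, or the type is not in the table.
    function actorLabel(actor: Actor): string {
      const type = actor.type ?? "unknown";
      const field = ID_FIELD[type];
      const value = field === undefined ? undefined : actor[field];
      return typeof value === "string" ? `${type}:${value}` : type;
    }
    ```

    Because the function falls back to the bare type, an actor type missing
    from the table still produces a readable label.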

  - `PrepaidAutoRechargeDisabled object`

    Auto-recharge was disabled for a prepaid API organization.

    - `type: optional "prepaid_auto_recharge_disabled"`

      default: prepaid_auto_recharge_disabled

    - `actor: APIActor or UserActor or UnauthenticatedUserActor or 9 more`

      - `APIActor object`

        - `type: optional "api_actor"`

          default: api_actor

        - `api_key_id: string`

        - `ip_address: string`

        - `user_agent: string`

      - `UserActor object`

        - `type: optional "user_actor"`

          default: user_actor

        - `email_address: string`

          format: email

        - `ip_address: string`

        - `user_agent: string`

        - `user_id: string`

      - `UnauthenticatedUserActor object`

        - `type: optional "unauthenticated_user_actor"`

          default: unauthenticated_user_actor

        - `ip_address: string`

        - `user_agent: string`

        - `unauthenticated_email_address: optional string or null`

          format: email

      - `AnthropicActor object`

        - `type: optional "anthropic_actor"`

          default: anthropic_actor

        - `email_address: optional string or null`

          format: email

      - `SystemActor object`

        Automated background processing performed by Anthropic systems, acting
        without a user or customer credential.

        - `type: optional "system_actor"`

          default: system_actor

        - `service: optional string or null`

          Name of the automated process that performed the action, when known.

      - `AgentActor object`

        An agent acting under its own identity rather than a user's.

        - `type: optional "agent_actor"`

          default: agent_actor

        - `agent_id: string`

          The agent's ID, such as "cagt_01HX...".

      - `AdminAPIKeyActor object`

        - `type: optional "admin_api_key_actor"`

          default: admin_api_key_actor

        - `admin_api_key_id: string`

        - `ip_address: string`

        - `user_agent: string`

      - `ServiceAccountActor object`

        - `type: optional "service_account_actor"`

          default: service_account_actor

        - `ip_address: string`

        - `service_account_id: string`

        - `user_agent: string`

      - `ScimDirectorySyncActor object`

        - `type: optional "scim_directory_sync_actor"`

          default: scim_directory_sync_actor

        - `directory_id: string`

        - `workos_event_id: string`

        - `idp_connection_type: optional string or null`

      - `FederatedIdentityActor object`

        A federated external workload authenticated via a verified OIDC token.

        Carries the verified issuer, subject, and audience claims from the
        presented JWT.

        - `type: optional "federated_identity_actor"`

          default: federated_identity_actor

        - `issuer: string`

        - `subject: string`

        - `audience: optional array of string`

        - `ip_address: optional string or null`

        - `user_agent: optional string or null`

      - `FederatedActor object`

        An external identity asserted by a trusted provider (a cloud-provider
        gateway or a customer-registered federation issuer), acting without an
        Anthropic-provisioned account or service account.

        - `type: optional "federated_actor"`

          default: federated_actor

        - `provider: Aws or Azure or Gcp or Oidc`

          - `Aws object`

            Asserting party: the AWS account the organization is bound to.

            - `type: optional "aws"`

              default: aws

            - `account_id: string`

            - `signed_principal: string`

              The AWS-signed ARN of the IAM principal that requested the token.

          - `Azure object`

            Asserting party: the Azure subscription the organization is bound to.

            - `type: optional "azure"`

              default: azure

            - `subscription_id: string`

          - `Gcp object`

            Asserting party: the GCP project the organization is bound to.

            - `type: optional "gcp"`

              default: gcp

            - `project_number: string`

          - `Oidc object`

            Asserting party: a customer-registered OIDC federation issuer.

            - `type: optional "oidc"`

              default: oidc

            - `issuer: optional string or null`

              The federation issuer's URL. Null when the presented credential failed verification.

        - `ip_address: optional string or null`

        - `subject: optional string or null`

          The provider's verified identifier for the caller; its form depends on the provider.

        - `user_agent: optional string or null`

      - `AttestedDeviceActor object`

        An attested mobile device authenticated via Apple App Attest.

        - `type: optional "attested_device_actor"`

          default: attested_device_actor

        - `external_client_id: string`

        - `kid_hash: string`

        - `ip_address: optional string or null`

        - `user_agent: optional string or null`

    - `id: optional string`

      Unique identifier for the activity, e.g. `activity_abcd1234`.

    - `created_at: optional string`

      When this activity occurred.

      format: date-time

    - `organization_id: optional string or null`

      ID of the organization this activity is associated with.

    - `organization_uuid: optional string or null`

      Organization UUID where the activity occurred. Null when the activity is not tied to an organization (for example, login and logout events or calls to the Compliance API).
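
    Because `organization_uuid` can be null, code that groups activities by
    organization needs somewhere to put the rest. A minimal sketch follows; the
    `NO_ORGANIZATION` key and the name `groupByOrganization` are hypothetical,
    and treating an absent field the same as null is an assumption.

    ```typescript
    // Fields shared by the activity objects in this schema.
    interface ActivityEnvelope {
      id?: string;
      organization_uuid?: string | null;
    }

    // Hypothetical bucket for activities not tied to an organization.
    const NO_ORGANIZATION = "(none)";

    // Hypothetical helper: groups activities by organization UUID,
    // preserving the input order within each group.
    function groupByOrganization<T extends ActivityEnvelope>(
      activities: T[],
    ): Record<string, T[]> {
      const groups: Record<string, T[]> = {};
      for (const activity of activities) {
        // Assumption: an absent UUID is handled the same way as null.
        const key = activity.organization_uuid ?? NO_ORGANIZATION;
        if (groups[key] === undefined) groups[key] = [];
        groups[key].push(activity);
      }
      return groups;
    }
    ```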

  - `PrepaidAutoRechargeUpdated object`

    Auto-recharge settings were updated for a prepaid API organization.

    - `type: optional "prepaid_auto_recharge_updated"`

      default: prepaid_auto_recharge_updated

    - `actor: APIActor or UserActor or UnauthenticatedUserActor or 9 more`

      - `APIActor object`

        - `type: optional "api_actor"`

          default: api_actor

        - `api_key_id: string`

        - `ip_address: string`

        - `user_agent: string`

      - `UserActor object`

        - `type: optional "user_actor"`

          default: user_actor

        - `email_address: string`

          format: email

        - `ip_address: string`

        - `user_agent: string`

        - `user_id: string`

      - `UnauthenticatedUserActor object`

        - `type: optional "unauthenticated_user_actor"`

          default: unauthenticated_user_actor

        - `ip_address: string`

        - `user_agent: string`

        - `unauthenticated_email_address: optional string or null`

          format: email

      - `AnthropicActor object`

        - `type: optional "anthropic_actor"`

          default: anthropic_actor

        - `email_address: optional string or null`

          format: email

      - `SystemActor object`

        Automated background processing performed by Anthropic systems, acting
        without a user or customer credential.

        - `type: optional "system_actor"`

          default: system_actor

        - `service: optional string or null`

          Name of the automated process that performed the action, when known.

      - `AgentActor object`

        An agent acting under its own identity rather than a user's.

        - `type: optional "agent_actor"`

          default: agent_actor

        - `agent_id: string`

          The agent's ID, such as "cagt_01HX...".

      - `AdminAPIKeyActor object`

        - `type: optional "admin_api_key_actor"`

          default: admin_api_key_actor

        - `admin_api_key_id: string`

        - `ip_address: string`

        - `user_agent: string`

      - `ServiceAccountActor object`

        - `type: optional "service_account_actor"`

          default: service_account_actor

        - `ip_address: string`

        - `service_account_id: string`

        - `user_agent: string`

      - `ScimDirectorySyncActor object`

        - `type: optional "scim_directory_sync_actor"`

          default: scim_directory_sync_actor

        - `directory_id: string`

        - `workos_event_id: string`

        - `idp_connection_type: optional string or null`

      - `FederatedIdentityActor object`

        A federated external workload authenticated via a verified OIDC token.

        Carries the verified issuer, subject, and audience claims from the
        presented JWT.

        - `type: optional "federated_identity_actor"`

          default: federated_identity_actor

        - `issuer: string`

        - `subject: string`

        - `audience: optional array of string`

        - `ip_address: optional string or null`

        - `user_agent: optional string or null`

      - `FederatedActor object`

        An external identity asserted by a trusted provider (a cloud-provider
        gateway or a customer-registered federation issuer), acting without an
        Anthropic-provisioned account or service account.

        - `type: optional "federated_actor"`

          default: federated_actor

        - `provider: Aws or Azure or Gcp or Oidc`

          - `Aws object`

            Asserting party: the AWS account the organization is bound to.

            - `type: optional "aws"`

              default: aws

            - `account_id: string`

            - `signed_principal: string`

              The AWS-signed ARN of the IAM principal that requested the token.

          - `Azure object`

            Asserting party: the Azure subscription the organization is bound to.

            - `type: optional "azure"`

              default: azure

            - `subscription_id: string`

          - `Gcp object`

            Asserting party: the GCP project the organization is bound to.

            - `type: optional "gcp"`

              default: gcp

            - `project_number: string`

          - `Oidc object`

            Asserting party: a customer-registered OIDC federation issuer.

            - `type: optional "oidc"`

              default: oidc

            - `issuer: optional string or null`

              The federation issuer's URL. Null when the presented credential failed verification.

        - `ip_address: optional string or null`

        - `subject: optional string or null`

          The provider's verified identifier for the caller; its form depends on the provider.

        - `user_agent: optional string or null`

      - `AttestedDeviceActor object`

        An attested mobile device authenticated via Apple App Attest.

        - `type: optional "attested_device_actor"`

          default: attested_device_actor

        - `external_client_id: string`

        - `kid_hash: string`

        - `ip_address: optional string or null`

        - `user_agent: optional string or null`

    - `id: optional string`

      Unique identifier for the activity, e.g. `activity_abcd1234`.

    - `created_at: optional string`

      When this activity occurred.

      format: date-time

    - `organization_id: optional string or null`

      ID of the organization this activity is associated with.

    - `organization_uuid: optional string or null`

      Organization UUID where the activity occurred. Null when the activity is not tied to an organization (for example, login and logout events or calls to the Compliance API).

    - `target_amount: optional number or null`

      Target recharge amount in minor units.

    - `threshold_amount: optional number or null`

      Threshold amount, in minor units, that triggers a recharge.
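
    Both amounts are expressed in minor units, so they need scaling before
    display. This object does not state a currency, so the sketch below takes
    the number of decimal places as a parameter and assumes 2 (as for cents) by
    default. The helper names and the output format are hypothetical.

    ```typescript
    // Subset of the `PrepaidAutoRechargeUpdated` fields.
    interface AutoRechargeUpdated {
      target_amount?: number | null;
      threshold_amount?: number | null;
    }

    // Hypothetical helper: converts minor units to a major-unit string.
    function formatMinorUnits(
      amount: number | null | undefined,
      decimals: number,
    ): string {
      // Check null and undefined explicitly so that 0 is still formatted.
      if (amount === null || amount === undefined) return "not reported";
      return (amount / Math.pow(10, decimals)).toFixed(decimals);
    }

    // Hypothetical helper. Assumption: the currency has 2 decimal places.
    function describeAutoRecharge(a: AutoRechargeUpdated, decimals = 2): string {
      const threshold = formatMinorUnits(a.threshold_amount, decimals);
      const target = formatMinorUnits(a.target_amount, decimals);
      return `threshold ${threshold}, target ${target}`;
    }
    ```

    For example, with 2 decimal places a `threshold_amount` of 1000 is shown as
    `10.00`.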

  - `PrepaidExtraUsageAutoReloadDisabled object`

    Prepaid usage credit auto-reload was disabled.

    - `type: optional "prepaid_extra_usage_auto_reload_disabled"`

      default: prepaid_extra_usage_auto_reload_disabled

    - `actor: APIActor or UserActor or UnauthenticatedUserActor or 9 more`

      - `APIActor object`

        - `type: optional "api_actor"`

          default: api_actor

        - `api_key_id: string`

        - `ip_address: string`

        - `user_agent: string`

      - `UserActor object`

        - `type: optional "user_actor"`

          default: user_actor

        - `email_address: string`

          format: email

        - `ip_address: string`

        - `user_agent: string`

        - `user_id: string`

      - `UnauthenticatedUserActor object`

        - `type: optional "unauthenticated_user_actor"`

          default: unauthenticated_user_actor

        - `ip_address: string`

        - `user_agent: string`

        - `unauthenticated_email_address: optional string or null`

          format: email

      - `AnthropicActor object`

        - `type: optional "anthropic_actor"`

          default: anthropic_actor

        - `email_address: optional string or null`

          format: email

      - `SystemActor object`

        Automated background processing performed by Anthropic systems, acting
        without a user or customer credential.

        - `type: optional "system_actor"`

          default: system_actor

        - `service: optional string or null`

          Name of the automated process that performed the action, when known.

      - `AgentActor object`

        An agent acting under its own identity rather than a user's.

        - `type: optional "agent_actor"`

          default: agent_actor

        - `agent_id: string`

          The agent's ID, such as "cagt_01HX...".

      - `AdminAPIKeyActor object`

        - `type: optional "admin_api_key_actor"`

          default: admin_api_key_actor

        - `admin_api_key_id: string`

        - `ip_address: string`

        - `user_agent: string`

      - `ServiceAccountActor object`

        - `type: optional "service_account_actor"`

          default: service_account_actor

        - `ip_address: string`

        - `service_account_id: string`

        - `user_agent: string`

      - `ScimDirectorySyncActor object`

        - `type: optional "scim_directory_sync_actor"`

          default: scim_directory_sync_actor

        - `directory_id: string`

        - `workos_event_id: string`

        - `idp_connection_type: optional string or null`

      - `FederatedIdentityActor object`

        A federated external workload authenticated via a verified OIDC token.

        Carries the verified issuer, subject, and audience claims from the
        presented JWT.

        - `type: optional "federated_identity_actor"`

          default: federated_identity_actor

        - `issuer: string`

        - `subject: string`

        - `audience: optional array of string`

        - `ip_address: optional string or null`

        - `user_agent: optional string or null`

      - `FederatedActor object`

        An external identity asserted by a trusted provider (a cloud-provider
        gateway or a customer-registered federation issuer), acting without an
        Anthropic-provisioned account or service account.

        - `type: optional "federated_actor"`

          default: federated_actor

        - `provider: Aws or Azure or Gcp or Oidc`

          - `Aws object`

            Asserting party: the AWS account the organization is bound to.

            - `type: optional "aws"`

              default: aws

            - `account_id: string`

            - `signed_principal: string`

              The AWS-signed ARN of the IAM principal that requested the token.

          - `Azure object`

            Asserting party: the Azure subscription the organization is bound to.

            - `type: optional "azure"`

              default: azure

            - `subscription_id: string`

          - `Gcp object`

            Asserting party: the GCP project the organization is bound to.

            - `type: optional "gcp"`

              default: gcp

            - `project_number: string`

          - `Oidc object`

            Asserting party: a customer-registered OIDC federation issuer.

            - `type: optional "oidc"`

              default: oidc

            - `issuer: optional string or null`

              The federation issuer's URL. Null when the presented credential failed verification.

        - `ip_address: optional string or null`

        - `subject: optional string or null`

          The provider's verified identifier for the caller; its form depends on the provider.

        - `user_agent: optional string or null`

      - `AttestedDeviceActor object`

        An attested mobile device authenticated via Apple App Attest.

        - `type: optional "attested_device_actor"`

          default: attested_device_actor

        - `external_client_id: string`

        - `kid_hash: string`

        - `ip_address: optional string or null`

        - `user_agent: optional string or null`

    - `id: optional string`

      Unique identifier for the activity, e.g. `activity_abcd1234`.

    - `created_at: optional string`

      When this activity occurred.

      format: date-time

    - `organization_id: optional string or null`

      ID of the organization this activity is associated with.

    - `organization_uuid: optional string or null`

      Organization UUID where the activity occurred. Null when the activity is not tied to an organization (for example, login and logout events or calls to the Compliance API).
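
    This activity pairs with `prepaid_extra_usage_auto_reload_enabled`, so the
    most recent of the two suggests the last recorded auto-reload setting. The
    sketch below compares `created_at` values instead of relying on the order
    of the feed. It groups activities by `organization_uuid`, and the name
    `latestAutoReload` is hypothetical.

    ```typescript
    const ENABLED = "prepaid_extra_usage_auto_reload_enabled";
    const DISABLED = "prepaid_extra_usage_auto_reload_disabled";

    interface Activity {
      type?: string;
      created_at?: string;
      organization_uuid?: string | null;
    }

    interface ReloadState {
      enabled: boolean;
      at: number; // milliseconds since the Unix epoch
    }

    // Hypothetical helper: keeps the latest enable or disable activity for each organization_uuid.
    function latestAutoReload(activities: Activity[]): Record<string, ReloadState> {
      const latest: Record<string, ReloadState> = {};
      for (const a of activities) {
        if (a.type !== ENABLED && a.type !== DISABLED) continue;
        // Both fields are optional; skip entries that cannot be keyed or ordered.
        if (!a.organization_uuid || !a.created_at) continue;
        const at = Date.parse(a.created_at);
        if (isNaN(at)) continue;
        const previous = latest[a.organization_uuid];
        if (previous === undefined || at > previous.at) {
          latest[a.organization_uuid] = { enabled: a.type === ENABLED, at };
        }
      }
      return latest;
    }
    ```

    The result reflects only the activities passed in, so it can be incomplete
    unless every page has been fetched.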

  - `PrepaidExtraUsageAutoReloadEnabled object`

    Prepaid usage credit auto-reload was enabled.

    - `type: optional "prepaid_extra_usage_auto_reload_enabled"`

      default: prepaid_extra_usage_auto_reload_enabled

    - `actor: APIActor or UserActor or UnauthenticatedUserActor or 9 more`

      - `APIActor object`

        - `type: optional "api_actor"`

          default: api_actor

        - `api_key_id: string`

        - `ip_address: string`

        - `user_agent: string`

      - `UserActor object`

        - `type: optional "user_actor"`

          default: user_actor

        - `email_address: string`

          format: email

        - `ip_address: string`

        - `user_agent: string`

        - `user_id: string`

      - `UnauthenticatedUserActor object`

        - `type: optional "unauthenticated_user_actor"`

          default: unauthenticated_user_actor

        - `ip_address: string`

        - `user_agent: string`

        - `unauthenticated_email_address: optional string or null`

          format: email

      - `AnthropicActor object`

        - `type: optional "anthropic_actor"`

          default: anthropic_actor

        - `email_address: optional string or null`

          format: email

      - `SystemActor object`

        Automated background processing performed by Anthropic systems, acting
        without a user or customer credential.

        - `type: optional "system_actor"`

          default: system_actor

        - `service: optional string or null`

          Name of the automated process that performed the action, when known.

      - `AgentActor object`

        An agent acting under its own identity rather than a user's.

        - `type: optional "agent_actor"`

          default: agent_actor

        - `agent_id: string`

          The agent's ID, such as "cagt_01HX...".

      - `AdminAPIKeyActor object`

        - `type: optional "admin_api_key_actor"`

          default: admin_api_key_actor

        - `admin_api_key_id: string`

        - `ip_address: string`

        - `user_agent: string`

      - `ServiceAccountActor object`

        - `type: optional "service_account_actor"`

          default: service_account_actor

        - `ip_address: string`

        - `service_account_id: string`

        - `user_agent: string`

      - `ScimDirectorySyncActor object`

        - `type: optional "scim_directory_sync_actor"`

          default: scim_directory_sync_actor

        - `directory_id: string`

        - `workos_event_id: string`

        - `idp_connection_type: optional string or null`

      - `FederatedIdentityActor object`

        A federated external workload authenticated via a verified OIDC token.

        Carries the verified issuer, subject, and audience claims from the
        presented JWT.

        - `type: optional "federated_identity_actor"`

          default: federated_identity_actor

        - `issuer: string`

        - `subject: string`

        - `audience: optional array of string`

        - `ip_address: optional string or null`

        - `user_agent: optional string or null`

      - `FederatedActor object`

        An external identity asserted by a trusted provider (a cloud-provider
        gateway or a customer-registered federation issuer), acting without an
        Anthropic-provisioned account or service account.

        - `type: optional "federated_actor"`

          default: federated_actor

        - `provider: Aws or Azure or Gcp or Oidc`

          - `Aws object`

            Asserting party: the AWS account the organization is bound to.

            - `type: optional "aws"`

              default: aws

            - `account_id: string`

            - `signed_principal: string`

              The AWS-signed ARN of the IAM principal that requested the token.

          - `Azure object`

            Asserting party: the Azure subscription the organization is bound to.

            - `type: optional "azure"`

              default: azure

            - `subscription_id: string`

          - `Gcp object`

            Asserting party: the GCP project the organization is bound to.

            - `type: optional "gcp"`

              default: gcp

            - `project_number: string`

          - `Oidc object`

            Asserting party: a customer-registered OIDC federation issuer.

            - `type: optional "oidc"`

              default: oidc

            - `issuer: optional string or null`

              The federation issuer's URL. Null when the presented credential failed verification.

        - `ip_address: optional string or null`

        - `subject: optional string or null`

          The provider's verified identifier for the caller; its form depends on the provider.

        - `user_agent: optional string or null`

      - `AttestedDeviceActor object`

        An attested mobile device authenticated via Apple App Attest.

        - `type: optional "attested_device_actor"`

          default: attested_device_actor

        - `external_client_id: string`

        - `kid_hash: string`

        - `ip_address: optional string or null`

        - `user_agent: optional string or null`

    - `id: optional string`

      Unique identifier for the activity, e.g. "activity_abcd1234".

    - `created_at: optional string`

      When this activity occurred.

      format: date-time

    - `organization_id: optional string or null`

      ID of the organization this activity is associated with.

    - `organization_uuid: optional string or null`

      Organization UUID where the activity occurred. Null when the activity is not tied to an organization (for example, login and logout events or calls to the Compliance API).
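
    The twelve `actor` variants carry different sets of fields, so a client can branch on `actor.type` to pick an identifying one. The schema marks `type` optional, so this sketch also handles a missing value; `actorLabel` and its fallback strings are hypothetical.

    ```typescript
    // Only the identifying fields of each variant are modeled.
    type Actor =
      | { type?: "api_actor"; api_key_id: string }
      | { type?: "user_actor"; email_address: string }
      | { type?: "unauthenticated_user_actor"; ip_address: string; unauthenticated_email_address?: string | null }
      | { type?: "anthropic_actor"; email_address?: string | null }
      | { type?: "system_actor"; service?: string | null }
      | { type?: "agent_actor"; agent_id: string }
      | { type?: "admin_api_key_actor"; admin_api_key_id: string }
      | { type?: "service_account_actor"; service_account_id: string }
      | { type?: "scim_directory_sync_actor"; directory_id: string }
      | { type?: "federated_identity_actor"; issuer: string; subject: string }
      | { type?: "federated_actor"; subject?: string | null }
      | { type?: "attested_device_actor"; external_client_id: string };

    // Hypothetical helper: returns a short display label for an actor.
    function actorLabel(actor: Actor): string {
      switch (actor.type) {
        case "api_actor":
          return actor.api_key_id;
        case "user_actor":
          return actor.email_address;
        case "unauthenticated_user_actor":
          // The email is optional, so fall back to the required IP address.
          return actor.unauthenticated_email_address ?? actor.ip_address;
        case "anthropic_actor":
          return actor.email_address ?? "Anthropic";
        case "system_actor":
          return actor.service ?? "system";
        case "agent_actor":
          return actor.agent_id;
        case "admin_api_key_actor":
          return actor.admin_api_key_id;
        case "service_account_actor":
          return actor.service_account_id;
        case "scim_directory_sync_actor":
          return actor.directory_id;
        case "federated_identity_actor":
          // An OIDC subject is unique only within its issuer, so show both.
          return `${actor.subject} (${actor.issuer})`;
        case "federated_actor":
          return actor.subject ?? "federated actor";
        case "attested_device_actor":
          return actor.external_client_id;
        case undefined:
          return "unknown actor";
      }
    }
    ```

    Leaving out a `default` branch lets the compiler, in strict mode, flag any variant added to the union but not handled in the switch.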

  - `PrepaidExtraUsageAutoReloadSettingsUpdated object`

    Prepaid usage credit auto-reload settings were updated.

    - `type: optional "prepaid_extra_usage_auto_reload_settings_updated"`

      default: prepaid_extra_usage_auto_reload_settings_updated

    - `actor: APIActor or UserActor or UnauthenticatedUserActor or 9 more`

      - `APIActor object`

        - `type: optional "api_actor"`

          default: api_actor

        - `api_key_id: string`

        - `ip_address: string`

        - `user_agent: string`

      - `UserActor object`

        - `type: optional "user_actor"`

          default: user_actor

        - `email_address: string`

          format: email

        - `ip_address: string`

        - `user_agent: string`

        - `user_id: string`

      - `UnauthenticatedUserActor object`

        - `type: optional "unauthenticated_user_actor"`

          default: unauthenticated_user_actor

        - `ip_address: string`

        - `user_agent: string`

        - `unauthenticated_email_address: optional string or null`

          format: email

      - `AnthropicActor object`

        - `type: optional "anthropic_actor"`

          default: anthropic_actor

        - `email_address: optional string or null`

          format: email

      - `SystemActor object`

        Automated background processing performed by Anthropic systems, acting
        without a user or customer credential.

        - `type: optional "system_actor"`

          default: system_actor

        - `service: optional string or null`

          Name of the automated process that performed the action, when known.

      - `AgentActor object`

        An agent acting under its own identity rather than a user's.

        - `type: optional "agent_actor"`

          default: agent_actor

        - `agent_id: string`

          The agent's ID, such as "cagt_01HX...".

      - `AdminAPIKeyActor object`

        - `type: optional "admin_api_key_actor"`

          default: admin_api_key_actor

        - `admin_api_key_id: string`

        - `ip_address: string`

        - `user_agent: string`

      - `ServiceAccountActor object`

        - `type: optional "service_account_actor"`

          default: service_account_actor

        - `ip_address: string`

        - `service_account_id: string`

        - `user_agent: string`

      - `ScimDirectorySyncActor object`

        - `type: optional "scim_directory_sync_actor"`

          default: scim_directory_sync_actor

        - `directory_id: string`

        - `workos_event_id: string`

        - `idp_connection_type: optional string or null`

      - `FederatedIdentityActor object`

        A federated external workload authenticated via a verified OIDC token.

        Carries the verified issuer, subject, and audience claims from the
        presented JWT.

        - `type: optional "federated_identity_actor"`

          default: federated_identity_actor

        - `issuer: string`

        - `subject: string`

        - `audience: optional array of string`

        - `ip_address: optional string or null`

        - `user_agent: optional string or null`

      - `FederatedActor object`

        An external identity asserted by a trusted provider (a cloud-provider
        gateway or a customer-registered federation issuer), acting without an
        Anthropic-provisioned account or service account.

        - `type: optional "federated_actor"`

          default: federated_actor

        - `provider: Aws or Azure or Gcp or Oidc`

          - `Aws object`

            Asserting party: the AWS account the organization is bound to.

            - `type: optional "aws"`

              default: aws

            - `account_id: string`

            - `signed_principal: string`

              The AWS-signed ARN of the IAM principal that requested the token.

          - `Azure object`

            Asserting party: the Azure subscription the organization is bound to.

            - `type: optional "azure"`

              default: azure

            - `subscription_id: string`

          - `Gcp object`

            Asserting party: the GCP project the organization is bound to.

            - `type: optional "gcp"`

              default: gcp

            - `project_number: string`

          - `Oidc object`

            Asserting party: a customer-registered OIDC federation issuer.

            - `type: optional "oidc"`

              default: oidc

            - `issuer: optional string or null`

              The federation issuer's URL. Null when the presented credential failed verification.

        - `ip_address: optional string or null`

        - `subject: optional string or null`

          The provider's verified identifier for the caller; its form depends on the provider.

        - `user_agent: optional string or null`

      - `AttestedDeviceActor object`

        An attested mobile device authenticated via Apple App Attest.

        - `type: optional "attested_device_actor"`

          default: attested_device_actor

        - `external_client_id: string`

        - `kid_hash: string`

        - `ip_address: optional string or null`

        - `user_agent: optional string or null`

    - `id: optional string`

      Unique identifier for the activity, e.g. "activity_abcd1234".

    - `created_at: optional string`

      When this activity occurred.

      format: date-time

    - `organization_id: optional string or null`

      ID of the organization this activity is associated with.

    - `organization_uuid: optional string or null`

      Organization UUID where the activity occurred. Null when the activity is not tied to an organization (for example, login and logout events or calls to the Compliance API).
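
    To review auto-reload changes together, a request can filter on both this type and `prepaid_extra_usage_auto_reload_enabled`. The sketch below only builds the request path. It assumes these `type` values are accepted by `activity_types[]` and that multiple values are sent by repeating the parameter; `activitiesPath` is a hypothetical helper.

    ```typescript
    // Hypothetical helper: builds the path and query string for a type filter.
    function activitiesPath(activityTypes: string[]): string {
      const params = new URLSearchParams();
      for (const activityType of activityTypes) {
        // Assumption: array values are sent as a repeated parameter.
        params.append("activity_types[]", activityType);
      }
      return `/v1/compliance/activities?${params.toString()}`;
    }

    const autoReloadPath = activitiesPath([
      "prepaid_extra_usage_auto_reload_enabled",
      "prepaid_extra_usage_auto_reload_settings_updated",
    ]);
    ```

    `URLSearchParams` percent-encodes the brackets, so the parameter name is sent as `activity_types%5B%5D`.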

  - `PrimaryOwnerTransferred object`

    The primary owner role was transferred to another member of the organization.

    - `type: optional "primary_owner_transferred"`

      default: primary_owner_transferred

    - `actor: APIActor or UserActor or UnauthenticatedUserActor or 9 more`

      - `APIActor object`

        - `type: optional "api_actor"`

          default: api_actor

        - `api_key_id: string`

        - `ip_address: string`

        - `user_agent: string`

      - `UserActor object`

        - `type: optional "user_actor"`

          default: user_actor

        - `email_address: string`

          format: email

        - `ip_address: string`

        - `user_agent: string`

        - `user_id: string`

      - `UnauthenticatedUserActor object`

        - `type: optional "unauthenticated_user_actor"`

          default: unauthenticated_user_actor

        - `ip_address: string`

        - `user_agent: string`

        - `unauthenticated_email_address: optional string or null`

          format: email

      - `AnthropicActor object`

        - `type: optional "anthropic_actor"`

          default: anthropic_actor

        - `email_address: optional string or null`

          format: email

      - `SystemActor object`

        Automated background processing performed by Anthropic systems, acting
        without a user or customer credential.

        - `type: optional "system_actor"`

          default: system_actor

        - `service: optional string or null`

          Name of the automated process that performed the action, when known.

      - `AgentActor object`

        An agent acting under its own identity rather than a user's.

        - `type: optional "agent_actor"`

          default: agent_actor

        - `agent_id: string`

          The agent's ID, such as "cagt_01HX...".

      - `AdminAPIKeyActor object`

        - `type: optional "admin_api_key_actor"`

          default: admin_api_key_actor

        - `admin_api_key_id: string`

        - `ip_address: string`

        - `user_agent: string`

      - `ServiceAccountActor object`

        - `type: optional "service_account_actor"`

          default: service_account_actor

        - `ip_address: string`

        - `service_account_id: string`

        - `user_agent: string`

      - `ScimDirectorySyncActor object`

        - `type: optional "scim_directory_sync_actor"`

          default: scim_directory_sync_actor

        - `directory_id: string`

        - `workos_event_id: string`

        - `idp_connection_type: optional string or null`

      - `FederatedIdentityActor object`

        A federated external workload authenticated via a verified OIDC token.

        Carries the verified issuer, subject, and audience claims from the
        presented JWT.

        - `type: optional "federated_identity_actor"`

          default: federated_identity_actor

        - `issuer: string`

        - `subject: string`

        - `audience: optional array of string`

        - `ip_address: optional string or null`

        - `user_agent: optional string or null`

      - `FederatedActor object`

        An external identity asserted by a trusted provider (a cloud-provider
        gateway or a customer-registered federation issuer), acting without an
        Anthropic-provisioned account or service account.

        - `type: optional "federated_actor"`

          default: federated_actor

        - `provider: Aws or Azure or Gcp or Oidc`

          - `Aws object`

            Asserting party: the AWS account the organization is bound to.

            - `type: optional "aws"`

              default: aws

            - `account_id: string`

            - `signed_principal: string`

              The AWS-signed ARN of the IAM principal that requested the token.

          - `Azure object`

            Asserting party: the Azure subscription the organization is bound to.

            - `type: optional "azure"`

              default: azure

            - `subscription_id: string`

          - `Gcp object`

            Asserting party: the GCP project the organization is bound to.

            - `type: optional "gcp"`

              default: gcp

            - `project_number: string`

          - `Oidc object`

            Asserting party: a customer-registered OIDC federation issuer.

            - `type: optional "oidc"`

              default: oidc

            - `issuer: optional string or null`

              The federation issuer's URL. Null when the presented credential failed verification.

        - `ip_address: optional string or null`

        - `subject: optional string or null`

          The provider's verified identifier for the caller; its form depends on the provider.

        - `user_agent: optional string or null`

      - `AttestedDeviceActor object`

        An attested mobile device authenticated via Apple App Attest.

        - `type: optional "attested_device_actor"`

          default: attested_device_actor

        - `external_client_id: string`

        - `kid_hash: string`

        - `ip_address: optional string or null`

        - `user_agent: optional string or null`

    - `new_owner_id: string`

      Tagged ID of the member who became the primary owner.

    - `previous_owner_id: string`

      Tagged ID of the member who was the primary owner before the transfer.

    - `id: optional string`

      Unique identifier for the activity, e.g. "activity_abcd1234".

    - `created_at: optional string`

      When this activity occurred.

      format: date-time

    - `organization_id: optional string or null`

      ID of the organization this activity is associated with.

    - `organization_uuid: optional string or null`

      Organization UUID where the activity occurred. Null when the activity is not tied to an organization (for example, login and logout events or calls to the Compliance API).
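
    Since each transfer records both `previous_owner_id` and `new_owner_id`, a sequence of them can be read as an ownership history. A rough sketch, assuming the input holds every transfer for a single organization and that `created_at` is set on each one; `ownerHistory` is a hypothetical name.

    ```typescript
    interface PrimaryOwnerTransferred {
      previous_owner_id: string;
      new_owner_id: string;
      // Assumption: present on every input, although the schema marks it optional.
      created_at: string;
    }

    // Hypothetical helper: lists owner IDs from earliest to most recent.
    function ownerHistory(transfers: PrimaryOwnerTransferred[]): string[] {
      // Copy before sorting so the caller's array is left unchanged.
      const ordered = transfers
        .slice()
        .sort((a, b) => Date.parse(a.created_at) - Date.parse(b.created_at));
      if (ordered.length === 0) {
        return [];
      }
      // The earliest known owner is the one who gave up the role first.
      const owners = [ordered[0].previous_owner_id];
      for (const transfer of ordered) {
        owners.push(transfer.new_owner_id);
      }
      return owners;
    }
    ```

    Under these assumptions, the last element is the most recent primary owner.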

  - `ClaudeProjectArchived object`

    A Claude project was archived.

    - `type: optional "claude_project_archived"`

      default: claude_project_archived

    - `actor: APIActor or UserActor or UnauthenticatedUserActor or 9 more`

      - `APIActor object`

        - `type: optional "api_actor"`

          default: api_actor

        - `api_key_id: string`

        - `ip_address: string`

        - `user_agent: string`

      - `UserActor object`

        - `type: optional "user_actor"`

          default: user_actor

        - `email_address: string`

          format: email

        - `ip_address: string`

        - `user_agent: string`

        - `user_id: string`

      - `UnauthenticatedUserActor object`

        - `type: optional "unauthenticated_user_actor"`

          default: unauthenticated_user_actor

        - `ip_address: string`

        - `user_agent: string`

        - `unauthenticated_email_address: optional string or null`

          format: email

      - `AnthropicActor object`

        - `type: optional "anthropic_actor"`

          default: anthropic_actor

        - `email_address: optional string or null`

          format: email

      - `SystemActor object`

        Automated background processing performed by Anthropic systems, acting
        without a user or customer credential.

        - `type: optional "system_actor"`

          default: system_actor

        - `service: optional string or null`

          Name of the automated process that performed the action, when known.

      - `AgentActor object`

        An agent acting under its own identity rather than a user's.

        - `type: optional "agent_actor"`

          default: agent_actor

        - `agent_id: string`

          The agent's ID, such as "cagt_01HX...".

      - `AdminAPIKeyActor object`

        - `type: optional "admin_api_key_actor"`

          default: admin_api_key_actor

        - `admin_api_key_id: string`

        - `ip_address: string`

        - `user_agent: string`

      - `ServiceAccountActor object`

        - `type: optional "service_account_actor"`

          default: service_account_actor

        - `ip_address: string`

        - `service_account_id: string`

        - `user_agent: string`

      - `ScimDirectorySyncActor object`

        - `type: optional "scim_directory_sync_actor"`

          default: scim_directory_sync_actor

        - `directory_id: string`

        - `workos_event_id: string`

        - `idp_connection_type: optional string or null`

      - `FederatedIdentityActor object`

        A federated external workload authenticated via a verified OIDC token.

        Carries the verified issuer, subject, and audience claims from the
        presented JWT.

        - `type: optional "federated_identity_actor"`

          default: federated_identity_actor

        - `issuer: string`

        - `subject: string`

        - `audience: optional array of string`

        - `ip_address: optional string or null`

        - `user_agent: optional string or null`

      - `FederatedActor object`

        An external identity asserted by a trusted provider (a cloud-provider
        gateway or a customer-registered federation issuer), acting without an
        Anthropic-provisioned account or service account.

        - `type: optional "federated_actor"`

          default: federated_actor

        - `provider: Aws or Azure or Gcp or Oidc`

          - `Aws object`

            Asserting party: the AWS account the organization is bound to.

            - `type: optional "aws"`

              default: aws

            - `account_id: string`

            - `signed_principal: string`

              The AWS-signed ARN of the IAM principal that requested the token.

          - `Azure object`

            Asserting party: the Azure subscription the organization is bound to.

            - `type: optional "azure"`

              default: azure

            - `subscription_id: string`

          - `Gcp object`

            Asserting party: the GCP project the organization is bound to.

            - `type: optional "gcp"`

              default: gcp

            - `project_number: string`

          - `Oidc object`

            Asserting party: a customer-registered OIDC federation issuer.

            - `type: optional "oidc"`

              default: oidc

            - `issuer: optional string or null`

              The federation issuer's URL. Null when the presented credential failed verification.

        - `ip_address: optional string or null`

        - `subject: optional string or null`

          The provider's verified identifier for the caller; its form depends on the provider.

        - `user_agent: optional string or null`

      - `AttestedDeviceActor object`

        An attested mobile device authenticated via Apple App Attest.

        - `type: optional "attested_device_actor"`

          default: attested_device_actor

        - `external_client_id: string`

        - `kid_hash: string`

        - `ip_address: optional string or null`

        - `user_agent: optional string or null`

    - `claude_project_id: string`

      Tagged ID of the project that was archived, e.g. "claude_proj_01HX...".

    - `id: optional string`

      Unique identifier for the activity, e.g. "activity_abcd1234".

    - `created_at: optional string`

      When this activity occurred.

      format: date-time

    - `organization_id: optional string or null`

      ID of the organization this activity is associated with.

    - `organization_uuid: optional string or null`

      Organization UUID where the activity occurred. Null when the activity is not tied to an organization (for example, login and logout events or calls to the Compliance API).
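
    When the actor is a `FederatedActor`, its `provider` field is a second union that names the asserting party. The sketch below formats that party for a report and handles a missing `provider.type`, which the schema marks optional; `assertingParty` and its output strings are hypothetical.

    ```typescript
    type FederatedProvider =
      | { type?: "aws"; account_id: string; signed_principal: string }
      | { type?: "azure"; subscription_id: string }
      | { type?: "gcp"; project_number: string }
      | { type?: "oidc"; issuer?: string | null };

    // Hypothetical helper: describes which party asserted the identity.
    function assertingParty(provider: FederatedProvider): string {
      switch (provider.type) {
        case "aws":
          return `AWS account ${provider.account_id}`;
        case "azure":
          return `Azure subscription ${provider.subscription_id}`;
        case "gcp":
          return `GCP project ${provider.project_number}`;
        case "oidc":
          // A null issuer means the credential failed verification.
          if (provider.issuer === null) return "unverified OIDC credential";
          return provider.issuer
            ? `OIDC issuer ${provider.issuer}`
            : "OIDC issuer not given";
        case undefined:
          return "unknown provider";
      }
    }
    ```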

  - `ClaudeProjectCreated object`

    A Claude project was created.

    - `type: optional "claude_project_created"`

      default: claude_project_created

    - `actor: APIActor or UserActor or UnauthenticatedUserActor or 9 more`

      - `APIActor object`

        - `type: optional "api_actor"`

          default: api_actor

        - `api_key_id: string`

        - `ip_address: string`

        - `user_agent: string`

      - `UserActor object`

        - `type: optional "user_actor"`

          default: user_actor

        - `email_address: string`

          format: email

        - `ip_address: string`

        - `user_agent: string`

        - `user_id: string`

      - `UnauthenticatedUserActor object`

        - `type: optional "unauthenticated_user_actor"`

          default: unauthenticated_user_actor

        - `ip_address: string`

        - `user_agent: string`

        - `unauthenticated_email_address: optional string or null`

          format: email

      - `AnthropicActor object`

        - `type: optional "anthropic_actor"`

          default: anthropic_actor

        - `email_address: optional string or null`

          format: email

      - `SystemActor object`

        Automated background processing performed by Anthropic systems, acting
        without a user or customer credential.

        - `type: optional "system_actor"`

          default: system_actor

        - `service: optional string or null`

          Name of the automated process that performed the action, when known.

      - `AgentActor object`

        An agent acting under its own identity rather than a user's.

        - `type: optional "agent_actor"`

          default: agent_actor

        - `agent_id: string`

          The agent's ID, such as "cagt_01HX...".

      - `AdminAPIKeyActor object`

        - `type: optional "admin_api_key_actor"`

          default: admin_api_key_actor

        - `admin_api_key_id: string`

        - `ip_address: string`

        - `user_agent: string`

      - `ServiceAccountActor object`

        - `type: optional "service_account_actor"`

          default: service_account_actor

        - `ip_address: string`

        - `service_account_id: string`

        - `user_agent: string`

      - `ScimDirectorySyncActor object`

        - `type: optional "scim_directory_sync_actor"`

          default: scim_directory_sync_actor

        - `directory_id: string`

        - `workos_event_id: string`

        - `idp_connection_type: optional string or null`

      - `FederatedIdentityActor object`

        A federated external workload authenticated via a verified OIDC token.

        Carries the verified issuer, subject, and audience claims from the
        presented JWT.

        - `type: optional "federated_identity_actor"`

          default: federated_identity_actor

        - `issuer: string`

        - `subject: string`

        - `audience: optional array of string`

        - `ip_address: optional string or null`

        - `user_agent: optional string or null`

      - `FederatedActor object`

        An external identity asserted by a trusted provider (a cloud-provider
        gateway or a customer-registered federation issuer), acting without an
        Anthropic-provisioned account or service account.

        - `type: optional "federated_actor"`

          default: federated_actor

        - `provider: Aws or Azure or Gcp or Oidc`

          - `Aws object`

            Asserting party: the AWS account the organization is bound to.

            - `type: optional "aws"`

              default: aws

            - `account_id: string`

            - `signed_principal: string`

              The AWS-signed ARN of the IAM principal that requested the token.

          - `Azure object`

            Asserting party: the Azure subscription the organization is bound to.

            - `type: optional "azure"`

              default: azure

            - `subscription_id: string`

          - `Gcp object`

            Asserting party: the GCP project the organization is bound to.

            - `type: optional "gcp"`

              default: gcp

            - `project_number: string`

          - `Oidc object`

            Asserting party: a customer-registered OIDC federation issuer.

            - `type: optional "oidc"`

              default: oidc

            - `issuer: optional string or null`

              The federation issuer's URL. Null when the presented credential failed verification.

        - `ip_address: optional string or null`

        - `subject: optional string or null`

          The provider's verified identifier for the caller; its form depends on the provider.

        - `user_agent: optional string or null`

      - `AttestedDeviceActor object`

        An attested mobile device authenticated via Apple App Attest.

        - `type: optional "attested_device_actor"`

          default: attested_device_actor

        - `external_client_id: string`

        - `kid_hash: string`

        - `ip_address: optional string or null`

        - `user_agent: optional string or null`

    - `claude_project_id: string`

      Tagged ID of the project that was created, e.g. "claude_proj_01HX...".

    - `id: optional string`

      Unique identifier for the activity, e.g. "activity_abcd1234".

    - `created_at: optional string`

      When this activity occurred.

      format: date-time

    - `organization_id: optional string or null`

      ID of the organization this activity is associated with.

    - `organization_uuid: optional string or null`

      Organization UUID where the activity occurred. Null when the activity is not tied to an organization (for example, login and logout events or calls to the Compliance API).
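
    Only `actor` and `claude_project_id` are required on this object, so a runtime check can test those two fields plus `type`. A minimal sketch, assuming `type` is present; `isProjectCreated` is a hypothetical helper and the sample values are placeholders, not real IDs.

    ```typescript
    interface ClaudeProjectCreated {
      type: "claude_project_created";
      actor: object;
      claude_project_id: string;
    }

    // Hypothetical type guard for one parsed element of the response data.
    function isProjectCreated(value: unknown): value is ClaudeProjectCreated {
      if (typeof value !== "object" || value === null) {
        return false;
      }
      const record = value as Record<string, unknown>;
      return (
        // Assumption: `type` is present; an object without it is rejected.
        record.type === "claude_project_created" &&
        typeof record.claude_project_id === "string" &&
        typeof record.actor === "object" &&
        record.actor !== null
      );
    }

    // Placeholder activity for illustration only.
    const sample: unknown = {
      type: "claude_project_created",
      actor: { type: "system_actor" },
      claude_project_id: "placeholder-project-id",
    };
    const createdProjectId = isProjectCreated(sample) ? sample.claude_project_id : null;
    ```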

  - `ClaudeProjectDeleted object`

    A Claude project was deleted.

    - `type: optional "claude_project_deleted"`

      default: claude_project_deleted

    - `actor: APIActor or UserActor or UnauthenticatedUserActor or 9 more`

      - `APIActor object`

        - `type: optional "api_actor"`

          default: api_actor

        - `api_key_id: string`

        - `ip_address: string`

        - `user_agent: string`

      - `UserActor object`

        - `type: optional "user_actor"`

          default: user_actor

        - `email_address: string`

          format: email

        - `ip_address: string`

        - `user_agent: string`

        - `user_id: string`

      - `UnauthenticatedUserActor object`

        - `type: optional "unauthenticated_user_actor"`

          default: unauthenticated_user_actor

        - `ip_address: string`

        - `user_agent: string`

        - `unauthenticated_email_address: optional string or null`

          format: email

      - `AnthropicActor object`

        - `type: optional "anthropic_actor"`

          default: anthropic_actor

        - `email_address: optional string or null`

          format: email

      - `SystemActor object`

        Automated background processing performed by Anthropic systems, acting
        without a user or customer credential.

        - `type: optional "system_actor"`

          default: system_actor

        - `service: optional string or null`

          Name of the automated process that performed the action, when known.

      - `AgentActor object`

        An agent acting under its own identity rather than a user's.

        - `type: optional "agent_actor"`

          default: agent_actor

        - `agent_id: string`

          The agent's ID, such as "cagt_01HX...".

      - `AdminAPIKeyActor object`

        - `type: optional "admin_api_key_actor"`

          default: admin_api_key_actor

        - `admin_api_key_id: string`

        - `ip_address: string`

        - `user_agent: string`

      - `ServiceAccountActor object`

        - `type: optional "service_account_actor"`

          default: service_account_actor

        - `ip_address: string`

        - `service_account_id: string`

        - `user_agent: string`

      - `ScimDirectorySyncActor object`

        - `type: optional "scim_directory_sync_actor"`

          default: scim_directory_sync_actor

        - `directory_id: string`

        - `workos_event_id: string`

        - `idp_connection_type: optional string or null`

      - `FederatedIdentityActor object`

        A federated external workload authenticated via a verified OIDC token.

        Carries the verified issuer, subject, and audience claims from the
        presented JWT.

        - `type: optional "federated_identity_actor"`

          default: federated_identity_actor

        - `issuer: string`

        - `subject: string`

        - `audience: optional array of string`

        - `ip_address: optional string or null`

        - `user_agent: optional string or null`

      - `FederatedActor object`

        An external identity asserted by a trusted provider (a cloud-provider
        gateway or a customer-registered federation issuer), acting without an
        Anthropic-provisioned account or service account.

        - `type: optional "federated_actor"`

          default: federated_actor

        - `provider: Aws or Azure or Gcp or Oidc`

          - `Aws object`

            Asserting party: the AWS account the organization is bound to.

            - `type: optional "aws"`

              default: aws

            - `account_id: string`

            - `signed_principal: string`

              The AWS-signed ARN of the IAM principal that requested the token.

          - `Azure object`

            Asserting party: the Azure subscription the organization is bound to.

            - `type: optional "azure"`

              default: azure

            - `subscription_id: string`

          - `Gcp object`

            Asserting party: the GCP project the organization is bound to.

            - `type: optional "gcp"`

              default: gcp

            - `project_number: string`

          - `Oidc object`

            Asserting party: a customer-registered OIDC federation issuer.

            - `type: optional "oidc"`

              default: oidc

            - `issuer: optional string or null`

              The federation issuer's URL. Null when the presented credential failed verification.

        - `ip_address: optional string or null`

        - `subject: optional string or null`

          The provider's verified identifier for the caller; its form depends on the provider.

        - `user_agent: optional string or null`

      - `AttestedDeviceActor object`

        An attested mobile device authenticated via Apple App Attest.

        - `type: optional "attested_device_actor"`

          default: attested_device_actor

        - `external_client_id: string`

        - `kid_hash: string`

        - `ip_address: optional string or null`

        - `user_agent: optional string or null`

    - `claude_project_id: string`

      Tagged ID of the project that was deleted, e.g. "claude_proj_01HX...".

    - `id: optional string`

      Unique identifier for the activity, e.g. "activity_abcd1234".

    - `created_at: optional string`

      When this activity occurred.

      format: date-time

    - `organization_id: optional string or null`

      ID of the organization this activity is associated with.

    - `organization_uuid: optional string or null`

      UUID of the organization where the activity occurred. Null when the activity is not tied to an organization (for example, login and logout events or calls to the Compliance API).
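
    When `actor` is a `FederatedActor`, the fields on `provider` depend on its `type`. The following minimal sketch narrows on that tag to name the asserting party. The schema marks `type` optional, so the sketch also handles a missing `type`. The `FederatedProvider` alias, the `assertingParty` helper, and the label format are hypothetical.

    ```typescript
    // Hypothetical alias built from the provider fields in the schema.
    // The schema marks `type` optional.
    type FederatedProvider =
      | { type?: "aws"; account_id: string; signed_principal: string }
      | { type?: "azure"; subscription_id: string }
      | { type?: "gcp"; project_number: string }
      | { type?: "oidc"; issuer?: string | null };

    // Hypothetical helper: returns a short label for the asserting party.
    function assertingParty(provider: FederatedProvider): string {
      switch (provider.type) {
        case "aws":
          return `aws:${provider.account_id}`;
        case "azure":
          return `azure:${provider.subscription_id}`;
        case "gcp":
          return `gcp:${provider.project_number}`;
        case "oidc":
          // A null issuer means the presented credential failed verification.
          if (provider.issuer === null) return "oidc:unverified";
          // The schema does not say what an omitted issuer means.
          if (provider.issuer === undefined) return "oidc:unknown";
          return `oidc:${provider.issuer}`;
        default:
          // No `type` to narrow on.
          return "unknown";
      }
    }
    ```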

  - `ClaudeProjectDocumentAccessFailed object`

    An attempt to access a document in a Claude project failed.

    - `type: optional "claude_project_document_access_failed"`

      default: claude_project_document_access_failed

    - `actor: APIActor or UserActor or UnauthenticatedUserActor or 9 more`

      - `APIActor object`

        - `type: optional "api_actor"`

          default: api_actor

        - `api_key_id: string`

        - `ip_address: string`

        - `user_agent: string`

      - `UserActor object`

        - `type: optional "user_actor"`

          default: user_actor

        - `email_address: string`

          format: email

        - `ip_address: string`

        - `user_agent: string`

        - `user_id: string`

      - `UnauthenticatedUserActor object`

        - `type: optional "unauthenticated_user_actor"`

          default: unauthenticated_user_actor

        - `ip_address: string`

        - `user_agent: string`

        - `unauthenticated_email_address: optional string or null`

          format: email

      - `AnthropicActor object`

        - `type: optional "anthropic_actor"`

          default: anthropic_actor

        - `email_address: optional string or null`

          format: email

      - `SystemActor object`

        Automated background processing performed by Anthropic systems, acting
        without a user or customer credential.

        - `type: optional "system_actor"`

          default: system_actor

        - `service: optional string or null`

          Name of the automated process that performed the action, when known.

      - `AgentActor object`

        An agent acting under its own identity rather than a user's.

        - `type: optional "agent_actor"`

          default: agent_actor

        - `agent_id: string`

          The agent's ID, such as "cagt_01HX...".

      - `AdminAPIKeyActor object`

        - `type: optional "admin_api_key_actor"`

          default: admin_api_key_actor

        - `admin_api_key_id: string`

        - `ip_address: string`

        - `user_agent: string`

      - `ServiceAccountActor object`

        - `type: optional "service_account_actor"`

          default: service_account_actor

        - `ip_address: string`

        - `service_account_id: string`

        - `user_agent: string`

      - `ScimDirectorySyncActor object`

        - `type: optional "scim_directory_sync_actor"`

          default: scim_directory_sync_actor

        - `directory_id: string`

        - `workos_event_id: string`

        - `idp_connection_type: optional string or null`

      - `FederatedIdentityActor object`

        A federated external workload authenticated via a verified OIDC token.

        Carries the verified issuer, subject, and audience claims from the
        presented JWT.

        - `type: optional "federated_identity_actor"`

          default: federated_identity_actor

        - `issuer: string`

        - `subject: string`

        - `audience: optional array of string`

        - `ip_address: optional string or null`

        - `user_agent: optional string or null`

      - `FederatedActor object`

        An external identity asserted by a trusted provider — a cloud-provider
        gateway or a customer-registered federation issuer — acting without an
        Anthropic-provisioned account or service account.

        - `type: optional "federated_actor"`

          default: federated_actor

        - `provider: Aws or Azure or Gcp or Oidc`

          - `Aws object`

            Asserting party: the AWS account the organization is bound to.

            - `type: optional "aws"`

              default: aws

            - `account_id: string`

            - `signed_principal: string`

              The AWS-signed ARN of the IAM principal that requested the token.

          - `Azure object`

            Asserting party: the Azure subscription the organization is bound to.

            - `type: optional "azure"`

              default: azure

            - `subscription_id: string`

          - `Gcp object`

            Asserting party: the GCP project the organization is bound to.

            - `type: optional "gcp"`

              default: gcp

            - `project_number: string`

          - `Oidc object`

            Asserting party: a customer-registered OIDC federation issuer.

            - `type: optional "oidc"`

              default: oidc

            - `issuer: optional string or null`

              The federation issuer's URL. Null when the presented credential failed verification.

        - `ip_address: optional string or null`

        - `subject: optional string or null`

          The provider's verified identifier for the caller; its form depends on the provider.

        - `user_agent: optional string or null`

      - `AttestedDeviceActor object`

        An attested mobile device authenticated via Apple App Attest.

        - `type: optional "attested_device_actor"`

          default: attested_device_actor

        - `external_client_id: string`

        - `kid_hash: string`

        - `ip_address: optional string or null`

        - `user_agent: optional string or null`

    - `claude_project_id: string`

      Tagged ID of the project the request targeted, e.g. "claude_proj_01HX...".

    - `id: optional string`

      Unique identifier for the activity, e.g. "activity_abcd1234".

    - `claude_project_document_id: optional string or null`

      Tagged ID of the document the request tried to access, e.g. "claude_proj_doc_01HX...". Absent when the request did not carry a well-formed document identifier.

    - `created_at: optional string`

      When this activity occurred.

      format: date-time

    - `organization_id: optional string or null`

      ID of the organization this activity is associated with.

    - `organization_uuid: optional string or null`

      UUID of the organization where the activity occurred. Null when the activity is not tied to an organization (for example, login and logout events or calls to the Compliance API).

    - `filename: optional string or null`

      **Deprecated**

      No longer populated. Where `claude_project_document_id` is present, resolve the name via the Compliance API project documents endpoint.
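
    Because `filename` is no longer populated, a client that wants document names has to look them up by ID. This sketch collects the distinct IDs worth resolving and skips activities that carry none. The `AccessFailed` interface and `documentIdsToResolve` helper are hypothetical, and the lookup request itself is not shown.

    ```typescript
    // Hypothetical subset of ClaudeProjectDocumentAccessFailed.
    interface AccessFailed {
      claude_project_id: string;
      claude_project_document_id?: string | null;
    }

    // Hypothetical helper: distinct document IDs, in first-seen order.
    function documentIdsToResolve(activities: AccessFailed[]): string[] {
      const ids: string[] = [];
      for (const activity of activities) {
        const documentId = activity.claude_project_document_id;
        // Skip activities whose request carried no well-formed document ID.
        if (!documentId) continue;
        if (ids.indexOf(documentId) === -1) ids.push(documentId);
      }
      return ids;
    }
    ```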

  - `ClaudeProjectDocumentBulkDeletionAuditTruncated object`

    A bulk request to delete documents from a Claude project failed, and it targeted more documents than were individually recorded in the audit log.

    - `type: optional "claude_project_document_bulk_deletion_audit_truncated"`

      default: claude_project_document_bulk_deletion_audit_truncated

    - `actor: APIActor or UserActor or UnauthenticatedUserActor or 9 more`

      - `APIActor object`

        - `type: optional "api_actor"`

          default: api_actor

        - `api_key_id: string`

        - `ip_address: string`

        - `user_agent: string`

      - `UserActor object`

        - `type: optional "user_actor"`

          default: user_actor

        - `email_address: string`

          format: email

        - `ip_address: string`

        - `user_agent: string`

        - `user_id: string`

      - `UnauthenticatedUserActor object`

        - `type: optional "unauthenticated_user_actor"`

          default: unauthenticated_user_actor

        - `ip_address: string`

        - `user_agent: string`

        - `unauthenticated_email_address: optional string or null`

          format: email

      - `AnthropicActor object`

        - `type: optional "anthropic_actor"`

          default: anthropic_actor

        - `email_address: optional string or null`

          format: email

      - `SystemActor object`

        Automated background processing performed by Anthropic systems, acting
        without a user or customer credential.

        - `type: optional "system_actor"`

          default: system_actor

        - `service: optional string or null`

          Name of the automated process that performed the action, when known.

      - `AgentActor object`

        An agent acting under its own identity rather than a user's.

        - `type: optional "agent_actor"`

          default: agent_actor

        - `agent_id: string`

          The agent's ID, such as "cagt_01HX...".

      - `AdminAPIKeyActor object`

        - `type: optional "admin_api_key_actor"`

          default: admin_api_key_actor

        - `admin_api_key_id: string`

        - `ip_address: string`

        - `user_agent: string`

      - `ServiceAccountActor object`

        - `type: optional "service_account_actor"`

          default: service_account_actor

        - `ip_address: string`

        - `service_account_id: string`

        - `user_agent: string`

      - `ScimDirectorySyncActor object`

        - `type: optional "scim_directory_sync_actor"`

          default: scim_directory_sync_actor

        - `directory_id: string`

        - `workos_event_id: string`

        - `idp_connection_type: optional string or null`

      - `FederatedIdentityActor object`

        A federated external workload authenticated via a verified OIDC token.

        Carries the verified issuer, subject, and audience claims from the
        presented JWT.

        - `type: optional "federated_identity_actor"`

          default: federated_identity_actor

        - `issuer: string`

        - `subject: string`

        - `audience: optional array of string`

        - `ip_address: optional string or null`

        - `user_agent: optional string or null`

      - `FederatedActor object`

        An external identity asserted by a trusted provider — a cloud-provider
        gateway or a customer-registered federation issuer — acting without an
        Anthropic-provisioned account or service account.

        - `type: optional "federated_actor"`

          default: federated_actor

        - `provider: Aws or Azure or Gcp or Oidc`

          - `Aws object`

            Asserting party: the AWS account the organization is bound to.

            - `type: optional "aws"`

              default: aws

            - `account_id: string`

            - `signed_principal: string`

              The AWS-signed ARN of the IAM principal that requested the token.

          - `Azure object`

            Asserting party: the Azure subscription the organization is bound to.

            - `type: optional "azure"`

              default: azure

            - `subscription_id: string`

          - `Gcp object`

            Asserting party: the GCP project the organization is bound to.

            - `type: optional "gcp"`

              default: gcp

            - `project_number: string`

          - `Oidc object`

            Asserting party: a customer-registered OIDC federation issuer.

            - `type: optional "oidc"`

              default: oidc

            - `issuer: optional string or null`

              The federation issuer's URL. Null when the presented credential failed verification.

        - `ip_address: optional string or null`

        - `subject: optional string or null`

          The provider's verified identifier for the caller; its form depends on the provider.

        - `user_agent: optional string or null`

      - `AttestedDeviceActor object`

        An attested mobile device authenticated via Apple App Attest.

        - `type: optional "attested_device_actor"`

          default: attested_device_actor

        - `external_client_id: string`

        - `kid_hash: string`

        - `ip_address: optional string or null`

        - `user_agent: optional string or null`

    - `audited_count: number`

      Number of documents that received an individual audit record.

    - `claude_project_id: string`

      Tagged ID of the project the bulk deletion targeted, e.g. "claude_proj_01HX...".

    - `requested_count: number`

      Total number of documents the request asked to delete.

    - `id: optional string`

      Unique identifier for the activity, e.g. "activity_abcd1234".

    - `created_at: optional string`

      When this activity occurred.

      format: date-time

    - `organization_id: optional string or null`

      ID of the organization this activity is associated with.

    - `organization_uuid: optional string or null`

      UUID of the organization where the activity occurred. Null when the activity is not tied to an organization (for example, login and logout events or calls to the Compliance API).
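
    The difference between `requested_count` and `audited_count` should give the number of documents with no individual audit record. A minimal sketch, assuming the audited documents are a subset of the requested ones. The `AuditTruncated` interface, the `unauditedCount` helper, and the sample values are hypothetical.

    ```typescript
    // Hypothetical subset of ClaudeProjectDocumentBulkDeletionAuditTruncated.
    interface AuditTruncated {
      claude_project_id: string;
      requested_count: number;
      audited_count: number;
    }

    // Hypothetical helper: requested documents that have no individual record.
    // Assumption: every audited document was also a requested document.
    function unauditedCount(activity: AuditTruncated): number {
      return activity.requested_count - activity.audited_count;
    }

    // Placeholder values, for illustration only.
    const truncated: AuditTruncated = {
      claude_project_id: "claude_proj_example",
      requested_count: 250,
      audited_count: 100,
    };
    console.log(unauditedCount(truncated)); // prints 150
    ```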

  - `ClaudeProjectDocumentDeleted object`

    A document was deleted from a Claude project.

    - `type: optional "claude_project_document_deleted"`

      default: claude_project_document_deleted

    - `actor: APIActor or UserActor or UnauthenticatedUserActor or 9 more`

      - `APIActor object`

        - `type: optional "api_actor"`

          default: api_actor

        - `api_key_id: string`

        - `ip_address: string`

        - `user_agent: string`

      - `UserActor object`

        - `type: optional "user_actor"`

          default: user_actor

        - `email_address: string`

          format: email

        - `ip_address: string`

        - `user_agent: string`

        - `user_id: string`

      - `UnauthenticatedUserActor object`

        - `type: optional "unauthenticated_user_actor"`

          default: unauthenticated_user_actor

        - `ip_address: string`

        - `user_agent: string`

        - `unauthenticated_email_address: optional string or null`

          format: email

      - `AnthropicActor object`

        - `type: optional "anthropic_actor"`

          default: anthropic_actor

        - `email_address: optional string or null`

          format: email

      - `SystemActor object`

        Automated background processing performed by Anthropic systems, acting
        without a user or customer credential.

        - `type: optional "system_actor"`

          default: system_actor

        - `service: optional string or null`

          Name of the automated process that performed the action, when known.

      - `AgentActor object`

        An agent acting under its own identity rather than a user's.

        - `type: optional "agent_actor"`

          default: agent_actor

        - `agent_id: string`

          The agent's ID, such as "cagt_01HX...".

      - `AdminAPIKeyActor object`

        - `type: optional "admin_api_key_actor"`

          default: admin_api_key_actor

        - `admin_api_key_id: string`

        - `ip_address: string`

        - `user_agent: string`

      - `ServiceAccountActor object`

        - `type: optional "service_account_actor"`

          default: service_account_actor

        - `ip_address: string`

        - `service_account_id: string`

        - `user_agent: string`

      - `ScimDirectorySyncActor object`

        - `type: optional "scim_directory_sync_actor"`

          default: scim_directory_sync_actor

        - `directory_id: string`

        - `workos_event_id: string`

        - `idp_connection_type: optional string or null`

      - `FederatedIdentityActor object`

        A federated external workload authenticated via a verified OIDC token.

        Carries the verified issuer, subject, and audience claims from the
        presented JWT.

        - `type: optional "federated_identity_actor"`

          default: federated_identity_actor

        - `issuer: string`

        - `subject: string`

        - `audience: optional array of string`

        - `ip_address: optional string or null`

        - `user_agent: optional string or null`

      - `FederatedActor object`

        An external identity asserted by a trusted provider — a cloud-provider
        gateway or a customer-registered federation issuer — acting without an
        Anthropic-provisioned account or service account.

        - `type: optional "federated_actor"`

          default: federated_actor

        - `provider: Aws or Azure or Gcp or Oidc`

          - `Aws object`

            Asserting party: the AWS account the organization is bound to.

            - `type: optional "aws"`

              default: aws

            - `account_id: string`

            - `signed_principal: string`

              The AWS-signed ARN of the IAM principal that requested the token.

          - `Azure object`

            Asserting party: the Azure subscription the organization is bound to.

            - `type: optional "azure"`

              default: azure

            - `subscription_id: string`

          - `Gcp object`

            Asserting party: the GCP project the organization is bound to.

            - `type: optional "gcp"`

              default: gcp

            - `project_number: string`

          - `Oidc object`

            Asserting party: a customer-registered OIDC federation issuer.

            - `type: optional "oidc"`

              default: oidc

            - `issuer: optional string or null`

              The federation issuer's URL. Null when the presented credential failed verification.

        - `ip_address: optional string or null`

        - `subject: optional string or null`

          The provider's verified identifier for the caller; its form depends on the provider.

        - `user_agent: optional string or null`

      - `AttestedDeviceActor object`

        An attested mobile device authenticated via Apple App Attest.

        - `type: optional "attested_device_actor"`

          default: attested_device_actor

        - `external_client_id: string`

        - `kid_hash: string`

        - `ip_address: optional string or null`

        - `user_agent: optional string or null`

    - `claude_project_document_id: string`

      Tagged ID of the document that was deleted, e.g. "claude_proj_doc_01HX...".

    - `claude_project_id: string`

      Tagged ID of the project the document was deleted from, e.g. "claude_proj_01HX...".

    - `id: optional string`

      Unique identifier for the activity, e.g. "activity_abcd1234".

    - `created_at: optional string`

      When this activity occurred.

      format: date-time

    - `organization_id: optional string or null`

      ID of the organization this activity is associated with.

    - `organization_uuid: optional string or null`

      UUID of the organization where the activity occurred. Null when the activity is not tied to an organization (for example, login and logout events or calls to the Compliance API).

    - `filename: optional string or null`

      **Deprecated**

      No longer populated. The name can't be looked up once the document is deleted.
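
    Since the name can't be looked up after deletion, one option is to keep your own record of names resolved while the documents still existed. This sketch assumes such a record, `knownNames`, is maintained by the client. It is not part of the API, and the `DocumentDeleted` interface and `deletedDocumentLabel` helper are also hypothetical.

    ```typescript
    // Hypothetical subset of ClaudeProjectDocumentDeleted.
    interface DocumentDeleted {
      claude_project_id: string;
      claude_project_document_id: string;
    }

    // Hypothetical helper. Assumption: `knownNames` maps document IDs to names
    // the client saved before the documents were deleted.
    function deletedDocumentLabel(
      activity: DocumentDeleted,
      knownNames: Record<string, string | undefined>,
    ): string {
      const documentId = activity.claude_project_document_id;
      // Fall back to the ID when no name was saved.
      return knownNames[documentId] ?? documentId;
    }
    ```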

  - `ClaudeProjectDocumentDeletionFailed object`

    A request to delete a document from a Claude project failed.

    - `type: optional "claude_project_document_deletion_failed"`

      default: claude_project_document_deletion_failed

    - `actor: APIActor or UserActor or UnauthenticatedUserActor or 9 more`

      - `APIActor object`

        - `type: optional "api_actor"`

          default: api_actor

        - `api_key_id: string`

        - `ip_address: string`

        - `user_agent: string`

      - `UserActor object`

        - `type: optional "user_actor"`

          default: user_actor

        - `email_address: string`

          format: email

        - `ip_address: string`

        - `user_agent: string`

        - `user_id: string`

      - `UnauthenticatedUserActor object`

        - `type: optional "unauthenticated_user_actor"`

          default: unauthenticated_user_actor

        - `ip_address: string`

        - `user_agent: string`

        - `unauthenticated_email_address: optional string or null`

          format: email

      - `AnthropicActor object`

        - `type: optional "anthropic_actor"`

          default: anthropic_actor

        - `email_address: optional string or null`

          format: email

      - `SystemActor object`

        Automated background processing performed by Anthropic systems, acting
        without a user or customer credential.

        - `type: optional "system_actor"`

          default: system_actor

        - `service: optional string or null`

          Name of the automated process that performed the action, when known.

      - `AgentActor object`

        An agent acting under its own identity rather than a user's.

        - `type: optional "agent_actor"`

          default: agent_actor

        - `agent_id: string`

          The agent's ID, such as "cagt_01HX...".

      - `AdminAPIKeyActor object`

        - `type: optional "admin_api_key_actor"`

          default: admin_api_key_actor

        - `admin_api_key_id: string`

        - `ip_address: string`

        - `user_agent: string`

      - `ServiceAccountActor object`

        - `type: optional "service_account_actor"`

          default: service_account_actor

        - `ip_address: string`

        - `service_account_id: string`

        - `user_agent: string`

      - `ScimDirectorySyncActor object`

        - `type: optional "scim_directory_sync_actor"`

          default: scim_directory_sync_actor

        - `directory_id: string`

        - `workos_event_id: string`

        - `idp_connection_type: optional string or null`

      - `FederatedIdentityActor object`

        A federated external workload authenticated via a verified OIDC token.

        Carries the verified issuer, subject, and audience claims from the
        presented JWT.

        - `type: optional "federated_identity_actor"`

          default: federated_identity_actor

        - `issuer: string`

        - `subject: string`

        - `audience: optional array of string`

        - `ip_address: optional string or null`

        - `user_agent: optional string or null`

      - `FederatedActor object`

        An external identity asserted by a trusted provider — a cloud-provider
        gateway or a customer-registered federation issuer — acting without an
        Anthropic-provisioned account or service account.

        - `type: optional "federated_actor"`

          default: federated_actor

        - `provider: Aws or Azure or Gcp or Oidc`

          - `Aws object`

            Asserting party: the AWS account the organization is bound to.

            - `type: optional "aws"`

              default: aws

            - `account_id: string`

            - `signed_principal: string`

              The AWS-signed ARN of the IAM principal that requested the token.

          - `Azure object`

            Asserting party: the Azure subscription the organization is bound to.

            - `type: optional "azure"`

              default: azure

            - `subscription_id: string`

          - `Gcp object`

            Asserting party: the GCP project the organization is bound to.

            - `type: optional "gcp"`

              default: gcp

            - `project_number: string`

          - `Oidc object`

            Asserting party: a customer-registered OIDC federation issuer.

            - `type: optional "oidc"`

              default: oidc

            - `issuer: optional string or null`

              The federation issuer's URL. Null when the presented credential failed verification.

        - `ip_address: optional string or null`

        - `subject: optional string or null`

          The provider's verified identifier for the caller; its form depends on the provider.

        - `user_agent: optional string or null`

      - `AttestedDeviceActor object`

        An attested mobile device authenticated via Apple App Attest.

        - `type: optional "attested_device_actor"`

          default: attested_device_actor

        - `external_client_id: string`

        - `kid_hash: string`

        - `ip_address: optional string or null`

        - `user_agent: optional string or null`

    - `claude_project_id: string`

      Tagged ID of the project the deletion targeted, e.g. "claude_proj_01HX...".

    - `id: optional string`

      Unique identifier for the activity, e.g. "activity_abcd1234".

    - `claude_project_document_id: optional string or null`

      Tagged ID of the document the deletion targeted, e.g. "claude_proj_doc_01HX...".

    - `created_at: optional string`

      When this activity occurred.

      format: date-time

    - `filename: optional string or null`

      Name of the document, when known.

    - `organization_id: optional string or null`

      ID of the organization this activity is associated with.

    - `organization_uuid: optional string or null`

      UUID of the organization where the activity occurred. Null when the activity is not tied to an organization (for example, login and logout events or calls to the Compliance API).
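
    On this activity both `filename` and `claude_project_document_id` can be absent or null, while `claude_project_id` is required. A minimal sketch of picking the most specific identifier available. The `DeletionFailed` interface, the `deletionTarget` helper, and the fallback order are illustrative assumptions.

    ```typescript
    // Hypothetical subset of ClaudeProjectDocumentDeletionFailed.
    interface DeletionFailed {
      claude_project_id: string;
      claude_project_document_id?: string | null;
      filename?: string | null;
    }

    // Hypothetical helper. Assumed preference: name, then document ID, then project.
    function deletionTarget(activity: DeletionFailed): string {
      // `??` falls through on both null and an omitted field.
      return (
        activity.filename ??
        activity.claude_project_document_id ??
        `unknown document in ${activity.claude_project_id}`
      );
    }
    ```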

  - `ClaudeProjectDocumentUpdated object`

    The content of a document in a Claude project was replaced in place.

    - `type: optional "claude_project_document_updated"`

      default: claude_project_document_updated

    - `actor: APIActor or UserActor or UnauthenticatedUserActor or 9 more`

      - `APIActor object`

        - `type: optional "api_actor"`

          default: api_actor

        - `api_key_id: string`

        - `ip_address: string`

        - `user_agent: string`

      - `UserActor object`

        - `type: optional "user_actor"`

          default: user_actor

        - `email_address: string`

          format: email

        - `ip_address: string`

        - `user_agent: string`

        - `user_id: string`

      - `UnauthenticatedUserActor object`

        - `type: optional "unauthenticated_user_actor"`

          default: unauthenticated_user_actor

        - `ip_address: string`

        - `user_agent: string`

        - `unauthenticated_email_address: optional string or null`

          format: email

      - `AnthropicActor object`

        - `type: optional "anthropic_actor"`

          default: anthropic_actor

        - `email_address: optional string or null`

          format: email

      - `SystemActor object`

        Automated background processing performed by Anthropic systems, acting
        without a user or customer credential.

        - `type: optional "system_actor"`

          default: system_actor

        - `service: optional string or null`

          Name of the automated process that performed the action, when known.

      - `AgentActor object`

        An agent acting under its own identity rather than a user's.

        - `type: optional "agent_actor"`

          default: agent_actor

        - `agent_id: string`

          The agent's ID, such as "cagt_01HX...".

      - `AdminAPIKeyActor object`

        - `type: optional "admin_api_key_actor"`

          default: admin_api_key_actor

        - `admin_api_key_id: string`

        - `ip_address: string`

        - `user_agent: string`

      - `ServiceAccountActor object`

        - `type: optional "service_account_actor"`

          default: service_account_actor

        - `ip_address: string`

        - `service_account_id: string`

        - `user_agent: string`

      - `ScimDirectorySyncActor object`

        - `type: optional "scim_directory_sync_actor"`

          default: scim_directory_sync_actor

        - `directory_id: string`

        - `workos_event_id: string`

        - `idp_connection_type: optional string or null`

      - `FederatedIdentityActor object`

        A federated external workload authenticated via a verified OIDC token.

        Carries the verified issuer, subject, and audience claims from the
        presented JWT.

        - `type: optional "federated_identity_actor"`

          default: federated_identity_actor

        - `issuer: string`

        - `subject: string`

        - `audience: optional array of string`

        - `ip_address: optional string or null`

        - `user_agent: optional string or null`

      - `FederatedActor object`

        An external identity asserted by a trusted provider — a cloud-provider
        gateway or a customer-registered federation issuer — acting without an
        Anthropic-provisioned account or service account.

        - `type: optional "federated_actor"`

          default: federated_actor

        - `provider: Aws or Azure or Gcp or Oidc`

          - `Aws object`

            Asserting party: the AWS account the organization is bound to.

            - `type: optional "aws"`

              default: aws

            - `account_id: string`

            - `signed_principal: string`

              The AWS-signed ARN of the IAM principal that requested the token.

          - `Azure object`

            Asserting party: the Azure subscription the organization is bound to.

            - `type: optional "azure"`

              default: azure

            - `subscription_id: string`

          - `Gcp object`

            Asserting party: the GCP project the organization is bound to.

            - `type: optional "gcp"`

              default: gcp

            - `project_number: string`

          - `Oidc object`

            Asserting party: a customer-registered OIDC federation issuer.

            - `type: optional "oidc"`

              default: oidc

            - `issuer: optional string or null`

              The federation issuer's URL. Null when the presented credential failed verification.

        - `ip_address: optional string or null`

        - `subject: optional string or null`

          The provider's verified identifier for the caller; its form depends on the provider.

        - `user_agent: optional string or null`

      - `AttestedDeviceActor object`

        An attested mobile device authenticated via Apple App Attest.

        - `type: optional "attested_device_actor"`

          default: attested_device_actor

        - `external_client_id: string`

        - `kid_hash: string`

        - `ip_address: optional string or null`

        - `user_agent: optional string or null`

    - `claude_project_document_id: string`

      Tagged ID of the document whose content was replaced, e.g. "claude_proj_doc_01HX...".

    - `claude_project_id: string`

      Tagged ID of the project containing the document, e.g. "claude_proj_01HX...".

    - `id: optional string`

      Unique identifier for the activity, e.g. "activity_abcd1234".

    - `created_at: optional string`

      When this activity occurred.

      format: date-time

    - `inference_hooks_not_checked_reason: optional "circuit_breaker_tripped" or "failed_open" or "unspecified" or null`

      Why the new content was stored without a verdict from the Inference hooks endpoint. Absent when the content was checked, but absence does not prove that a check ran: the field is also absent in shadow mode, when the Inference hooks rollout percentage excluded the content, when no check applies to this upload, and on records that predate this field.

      - `"circuit_breaker_tripped"`

      - `"failed_open"`

      - `"unspecified"`

    - `organization_id: optional string or null`

      ID of the organization this activity is associated with.

    - `organization_uuid: optional string or null`

      Organization UUID where the activity occurred. Null when the activity is not tied to an organization (for example, login and logout events or calls to the Compliance API).

    - `filename: optional string or null`

      **Deprecated**

      No longer populated. The feed carries the object ID; resolve the name via the Compliance API.
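
    Because a missing `inference_hooks_not_checked_reason` has several possible causes, a consumer can only conclude something when the field is set. The following is a minimal sketch of that reading; the names `HookCheckedActivity`, `HookStatus`, and `hookStatus` are hypothetical, and treating `null` the same as an absent field is an assumption.

    ```typescript
    // Hypothetical type covering only the field this sketch reads.
    interface HookCheckedActivity {
      inference_hooks_not_checked_reason?: string | null;
    }

    // There is deliberately no "checked" outcome: the field cannot prove it.
    type HookStatus = "not_checked" | "inconclusive";

    // Hypothetical helper. Assumption: null is handled like an absent field.
    function hookStatus(activity: HookCheckedActivity): HookStatus {
      const reason = activity.inference_hooks_not_checked_reason;
      // Any reason value means the content was stored without a verdict.
      return reason == null ? "inconclusive" : "not_checked";
    }

    console.log(hookStatus({ inference_hooks_not_checked_reason: "failed_open" })); // not_checked
    console.log(hookStatus({})); // inconclusive
    ```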

  - `ClaudeProjectDocumentUploaded object`

    A document was uploaded to a Claude project.

    - `type: optional "claude_project_document_uploaded"`

      default: claude_project_document_uploaded

    - `actor: APIActor or UserActor or UnauthenticatedUserActor or 9 more`

      - `APIActor object`

        - `type: optional "api_actor"`

          default: api_actor

        - `api_key_id: string`

        - `ip_address: string`

        - `user_agent: string`

      - `UserActor object`

        - `type: optional "user_actor"`

          default: user_actor

        - `email_address: string`

          format: email

        - `ip_address: string`

        - `user_agent: string`

        - `user_id: string`

      - `UnauthenticatedUserActor object`

        - `type: optional "unauthenticated_user_actor"`

          default: unauthenticated_user_actor

        - `ip_address: string`

        - `user_agent: string`

        - `unauthenticated_email_address: optional string or null`

          format: email

      - `AnthropicActor object`

        - `type: optional "anthropic_actor"`

          default: anthropic_actor

        - `email_address: optional string or null`

          format: email

      - `SystemActor object`

        Automated background processing performed by Anthropic systems, acting
        without a user or customer credential.

        - `type: optional "system_actor"`

          default: system_actor

        - `service: optional string or null`

          Name of the automated process that performed the action, when known.

      - `AgentActor object`

        An agent acting under its own identity rather than a user's.

        - `type: optional "agent_actor"`

          default: agent_actor

        - `agent_id: string`

          The agent's ID, such as "cagt_01HX...".

      - `AdminAPIKeyActor object`

        - `type: optional "admin_api_key_actor"`

          default: admin_api_key_actor

        - `admin_api_key_id: string`

        - `ip_address: string`

        - `user_agent: string`

      - `ServiceAccountActor object`

        - `type: optional "service_account_actor"`

          default: service_account_actor

        - `ip_address: string`

        - `service_account_id: string`

        - `user_agent: string`

      - `ScimDirectorySyncActor object`

        - `type: optional "scim_directory_sync_actor"`

          default: scim_directory_sync_actor

        - `directory_id: string`

        - `workos_event_id: string`

        - `idp_connection_type: optional string or null`

      - `FederatedIdentityActor object`

        A federated external workload authenticated via a verified OIDC token.

        Carries the verified issuer, subject, and audience claims from the
        presented JWT.

        - `type: optional "federated_identity_actor"`

          default: federated_identity_actor

        - `issuer: string`

        - `subject: string`

        - `audience: optional array of string`

        - `ip_address: optional string or null`

        - `user_agent: optional string or null`

      - `FederatedActor object`

        An external identity asserted by a trusted provider (a cloud-provider
        gateway or a customer-registered federation issuer), acting without an
        Anthropic-provisioned account or service account.

        - `type: optional "federated_actor"`

          default: federated_actor

        - `provider: Aws or Azure or Gcp or Oidc`

          - `Aws object`

            Asserting party: the AWS account the organization is bound to.

            - `type: optional "aws"`

              default: aws

            - `account_id: string`

            - `signed_principal: string`

              The AWS-signed ARN of the IAM principal that requested the token.

          - `Azure object`

            Asserting party: the Azure subscription the organization is bound to.

            - `type: optional "azure"`

              default: azure

            - `subscription_id: string`

          - `Gcp object`

            Asserting party: the GCP project the organization is bound to.

            - `type: optional "gcp"`

              default: gcp

            - `project_number: string`

          - `Oidc object`

            Asserting party: a customer-registered OIDC federation issuer.

            - `type: optional "oidc"`

              default: oidc

            - `issuer: optional string or null`

              The federation issuer's URL. Null when the presented credential failed verification.

        - `ip_address: optional string or null`

        - `subject: optional string or null`

          The provider's verified identifier for the caller; its form depends on the provider.

        - `user_agent: optional string or null`

      - `AttestedDeviceActor object`

        An attested mobile device authenticated via Apple App Attest.

        - `type: optional "attested_device_actor"`

          default: attested_device_actor

        - `external_client_id: string`

        - `kid_hash: string`

        - `ip_address: optional string or null`

        - `user_agent: optional string or null`

    - `claude_project_document_id: string`

      Tagged ID of the document that was uploaded, e.g. "claude_proj_doc_01HX...".

    - `claude_project_id: string`

      Tagged ID of the project the document was uploaded to, e.g. "claude_proj_01HX...".

    - `id: optional string`

      Unique identifier for the activity, e.g. "activity_abcd1234".

    - `created_at: optional string`

      When this activity occurred.

      format: date-time

    - `inference_hooks_not_checked_reason: optional "circuit_breaker_tripped" or "failed_open" or "unspecified" or null`

      Why this document was stored with no verdict from the Inference hooks endpoint. Absent when the document was checked, but absence does not prove that a check ran: the field is also absent in shadow mode, when the Inference hooks rollout percentage excluded the document, when no check applies to this upload, and on records created before this field existed.

      - `"circuit_breaker_tripped"`

      - `"failed_open"`

      - `"unspecified"`

    - `organization_id: optional string or null`

      ID of the organization this activity is associated with.

    - `organization_uuid: optional string or null`

      Organization UUID where the activity occurred. Null when the activity is not tied to an organization (for example, login and logout events or calls to the Compliance API).

    - `purview_sensitivity_labels: optional Found or NotApplicable or Unreadable or NotChecked or null`

      The Microsoft Purview sensitivity labels of the file that the document's text was extracted from. Null or absent when no result was recorded, for example because Anthropic had not enabled this field for the organization, or because the document was saved from text alone, without its file. An absent value does not show that the field was disabled.

      Only `found` with an empty `labels` means that no label was found in the file. `found` alone does not mean that the file has a label, so a rule that looks for labeled files must test the entries of `labels`, not only `type`. Treat a `type` that you do not recognize as an unknown result.

      The values come from unsigned text inside the file, so they are a signal to alert on, not proof of how the file is classified. They are not encrypted with the organization's customer-managed key, if it has one.

      - `Found object`

        The file's labels were read. If `labels` is empty, every place where a file of this type can store a label was read, and the file has no label other than ones marked disabled or removed.

        - `type: optional "found"`

          default: found

        - `labels: optional array of object`

          The labels that the file applies, in no particular order: at most 16, and no two with the same `label_id` and `entra_tenant_id`. A non-empty list may be incomplete, because part of the file could not be read, the file names more than 16 labels, or an ID in it is not a GUID.

          - `label_id: string`

            ID of the label in Microsoft Purview, a lowercase GUID.

          - `entra_tenant_id: optional string or null`

            Directory (tenant) ID of the Microsoft Entra tenant that the label belongs to, a lowercase GUID. Null or absent when the file does not name exactly one tenant for the label, or names something that is not a GUID.

          - `has_protection: optional boolean or null`

            Whether the file says that the label encrypts it. Null or absent when the file does not say.

          - `label_name: optional string or null`

            The name that the file gives the label, at most 256 characters. Returned only in file metadata and on the files of chat messages, not in the Activity Feed. It can differ from the label's display name in Microsoft Purview, so use `label_id` to look that up. Null or absent when no name was recorded, for example because the file stores no usable name or was uploaded before Anthropic began recording names.

          - `set_at: optional string or null`

            When the file says the label was applied, in UTC and whole seconds. Null or absent when the file gives no readable time.

            format: date-time

      - `NotApplicable object`

        Labels are not read from files of this type, whether or not such a file could hold one.

        - `type: optional "not_applicable"`

          default: not_applicable

      - `Unreadable object`

        No label could be read because of the file itself, for example because it is damaged or in an older Office format such as .doc.

        - `type: optional "unreadable"`

          default: unreadable

      - `NotChecked object`

        The labels were not read, or the read did not complete, for a reason unrelated to the file's content, such as a timeout.

        - `type: optional "not_checked"`

          default: not_checked

    - `filename: optional string or null`

      **Deprecated**

      No longer populated. The feed carries the object ID; resolve the name via the Compliance API.
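
    The rules for `purview_sensitivity_labels` can be sketched as a three-way classification plus a watchlist check on `label_id`. The type and function names are hypothetical, the GUID is a placeholder, and treating `found` without a `labels` array as unknown is a conservative assumption.

    ```typescript
    // Hypothetical types covering only the fields this sketch reads.
    interface PurviewLabel {
      label_id: string;
    }

    interface PurviewResult {
      type?: string;
      labels?: PurviewLabel[];
    }

    type LabelFinding = "labeled" | "no_label_found" | "unknown";

    // Hypothetical helper: only `found` with a labels array is conclusive.
    function classifyLabels(result?: PurviewResult | null): LabelFinding {
      // Null, absent, not_applicable, unreadable, not_checked, or an unrecognized type.
      if (result == null || result.type !== "found") return "unknown";
      // Assumption: `found` with no labels array is treated as unknown.
      if (result.labels === undefined) return "unknown";
      return result.labels.length > 0 ? "labeled" : "no_label_found";
    }

    // Hypothetical helper: true when a reported label is on the watchlist.
    function hasWatchedLabel(result: PurviewResult | null | undefined, watchedIds: string[]): boolean {
      if (result == null || result.type !== "found" || result.labels === undefined) return false;
      // label_id is a lowercase GUID, so normalize the watchlist before comparing.
      const watched = watchedIds.map((id) => id.toLowerCase());
      return result.labels.some((label) => watched.indexOf(label.label_id) !== -1);
    }

    const placeholderId = "00000000-0000-0000-0000-00000000000a"; // placeholder GUID
    const sample: PurviewResult = { type: "found", labels: [{ label_id: placeholderId }] };
    console.log(classifyLabels(sample)); // labeled
    console.log(hasWatchedLabel(sample, [placeholderId])); // true
    ```

    A `false` result from the watchlist check is not proof that the file lacks the label, since a non-empty `labels` list may be incomplete.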

  - `ClaudeProjectDocumentViewed object`

    A document in a Claude project was viewed.

    - `type: optional "claude_project_document_viewed"`

      default: claude_project_document_viewed

    - `actor: APIActor or UserActor or UnauthenticatedUserActor or 9 more`

      - `APIActor object`

        - `type: optional "api_actor"`

          default: api_actor

        - `api_key_id: string`

        - `ip_address: string`

        - `user_agent: string`

      - `UserActor object`

        - `type: optional "user_actor"`

          default: user_actor

        - `email_address: string`

          format: email

        - `ip_address: string`

        - `user_agent: string`

        - `user_id: string`

      - `UnauthenticatedUserActor object`

        - `type: optional "unauthenticated_user_actor"`

          default: unauthenticated_user_actor

        - `ip_address: string`

        - `user_agent: string`

        - `unauthenticated_email_address: optional string or null`

          format: email

      - `AnthropicActor object`

        - `type: optional "anthropic_actor"`

          default: anthropic_actor

        - `email_address: optional string or null`

          format: email

      - `SystemActor object`

        Automated background processing performed by Anthropic systems, acting
        without a user or customer credential.

        - `type: optional "system_actor"`

          default: system_actor

        - `service: optional string or null`

          Name of the automated process that performed the action, when known.

      - `AgentActor object`

        An agent acting under its own identity rather than a user's.

        - `type: optional "agent_actor"`

          default: agent_actor

        - `agent_id: string`

          The agent's ID, such as "cagt_01HX...".

      - `AdminAPIKeyActor object`

        - `type: optional "admin_api_key_actor"`

          default: admin_api_key_actor

        - `admin_api_key_id: string`

        - `ip_address: string`

        - `user_agent: string`

      - `ServiceAccountActor object`

        - `type: optional "service_account_actor"`

          default: service_account_actor

        - `ip_address: string`

        - `service_account_id: string`

        - `user_agent: string`

      - `ScimDirectorySyncActor object`

        - `type: optional "scim_directory_sync_actor"`

          default: scim_directory_sync_actor

        - `directory_id: string`

        - `workos_event_id: string`

        - `idp_connection_type: optional string or null`

      - `FederatedIdentityActor object`

        A federated external workload authenticated via a verified OIDC token.

        Carries the verified issuer, subject, and audience claims from the
        presented JWT.

        - `type: optional "federated_identity_actor"`

          default: federated_identity_actor

        - `issuer: string`

        - `subject: string`

        - `audience: optional array of string`

        - `ip_address: optional string or null`

        - `user_agent: optional string or null`

      - `FederatedActor object`

        An external identity asserted by a trusted provider (a cloud-provider
        gateway or a customer-registered federation issuer), acting without an
        Anthropic-provisioned account or service account.

        - `type: optional "federated_actor"`

          default: federated_actor

        - `provider: Aws or Azure or Gcp or Oidc`

          - `Aws object`

            Asserting party: the AWS account the organization is bound to.

            - `type: optional "aws"`

              default: aws

            - `account_id: string`

            - `signed_principal: string`

              The AWS-signed ARN of the IAM principal that requested the token.

          - `Azure object`

            Asserting party: the Azure subscription the organization is bound to.

            - `type: optional "azure"`

              default: azure

            - `subscription_id: string`

          - `Gcp object`

            Asserting party: the GCP project the organization is bound to.

            - `type: optional "gcp"`

              default: gcp

            - `project_number: string`

          - `Oidc object`

            Asserting party: a customer-registered OIDC federation issuer.

            - `type: optional "oidc"`

              default: oidc

            - `issuer: optional string or null`

              The federation issuer's URL. Null when the presented credential failed verification.

        - `ip_address: optional string or null`

        - `subject: optional string or null`

          The provider's verified identifier for the caller; its form depends on the provider.

        - `user_agent: optional string or null`

      - `AttestedDeviceActor object`

        An attested mobile device authenticated via Apple App Attest.

        - `type: optional "attested_device_actor"`

          default: attested_device_actor

        - `external_client_id: string`

        - `kid_hash: string`

        - `ip_address: optional string or null`

        - `user_agent: optional string or null`

    - `claude_project_document_id: string`

      Tagged ID of the document that was viewed, e.g. "claude_proj_doc_01HX...".

    - `claude_project_id: string`

      Tagged ID of the project containing the document, e.g. "claude_proj_01HX...".

    - `id: optional string`

      Unique identifier for the activity, e.g. "activity_abcd1234".

    - `created_at: optional string`

      When this activity occurred.

      format: date-time

    - `organization_id: optional string or null`

      ID of the organization this activity is associated with.

    - `organization_uuid: optional string or null`

      Organization UUID where the activity occurred. Null when the activity is not tied to an organization (for example, login and logout events or calls to the Compliance API).

    - `filename: optional string or null`

      **Deprecated**

      No longer populated. The feed carries the object ID; resolve the name via the Compliance API.
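
    Each `actor` variant carries different fields, so a log formatter has to branch on `actor.type`. This is a minimal sketch that summarizes a document view using IDs rather than the deprecated `filename`. The type and function names and the sample IDs are hypothetical, and the choice of one identifying field per variant is an assumption made for illustration.

    ```typescript
    // Hypothetical loose types covering only what this sketch reads.
    interface ActivityActor {
      type?: string;
      [field: string]: unknown;
    }

    interface DocumentViewed {
      actor: ActivityActor;
      claude_project_document_id: string;
      claude_project_id: string;
    }

    // Assumption: the field chosen as the display identifier for each actor type.
    const ID_FIELD: Record<string, string> = {
      api_actor: "api_key_id",
      user_actor: "user_id",
      unauthenticated_user_actor: "unauthenticated_email_address",
      anthropic_actor: "email_address",
      system_actor: "service",
      agent_actor: "agent_id",
      admin_api_key_actor: "admin_api_key_id",
      service_account_actor: "service_account_id",
      scim_directory_sync_actor: "directory_id",
      federated_identity_actor: "subject",
      federated_actor: "subject",
      attested_device_actor: "external_client_id",
    };

    // Hypothetical helper: falls back to "unknown" for missing or null values.
    function describeView(activity: DocumentViewed): string {
      const actorType = activity.actor.type ?? "unknown";
      const field = ID_FIELD[actorType];
      const value = field ? activity.actor[field] : undefined;
      const actorId = typeof value === "string" ? value : "unknown";
      return `${actorType}:${actorId} viewed ${activity.claude_project_document_id} in ${activity.claude_project_id}`;
    }

    console.log(
      describeView({
        actor: { type: "user_actor", user_id: "u1" }, // placeholder IDs
        claude_project_document_id: "doc1",
        claude_project_id: "proj1",
      })
    ); // user_actor:u1 viewed doc1 in proj1
    ```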

  - `ClaudeProjectFileAccessFailed object`

    An attempt to access a file in a Claude project failed.

    - `type: optional "claude_project_file_access_failed"`

      default: claude_project_file_access_failed

    - `actor: APIActor or UserActor or UnauthenticatedUserActor or 9 more`

      - `APIActor object`

        - `type: optional "api_actor"`

          default: api_actor

        - `api_key_id: string`

        - `ip_address: string`

        - `user_agent: string`

      - `UserActor object`

        - `type: optional "user_actor"`

          default: user_actor

        - `email_address: string`

          format: email

        - `ip_address: string`

        - `user_agent: string`

        - `user_id: string`

      - `UnauthenticatedUserActor object`

        - `type: optional "unauthenticated_user_actor"`

          default: unauthenticated_user_actor

        - `ip_address: string`

        - `user_agent: string`

        - `unauthenticated_email_address: optional string or null`

          format: email

      - `AnthropicActor object`

        - `type: optional "anthropic_actor"`

          default: anthropic_actor

        - `email_address: optional string or null`

          format: email

      - `SystemActor object`

        Automated background processing performed by Anthropic systems, acting
        without a user or customer credential.

        - `type: optional "system_actor"`

          default: system_actor

        - `service: optional string or null`

          Name of the automated process that performed the action, when known.

      - `AgentActor object`

        An agent acting under its own identity rather than a user's.

        - `type: optional "agent_actor"`

          default: agent_actor

        - `agent_id: string`

          The agent's ID, such as "cagt_01HX...".

      - `AdminAPIKeyActor object`

        - `type: optional "admin_api_key_actor"`

          default: admin_api_key_actor

        - `admin_api_key_id: string`

        - `ip_address: string`

        - `user_agent: string`

      - `ServiceAccountActor object`

        - `type: optional "service_account_actor"`

          default: service_account_actor

        - `ip_address: string`

        - `service_account_id: string`

        - `user_agent: string`

      - `ScimDirectorySyncActor object`

        - `type: optional "scim_directory_sync_actor"`

          default: scim_directory_sync_actor

        - `directory_id: string`

        - `workos_event_id: string`

        - `idp_connection_type: optional string or null`

      - `FederatedIdentityActor object`

        A federated external workload authenticated via a verified OIDC token.

        Carries the verified issuer, subject, and audience claims from the
        presented JWT.

        - `type: optional "federated_identity_actor"`

          default: federated_identity_actor

        - `issuer: string`

        - `subject: string`

        - `audience: optional array of string`

        - `ip_address: optional string or null`

        - `user_agent: optional string or null`

      - `FederatedActor object`

        An external identity asserted by a trusted provider (a cloud-provider
        gateway or a customer-registered federation issuer), acting without an
        Anthropic-provisioned account or service account.

        - `type: optional "federated_actor"`

          default: federated_actor

        - `provider: Aws or Azure or Gcp or Oidc`

          - `Aws object`

            Asserting party: the AWS account the organization is bound to.

            - `type: optional "aws"`

              default: aws

            - `account_id: string`

            - `signed_principal: string`

              The AWS-signed ARN of the IAM principal that requested the token.

          - `Azure object`

            Asserting party: the Azure subscription the organization is bound to.

            - `type: optional "azure"`

              default: azure

            - `subscription_id: string`

          - `Gcp object`

            Asserting party: the GCP project the organization is bound to.

            - `type: optional "gcp"`

              default: gcp

            - `project_number: string`

          - `Oidc object`

            Asserting party: a customer-registered OIDC federation issuer.

            - `type: optional "oidc"`

              default: oidc

            - `issuer: optional string or null`

              The federation issuer's URL. Null when the presented credential failed verification.

        - `ip_address: optional string or null`

        - `subject: optional string or null`

          The provider's verified identifier for the caller; its form depends on the provider.

        - `user_agent: optional string or null`

      - `AttestedDeviceActor object`

        An attested mobile device authenticated via Apple App Attest.

        - `type: optional "attested_device_actor"`

          default: attested_device_actor

        - `external_client_id: string`

        - `kid_hash: string`

        - `ip_address: optional string or null`

        - `user_agent: optional string or null`

    - `claude_file_id: string`

      Tagged ID of the file the request tried to access, e.g. "claude_file_01HX...".

    - `claude_project_id: string`

      Tagged ID of the project the request targeted, e.g. "claude_proj_01HX...".

    - `id: optional string`

      Unique identifier for the activity, e.g. "activity_abcd1234".

    - `created_at: optional string`

      When this activity occurred.

      format: date-time

    - `organization_id: optional string or null`

      ID of the organization this activity is associated with.

    - `organization_uuid: optional string or null`

      Organization UUID where the activity occurred. Null when the activity is not tied to an organization (for example, login and logout events or calls to the Compliance API).
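
    When a failed access comes from a `FederatedActor`, the `provider` object names the asserting party. The following is a minimal sketch of reading it; `Provider`, `assertingParty`, and the sample values are hypothetical, and it handles a missing `provider.type` because the schema marks it optional.

    ```typescript
    // Hypothetical union mirroring the four provider shapes.
    // The schema marks `type` optional; when present, it acts as the discriminant.
    type Provider =
      | { type?: "aws"; account_id: string; signed_principal: string }
      | { type?: "azure"; subscription_id: string }
      | { type?: "gcp"; project_number: string }
      | { type?: "oidc"; issuer?: string | null };

    // Hypothetical helper: returns a readable label for the asserting party.
    function assertingParty(provider: Provider): string {
      switch (provider.type) {
        case "aws":
          return `AWS account ${provider.account_id}`;
        case "azure":
          return `Azure subscription ${provider.subscription_id}`;
        case "gcp":
          return `GCP project ${provider.project_number}`;
        case "oidc":
          // A null issuer means the presented credential failed verification.
          return provider.issuer == null ? "OIDC issuer not available" : `OIDC issuer ${provider.issuer}`;
        default:
          // No `type` to narrow on.
          return "Provider type not available";
      }
    }

    console.log(assertingParty({ type: "gcp", project_number: "123" })); // GCP project 123
    console.log(assertingParty({ type: "oidc", issuer: null })); // OIDC issuer not available
    ```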

  - `ClaudeProjectFileBulkDeletionAuditTruncated object`

    A bulk request to delete files from a Claude project failed, and it named more files than were individually recorded in the audit log.

    - `type: optional "claude_project_file_bulk_deletion_audit_truncated"`

      default: claude_project_file_bulk_deletion_audit_truncated

    - `actor: APIActor or UserActor or UnauthenticatedUserActor or 9 more`

      - `APIActor object`

        - `type: optional "api_actor"`

          default: api_actor

        - `api_key_id: string`

        - `ip_address: string`

        - `user_agent: string`

      - `UserActor object`

        - `type: optional "user_actor"`

          default: user_actor

        - `email_address: string`

          format: email

        - `ip_address: string`

        - `user_agent: string`

        - `user_id: string`

      - `UnauthenticatedUserActor object`

        - `type: optional "unauthenticated_user_actor"`

          default: unauthenticated_user_actor

        - `ip_address: string`

        - `user_agent: string`

        - `unauthenticated_email_address: optional string or null`

          format: email

      - `AnthropicActor object`

        - `type: optional "anthropic_actor"`

          default: anthropic_actor

        - `email_address: optional string or null`

          format: email

      - `SystemActor object`

        Automated background processing performed by Anthropic systems, acting
        without a user or customer credential.

        - `type: optional "system_actor"`

          default: system_actor

        - `service: optional string or null`

          Name of the automated process that performed the action, when known.

      - `AgentActor object`

        An agent acting under its own identity rather than a user's.

        - `type: optional "agent_actor"`

          default: agent_actor

        - `agent_id: string`

          The agent's ID, such as "cagt_01HX...".

      - `AdminAPIKeyActor object`

        - `type: optional "admin_api_key_actor"`

          default: admin_api_key_actor

        - `admin_api_key_id: string`

        - `ip_address: string`

        - `user_agent: string`

      - `ServiceAccountActor object`

        - `type: optional "service_account_actor"`

          default: service_account_actor

        - `ip_address: string`

        - `service_account_id: string`

        - `user_agent: string`

      - `ScimDirectorySyncActor object`

        - `type: optional "scim_directory_sync_actor"`

          default: scim_directory_sync_actor

        - `directory_id: string`

        - `workos_event_id: string`

        - `idp_connection_type: optional string or null`

      - `FederatedIdentityActor object`

        A federated external workload authenticated via a verified OIDC token.

        Carries the verified issuer, subject, and audience claims from the
        presented JWT.

        - `type: optional "federated_identity_actor"`

          default: federated_identity_actor

        - `issuer: string`

        - `subject: string`

        - `audience: optional array of string`

        - `ip_address: optional string or null`

        - `user_agent: optional string or null`

      - `FederatedActor object`

        An external identity asserted by a trusted provider (a cloud-provider
        gateway or a customer-registered federation issuer), acting without an
        Anthropic-provisioned account or service account.

        - `type: optional "federated_actor"`

          default: federated_actor

        - `provider: Aws or Azure or Gcp or Oidc`

          - `Aws object`

            Asserting party: the AWS account the organization is bound to.

            - `type: optional "aws"`

              default: aws

            - `account_id: string`

            - `signed_principal: string`

              The AWS-signed ARN of the IAM principal that requested the token.

          - `Azure object`

            Asserting party: the Azure subscription the organization is bound to.

            - `type: optional "azure"`

              default: azure

            - `subscription_id: string`

          - `Gcp object`

            Asserting party: the GCP project the organization is bound to.

            - `type: optional "gcp"`

              default: gcp

            - `project_number: string`

          - `Oidc object`

            Asserting party: a customer-registered OIDC federation issuer.

            - `type: optional "oidc"`

              default: oidc

            - `issuer: optional string or null`

              The federation issuer's URL. Null when the presented credential failed verification.

        - `ip_address: optional string or null`

        - `subject: optional string or null`

          The provider's verified identifier for the caller; its form depends on the provider.

        - `user_agent: optional string or null`

      - `AttestedDeviceActor object`

        An attested mobile device authenticated via Apple App Attest.

        - `type: optional "attested_device_actor"`

          default: attested_device_actor

        - `external_client_id: string`

        - `kid_hash: string`

        - `ip_address: optional string or null`

        - `user_agent: optional string or null`

    - `audited_count: number`

      Number of files that received an individual audit record.

    - `claude_project_id: string`

      Tagged ID of the project the bulk deletion targeted, e.g. "claude_proj_01HX...".

    - `requested_count: number`

      Total number of files the request asked to delete.

    - `id: optional string`

      Unique identifier for the activity, e.g. "activity_abcd1234".

    - `created_at: optional string`

      When this activity occurred.

      format: date-time

    - `organization_id: optional string or null`

      ID of the organization this activity is associated with.

    - `organization_uuid: optional string or null`

      Organization UUID where the activity occurred. Null when the activity is not tied to an organization (for example, login and logout events or calls to the Compliance API).
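
    The gap in the audit trail is the difference between `requested_count` and `audited_count`. This minimal sketch totals that gap per project; the type and function names, project IDs, and counts are hypothetical.

    ```typescript
    // Hypothetical type covering only the fields this sketch reads.
    interface TruncatedBulkDeletion {
      claude_project_id: string;
      requested_count: number;
      audited_count: number;
    }

    // Hypothetical helper: sums files with no individual audit record, by project.
    function unauditedByProject(activities: TruncatedBulkDeletion[]): Record<string, number> {
      const totals: Record<string, number> = {};
      activities.forEach((activity) => {
        const missing = activity.requested_count - activity.audited_count;
        totals[activity.claude_project_id] = (totals[activity.claude_project_id] ?? 0) + missing;
      });
      return totals;
    }

    // Placeholder values for illustration only.
    const gaps = unauditedByProject([
      { claude_project_id: "proj1", requested_count: 120, audited_count: 100 },
      { claude_project_id: "proj1", requested_count: 105, audited_count: 100 },
    ]);
    console.log(gaps["proj1"]); // 25
    ```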

  - `ClaudeProjectFileDeleted object`

    A file was deleted from a Claude project.

    - `type: optional "claude_project_file_deleted"`

      default: claude_project_file_deleted

    - `actor: APIActor or UserActor or UnauthenticatedUserActor or 9 more`

      - `APIActor object`

        - `type: optional "api_actor"`

          default: api_actor

        - `api_key_id: string`

        - `ip_address: string`

        - `user_agent: string`

      - `UserActor object`

        - `type: optional "user_actor"`

          default: user_actor

        - `email_address: string`

          format: email

        - `ip_address: string`

        - `user_agent: string`

        - `user_id: string`

      - `UnauthenticatedUserActor object`

        - `type: optional "unauthenticated_user_actor"`

          default: unauthenticated_user_actor

        - `ip_address: string`

        - `user_agent: string`

        - `unauthenticated_email_address: optional string or null`

          format: email

      - `AnthropicActor object`

        - `type: optional "anthropic_actor"`

          default: anthropic_actor

        - `email_address: optional string or null`

          format: email

      - `SystemActor object`

        Automated background processing performed by Anthropic systems, acting
        without a user or customer credential.

        - `type: optional "system_actor"`

          default: system_actor

        - `service: optional string or null`

          Name of the automated process that performed the action, when known.

      - `AgentActor object`

        An agent acting under its own identity rather than a user's.

        - `type: optional "agent_actor"`

          default: agent_actor

        - `agent_id: string`

          The agent's ID, such as "cagt_01HX...".

      - `AdminAPIKeyActor object`

        - `type: optional "admin_api_key_actor"`

          default: admin_api_key_actor

        - `admin_api_key_id: string`

        - `ip_address: string`

        - `user_agent: string`

      - `ServiceAccountActor object`

        - `type: optional "service_account_actor"`

          default: service_account_actor

        - `ip_address: string`

        - `service_account_id: string`

        - `user_agent: string`

      - `ScimDirectorySyncActor object`

        - `type: optional "scim_directory_sync_actor"`

          default: scim_directory_sync_actor

        - `directory_id: string`

        - `workos_event_id: string`

        - `idp_connection_type: optional string or null`

      - `FederatedIdentityActor object`

        A federated external workload authenticated via a verified OIDC token.

        Carries the verified issuer, subject, and audience claims from the
        presented JWT.

        - `type: optional "federated_identity_actor"`

          default: federated_identity_actor

        - `issuer: string`

        - `subject: string`

        - `audience: optional array of string`

        - `ip_address: optional string or null`

        - `user_agent: optional string or null`

      - `FederatedActor object`

        An external identity asserted by a trusted provider (a cloud-provider
        gateway or a customer-registered federation issuer), acting without an
        Anthropic-provisioned account or service account.

        - `type: optional "federated_actor"`

          default: federated_actor

        - `provider: Aws or Azure or Gcp or Oidc`

          - `Aws object`

            Asserting party: the AWS account the organization is bound to.

            - `type: optional "aws"`

              default: aws

            - `account_id: string`

            - `signed_principal: string`

              The AWS-signed ARN of the IAM principal that requested the token.

          - `Azure object`

            Asserting party: the Azure subscription the organization is bound to.

            - `type: optional "azure"`

              default: azure

            - `subscription_id: string`

          - `Gcp object`

            Asserting party: the GCP project the organization is bound to.

            - `type: optional "gcp"`

              default: gcp

            - `project_number: string`

          - `Oidc object`

            Asserting party: a customer-registered OIDC federation issuer.

            - `type: optional "oidc"`

              default: oidc

            - `issuer: optional string or null`

              The federation issuer's URL. Null when the presented credential failed verification.

        - `ip_address: optional string or null`

        - `subject: optional string or null`

          The provider's verified identifier for the caller; its form depends on the provider.

        - `user_agent: optional string or null`

      - `AttestedDeviceActor object`

        An attested mobile device authenticated via Apple App Attest.

        - `type: optional "attested_device_actor"`

          default: attested_device_actor

        - `external_client_id: string`

        - `kid_hash: string`

        - `ip_address: optional string or null`

        - `user_agent: optional string or null`

    - `claude_file_id: string`

      Tagged ID of the file that was deleted, e.g. "claude_file_01HX...".

    - `claude_project_id: string`

      Tagged ID of the project the file was deleted from, e.g. "claude_proj_01HX...".

    - `id: optional string`

      Unique identifier for the activity, e.g. "activity_abcd1234".

    - `created_at: optional string`

      When this activity occurred.

      format: date-time

    - `organization_id: optional string or null`

      ID of the organization this activity is associated with.

    - `organization_uuid: optional string or null`

      Organization UUID where the activity occurred. Null when the activity is not tied to an organization (for example, login and logout events or calls to the Compliance API).
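
The `actor` variants share no common identifier field, so a consumer has to branch on `type`. The following is a minimal sketch of one way to pick a single identifier per actor. The `type` values and field names come from the schema; the helper name `actor_principal`, the choice of which field counts as the identifier, and the sample values are assumptions for illustration.

```python
from typing import Any, Optional

# Assumption: which field best identifies each actor type is a local choice.
PRINCIPAL_FIELD = {
    "api_actor": "api_key_id",
    "user_actor": "user_id",
    "unauthenticated_user_actor": "unauthenticated_email_address",
    "anthropic_actor": "email_address",
    "system_actor": "service",
    "agent_actor": "agent_id",
    "admin_api_key_actor": "admin_api_key_id",
    "service_account_actor": "service_account_id",
    "scim_directory_sync_actor": "directory_id",
    "federated_identity_actor": "subject",
    "attested_device_actor": "external_client_id",
}

# Assumption: fallback field per provider when a federated actor has no subject.
PROVIDER_FIELD = {
    "aws": "signed_principal",
    "azure": "subscription_id",
    "gcp": "project_number",
    "oidc": "issuer",
}


def actor_principal(actor: dict[str, Any]) -> Optional[str]:
    """Hypothetical helper: return one identifier, or None if none is available."""
    kind = actor.get("type")
    if kind == "federated_actor":
        # Prefer the provider's verified identifier for the caller.
        if actor.get("subject"):
            return actor["subject"]
        provider = actor.get("provider") or {}
        field = PROVIDER_FIELD.get(provider.get("type"))
        return provider.get(field) if field else None
    # A missing or unrecognized type yields None instead of raising.
    field = PRINCIPAL_FIELD.get(kind)
    return actor.get(field) if field else None


# Hypothetical sample values.
print(actor_principal({"type": "agent_actor", "agent_id": "example-agent"}))
```

Several of these fields are optional or nullable (for example `service` and the OIDC `issuer`), so callers should expect `None` even for a recognized `type`.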

  - `ClaudeProjectFileDeletionFailed object`

    A request to delete a file from a Claude project failed.

    - `type: optional "claude_project_file_deletion_failed"`

      default: claude_project_file_deletion_failed

    - `actor: APIActor or UserActor or UnauthenticatedUserActor or 9 more`

      - `APIActor object`

        - `type: optional "api_actor"`

          default: api_actor

        - `api_key_id: string`

        - `ip_address: string`

        - `user_agent: string`

      - `UserActor object`

        - `type: optional "user_actor"`

          default: user_actor

        - `email_address: string`

          format: email

        - `ip_address: string`

        - `user_agent: string`

        - `user_id: string`

      - `UnauthenticatedUserActor object`

        - `type: optional "unauthenticated_user_actor"`

          default: unauthenticated_user_actor

        - `ip_address: string`

        - `user_agent: string`

        - `unauthenticated_email_address: optional string or null`

          format: email

      - `AnthropicActor object`

        - `type: optional "anthropic_actor"`

          default: anthropic_actor

        - `email_address: optional string or null`

          format: email

      - `SystemActor object`

        Automated background processing performed by Anthropic systems, acting
        without a user or customer credential.

        - `type: optional "system_actor"`

          default: system_actor

        - `service: optional string or null`

          Name of the automated process that performed the action, when known.

      - `AgentActor object`

        An agent acting under its own identity rather than a user's.

        - `type: optional "agent_actor"`

          default: agent_actor

        - `agent_id: string`

          The agent's ID, such as "cagt_01HX...".

      - `AdminAPIKeyActor object`

        - `type: optional "admin_api_key_actor"`

          default: admin_api_key_actor

        - `admin_api_key_id: string`

        - `ip_address: string`

        - `user_agent: string`

      - `ServiceAccountActor object`

        - `type: optional "service_account_actor"`

          default: service_account_actor

        - `ip_address: string`

        - `service_account_id: string`

        - `user_agent: string`

      - `ScimDirectorySyncActor object`

        - `type: optional "scim_directory_sync_actor"`

          default: scim_directory_sync_actor

        - `directory_id: string`

        - `workos_event_id: string`

        - `idp_connection_type: optional string or null`

      - `FederatedIdentityActor object`

        A federated external workload authenticated via a verified OIDC token.

        Carries the verified issuer, subject, and audience claims from the
        presented JWT.

        - `type: optional "federated_identity_actor"`

          default: federated_identity_actor

        - `issuer: string`

        - `subject: string`

        - `audience: optional array of string`

        - `ip_address: optional string or null`

        - `user_agent: optional string or null`

      - `FederatedActor object`

        An external identity asserted by a trusted provider (a cloud-provider
        gateway or a customer-registered federation issuer), acting without an
        Anthropic-provisioned account or service account.

        - `type: optional "federated_actor"`

          default: federated_actor

        - `provider: Aws or Azure or Gcp or Oidc`

          - `Aws object`

            Asserting party: the AWS account the organization is bound to.

            - `type: optional "aws"`

              default: aws

            - `account_id: string`

            - `signed_principal: string`

              The AWS-signed ARN of the IAM principal that requested the token.

          - `Azure object`

            Asserting party: the Azure subscription the organization is bound to.

            - `type: optional "azure"`

              default: azure

            - `subscription_id: string`

          - `Gcp object`

            Asserting party: the GCP project the organization is bound to.

            - `type: optional "gcp"`

              default: gcp

            - `project_number: string`

          - `Oidc object`

            Asserting party: a customer-registered OIDC federation issuer.

            - `type: optional "oidc"`

              default: oidc

            - `issuer: optional string or null`

              The federation issuer's URL. Null when the presented credential failed verification.

        - `ip_address: optional string or null`

        - `subject: optional string or null`

          The provider's verified identifier for the caller; its form depends on the provider.

        - `user_agent: optional string or null`

      - `AttestedDeviceActor object`

        An attested mobile device authenticated via Apple App Attest.

        - `type: optional "attested_device_actor"`

          default: attested_device_actor

        - `external_client_id: string`

        - `kid_hash: string`

        - `ip_address: optional string or null`

        - `user_agent: optional string or null`

    - `claude_project_id: string`

      Tagged ID of the project the deletion targeted, e.g. "claude_proj_01HX...".

    - `id: optional string`

      Unique identifier for the activity, e.g. "activity_abcd1234".

    - `claude_file_id: optional string or null`

      Tagged ID of the file that was not deleted, e.g. "claude_file_01HX...".

    - `created_at: optional string`

      When this activity occurred.

      format: date-time

    - `organization_id: optional string or null`

      ID of the organization this activity is associated with.

    - `organization_uuid: optional string or null`

      Organization UUID where the activity occurred. Null when the activity is not tied to an organization (for example, login and logout events or calls to the Compliance API).
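
On a failed deletion, `claude_project_id` is required but `claude_file_id` can be null or absent. A minimal sketch of grouping these activities by project while keeping the ones with no file ID follows; the helper name `failed_deletions_by_project` and the sample values are assumptions, not part of the API.

```python
from collections import defaultdict
from typing import Any, Iterable, Optional


def failed_deletions_by_project(
    activities: Iterable[dict[str, Any]],
) -> dict[str, list[Optional[str]]]:
    """Hypothetical helper: map each project ID to the file IDs that were not deleted."""
    grouped: dict[str, list[Optional[str]]] = defaultdict(list)
    for activity in activities:
        if activity.get("type") != "claude_project_file_deletion_failed":
            continue
        # .get() returns None when claude_file_id is absent or null,
        # so the failure is still recorded for the project.
        grouped[activity["claude_project_id"]].append(activity.get("claude_file_id"))
    return dict(grouped)


# Hypothetical sample values.
sample = [
    {"type": "claude_project_file_deletion_failed",
     "claude_project_id": "example-project", "claude_file_id": "example-file"},
    {"type": "claude_project_file_deletion_failed",
     "claude_project_id": "example-project"},
]
print(failed_deletions_by_project(sample))
```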

  - `ClaudeProjectFileUploaded object`

    A file was uploaded to a Claude project.

    - `type: optional "claude_project_file_uploaded"`

      default: claude_project_file_uploaded

    - `actor: APIActor or UserActor or UnauthenticatedUserActor or 9 more`

      - `APIActor object`

        - `type: optional "api_actor"`

          default: api_actor

        - `api_key_id: string`

        - `ip_address: string`

        - `user_agent: string`

      - `UserActor object`

        - `type: optional "user_actor"`

          default: user_actor

        - `email_address: string`

          format: email

        - `ip_address: string`

        - `user_agent: string`

        - `user_id: string`

      - `UnauthenticatedUserActor object`

        - `type: optional "unauthenticated_user_actor"`

          default: unauthenticated_user_actor

        - `ip_address: string`

        - `user_agent: string`

        - `unauthenticated_email_address: optional string or null`

          format: email

      - `AnthropicActor object`

        - `type: optional "anthropic_actor"`

          default: anthropic_actor

        - `email_address: optional string or null`

          format: email

      - `SystemActor object`

        Automated background processing performed by Anthropic systems, acting
        without a user or customer credential.

        - `type: optional "system_actor"`

          default: system_actor

        - `service: optional string or null`

          Name of the automated process that performed the action, when known.

      - `AgentActor object`

        An agent acting under its own identity rather than a user's.

        - `type: optional "agent_actor"`

          default: agent_actor

        - `agent_id: string`

          The agent's ID, such as "cagt_01HX...".

      - `AdminAPIKeyActor object`

        - `type: optional "admin_api_key_actor"`

          default: admin_api_key_actor

        - `admin_api_key_id: string`

        - `ip_address: string`

        - `user_agent: string`

      - `ServiceAccountActor object`

        - `type: optional "service_account_actor"`

          default: service_account_actor

        - `ip_address: string`

        - `service_account_id: string`

        - `user_agent: string`

      - `ScimDirectorySyncActor object`

        - `type: optional "scim_directory_sync_actor"`

          default: scim_directory_sync_actor

        - `directory_id: string`

        - `workos_event_id: string`

        - `idp_connection_type: optional string or null`

      - `FederatedIdentityActor object`

        A federated external workload authenticated via a verified OIDC token.

        Carries the verified issuer, subject, and audience claims from the
        presented JWT.

        - `type: optional "federated_identity_actor"`

          default: federated_identity_actor

        - `issuer: string`

        - `subject: string`

        - `audience: optional array of string`

        - `ip_address: optional string or null`

        - `user_agent: optional string or null`

      - `FederatedActor object`

        An external identity asserted by a trusted provider (a cloud-provider
        gateway or a customer-registered federation issuer), acting without an
        Anthropic-provisioned account or service account.

        - `type: optional "federated_actor"`

          default: federated_actor

        - `provider: Aws or Azure or Gcp or Oidc`

          - `Aws object`

            Asserting party: the AWS account the organization is bound to.

            - `type: optional "aws"`

              default: aws

            - `account_id: string`

            - `signed_principal: string`

              The AWS-signed ARN of the IAM principal that requested the token.

          - `Azure object`

            Asserting party: the Azure subscription the organization is bound to.

            - `type: optional "azure"`

              default: azure

            - `subscription_id: string`

          - `Gcp object`

            Asserting party: the GCP project the organization is bound to.

            - `type: optional "gcp"`

              default: gcp

            - `project_number: string`

          - `Oidc object`

            Asserting party: a customer-registered OIDC federation issuer.

            - `type: optional "oidc"`

              default: oidc

            - `issuer: optional string or null`

              The federation issuer's URL. Null when the presented credential failed verification.

        - `ip_address: optional string or null`

        - `subject: optional string or null`

          The provider's verified identifier for the caller; its form depends on the provider.

        - `user_agent: optional string or null`

      - `AttestedDeviceActor object`

        An attested mobile device authenticated via Apple App Attest.

        - `type: optional "attested_device_actor"`

          default: attested_device_actor

        - `external_client_id: string`

        - `kid_hash: string`

        - `ip_address: optional string or null`

        - `user_agent: optional string or null`

    - `claude_file_id: string`

      Tagged ID of the file that was uploaded, e.g. "claude_file_01HX...".

    - `claude_project_id: string`

      Tagged ID of the project the file was uploaded to, e.g. "claude_proj_01HX...".

    - `id: optional string`

      Unique identifier for the activity, e.g. "activity_abcd1234".

    - `created_at: optional string`

      When this activity occurred.

      format: date-time

    - `inference_hooks_not_checked_reason: optional "circuit_breaker_tripped" or "failed_open" or "unspecified" or null`

      Why this file was stored with no verdict from the Inference hooks endpoint. Absent when the file was checked, but absence does not prove that a check ran: the field is also absent in shadow mode, when the Inference hooks rollout percentage left the file out, when no check applies to this upload, and on records from before this field existed.

      - `"circuit_breaker_tripped"`

      - `"failed_open"`

      - `"unspecified"`

    - `organization_id: optional string or null`

      ID of the organization this activity is associated with.

    - `organization_uuid: optional string or null`

      Organization UUID where the activity occurred. Null when the activity is not tied to an organization (for example, login and logout events or calls to the Compliance API).

    - `purview_sensitivity_labels: optional Found or NotApplicable or Unreadable or NotChecked or null`

      The Microsoft Purview sensitivity labels that the file had when it was uploaded. Null or absent when no answer was recorded, for example because Anthropic had not enabled this field for the organization when the file was uploaded. An absent value does not prove that the field was disabled.

      Only `found` with an empty `labels` means that the file had no label. `found` alone does not mean that the file had one, so a rule that looks for labeled files must test the entries of `labels` and not only `type`. Treat a `type` that you do not recognize as an unknown answer.

      The values come from unsigned text inside the file, so they are a signal to alert on, not proof of how the file is classified. They are not encrypted with the organization's customer-managed key, if it has one.

      - `Found object`

        The file's labels were read. If `labels` is empty, every place where a file of this type can store a label was read, and the file has no label other than ones marked disabled or removed.

        - `type: optional "found"`

          default: found

        - `labels: optional array of object`

          The labels that the file applies, in no particular order: at most 16, and no two with the same `label_id` and `entra_tenant_id`. A non-empty list can be incomplete, because part of the file could not be read, the file names more than 16 labels, or an ID in the file is not a GUID.

          - `label_id: string`

            ID of the label in Microsoft Purview, a lowercase GUID.

          - `entra_tenant_id: optional string or null`

            Directory (tenant) ID of the Microsoft Entra tenant that the label belongs to, a lowercase GUID. Null or absent when the file does not name exactly one tenant for the label, or names something that is not a GUID.

          - `has_protection: optional boolean or null`

            Whether the file says that the label encrypts it. Null or absent when the file does not say.

          - `label_name: optional string or null`

            The name that the file gives the label, at most 256 characters. Returned only in file metadata and on the files of chat messages, not in the Activity Feed. It can differ from the label's display name in Microsoft Purview, so use `label_id` to look that up. Null or absent when no name was recorded, for example because the file stores no usable name or was uploaded before Anthropic began recording names.

          - `set_at: optional string or null`

            When the file says the label was applied, in UTC and whole seconds. Null or absent when the file gives no readable time.

            format: date-time

      - `NotApplicable object`

        Labels are not read from files of this type, whether or not such a file could hold one.

        - `type: optional "not_applicable"`

          default: not_applicable

      - `Unreadable object`

        No label could be read because of the file itself, for example because it is damaged or in an older Office format such as .doc.

        - `type: optional "unreadable"`

          default: unreadable

      - `NotChecked object`

        The read was not attempted or did not complete, for a reason unrelated to the file's content, such as a timeout.

        - `type: optional "not_checked"`

          default: not_checked

    - `filename: optional string or null`

      **Deprecated**

      No longer populated: the feed carries the object ID; resolve the name via the Compliance API.
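
The rules for `purview_sensitivity_labels` and `inference_hooks_not_checked_reason` both hinge on not reading too much into a missing value. The following is a minimal sketch of how an alerting rule might apply them. The helper names, the result strings, and the treatment of a `found` value with no `labels` key as unknown are assumptions for illustration.

```python
from typing import Any


def label_status(upload: dict[str, Any]) -> str:
    """Hypothetical helper: return "labeled", "unlabeled", or "unknown"."""
    purview = upload.get("purview_sensitivity_labels")
    # Null, absent, not_applicable, unreadable, not_checked, or an
    # unrecognized type: none of these says whether the file had a label.
    if not purview or purview.get("type") != "found":
        return "unknown"
    labels = purview.get("labels")
    if labels is None:
        # Assumption: a missing list is not treated as an empty list.
        return "unknown"
    # Only "found" with an empty list means the file had no label.
    return "labeled" if labels else "unlabeled"


def known_unchecked(upload: dict[str, Any]) -> bool:
    """Hypothetical helper: True when the record gives a reason no verdict exists.

    False does not prove that an Inference hooks check ran.
    """
    return upload.get("inference_hooks_not_checked_reason") is not None


# Hypothetical sample values.
upload = {
    "type": "claude_project_file_uploaded",
    "inference_hooks_not_checked_reason": "failed_open",
    "purview_sensitivity_labels": {"type": "found", "labels": []},
}
print(label_status(upload), known_unchecked(upload))
```

Keeping "unknown" separate from "unlabeled" prevents an unreadable or unchecked file from being reported as having no label.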

  - `ClaudeProjectReported object`

    A Claude project was reported.

    - `type: optional "claude_project_reported"`

      default: claude_project_reported

    - `actor: APIActor or UserActor or UnauthenticatedUserActor or 9 more`

      - `APIActor object`

        - `type: optional "api_actor"`

          default: api_actor

        - `api_key_id: string`

        - `ip_address: string`

        - `user_agent: string`

      - `UserActor object`

        - `type: optional "user_actor"`

          default: user_actor

        - `email_address: string`

          format: email

        - `ip_address: string`

        - `user_agent: string`

        - `user_id: string`

      - `UnauthenticatedUserActor object`

        - `type: optional "unauthenticated_user_actor"`

          default: unauthenticated_user_actor

        - `ip_address: string`

        - `user_agent: string`

        - `unauthenticated_email_address: optional string or null`

          format: email

      - `AnthropicActor object`

        - `type: optional "anthropic_actor"`

          default: anthropic_actor

        - `email_address: optional string or null`

          format: email

      - `SystemActor object`

        Automated background processing performed by Anthropic systems, acting
        without a user or customer credential.

        - `type: optional "system_actor"`

          default: system_actor

        - `service: optional string or null`

          Name of the automated process that performed the action, when known.

      - `AgentActor object`

        An agent acting under its own identity rather than a user's.

        - `type: optional "agent_actor"`

          default: agent_actor

        - `agent_id: string`

          The agent's ID, such as "cagt_01HX...".

      - `AdminAPIKeyActor object`

        - `type: optional "admin_api_key_actor"`

          default: admin_api_key_actor

        - `admin_api_key_id: string`

        - `ip_address: string`

        - `user_agent: string`

      - `ServiceAccountActor object`

        - `type: optional "service_account_actor"`

          default: service_account_actor

        - `ip_address: string`

        - `service_account_id: string`

        - `user_agent: string`

      - `ScimDirectorySyncActor object`

        - `type: optional "scim_directory_sync_actor"`

          default: scim_directory_sync_actor

        - `directory_id: string`

        - `workos_event_id: string`

        - `idp_connection_type: optional string or null`

      - `FederatedIdentityActor object`

        A federated external workload authenticated via a verified OIDC token.

        Carries the verified issuer, subject, and audience claims from the
        presented JWT.

        - `type: optional "federated_identity_actor"`

          default: federated_identity_actor

        - `issuer: string`

        - `subject: string`

        - `audience: optional array of string`

        - `ip_address: optional string or null`

        - `user_agent: optional string or null`

      - `FederatedActor object`

        An external identity asserted by a trusted provider (a cloud-provider
        gateway or a customer-registered federation issuer), acting without an
        Anthropic-provisioned account or service account.

        - `type: optional "federated_actor"`

          default: federated_actor

        - `provider: Aws or Azure or Gcp or Oidc`

          - `Aws object`

            Asserting party: the AWS account the organization is bound to.

            - `type: optional "aws"`

              default: aws

            - `account_id: string`

            - `signed_principal: string`

              The AWS-signed ARN of the IAM principal that requested the token.

          - `Azure object`

            Asserting party: the Azure subscription the organization is bound to.

            - `type: optional "azure"`

              default: azure

            - `subscription_id: string`

          - `Gcp object`

            Asserting party: the GCP project the organization is bound to.

            - `type: optional "gcp"`

              default: gcp

            - `project_number: string`

          - `Oidc object`

            Asserting party: a customer-registered OIDC federation issuer.

            - `type: optional "oidc"`

              default: oidc

            - `issuer: optional string or null`

              The federation issuer's URL. Null when the presented credential failed verification.

        - `ip_address: optional string or null`

        - `subject: optional string or null`

          The provider's verified identifier for the caller; its form depends on the provider.

        - `user_agent: optional string or null`

      - `AttestedDeviceActor object`

        An attested mobile device authenticated via Apple App Attest.

        - `type: optional "attested_device_actor"`

          default: attested_device_actor

        - `external_client_id: string`

        - `kid_hash: string`

        - `ip_address: optional string or null`

        - `user_agent: optional string or null`

    - `claude_project_id: string`

      Tagged ID of the project that was reported, e.g. "claude_proj_01HX...".

    - `id: optional string`

      Unique identifier for the activity, e.g. "activity_abcd1234".

    - `created_at: optional string`

      When this activity occurred.

      format: date-time

    - `organization_id: optional string or null`

      ID of the organization this activity is associated with.

    - `organization_uuid: optional string or null`

      Organization UUID where the activity occurred. Null when the activity is not tied to an organization (for example, login and logout events or calls to the Compliance API).

  - `ClaudeProjectSharingUpdated object`

    A Claude project's sharing settings were updated.

    - `type: optional "claude_project_sharing_updated"`

      default: claude_project_sharing_updated

    - `actor: APIActor or UserActor or UnauthenticatedUserActor or 9 more`

      - `APIActor object`

        - `type: optional "api_actor"`

          default: api_actor

        - `api_key_id: string`

        - `ip_address: string`

        - `user_agent: string`

      - `UserActor object`

        - `type: optional "user_actor"`

          default: user_actor

        - `email_address: string`

          format: email

        - `ip_address: string`

        - `user_agent: string`

        - `user_id: string`

      - `UnauthenticatedUserActor object`

        - `type: optional "unauthenticated_user_actor"`

          default: unauthenticated_user_actor

        - `ip_address: string`

        - `user_agent: string`

        - `unauthenticated_email_address: optional string or null`

          format: email

      - `AnthropicActor object`

        - `type: optional "anthropic_actor"`

          default: anthropic_actor

        - `email_address: optional string or null`

          format: email

      - `SystemActor object`

        Automated background processing performed by Anthropic systems, acting
        without a user or customer credential.

        - `type: optional "system_actor"`

          default: system_actor

        - `service: optional string or null`

          Name of the automated process that performed the action, when known.

      - `AgentActor object`

        An agent acting under its own identity rather than a user's.

        - `type: optional "agent_actor"`

          default: agent_actor

        - `agent_id: string`

          The agent's ID, such as "cagt_01HX...".

      - `AdminAPIKeyActor object`

        - `type: optional "admin_api_key_actor"`

          default: admin_api_key_actor

        - `admin_api_key_id: string`

        - `ip_address: string`

        - `user_agent: string`

      - `ServiceAccountActor object`

        - `type: optional "service_account_actor"`

          default: service_account_actor

        - `ip_address: string`

        - `service_account_id: string`

        - `user_agent: string`

      - `ScimDirectorySyncActor object`

        - `type: optional "scim_directory_sync_actor"`

          default: scim_directory_sync_actor

        - `directory_id: string`

        - `workos_event_id: string`

        - `idp_connection_type: optional string or null`

      - `FederatedIdentityActor object`

        A federated external workload authenticated via a verified OIDC token.

        Carries the verified issuer, subject, and audience claims from the
        presented JWT.

        - `type: optional "federated_identity_actor"`

          default: federated_identity_actor

        - `issuer: string`

        - `subject: string`

        - `audience: optional array of string`

        - `ip_address: optional string or null`

        - `user_agent: optional string or null`

      - `FederatedActor object`

        An external identity asserted by a trusted provider (a cloud-provider
        gateway or a customer-registered federation issuer), acting without an
        Anthropic-provisioned account or service account.

        - `type: optional "federated_actor"`

          default: federated_actor

        - `provider: Aws or Azure or Gcp or Oidc`

          - `Aws object`

            Asserting party: the AWS account the organization is bound to.

            - `type: optional "aws"`

              default: aws

            - `account_id: string`

            - `signed_principal: string`

              The AWS-signed ARN of the IAM principal that requested the token.

          - `Azure object`

            Asserting party: the Azure subscription the organization is bound to.

            - `type: optional "azure"`

              default: azure

            - `subscription_id: string`

          - `Gcp object`

            Asserting party: the GCP project the organization is bound to.

            - `type: optional "gcp"`

              default: gcp

            - `project_number: string`

          - `Oidc object`

            Asserting party: a customer-registered OIDC federation issuer.

            - `type: optional "oidc"`

              default: oidc

            - `issuer: optional string or null`

              The federation issuer's URL. Null when the presented credential failed verification.

        - `ip_address: optional string or null`

        - `subject: optional string or null`

          The provider's verified identifier for the caller; its form depends on the provider.

        - `user_agent: optional string or null`

      - `AttestedDeviceActor object`

        An attested mobile device authenticated via Apple App Attest.

        - `type: optional "attested_device_actor"`

          default: attested_device_actor

        - `external_client_id: string`

        - `kid_hash: string`

        - `ip_address: optional string or null`

        - `user_agent: optional string or null`

    - `audience: array of Public or Organization`

      Sharing audience for the project. If empty, the project is visible only to the user who created it.

      - `Public object`

        Sharing audience: public.

        - `type: optional "public"`

          default: public

      - `Organization object`

        Sharing audience: the project is visible to members of the owning organization.

        - `type: optional "organization"`

          default: organization

    - `claude_project_id: string`

      The project's identifier, e.g. "claude_proj_01Ab...".

    - `id: optional string`

      Unique identifier for the activity, e.g. "activity_abcd1234".

    - `created_at: optional string`

      When this activity occurred.

      format: date-time

    - `organization_id: optional string or null`

      ID of the organization this activity is associated with.

    - `organization_uuid: optional string or null`

      Organization UUID where the activity occurred. Null when the activity is not tied to an organization (for example, login and logout events or calls to the Compliance API).
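
Because `audience` is an array whose empty value has its own meaning, it can help to reduce it to one visibility level. A minimal sketch follows; the helper name `project_visibility` and its result strings are hypothetical.

```python
from typing import Any


def project_visibility(activity: dict[str, Any]) -> str:
    """Hypothetical helper: reduce the audience array to one level."""
    audience = activity["audience"]
    if not audience:
        # An empty array means only the creating user can see the project.
        return "creator_only"
    types = {entry.get("type") for entry in audience}
    for level in ("public", "organization"):
        if level in types:
            return level
    # Non-empty, but no entry has a recognized type.
    return "unknown"


print(project_visibility({"audience": [{"type": "organization"}]}))
```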

  - `ClaudeProjectViewed object`

    A Claude project was viewed.

    - `type: optional "claude_project_viewed"`

      default: claude_project_viewed

    - `actor: APIActor or UserActor or UnauthenticatedUserActor or 9 more`

      - `APIActor object`

        - `type: optional "api_actor"`

          default: api_actor

        - `api_key_id: string`

        - `ip_address: string`

        - `user_agent: string`

      - `UserActor object`

        - `type: optional "user_actor"`

          default: user_actor

        - `email_address: string`

          format: email

        - `ip_address: string`

        - `user_agent: string`

        - `user_id: string`

      - `UnauthenticatedUserActor object`

        - `type: optional "unauthenticated_user_actor"`

          default: unauthenticated_user_actor

        - `ip_address: string`

        - `user_agent: string`

        - `unauthenticated_email_address: optional string or null`

          format: email

      - `AnthropicActor object`

        - `type: optional "anthropic_actor"`

          default: anthropic_actor

        - `email_address: optional string or null`

          format: email

      - `SystemActor object`

        Automated background processing performed by Anthropic systems, acting
        without a user or customer credential.

        - `type: optional "system_actor"`

          default: system_actor

        - `service: optional string or null`

          Name of the automated process that performed the action, when known.

      - `AgentActor object`

        An agent acting under its own identity rather than a user's.

        - `type: optional "agent_actor"`

          default: agent_actor

        - `agent_id: string`

          The agent's ID, such as "cagt_01HX...".

      - `AdminAPIKeyActor object`

        - `type: optional "admin_api_key_actor"`

          default: admin_api_key_actor

        - `admin_api_key_id: string`

        - `ip_address: string`

        - `user_agent: string`

      - `ServiceAccountActor object`

        - `type: optional "service_account_actor"`

          default: service_account_actor

        - `ip_address: string`

        - `service_account_id: string`

        - `user_agent: string`

      - `ScimDirectorySyncActor object`

        - `type: optional "scim_directory_sync_actor"`

          default: scim_directory_sync_actor

        - `directory_id: string`

        - `workos_event_id: string`

        - `idp_connection_type: optional string or null`

      - `FederatedIdentityActor object`

        A federated external workload authenticated via a verified OIDC token.

        Carries the verified issuer, subject, and audience claims from the
        presented JWT.

        - `type: optional "federated_identity_actor"`

          default: federated_identity_actor

        - `issuer: string`

        - `subject: string`

        - `audience: optional array of string`

        - `ip_address: optional string or null`

        - `user_agent: optional string or null`

      - `FederatedActor object`

        An external identity asserted by a trusted provider — a cloud-provider
        gateway or a customer-registered federation issuer — acting without an
        Anthropic-provisioned account or service account.

        - `type: optional "federated_actor"`

          default: federated_actor

        - `provider: Aws or Azure or Gcp or Oidc`

          - `Aws object`

            Asserting party: the AWS account the organization is bound to.

            - `type: optional "aws"`

              default: aws

            - `account_id: string`

            - `signed_principal: string`

              The AWS-signed ARN of the IAM principal that requested the token.

          - `Azure object`

            Asserting party: the Azure subscription the organization is bound to.

            - `type: optional "azure"`

              default: azure

            - `subscription_id: string`

          - `Gcp object`

            Asserting party: the GCP project the organization is bound to.

            - `type: optional "gcp"`

              default: gcp

            - `project_number: string`

          - `Oidc object`

            Asserting party: a customer-registered OIDC federation issuer.

            - `type: optional "oidc"`

              default: oidc

            - `issuer: optional string or null`

              The federation issuer's URL. Null when the presented credential failed verification.
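
          Each provider variant names its asserting party in a different field, so a consumer can branch on `type` to read it. A minimal sketch; `FederatedProvider` and `assertingParty` are hypothetical names, not part of any SDK.

          ```typescript
          // `type` is optional in the schema.
          // FederatedProvider and assertingParty are hypothetical names.
          type FederatedProvider =
            | { type?: "aws"; account_id: string; signed_principal: string }
            | { type?: "azure"; subscription_id: string }
            | { type?: "gcp"; project_number: string }
            | { type?: "oidc"; issuer?: string | null };

          // Returns a readable label for the party that asserted the identity.
          function assertingParty(p: FederatedProvider): string {
            switch (p.type) {
              case "aws":
                return `AWS account ${p.account_id} (${p.signed_principal})`;
              case "azure":
                return `Azure subscription ${p.subscription_id}`;
              case "gcp":
                return `GCP project ${p.project_number}`;
              case "oidc":
                // A null issuer means the credential failed verification.
                if (p.issuer === null) return "OIDC issuer (verification failed)";
                // An omitted issuer is reported separately from a null one.
                if (p.issuer === undefined) return "OIDC issuer (not reported)";
                return `OIDC issuer ${p.issuer}`;
              default:
                return "unknown provider";
            }
          }
          ```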

        - `ip_address: optional string or null`

        - `subject: optional string or null`

          The provider's verified identifier for the caller; its form depends on the provider.

        - `user_agent: optional string or null`

      - `AttestedDeviceActor object`

        An attested mobile device authenticated via Apple App Attest.

        - `type: optional "attested_device_actor"`

          default: attested_device_actor

        - `external_client_id: string`

        - `kid_hash: string`

        - `ip_address: optional string or null`

        - `user_agent: optional string or null`
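
      The twelve actor variants share no common identifier field, so grouping activities by actor means picking one per `type`. A minimal sketch that models only the fields it reads; `ActivityActor`, `actorKey`, and the key format are hypothetical.

      ```typescript
      // `type` is optional in the schema. Only fields read below are modeled.
      type ActivityActor =
        | { type?: "api_actor"; api_key_id: string }
        | { type?: "user_actor"; user_id: string }
        | {
            type?: "unauthenticated_user_actor";
            ip_address: string;
            unauthenticated_email_address?: string | null;
          }
        | { type?: "anthropic_actor"; email_address?: string | null }
        | { type?: "system_actor"; service?: string | null }
        | { type?: "agent_actor"; agent_id: string }
        | { type?: "admin_api_key_actor"; admin_api_key_id: string }
        | { type?: "service_account_actor"; service_account_id: string }
        | { type?: "scim_directory_sync_actor"; directory_id: string }
        | { type?: "federated_identity_actor"; issuer: string; subject: string }
        | { type?: "federated_actor"; subject?: string | null }
        | { type?: "attested_device_actor"; external_client_id: string };

      // Hypothetical helper: builds a "<type>:<identifier>" grouping key.
      function actorKey(a: ActivityActor): string {
        switch (a.type) {
          case "api_actor":
            return `${a.type}:${a.api_key_id}`;
          case "user_actor":
            return `${a.type}:${a.user_id}`;
          case "unauthenticated_user_actor":
            // Falls back to the IP address when no email address was recorded.
            return `${a.type}:${a.unauthenticated_email_address ?? a.ip_address}`;
          case "anthropic_actor":
            return `${a.type}:${a.email_address ?? "unknown"}`;
          case "system_actor":
            return `${a.type}:${a.service ?? "unknown"}`;
          case "agent_actor":
            return `${a.type}:${a.agent_id}`;
          case "admin_api_key_actor":
            return `${a.type}:${a.admin_api_key_id}`;
          case "service_account_actor":
            return `${a.type}:${a.service_account_id}`;
          case "scim_directory_sync_actor":
            return `${a.type}:${a.directory_id}`;
          case "federated_identity_actor":
            // An OIDC subject is unique only within its issuer, so both are used.
            return `${a.type}:${a.issuer}|${a.subject}`;
          case "federated_actor":
            return `${a.type}:${a.subject ?? "unknown"}`;
          case "attested_device_actor":
            return `${a.type}:${a.external_client_id}`;
          default:
            return "unknown";
        }
      }
      ```

      Prefixing the key with `type` keeps identifiers from different variants from colliding.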

    - `claude_project_id: string`

      Tagged ID of the project that was viewed, e.g. "claude_proj_01HX...".

    - `id: optional string`

      Unique identifier for the activity, e.g. "activity_abcd1234".

    - `created_at: optional string`

      When this activity occurred.

      format: date-time

    - `organization_id: optional string or null`

      ID of the organization this activity is associated with.

    - `organization_uuid: optional string or null`

      Organization UUID where the activity occurred. Null when the activity is not tied to an organization (for example, login and logout events or calls to the Compliance API).

    - `preview_only: optional boolean or null`

      Whether only the project's summary metadata was viewed rather than the full project.
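
    Because `preview_only` can be `true`, `false`, `null`, or absent, a plain truthiness check would count a `null` or absent value as a full view. A minimal sketch that keeps the cases apart; `ProjectView` and `viewKind` are hypothetical names.

    ```typescript
    // Hypothetical subset of a claude_project_viewed activity.
    interface ProjectView {
      claude_project_id: string;
      preview_only?: boolean | null;
    }

    // Classifies a view by how much of the project was seen.
    function viewKind(view: ProjectView): "preview" | "full" | "unknown" {
      if (view.preview_only === true) return "preview"; // summary metadata only
      if (view.preview_only === false) return "full";
      // null or absent
      return "unknown";
    }
    ```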

  - `ClaudePubsecIdentityConfigured object`

    The SAML IdP configuration was updated for a public sector organization.

    - `type: optional "claude_pubsec_identity_configured"`

      default: claude_pubsec_identity_configured

    - `actor: APIActor or UserActor or UnauthenticatedUserActor or 9 more`

      - `APIActor object`

        - `type: optional "api_actor"`

          default: api_actor

        - `api_key_id: string`

        - `ip_address: string`

        - `user_agent: string`

      - `UserActor object`

        - `type: optional "user_actor"`

          default: user_actor

        - `email_address: string`

          format: email

        - `ip_address: string`

        - `user_agent: string`

        - `user_id: string`

      - `UnauthenticatedUserActor object`

        - `type: optional "unauthenticated_user_actor"`

          default: unauthenticated_user_actor

        - `ip_address: string`

        - `user_agent: string`

        - `unauthenticated_email_address: optional string or null`

          format: email

      - `AnthropicActor object`

        - `type: optional "anthropic_actor"`

          default: anthropic_actor

        - `email_address: optional string or null`

          format: email

      - `SystemActor object`

        Automated background processing performed by Anthropic systems, acting
        without a user or customer credential.

        - `type: optional "system_actor"`

          default: system_actor

        - `service: optional string or null`

          Name of the automated process that performed the action, when known.

      - `AgentActor object`

        An agent acting under its own identity rather than a user's.

        - `type: optional "agent_actor"`

          default: agent_actor

        - `agent_id: string`

          The agent's ID, such as "cagt_01HX...".

      - `AdminAPIKeyActor object`

        - `type: optional "admin_api_key_actor"`

          default: admin_api_key_actor

        - `admin_api_key_id: string`

        - `ip_address: string`

        - `user_agent: string`

      - `ServiceAccountActor object`

        - `type: optional "service_account_actor"`

          default: service_account_actor

        - `ip_address: string`

        - `service_account_id: string`

        - `user_agent: string`

      - `ScimDirectorySyncActor object`

        - `type: optional "scim_directory_sync_actor"`

          default: scim_directory_sync_actor

        - `directory_id: string`

        - `workos_event_id: string`

        - `idp_connection_type: optional string or null`

      - `FederatedIdentityActor object`

        A federated external workload authenticated via a verified OIDC token.

        Carries the verified issuer, subject, and audience claims from the
        presented JWT.

        - `type: optional "federated_identity_actor"`

          default: federated_identity_actor

        - `issuer: string`

        - `subject: string`

        - `audience: optional array of string`

        - `ip_address: optional string or null`

        - `user_agent: optional string or null`

      - `FederatedActor object`

        An external identity asserted by a trusted provider — a cloud-provider
        gateway or a customer-registered federation issuer — acting without an
        Anthropic-provisioned account or service account.

        - `type: optional "federated_actor"`

          default: federated_actor

        - `provider: Aws or Azure or Gcp or Oidc`

          - `Aws object`

            Asserting party: the AWS account the organization is bound to.

            - `type: optional "aws"`

              default: aws

            - `account_id: string`

            - `signed_principal: string`

              The AWS-signed ARN of the IAM principal that requested the token.

          - `Azure object`

            Asserting party: the Azure subscription the organization is bound to.

            - `type: optional "azure"`

              default: azure

            - `subscription_id: string`

          - `Gcp object`

            Asserting party: the GCP project the organization is bound to.

            - `type: optional "gcp"`

              default: gcp

            - `project_number: string`

          - `Oidc object`

            Asserting party: a customer-registered OIDC federation issuer.

            - `type: optional "oidc"`

              default: oidc

            - `issuer: optional string or null`

              The federation issuer's URL. Null when the presented credential failed verification.

        - `ip_address: optional string or null`

        - `subject: optional string or null`

          The provider's verified identifier for the caller; its form depends on the provider.

        - `user_agent: optional string or null`

      - `AttestedDeviceActor object`

        An attested mobile device authenticated via Apple App Attest.

        - `type: optional "attested_device_actor"`

          default: attested_device_actor

        - `external_client_id: string`

        - `kid_hash: string`

        - `ip_address: optional string or null`

        - `user_agent: optional string or null`

    - `idp_saml_config_updated: boolean`

    - `magic_link_toggled: boolean`

    - `id: optional string`

      Unique identifier for the activity, e.g. "activity_abcd1234".

    - `created_at: optional string`

      When this activity occurred.

      format: date-time

    - `magic_link_enabled: optional boolean or null`

    - `organization_id: optional string or null`

      ID of the organization this activity is associated with.

    - `organization_uuid: optional string or null`

      Organization UUID where the activity occurred. Null when the activity is not tied to an organization (for example, login and logout events or calls to the Compliance API).

  - `RbacRoleAssigned object`

    An admin assigned an RBAC custom role to a principal.

    - `type: optional "rbac_role_assigned"`

      default: rbac_role_assigned

    - `actor: APIActor or UserActor or UnauthenticatedUserActor or 9 more`

      - `APIActor object`

        - `type: optional "api_actor"`

          default: api_actor

        - `api_key_id: string`

        - `ip_address: string`

        - `user_agent: string`

      - `UserActor object`

        - `type: optional "user_actor"`

          default: user_actor

        - `email_address: string`

          format: email

        - `ip_address: string`

        - `user_agent: string`

        - `user_id: string`

      - `UnauthenticatedUserActor object`

        - `type: optional "unauthenticated_user_actor"`

          default: unauthenticated_user_actor

        - `ip_address: string`

        - `user_agent: string`

        - `unauthenticated_email_address: optional string or null`

          format: email

      - `AnthropicActor object`

        - `type: optional "anthropic_actor"`

          default: anthropic_actor

        - `email_address: optional string or null`

          format: email

      - `SystemActor object`

        Automated background processing performed by Anthropic systems, acting
        without a user or customer credential.

        - `type: optional "system_actor"`

          default: system_actor

        - `service: optional string or null`

          Name of the automated process that performed the action, when known.

      - `AgentActor object`

        An agent acting under its own identity rather than a user's.

        - `type: optional "agent_actor"`

          default: agent_actor

        - `agent_id: string`

          The agent's ID, such as "cagt_01HX...".

      - `AdminAPIKeyActor object`

        - `type: optional "admin_api_key_actor"`

          default: admin_api_key_actor

        - `admin_api_key_id: string`

        - `ip_address: string`

        - `user_agent: string`

      - `ServiceAccountActor object`

        - `type: optional "service_account_actor"`

          default: service_account_actor

        - `ip_address: string`

        - `service_account_id: string`

        - `user_agent: string`

      - `ScimDirectorySyncActor object`

        - `type: optional "scim_directory_sync_actor"`

          default: scim_directory_sync_actor

        - `directory_id: string`

        - `workos_event_id: string`

        - `idp_connection_type: optional string or null`

      - `FederatedIdentityActor object`

        A federated external workload authenticated via a verified OIDC token.

        Carries the verified issuer, subject, and audience claims from the
        presented JWT.

        - `type: optional "federated_identity_actor"`

          default: federated_identity_actor

        - `issuer: string`

        - `subject: string`

        - `audience: optional array of string`

        - `ip_address: optional string or null`

        - `user_agent: optional string or null`

      - `FederatedActor object`

        An external identity asserted by a trusted provider — a cloud-provider
        gateway or a customer-registered federation issuer — acting without an
        Anthropic-provisioned account or service account.

        - `type: optional "federated_actor"`

          default: federated_actor

        - `provider: Aws or Azure or Gcp or Oidc`

          - `Aws object`

            Asserting party: the AWS account the organization is bound to.

            - `type: optional "aws"`

              default: aws

            - `account_id: string`

            - `signed_principal: string`

              The AWS-signed ARN of the IAM principal that requested the token.

          - `Azure object`

            Asserting party: the Azure subscription the organization is bound to.

            - `type: optional "azure"`

              default: azure

            - `subscription_id: string`

          - `Gcp object`

            Asserting party: the GCP project the organization is bound to.

            - `type: optional "gcp"`

              default: gcp

            - `project_number: string`

          - `Oidc object`

            Asserting party: a customer-registered OIDC federation issuer.

            - `type: optional "oidc"`

              default: oidc

            - `issuer: optional string or null`

              The federation issuer's URL. Null when the presented credential failed verification.

        - `ip_address: optional string or null`

        - `subject: optional string or null`

          The provider's verified identifier for the caller; its form depends on the provider.

        - `user_agent: optional string or null`

      - `AttestedDeviceActor object`

        An attested mobile device authenticated via Apple App Attest.

        - `type: optional "attested_device_actor"`

          default: attested_device_actor

        - `external_client_id: string`

        - `kid_hash: string`

        - `ip_address: optional string or null`

        - `user_agent: optional string or null`

    - `principal_id: string`

      Tagged ID of the principal the role was assigned to.

    - `principal_type: string`

      Type of principal: `account`, `group`, or `service_account`.

    - `role_id: string`

      Tagged ID of the assigned role.

    - `id: optional string`

      Unique identifier for the activity, e.g. "activity_abcd1234".

    - `created_at: optional string`

      When this activity occurred.

      format: date-time

    - `organization_id: optional string or null`

      ID of the organization this activity is associated with.

    - `organization_uuid: optional string or null`

      Organization UUID where the activity occurred. Null when the activity is not tied to an organization (for example, login and logout events or calls to the Compliance API).
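
    Each activity records a single role and principal pair, so an audit view usually groups them by principal. A minimal sketch; `RoleAssignment`, `rolesByPrincipal`, and the key format are hypothetical. It reports which roles were assigned in the given activities, which is not necessarily what each principal holds now.

    ```typescript
    // Hypothetical subset of an rbac_role_assigned activity.
    interface RoleAssignment {
      principal_id: string;
      principal_type: string; // "account", "group", or "service_account"
      role_id: string;
    }

    // Maps "<principal_type>:<principal_id>" (a hypothetical key format)
    // to the distinct role IDs assigned to that principal.
    function rolesByPrincipal(items: RoleAssignment[]): Record<string, string[]> {
      const result: Record<string, string[]> = {};
      for (const item of items) {
        const key = `${item.principal_type}:${item.principal_id}`;
        const roles = result[key] ?? [];
        // Skip a role already recorded for this principal.
        if (roles.indexOf(item.role_id) === -1) roles.push(item.role_id);
        result[key] = roles;
      }
      return result;
    }
    ```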

  - `RbacRoleCreated object`

    An admin created an RBAC custom role.

    - `type: optional "rbac_role_created"`

      default: rbac_role_created

    - `actor: APIActor or UserActor or UnauthenticatedUserActor or 9 more`

      - `APIActor object`

        - `type: optional "api_actor"`

          default: api_actor

        - `api_key_id: string`

        - `ip_address: string`

        - `user_agent: string`

      - `UserActor object`

        - `type: optional "user_actor"`

          default: user_actor

        - `email_address: string`

          format: email

        - `ip_address: string`

        - `user_agent: string`

        - `user_id: string`

      - `UnauthenticatedUserActor object`

        - `type: optional "unauthenticated_user_actor"`

          default: unauthenticated_user_actor

        - `ip_address: string`

        - `user_agent: string`

        - `unauthenticated_email_address: optional string or null`

          format: email

      - `AnthropicActor object`

        - `type: optional "anthropic_actor"`

          default: anthropic_actor

        - `email_address: optional string or null`

          format: email

      - `SystemActor object`

        Automated background processing performed by Anthropic systems, acting
        without a user or customer credential.

        - `type: optional "system_actor"`

          default: system_actor

        - `service: optional string or null`

          Name of the automated process that performed the action, when known.

      - `AgentActor object`

        An agent acting under its own identity rather than a user's.

        - `type: optional "agent_actor"`

          default: agent_actor

        - `agent_id: string`

          The agent's ID, such as "cagt_01HX...".

      - `AdminAPIKeyActor object`

        - `type: optional "admin_api_key_actor"`

          default: admin_api_key_actor

        - `admin_api_key_id: string`

        - `ip_address: string`

        - `user_agent: string`

      - `ServiceAccountActor object`

        - `type: optional "service_account_actor"`

          default: service_account_actor

        - `ip_address: string`

        - `service_account_id: string`

        - `user_agent: string`

      - `ScimDirectorySyncActor object`

        - `type: optional "scim_directory_sync_actor"`

          default: scim_directory_sync_actor

        - `directory_id: string`

        - `workos_event_id: string`

        - `idp_connection_type: optional string or null`

      - `FederatedIdentityActor object`

        A federated external workload authenticated via a verified OIDC token.

        Carries the verified issuer, subject, and audience claims from the
        presented JWT.

        - `type: optional "federated_identity_actor"`

          default: federated_identity_actor

        - `issuer: string`

        - `subject: string`

        - `audience: optional array of string`

        - `ip_address: optional string or null`

        - `user_agent: optional string or null`

      - `FederatedActor object`

        An external identity asserted by a trusted provider — a cloud-provider
        gateway or a customer-registered federation issuer — acting without an
        Anthropic-provisioned account or service account.

        - `type: optional "federated_actor"`

          default: federated_actor

        - `provider: Aws or Azure or Gcp or Oidc`

          - `Aws object`

            Asserting party: the AWS account the organization is bound to.

            - `type: optional "aws"`

              default: aws

            - `account_id: string`

            - `signed_principal: string`

              The AWS-signed ARN of the IAM principal that requested the token.

          - `Azure object`

            Asserting party: the Azure subscription the organization is bound to.

            - `type: optional "azure"`

              default: azure

            - `subscription_id: string`

          - `Gcp object`

            Asserting party: the GCP project the organization is bound to.

            - `type: optional "gcp"`

              default: gcp

            - `project_number: string`

          - `Oidc object`

            Asserting party: a customer-registered OIDC federation issuer.

            - `type: optional "oidc"`

              default: oidc

            - `issuer: optional string or null`

              The federation issuer's URL. Null when the presented credential failed verification.

        - `ip_address: optional string or null`

        - `subject: optional string or null`

          The provider's verified identifier for the caller; its form depends on the provider.

        - `user_agent: optional string or null`

      - `AttestedDeviceActor object`

        An attested mobile device authenticated via Apple App Attest.

        - `type: optional "attested_device_actor"`

          default: attested_device_actor

        - `external_client_id: string`

        - `kid_hash: string`

        - `ip_address: optional string or null`

        - `user_agent: optional string or null`

    - `role_id: string`

      Tagged ID of the created role.

    - `role_name: string`

      Name of the created role.

    - `id: optional string`

      Unique identifier for the activity, e.g. "activity_abcd1234".

    - `created_at: optional string`

      When this activity occurred.

      format: date-time

    - `organization_id: optional string or null`

      ID of the organization this activity is associated with.

    - `organization_uuid: optional string or null`

      Organization UUID where the activity occurred. Null when the activity is not tied to an organization (for example, login and logout events or calls to the Compliance API).
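
    To retrieve only activities of this type, pass its `type` value in the `activity_types[]` query parameter. A minimal sketch that builds the request path, assuming an array parameter is sent by repeating its key once per value; `activitiesPath` is a hypothetical helper.

    ```typescript
    // Hypothetical helper: builds the request path filtered by activity type.
    function activitiesPath(types: string[]): string {
      const base = "/v1/compliance/activities";
      if (types.length === 0) return base;
      const key = encodeURIComponent("activity_types[]");
      // Assumption: array parameters are sent by repeating the key.
      const query = types.map((t) => `${key}=${encodeURIComponent(t)}`).join("&");
      return `${base}?${query}`;
    }

    console.log(activitiesPath(["rbac_role_created"]));
    // prints "/v1/compliance/activities?activity_types%5B%5D=rbac_role_created"
    ```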

  - `RbacRoleDeleted object`

    An admin deleted an RBAC custom role.

    - `type: optional "rbac_role_deleted"`

      default: rbac_role_deleted

    - `actor: APIActor or UserActor or UnauthenticatedUserActor or 9 more`

      - `APIActor object`

        - `type: optional "api_actor"`

          default: api_actor

        - `api_key_id: string`

        - `ip_address: string`

        - `user_agent: string`

      - `UserActor object`

        - `type: optional "user_actor"`

          default: user_actor

        - `email_address: string`

          format: email

        - `ip_address: string`

        - `user_agent: string`

        - `user_id: string`

      - `UnauthenticatedUserActor object`

        - `type: optional "unauthenticated_user_actor"`

          default: unauthenticated_user_actor

        - `ip_address: string`

        - `user_agent: string`

        - `unauthenticated_email_address: optional string or null`

          format: email

      - `AnthropicActor object`

        - `type: optional "anthropic_actor"`

          default: anthropic_actor

        - `email_address: optional string or null`

          format: email

      - `SystemActor object`

        Automated background processing performed by Anthropic systems, acting
        without a user or customer credential.

        - `type: optional "system_actor"`

          default: system_actor

        - `service: optional string or null`

          Name of the automated process that performed the action, when known.

      - `AgentActor object`

        An agent acting under its own identity rather than a user's.

        - `type: optional "agent_actor"`

          default: agent_actor

        - `agent_id: string`

          The agent's ID, such as "cagt_01HX...".

      - `AdminAPIKeyActor object`

        - `type: optional "admin_api_key_actor"`

          default: admin_api_key_actor

        - `admin_api_key_id: string`

        - `ip_address: string`

        - `user_agent: string`

      - `ServiceAccountActor object`

        - `type: optional "service_account_actor"`

          default: service_account_actor

        - `ip_address: string`

        - `service_account_id: string`

        - `user_agent: string`

      - `ScimDirectorySyncActor object`

        - `type: optional "scim_directory_sync_actor"`

          default: scim_directory_sync_actor

        - `directory_id: string`

        - `workos_event_id: string`

        - `idp_connection_type: optional string or null`

      - `FederatedIdentityActor object`

        A federated external workload authenticated via a verified OIDC token.

        Carries the verified issuer, subject, and audience claims from the
        presented JWT.

        - `type: optional "federated_identity_actor"`

          default: federated_identity_actor

        - `issuer: string`

        - `subject: string`

        - `audience: optional array of string`

        - `ip_address: optional string or null`

        - `user_agent: optional string or null`

      - `FederatedActor object`

        An external identity asserted by a trusted provider — a cloud-provider
        gateway or a customer-registered federation issuer — acting without an
        Anthropic-provisioned account or service account.

        - `type: optional "federated_actor"`

          default: federated_actor

        - `provider: Aws or Azure or Gcp or Oidc`

          - `Aws object`

            Asserting party: the AWS account the organization is bound to.

            - `type: optional "aws"`

              default: aws

            - `account_id: string`

            - `signed_principal: string`

              The AWS-signed ARN of the IAM principal that requested the token.

          - `Azure object`

            Asserting party: the Azure subscription the organization is bound to.

            - `type: optional "azure"`

              default: azure

            - `subscription_id: string`

          - `Gcp object`

            Asserting party: the GCP project the organization is bound to.

            - `type: optional "gcp"`

              default: gcp

            - `project_number: string`

          - `Oidc object`

            Asserting party: a customer-registered OIDC federation issuer.

            - `type: optional "oidc"`

              default: oidc

            - `issuer: optional string or null`

              The federation issuer's URL. Null when the presented credential failed verification.

        - `ip_address: optional string or null`

        - `subject: optional string or null`

          The provider's verified identifier for the caller; its form depends on the provider.

        - `user_agent: optional string or null`

      - `AttestedDeviceActor object`

        An attested mobile device authenticated via Apple App Attest.

        - `type: optional "attested_device_actor"`

          default: attested_device_actor

        - `external_client_id: string`

        - `kid_hash: string`

        - `ip_address: optional string or null`

        - `user_agent: optional string or null`

    - `role_id: string`

      Tagged ID of the deleted role.

    - `id: optional string`

      Unique identifier for the activity, e.g. "activity_abcd1234".

    - `created_at: optional string`

      When this activity occurred.

      format: date-time

    - `organization_id: optional string or null`

      ID of the organization this activity is associated with.

    - `organization_uuid: optional string or null`

      Organization UUID where the activity occurred. Null when the activity is not tied to an organization (for example, login and logout events or calls to the Compliance API).
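
    This activity carries `role_id` but no `role_name`, so one way to label a deleted role is to join it to its `rbac_role_created` activity on `role_id`. A minimal sketch, assuming `type` is present in responses; `RoleActivity` and `deletedRoleLabels` are hypothetical names. The label is the name at creation time, and it falls back to the ID when the creation activity was not retrieved.

    ```typescript
    // Hypothetical subset of the two activity types; assumes `type` is populated.
    type RoleActivity =
      | { type: "rbac_role_created"; role_id: string; role_name: string }
      | { type: "rbac_role_deleted"; role_id: string };

    // Returns one label per deletion, preferring the role's name at creation.
    function deletedRoleLabels(items: RoleActivity[]): string[] {
      const names: Record<string, string> = {};
      // First pass: collect names, so input order does not matter.
      for (const item of items) {
        if (item.type === "rbac_role_created") names[item.role_id] = item.role_name;
      }
      const labels: string[] = [];
      // Second pass: label each deletion, falling back to the role ID.
      for (const item of items) {
        if (item.type === "rbac_role_deleted") {
          labels.push(names[item.role_id] ?? item.role_id);
        }
      }
      return labels;
    }
    ```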

  - `RbacRoleGrantUpdated object`

    An admin requested a capability grant for an RBAC custom role or removed one from it.

    Records the admin's change to the role. Whether the grant is currently in
    effect on the role is reported separately.

    - `type: optional "rbac_role_grant_updated"`

      default: rbac_role_grant_updated

    - `action: "removed" or "requested" or "unspecified"`

      Whether the grant was requested for the role or removed from it.

      - `"removed"`

      - `"requested"`

      - `"unspecified"`

    - `actor: APIActor or UserActor or UnauthenticatedUserActor or 9 more`

      - `APIActor object`

        - `type: optional "api_actor"`

          default: api_actor

        - `api_key_id: string`

        - `ip_address: string`

        - `user_agent: string`

      - `UserActor object`

        - `type: optional "user_actor"`

          default: user_actor

        - `email_address: string`

          format: email

        - `ip_address: string`

        - `user_agent: string`

        - `user_id: string`

      - `UnauthenticatedUserActor object`

        - `type: optional "unauthenticated_user_actor"`

          default: unauthenticated_user_actor

        - `ip_address: string`

        - `user_agent: string`

        - `unauthenticated_email_address: optional string or null`

          format: email

      - `AnthropicActor object`

        - `type: optional "anthropic_actor"`

          default: anthropic_actor

        - `email_address: optional string or null`

          format: email

      - `SystemActor object`

        Automated background processing performed by Anthropic systems, acting
        without a user or customer credential.

        - `type: optional "system_actor"`

          default: system_actor

        - `service: optional string or null`

          Name of the automated process that performed the action, when known.

      - `AgentActor object`

        An agent acting under its own identity rather than a user's.

        - `type: optional "agent_actor"`

          default: agent_actor

        - `agent_id: string`

          The agent's ID, such as "cagt_01HX...".

      - `AdminAPIKeyActor object`

        - `type: optional "admin_api_key_actor"`

          default: admin_api_key_actor

        - `admin_api_key_id: string`

        - `ip_address: string`

        - `user_agent: string`

      - `ServiceAccountActor object`

        - `type: optional "service_account_actor"`

          default: service_account_actor

        - `ip_address: string`

        - `service_account_id: string`

        - `user_agent: string`

      - `ScimDirectorySyncActor object`

        - `type: optional "scim_directory_sync_actor"`

          default: scim_directory_sync_actor

        - `directory_id: string`

        - `workos_event_id: string`

        - `idp_connection_type: optional string or null`

      - `FederatedIdentityActor object`

        A federated external workload authenticated via a verified OIDC token.

        Carries the verified issuer, subject, and audience claims from the
        presented JWT.

        - `type: optional "federated_identity_actor"`

          default: federated_identity_actor

        - `issuer: string`

        - `subject: string`

        - `audience: optional array of string`

        - `ip_address: optional string or null`

        - `user_agent: optional string or null`

      - `FederatedActor object`

        An external identity asserted by a trusted provider — a cloud-provider
        gateway or a customer-registered federation issuer — acting without an
        Anthropic-provisioned account or service account.

        - `type: optional "federated_actor"`

          default: federated_actor

        - `provider: Aws or Azure or Gcp or Oidc`

          - `Aws object`

            Asserting party: the AWS account the organization is bound to.

            - `type: optional "aws"`

              default: aws

            - `account_id: string`

            - `signed_principal: string`

              The AWS-signed ARN of the IAM principal that requested the token.

          - `Azure object`

            Asserting party: the Azure subscription the organization is bound to.

            - `type: optional "azure"`

              default: azure

            - `subscription_id: string`

          - `Gcp object`

            Asserting party: the GCP project the organization is bound to.

            - `type: optional "gcp"`

              default: gcp

            - `project_number: string`

          - `Oidc object`

            Asserting party: a customer-registered OIDC federation issuer.

            - `type: optional "oidc"`

              default: oidc

            - `issuer: optional string or null`

              The federation issuer's URL. Null when the presented credential failed verification.

        - `ip_address: optional string or null`

        - `subject: optional string or null`

          The provider's verified identifier for the caller; its form depends on the provider.

        - `user_agent: optional string or null`

      - `AttestedDeviceActor object`

        An attested mobile device authenticated via Apple App Attest.

        - `type: optional "attested_device_actor"`

          default: attested_device_actor

        - `external_client_id: string`

        - `kid_hash: string`

        - `ip_address: optional string or null`

        - `user_agent: optional string or null`

    - `grant_type: string`

      The type of capability grant.

    - `role_id: string`

      Tagged ID of the role.

    - `id: optional string`

      Unique identifier for the activity, e.g. `activity_abcd1234`.

    - `created_at: optional string`

      When this activity occurred.

      format: date-time

    - `organization_id: optional string or null`

      ID of the organization this activity is associated with.

    - `organization_uuid: optional string or null`

      UUID of the organization where the activity occurred. Null when the activity is not tied to an organization (for example, login and logout events or calls to the Compliance API).
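
    The actor variants above, and the nested `provider` variants of `FederatedActor`, can be told apart by their `type` field. A minimal sketch for a subset of the variants (the schema marks `type` optional with a default). The helpers `describeProvider` and `describeActor` and the label format are hypothetical.

    ```typescript
    // Subset of the documented fields.
    // `type` is optional in the schema.
    type Provider =
      | { type?: "aws"; account_id: string; signed_principal: string }
      | { type?: "azure"; subscription_id: string }
      | { type?: "gcp"; project_number: string }
      | { type?: "oidc"; issuer?: string | null };

    type Actor =
      | { type?: "admin_api_key_actor"; admin_api_key_id: string }
      | { type?: "service_account_actor"; service_account_id: string }
      | { type?: "federated_identity_actor"; issuer: string; subject: string }
      | { type?: "federated_actor"; provider: Provider; subject?: string | null };

    // Hypothetical helper: names the party that asserted the identity.
    function describeProvider(provider: Provider): string {
      switch (provider.type) {
        case "aws":
          return `aws:${provider.account_id}`;
        case "azure":
          return `azure:${provider.subscription_id}`;
        case "gcp":
          return `gcp:${provider.project_number}`;
        case "oidc":
          // `issuer` is null when the credential failed verification.
          return `oidc:${provider.issuer ?? "unknown-issuer"}`;
        default:
          return "unknown-provider";
      }
    }

    // Hypothetical helper: builds a one-line label for an audit log.
    function describeActor(actor: Actor): string {
      switch (actor.type) {
        case "admin_api_key_actor":
          return `admin-key ${actor.admin_api_key_id}`;
        case "service_account_actor":
          return `service-account ${actor.service_account_id}`;
        case "federated_identity_actor":
          return `${actor.subject} via ${actor.issuer}`;
        case "federated_actor":
          return `${actor.subject ?? "unknown-subject"} via ${describeProvider(actor.provider)}`;
        default:
          return "unknown-actor";
      }
    }
    ```

    A real client would also cover the remaining actor variants and fall back gracefully on a `type` it does not recognize.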

  - `RbacRolePermissionAdded object`

    A permission was added to an RBAC custom role.

    A request records one activity per permission it asks to add, including any
    the role already had, so a retry still leaves a complete audit record.

    - `type: optional "rbac_role_permission_added"`

      default: rbac_role_permission_added

    - `action: string`

      Action permitted on the resource.

    - `actor: APIActor or UserActor or UnauthenticatedUserActor or 9 more`

      - `APIActor object`

        - `type: optional "api_actor"`

          default: api_actor

        - `api_key_id: string`

        - `ip_address: string`

        - `user_agent: string`

      - `UserActor object`

        - `type: optional "user_actor"`

          default: user_actor

        - `email_address: string`

          format: email

        - `ip_address: string`

        - `user_agent: string`

        - `user_id: string`

      - `UnauthenticatedUserActor object`

        - `type: optional "unauthenticated_user_actor"`

          default: unauthenticated_user_actor

        - `ip_address: string`

        - `user_agent: string`

        - `unauthenticated_email_address: optional string or null`

          format: email

      - `AnthropicActor object`

        - `type: optional "anthropic_actor"`

          default: anthropic_actor

        - `email_address: optional string or null`

          format: email

      - `SystemActor object`

        Automated background processing performed by Anthropic systems, acting
        without a user or customer credential.

        - `type: optional "system_actor"`

          default: system_actor

        - `service: optional string or null`

          Name of the automated process that performed the action, when known.

      - `AgentActor object`

        An agent acting under its own identity rather than a user's.

        - `type: optional "agent_actor"`

          default: agent_actor

        - `agent_id: string`

          The agent's ID, such as "cagt_01HX...".

      - `AdminAPIKeyActor object`

        - `type: optional "admin_api_key_actor"`

          default: admin_api_key_actor

        - `admin_api_key_id: string`

        - `ip_address: string`

        - `user_agent: string`

      - `ServiceAccountActor object`

        - `type: optional "service_account_actor"`

          default: service_account_actor

        - `ip_address: string`

        - `service_account_id: string`

        - `user_agent: string`

      - `ScimDirectorySyncActor object`

        - `type: optional "scim_directory_sync_actor"`

          default: scim_directory_sync_actor

        - `directory_id: string`

        - `workos_event_id: string`

        - `idp_connection_type: optional string or null`

      - `FederatedIdentityActor object`

        A federated external workload authenticated via a verified OIDC token.

        Carries the verified issuer, subject, and audience claims from the
        presented JWT.

        - `type: optional "federated_identity_actor"`

          default: federated_identity_actor

        - `issuer: string`

        - `subject: string`

        - `audience: optional array of string`

        - `ip_address: optional string or null`

        - `user_agent: optional string or null`

      - `FederatedActor object`

        An external identity asserted by a trusted provider — a cloud-provider
        gateway or a customer-registered federation issuer — acting without an
        Anthropic-provisioned account or service account.

        - `type: optional "federated_actor"`

          default: federated_actor

        - `provider: Aws or Azure or Gcp or Oidc`

          - `Aws object`

            Asserting party: the AWS account the organization is bound to.

            - `type: optional "aws"`

              default: aws

            - `account_id: string`

            - `signed_principal: string`

              The AWS-signed ARN of the IAM principal that requested the token.

          - `Azure object`

            Asserting party: the Azure subscription the organization is bound to.

            - `type: optional "azure"`

              default: azure

            - `subscription_id: string`

          - `Gcp object`

            Asserting party: the GCP project the organization is bound to.

            - `type: optional "gcp"`

              default: gcp

            - `project_number: string`

          - `Oidc object`

            Asserting party: a customer-registered OIDC federation issuer.

            - `type: optional "oidc"`

              default: oidc

            - `issuer: optional string or null`

              The federation issuer's URL. Null when the presented credential failed verification.

        - `ip_address: optional string or null`

        - `subject: optional string or null`

          The provider's verified identifier for the caller; its form depends on the provider.

        - `user_agent: optional string or null`

      - `AttestedDeviceActor object`

        An attested mobile device authenticated via Apple App Attest.

        - `type: optional "attested_device_actor"`

          default: attested_device_actor

        - `external_client_id: string`

        - `kid_hash: string`

        - `ip_address: optional string or null`

        - `user_agent: optional string or null`

    - `resource_id: string`

      ID of the resource the permission applies to.

    - `resource_type: string`

      Type of resource the permission applies to.

    - `role_id: string`

      Tagged ID of the role.

    - `id: optional string`

      Unique identifier for the activity, e.g. `activity_abcd1234`.

    - `created_at: optional string`

      When this activity occurred.

      format: date-time

    - `organization_id: optional string or null`

      ID of the organization this activity is associated with.

    - `organization_uuid: optional string or null`

      UUID of the organization where the activity occurred. Null when the activity is not tied to an organization (for example, login and logout events or calls to the Compliance API).
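
    Because a retried request records the same permission again, counting these activities can overstate how many distinct permissions were requested. One possible way to collapse the repeats, assuming a permission is identified by `role_id`, `resource_type`, `resource_id`, and `action` together. The helper `distinctPermissions` is hypothetical.

    ```typescript
    // Subset of the documented `rbac_role_permission_added` fields.
    interface PermissionAdded {
      role_id: string;
      resource_type: string;
      resource_id: string;
      action: string;
    }

    // Hypothetical helper: keeps the first activity seen for each permission.
    function distinctPermissions(activities: PermissionAdded[]): PermissionAdded[] {
      const seen = new Map<string, PermissionAdded>();
      for (const activity of activities) {
        // Assumption: these four fields together identify one permission.
        const key = JSON.stringify([
          activity.role_id,
          activity.resource_type,
          activity.resource_id,
          activity.action,
        ]);
        if (!seen.has(key)) {
          seen.set(key, activity);
        }
      }
      return Array.from(seen.values());
    }
    ```

    Serializing the fields as a JSON array avoids key collisions that a plain delimiter could cause when a value contains that delimiter.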

  - `RbacRolePermissionRemoved object`

    A permission was removed from an RBAC custom role.

    A request records one activity per permission it asks to remove, including
    any the role already lacked, so a retry still leaves a complete audit
    record.

    - `type: optional "rbac_role_permission_removed"`

      default: rbac_role_permission_removed

    - `action: string`

      Action that was permitted on the resource.

    - `actor: APIActor or UserActor or UnauthenticatedUserActor or 9 more`

      - `APIActor object`

        - `type: optional "api_actor"`

          default: api_actor

        - `api_key_id: string`

        - `ip_address: string`

        - `user_agent: string`

      - `UserActor object`

        - `type: optional "user_actor"`

          default: user_actor

        - `email_address: string`

          format: email

        - `ip_address: string`

        - `user_agent: string`

        - `user_id: string`

      - `UnauthenticatedUserActor object`

        - `type: optional "unauthenticated_user_actor"`

          default: unauthenticated_user_actor

        - `ip_address: string`

        - `user_agent: string`

        - `unauthenticated_email_address: optional string or null`

          format: email

      - `AnthropicActor object`

        - `type: optional "anthropic_actor"`

          default: anthropic_actor

        - `email_address: optional string or null`

          format: email

      - `SystemActor object`

        Automated background processing performed by Anthropic systems, acting
        without a user or customer credential.

        - `type: optional "system_actor"`

          default: system_actor

        - `service: optional string or null`

          Name of the automated process that performed the action, when known.

      - `AgentActor object`

        An agent acting under its own identity rather than a user's.

        - `type: optional "agent_actor"`

          default: agent_actor

        - `agent_id: string`

          The agent's ID, such as "cagt_01HX...".

      - `AdminAPIKeyActor object`

        - `type: optional "admin_api_key_actor"`

          default: admin_api_key_actor

        - `admin_api_key_id: string`

        - `ip_address: string`

        - `user_agent: string`

      - `ServiceAccountActor object`

        - `type: optional "service_account_actor"`

          default: service_account_actor

        - `ip_address: string`

        - `service_account_id: string`

        - `user_agent: string`

      - `ScimDirectorySyncActor object`

        - `type: optional "scim_directory_sync_actor"`

          default: scim_directory_sync_actor

        - `directory_id: string`

        - `workos_event_id: string`

        - `idp_connection_type: optional string or null`

      - `FederatedIdentityActor object`

        A federated external workload authenticated via a verified OIDC token.

        Carries the verified issuer, subject, and audience claims from the
        presented JWT.

        - `type: optional "federated_identity_actor"`

          default: federated_identity_actor

        - `issuer: string`

        - `subject: string`

        - `audience: optional array of string`

        - `ip_address: optional string or null`

        - `user_agent: optional string or null`

      - `FederatedActor object`

        An external identity asserted by a trusted provider — a cloud-provider
        gateway or a customer-registered federation issuer — acting without an
        Anthropic-provisioned account or service account.

        - `type: optional "federated_actor"`

          default: federated_actor

        - `provider: Aws or Azure or Gcp or Oidc`

          - `Aws object`

            Asserting party: the AWS account the organization is bound to.

            - `type: optional "aws"`

              default: aws

            - `account_id: string`

            - `signed_principal: string`

              The AWS-signed ARN of the IAM principal that requested the token.

          - `Azure object`

            Asserting party: the Azure subscription the organization is bound to.

            - `type: optional "azure"`

              default: azure

            - `subscription_id: string`

          - `Gcp object`

            Asserting party: the GCP project the organization is bound to.

            - `type: optional "gcp"`

              default: gcp

            - `project_number: string`

          - `Oidc object`

            Asserting party: a customer-registered OIDC federation issuer.

            - `type: optional "oidc"`

              default: oidc

            - `issuer: optional string or null`

              The federation issuer's URL. Null when the presented credential failed verification.

        - `ip_address: optional string or null`

        - `subject: optional string or null`

          The provider's verified identifier for the caller; its form depends on the provider.

        - `user_agent: optional string or null`

      - `AttestedDeviceActor object`

        An attested mobile device authenticated via Apple App Attest.

        - `type: optional "attested_device_actor"`

          default: attested_device_actor

        - `external_client_id: string`

        - `kid_hash: string`

        - `ip_address: optional string or null`

        - `user_agent: optional string or null`

    - `resource_id: string`

      ID of the resource the permission applied to.

    - `resource_type: string`

      Type of resource the permission applied to.

    - `role_id: string`

      Tagged ID of the role.

    - `id: optional string`

      Unique identifier for the activity, e.g. `activity_abcd1234`.

    - `created_at: optional string`

      When this activity occurred.

      format: date-time

    - `organization_id: optional string or null`

      ID of the organization this activity is associated with.

    - `organization_uuid: optional string or null`

      UUID of the organization where the activity occurred. Null when the activity is not tied to an organization (for example, login and logout events or calls to the Compliance API).
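
    A removal may be recorded for a permission the role already lacked, and an addition for one it already had, so replaying both activity types against a set tolerates those repeats. A minimal sketch, assuming every activity carries `created_at` (optional in the schema) and that the input covers the role's full history. The helper `replayPermissions` and its key format are hypothetical.

    ```typescript
    // Subset of the documented fields.
    // Assumption: `type` and `created_at` are present.
    interface PermissionChange {
      type: "rbac_role_permission_added" | "rbac_role_permission_removed";
      role_id: string;
      resource_type: string;
      resource_id: string;
      action: string;
      created_at: string;
    }

    // Hypothetical helper: returns the permissions left on one role
    // after applying its changes from oldest to newest.
    function replayPermissions(changes: PermissionChange[], roleId: string): string[] {
      const ordered = changes
        .filter((change) => change.role_id === roleId)
        .sort((a, b) => Date.parse(a.created_at) - Date.parse(b.created_at));

      const held = new Set<string>();
      for (const change of ordered) {
        const key = JSON.stringify([change.resource_type, change.resource_id, change.action]);
        if (change.type === "rbac_role_permission_added") {
          held.add(key); // Adding an existing entry changes nothing.
        } else {
          held.delete(key); // Removing a missing entry changes nothing.
        }
      }
      return Array.from(held);
    }
    ```

    If the input covers only part of the history, the result omits any permission added before that window.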

  - `RbacRoleUnassigned object`

    An admin unassigned an RBAC custom role from a principal.

    - `type: optional "rbac_role_unassigned"`

      default: rbac_role_unassigned

    - `actor: APIActor or UserActor or UnauthenticatedUserActor or 9 more`

      - `APIActor object`

        - `type: optional "api_actor"`

          default: api_actor

        - `api_key_id: string`

        - `ip_address: string`

        - `user_agent: string`

      - `UserActor object`

        - `type: optional "user_actor"`

          default: user_actor

        - `email_address: string`

          format: email

        - `ip_address: string`

        - `user_agent: string`

        - `user_id: string`

      - `UnauthenticatedUserActor object`

        - `type: optional "unauthenticated_user_actor"`

          default: unauthenticated_user_actor

        - `ip_address: string`

        - `user_agent: string`

        - `unauthenticated_email_address: optional string or null`

          format: email

      - `AnthropicActor object`

        - `type: optional "anthropic_actor"`

          default: anthropic_actor

        - `email_address: optional string or null`

          format: email

      - `SystemActor object`

        Automated background processing performed by Anthropic systems, acting
        without a user or customer credential.

        - `type: optional "system_actor"`

          default: system_actor

        - `service: optional string or null`

          Name of the automated process that performed the action, when known.

      - `AgentActor object`

        An agent acting under its own identity rather than a user's.

        - `type: optional "agent_actor"`

          default: agent_actor

        - `agent_id: string`

          The agent's ID, such as "cagt_01HX...".

      - `AdminAPIKeyActor object`

        - `type: optional "admin_api_key_actor"`

          default: admin_api_key_actor

        - `admin_api_key_id: string`

        - `ip_address: string`

        - `user_agent: string`

      - `ServiceAccountActor object`

        - `type: optional "service_account_actor"`

          default: service_account_actor

        - `ip_address: string`

        - `service_account_id: string`

        - `user_agent: string`

      - `ScimDirectorySyncActor object`

        - `type: optional "scim_directory_sync_actor"`

          default: scim_directory_sync_actor

        - `directory_id: string`

        - `workos_event_id: string`

        - `idp_connection_type: optional string or null`

      - `FederatedIdentityActor object`

        A federated external workload authenticated via a verified OIDC token.

        Carries the verified issuer, subject, and audience claims from the
        presented JWT.

        - `type: optional "federated_identity_actor"`

          default: federated_identity_actor

        - `issuer: string`

        - `subject: string`

        - `audience: optional array of string`

        - `ip_address: optional string or null`

        - `user_agent: optional string or null`

      - `FederatedActor object`

        An external identity asserted by a trusted provider — a cloud-provider
        gateway or a customer-registered federation issuer — acting without an
        Anthropic-provisioned account or service account.

        - `type: optional "federated_actor"`

          default: federated_actor

        - `provider: Aws or Azure or Gcp or Oidc`

          - `Aws object`

            Asserting party: the AWS account the organization is bound to.

            - `type: optional "aws"`

              default: aws

            - `account_id: string`

            - `signed_principal: string`

              The AWS-signed ARN of the IAM principal that requested the token.

          - `Azure object`

            Asserting party: the Azure subscription the organization is bound to.

            - `type: optional "azure"`

              default: azure

            - `subscription_id: string`

          - `Gcp object`

            Asserting party: the GCP project the organization is bound to.

            - `type: optional "gcp"`

              default: gcp

            - `project_number: string`

          - `Oidc object`

            Asserting party: a customer-registered OIDC federation issuer.

            - `type: optional "oidc"`

              default: oidc

            - `issuer: optional string or null`

              The federation issuer's URL. Null when the presented credential failed verification.

        - `ip_address: optional string or null`

        - `subject: optional string or null`

          The provider's verified identifier for the caller; its form depends on the provider.

        - `user_agent: optional string or null`

      - `AttestedDeviceActor object`

        An attested mobile device authenticated via Apple App Attest.

        - `type: optional "attested_device_actor"`

          default: attested_device_actor

        - `external_client_id: string`

        - `kid_hash: string`

        - `ip_address: optional string or null`

        - `user_agent: optional string or null`

    - `principal_id: string`

      Tagged ID of the principal.

    - `principal_type: string`

      Type of principal: `account`, `group`, or `service_account`.

    - `role_id: string`

      Tagged ID of the role.

    - `id: optional string`

      Unique identifier for the activity, e.g. `activity_abcd1234`.

    - `created_at: optional string`

      When this activity occurred.

      format: date-time

    - `organization_id: optional string or null`

      ID of the organization this activity is associated with.

    - `organization_uuid: optional string or null`

      UUID of the organization where the activity occurred. Null when the activity is not tied to an organization (for example, login and logout events or calls to the Compliance API).
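
    For an access review, these activities can be grouped by `principal_type` to see which principals lost a given role. A small sketch using only the fields above; the helper `unassignedByType` is hypothetical.

    ```typescript
    // Subset of the documented `rbac_role_unassigned` fields.
    interface RoleUnassigned {
      principal_id: string;
      principal_type: string; // Documented values: account, group, service_account.
      role_id: string;
    }

    // Hypothetical helper: maps each principal type to the unique
    // principal IDs that were unassigned from `roleId`.
    function unassignedByType(
      activities: RoleUnassigned[],
      roleId: string,
    ): Map<string, Set<string>> {
      const result = new Map<string, Set<string>>();
      for (const activity of activities) {
        if (activity.role_id !== roleId) continue;
        const ids = result.get(activity.principal_type) ?? new Set<string>();
        ids.add(activity.principal_id);
        result.set(activity.principal_type, ids);
      }
      return result;
    }
    ```

    Keeping `principal_type` as a plain string matches the schema, so an unexpected value gets its own group instead of being dropped.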

  - `RbacRoleUpdated object`

    An admin updated an RBAC custom role.

    - `type: optional "rbac_role_updated"`

      default: rbac_role_updated

    - `actor: APIActor or UserActor or UnauthenticatedUserActor or 9 more`

      - `APIActor object`

        - `type: optional "api_actor"`

          default: api_actor

        - `api_key_id: string`

        - `ip_address: string`

        - `user_agent: string`

      - `UserActor object`

        - `type: optional "user_actor"`

          default: user_actor

        - `email_address: string`

          format: email

        - `ip_address: string`

        - `user_agent: string`

        - `user_id: string`

      - `UnauthenticatedUserActor object`

        - `type: optional "unauthenticated_user_actor"`

          default: unauthenticated_user_actor

        - `ip_address: string`

        - `user_agent: string`

        - `unauthenticated_email_address: optional string or null`

          format: email

      - `AnthropicActor object`

        - `type: optional "anthropic_actor"`

          default: anthropic_actor

        - `email_address: optional string or null`

          format: email

      - `SystemActor object`

        Automated background processing performed by Anthropic systems, acting
        without a user or customer credential.

        - `type: optional "system_actor"`

          default: system_actor

        - `service: optional string or null`

          Name of the automated process that performed the action, when known.

      - `AgentActor object`

        An agent acting under its own identity rather than a user's.

        - `type: optional "agent_actor"`

          default: agent_actor

        - `agent_id: string`

          The agent's ID, such as "cagt_01HX...".

      - `AdminAPIKeyActor object`

        - `type: optional "admin_api_key_actor"`

          default: admin_api_key_actor

        - `admin_api_key_id: string`

        - `ip_address: string`

        - `user_agent: string`

      - `ServiceAccountActor object`

        - `type: optional "service_account_actor"`

          default: service_account_actor

        - `ip_address: string`

        - `service_account_id: string`

        - `user_agent: string`

      - `ScimDirectorySyncActor object`

        - `type: optional "scim_directory_sync_actor"`

          default: scim_directory_sync_actor

        - `directory_id: string`

        - `workos_event_id: string`

        - `idp_connection_type: optional string or null`

      - `FederatedIdentityActor object`

        A federated external workload authenticated via a verified OIDC token.

        Carries the verified issuer, subject, and audience claims from the
        presented JWT.

        - `type: optional "federated_identity_actor"`

          default: federated_identity_actor

        - `issuer: string`

        - `subject: string`

        - `audience: optional array of string`

        - `ip_address: optional string or null`

        - `user_agent: optional string or null`

      - `FederatedActor object`

        An external identity asserted by a trusted provider — a cloud-provider
        gateway or a customer-registered federation issuer — acting without an
        Anthropic-provisioned account or service account.

        - `type: optional "federated_actor"`

          default: federated_actor

        - `provider: Aws or Azure or Gcp or Oidc`

          - `Aws object`

            Asserting party: the AWS account the organization is bound to.

            - `type: optional "aws"`

              default: aws

            - `account_id: string`

            - `signed_principal: string`

              The AWS-signed ARN of the IAM principal that requested the token.

          - `Azure object`

            Asserting party: the Azure subscription the organization is bound to.

            - `type: optional "azure"`

              default: azure

            - `subscription_id: string`

          - `Gcp object`

            Asserting party: the GCP project the organization is bound to.

            - `type: optional "gcp"`

              default: gcp

            - `project_number: string`

          - `Oidc object`

            Asserting party: a customer-registered OIDC federation issuer.

            - `type: optional "oidc"`

              default: oidc

            - `issuer: optional string or null`

              The federation issuer's URL. Null when the presented credential failed verification.

        - `ip_address: optional string or null`

        - `subject: optional string or null`

          The provider's verified identifier for the caller; its form depends on the provider.

        - `user_agent: optional string or null`

      - `AttestedDeviceActor object`

        An attested mobile device authenticated via Apple App Attest.

        - `type: optional "attested_device_actor"`

          default: attested_device_actor

        - `external_client_id: string`

        - `kid_hash: string`

        - `ip_address: optional string or null`

        - `user_agent: optional string or null`

    - `role_id: string`

      Tagged ID of the updated role.

    - `id: optional string`

      Unique identifier for the activity, e.g. `activity_abcd1234`.

    - `created_at: optional string`

      When this activity occurred.

      format: date-time

    - `organization_id: optional string or null`

      ID of the organization this activity is associated with.

    - `organization_uuid: optional string or null`

      UUID of the organization where the activity occurred. Null when the activity is not tied to an organization (for example, login and logout events or calls to the Compliance API).
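
    The fields above identify the updated role but do not describe what changed. One way to add context is to request related RBAC activity types together and order them per `role_id`. A minimal sketch, assuming `activity_types[]` is sent as a repeated query parameter. `type` and `created_at` are optional, so activities without `created_at` are skipped. The helpers `activitiesPath` and `roleTimeline` are hypothetical.

    ```typescript
    // Hypothetical helper: builds the request path.
    // Assumption: array filters are sent by repeating the parameter.
    function activitiesPath(types: string[]): string {
      const name = encodeURIComponent("activity_types[]");
      const query = types.map((type) => `${name}=${encodeURIComponent(type)}`).join("&");
      return `/v1/compliance/activities?${query}`;
    }

    // Fields shared by the RBAC role activities.
    // `type` and `created_at` are optional in the schema.
    interface RoleActivity {
      type?: string;
      role_id: string;
      created_at?: string;
    }

    // Hypothetical helper: one role's activities, oldest first.
    function roleTimeline(activities: RoleActivity[], roleId: string): RoleActivity[] {
      return activities
        .filter((activity) => activity.role_id === roleId && activity.created_at !== undefined)
        .sort((a, b) => Date.parse(a.created_at!) - Date.parse(b.created_at!));
    }

    const requestPath = activitiesPath([
      "rbac_role_updated",
      "rbac_role_permission_added",
      "rbac_role_permission_removed",
    ]);
    ```

    Collect every page (until `has_more` is `false`) before building the timeline, or it may have gaps.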

  - `RoleAssignmentGranted object`

    A role assignment was granted.

    - `type: optional "role_assignment_granted"`

      default: role_assignment_granted

    - `actor: APIActor or UserActor or UnauthenticatedUserActor or 9 more`

      - `APIActor object`

        - `type: optional "api_actor"`

          default: api_actor

        - `api_key_id: string`

        - `ip_address: string`

        - `user_agent: string`

      - `UserActor object`

        - `type: optional "user_actor"`

          default: user_actor

        - `email_address: string`

          format: email

        - `ip_address: string`

        - `user_agent: string`

        - `user_id: string`

      - `UnauthenticatedUserActor object`

        - `type: optional "unauthenticated_user_actor"`

          default: unauthenticated_user_actor

        - `ip_address: string`

        - `user_agent: string`

        - `unauthenticated_email_address: optional string or null`

          format: email

      - `AnthropicActor object`

        - `type: optional "anthropic_actor"`

          default: anthropic_actor

        - `email_address: optional string or null`

          format: email

      - `SystemActor object`

        Automated background processing performed by Anthropic systems, acting
        without a user or customer credential.

        - `type: optional "system_actor"`

          default: system_actor

        - `service: optional string or null`

          Name of the automated process that performed the action, when known.

      - `AgentActor object`

        An agent acting under its own identity rather than a user's.

        - `type: optional "agent_actor"`

          default: agent_actor

        - `agent_id: string`

          The agent's ID, such as "cagt_01HX...".

      - `AdminAPIKeyActor object`

        - `type: optional "admin_api_key_actor"`

          default: admin_api_key_actor

        - `admin_api_key_id: string`

        - `ip_address: string`

        - `user_agent: string`

      - `ServiceAccountActor object`

        - `type: optional "service_account_actor"`

          default: service_account_actor

        - `ip_address: string`

        - `service_account_id: string`

        - `user_agent: string`

      - `ScimDirectorySyncActor object`

        - `type: optional "scim_directory_sync_actor"`

          default: scim_directory_sync_actor

        - `directory_id: string`

        - `workos_event_id: string`

        - `idp_connection_type: optional string or null`

      - `FederatedIdentityActor object`

        A federated external workload authenticated via a verified OIDC token.

        Carries the verified issuer, subject, and audience claims from the
        presented JWT.

        - `type: optional "federated_identity_actor"`

          default: federated_identity_actor

        - `issuer: string`

        - `subject: string`

        - `audience: optional array of string`

        - `ip_address: optional string or null`

        - `user_agent: optional string or null`

      - `FederatedActor object`

        An external identity asserted by a trusted provider — a cloud-provider
        gateway or a customer-registered federation issuer — acting without an
        Anthropic-provisioned account or service account.

        - `type: optional "federated_actor"`

          default: federated_actor

        - `provider: Aws or Azure or Gcp or Oidc`

          - `Aws object`

            Asserting party: the AWS account the organization is bound to.

            - `type: optional "aws"`

              default: aws

            - `account_id: string`

            - `signed_principal: string`

              The AWS-signed ARN of the IAM principal that requested the token.

          - `Azure object`

            Asserting party: the Azure subscription the organization is bound to.

            - `type: optional "azure"`

              default: azure

            - `subscription_id: string`

          - `Gcp object`

            Asserting party: the GCP project the organization is bound to.

            - `type: optional "gcp"`

              default: gcp

            - `project_number: string`

          - `Oidc object`

            Asserting party: a customer-registered OIDC federation issuer.

            - `type: optional "oidc"`

              default: oidc

            - `issuer: optional string or null`

              The federation issuer's URL. Null when the presented credential failed verification.

        - `ip_address: optional string or null`

        - `subject: optional string or null`

          The provider's verified identifier for the caller; its form depends on the provider.

        - `user_agent: optional string or null`

      - `AttestedDeviceActor object`

        An attested mobile device authenticated via Apple App Attest.

        - `type: optional "attested_device_actor"`

          default: attested_device_actor

        - `external_client_id: string`

        - `kid_hash: string`

        - `ip_address: optional string or null`

        - `user_agent: optional string or null`

    - `id: optional string`

      Unique identifier for the activity, e.g. `activity_abcd1234`.

    - `basis: optional string or null`

      Why the role was granted automatically rather than by someone sharing the resource. Example values:

      - `"meeting_invitee"`: a person invited to a meeting, where the project holds that meeting's Claude Meetings notes.

      - `"meeting_owner"`: the member for whom such a project was created.

      - `"meeting_sender"`: the member whose request or Auto-join setting created such a project for someone else.

      - `"desktop_project_move"`: the owner of a local project that Claude Desktop moved to their Claude account as a private project.

      Absent otherwise, for example on a direct share or for the owner of any other new project. Automatic grants recorded before this field existed (September 2026), and moves recorded before the `"desktop_project_move"` value existed (November 2026), also omit it.

    - `created_at: optional string`

      When this activity occurred.

      format: date-time

    - `organization_id: optional string or null`

      ID of the organization this activity is associated with.

    - `organization_uuid: optional string or null`

      UUID of the organization where the activity occurred. Null when the activity is not tied to an organization (for example, login and logout events or calls to the Compliance API).

    - `resource_id: optional string or null`

      ID of the resource the role is on.

    - `resource_type: optional string or null`

      What kind of resource the role is on, for example "chat_project", "skill", or "plugin".

    - `role: optional string or null`

      The role that was granted, for example "skill:viewer" or "plugin:viewer".

    - `target_email: optional string or null`

      Email address of the person who received the role, when that person is an invitee identified by email address or an account outside the organization. Absent or null for members and groups.

    - `target_id: optional string or null`

      ID of the grantee: a user ID for a member or for an account outside the organization, a group ID for a group, the organization ID for an organization-wide grant, or an opaque "email:" key for an invitee identified only by email address.

    - `target_type: optional string or null`

      What kind of grantee received the role, for example "organization_member", "group", "organization", "account" (an account outside the organization), or "email" (an invitee identified by email address).
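
    A minimal sketch of how a client might summarize a grant from `basis` and the `target_*` fields. The `RoleGrant` type, the `describeGrant` helper, the output wording, and the sample ID are hypothetical; only the field names come from the schema.

    ```typescript
    // Hypothetical local type: only the fields this sketch reads.
    interface RoleGrant {
      basis?: string | null;
      role?: string | null;
      target_email?: string | null;
      target_id?: string | null;
      target_type?: string | null;
    }

    // Hypothetical helper: builds one readable line per grant.
    function describeGrant(grant: RoleGrant): string {
      // target_email is absent or null for members and groups, so fall back to target_id.
      const grantee = grant.target_email ?? grant.target_id ?? "unknown";
      const kind = grant.target_type ?? "unknown";
      // A missing basis does not prove a manual share: older automatic grants omit it too.
      const how = grant.basis ? `automatic (${grant.basis})` : "no basis recorded";
      return `${grant.role ?? "unknown role"} -> ${kind} ${grantee}, ${how}`;
    }

    // "group-1" is a made-up ID.
    console.log(describeGrant({ role: "skill:viewer", target_type: "group", target_id: "group-1" }));
    // skill:viewer -> group group-1, no basis recorded
    ```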

  - `RoleAssignmentRevoked object`

    A role assignment was revoked.

    - `type: optional "role_assignment_revoked"`

      default: role_assignment_revoked

    - `actor: APIActor or UserActor or UnauthenticatedUserActor or 9 more`

      - `APIActor object`

        - `type: optional "api_actor"`

          default: api_actor

        - `api_key_id: string`

        - `ip_address: string`

        - `user_agent: string`

      - `UserActor object`

        - `type: optional "user_actor"`

          default: user_actor

        - `email_address: string`

          format: email

        - `ip_address: string`

        - `user_agent: string`

        - `user_id: string`

      - `UnauthenticatedUserActor object`

        - `type: optional "unauthenticated_user_actor"`

          default: unauthenticated_user_actor

        - `ip_address: string`

        - `user_agent: string`

        - `unauthenticated_email_address: optional string or null`

          format: email

      - `AnthropicActor object`

        - `type: optional "anthropic_actor"`

          default: anthropic_actor

        - `email_address: optional string or null`

          format: email

      - `SystemActor object`

        Automated background processing performed by Anthropic systems, acting
        without a user or customer credential.

        - `type: optional "system_actor"`

          default: system_actor

        - `service: optional string or null`

          Name of the automated process that performed the action, when known.

      - `AgentActor object`

        An agent acting under its own identity rather than a user's.

        - `type: optional "agent_actor"`

          default: agent_actor

        - `agent_id: string`

          The agent's ID, such as "cagt_01HX...".

      - `AdminAPIKeyActor object`

        - `type: optional "admin_api_key_actor"`

          default: admin_api_key_actor

        - `admin_api_key_id: string`

        - `ip_address: string`

        - `user_agent: string`

      - `ServiceAccountActor object`

        - `type: optional "service_account_actor"`

          default: service_account_actor

        - `ip_address: string`

        - `service_account_id: string`

        - `user_agent: string`

      - `ScimDirectorySyncActor object`

        - `type: optional "scim_directory_sync_actor"`

          default: scim_directory_sync_actor

        - `directory_id: string`

        - `workos_event_id: string`

        - `idp_connection_type: optional string or null`

      - `FederatedIdentityActor object`

        A federated external workload authenticated via a verified OIDC token.

        Carries the verified issuer, subject, and audience claims from the
        presented JWT.

        - `type: optional "federated_identity_actor"`

          default: federated_identity_actor

        - `issuer: string`

        - `subject: string`

        - `audience: optional array of string`

        - `ip_address: optional string or null`

        - `user_agent: optional string or null`

      - `FederatedActor object`

        An external identity asserted by a trusted provider — a cloud-provider
        gateway or a customer-registered federation issuer — acting without an
        Anthropic-provisioned account or service account.

        - `type: optional "federated_actor"`

          default: federated_actor

        - `provider: Aws or Azure or Gcp or Oidc`

          - `Aws object`

            Asserting party: the AWS account the organization is bound to.

            - `type: optional "aws"`

              default: aws

            - `account_id: string`

            - `signed_principal: string`

              The AWS-signed ARN of the IAM principal that requested the token.

          - `Azure object`

            Asserting party: the Azure subscription the organization is bound to.

            - `type: optional "azure"`

              default: azure

            - `subscription_id: string`

          - `Gcp object`

            Asserting party: the GCP project the organization is bound to.

            - `type: optional "gcp"`

              default: gcp

            - `project_number: string`

          - `Oidc object`

            Asserting party: a customer-registered OIDC federation issuer.

            - `type: optional "oidc"`

              default: oidc

            - `issuer: optional string or null`

              The federation issuer's URL. Null when the presented credential failed verification.

        - `ip_address: optional string or null`

        - `subject: optional string or null`

          The provider's verified identifier for the caller; its form depends on the provider.

        - `user_agent: optional string or null`

      - `AttestedDeviceActor object`

        An attested mobile device authenticated via Apple App Attest.

        - `type: optional "attested_device_actor"`

          default: attested_device_actor

        - `external_client_id: string`

        - `kid_hash: string`

        - `ip_address: optional string or null`

        - `user_agent: optional string or null`
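
      The actor variants, and the `provider` variants inside `FederatedActor`, can be told apart by `type`. This is a minimal sketch covering five of the actor variants. The schema marks `type` optional with a default, so the helpers return a fallback label when it is absent. The type aliases, helper names, label format, and sample value are hypothetical.

      ```typescript
      // `type` is optional in the schema, so each switch below has a fallback.
      type FederatedProvider =
        | { type?: "aws"; account_id: string; signed_principal: string }
        | { type?: "azure"; subscription_id: string }
        | { type?: "gcp"; project_number: string }
        | { type?: "oidc"; issuer?: string | null };

      // Hypothetical subset: five variants, with only the fields read below.
      type ActivityActor =
        | { type?: "api_actor"; api_key_id: string }
        | { type?: "user_actor"; user_id: string }
        | { type?: "system_actor"; service?: string | null }
        | { type?: "agent_actor"; agent_id: string }
        | { type?: "federated_actor"; provider: FederatedProvider };

      // Hypothetical helper: names the asserting party of a federated actor.
      function providerLabel(provider: FederatedProvider): string {
        switch (provider.type) {
          case "aws":
            return `aws:${provider.account_id}`;
          case "azure":
            return `azure:${provider.subscription_id}`;
          case "gcp":
            return `gcp:${provider.project_number}`;
          case "oidc":
            // issuer is null when the presented credential failed verification.
            return `oidc:${provider.issuer ?? "no-issuer"}`;
          default:
            return "unknown";
        }
      }

      // Hypothetical helper: returns a short label for whoever acted.
      function actorLabel(actor: ActivityActor): string {
        switch (actor.type) {
          case "api_actor":
            return `api-key:${actor.api_key_id}`;
          case "user_actor":
            return `user:${actor.user_id}`;
          case "system_actor":
            return `system:${actor.service ?? "unknown"}`;
          case "agent_actor":
            return `agent:${actor.agent_id}`;
          case "federated_actor":
            return providerLabel(actor.provider);
          default:
            return "unknown";
        }
      }

      // "123456" is a made-up project number.
      console.log(actorLabel({ type: "federated_actor", provider: { type: "gcp", project_number: "123456" } }));
      // gcp:123456
      ```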

    - `id: optional string`

      Unique identifier for the activity, for example "activity_abcd1234".

    - `created_at: optional string`

      When this activity occurred.

      format: date-time

    - `organization_id: optional string or null`

      ID of the organization this activity is associated with.

    - `organization_uuid: optional string or null`

      Organization UUID where the activity occurred. Null when the activity is not tied to an organization (for example, login and logout events or calls to the Compliance API).

    - `resource_id: optional string or null`

      ID of the resource the role was on.

    - `resource_type: optional string or null`

      What kind of resource the role was on, for example "chat_project", "skill", or "plugin".

    - `role: optional string or null`

      The role that was revoked, for example "skill:viewer" or "plugin:viewer".

    - `target_email: optional string or null`

      Email address of the person who held the role, when that person is an invitee identified by email address or an account outside the organization. Absent or null for members and groups.

    - `target_id: optional string or null`

      ID of the grantee that held the role: a user ID for a member or for an account outside the organization, a group ID for a group, the organization ID for an organization-wide grant, or an opaque "email:" key for an invitee identified only by email address.

    - `target_type: optional string or null`

      What kind of grantee held the role, for example "organization_member", "group", "organization", "account" (an account outside the organization), or "email" (an invitee identified by email address).
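
    Grants and revocations share the resource, role, and target fields, so one way to use them is to replay both in time order. The grant activity's type is `role_assignment_granted`. This sketch skips activities without `created_at` and matches grants to revocations on `resource_id`, `role`, `target_type`, and `target_id`. The helper and sample IDs are hypothetical.

    ```typescript
    // type and created_at are optional in the schema.
    interface RoleActivity {
      type?: "role_assignment_granted" | "role_assignment_revoked";
      created_at?: string;
      resource_id?: string | null;
      role?: string | null;
      target_id?: string | null;
      target_type?: string | null;
    }

    // Hypothetical helper: returns a key for each assignment granted and not later revoked.
    function activeAssignments(activities: RoleActivity[]): string[] {
      const active: Record<string, true> = {};
      // Sort a copy oldest first so later activities override earlier ones.
      const ordered = activities
        .filter((a) => a.created_at !== undefined)
        .sort((a, b) => Date.parse(a.created_at!) - Date.parse(b.created_at!));
      for (const a of ordered) {
        // The helper's own matching key, built from four shared fields.
        const key = JSON.stringify([a.resource_id, a.role, a.target_type, a.target_id]);
        if (a.type === "role_assignment_revoked") {
          delete active[key];
        } else if (a.type === "role_assignment_granted") {
          active[key] = true;
        }
      }
      return Object.keys(active);
    }

    // Made-up IDs: a grant followed by its revocation leaves nothing active.
    const assignment = { resource_id: "r1", role: "skill:viewer", target_type: "group", target_id: "g1" };
    console.log(
      activeAssignments([
        { type: "role_assignment_revoked", created_at: "2026-01-02T00:00:00Z", ...assignment },
        { type: "role_assignment_granted", created_at: "2026-01-01T00:00:00Z", ...assignment },
      ]).length,
    ); // 0
    ```

    The result reflects only the activities passed in, so roles granted before the queried window do not appear.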

  - `SSOLoginFailed object`

    An SSO sign-in attempt failed.

    - `type: optional "sso_login_failed"`

      default: sso_login_failed

    - `actor: APIActor or UserActor or UnauthenticatedUserActor or 9 more`

      - `APIActor object`

        - `type: optional "api_actor"`

          default: api_actor

        - `api_key_id: string`

        - `ip_address: string`

        - `user_agent: string`

      - `UserActor object`

        - `type: optional "user_actor"`

          default: user_actor

        - `email_address: string`

          format: email

        - `ip_address: string`

        - `user_agent: string`

        - `user_id: string`

      - `UnauthenticatedUserActor object`

        - `type: optional "unauthenticated_user_actor"`

          default: unauthenticated_user_actor

        - `ip_address: string`

        - `user_agent: string`

        - `unauthenticated_email_address: optional string or null`

          format: email

      - `AnthropicActor object`

        - `type: optional "anthropic_actor"`

          default: anthropic_actor

        - `email_address: optional string or null`

          format: email

      - `SystemActor object`

        Automated background processing performed by Anthropic systems, acting
        without a user or customer credential.

        - `type: optional "system_actor"`

          default: system_actor

        - `service: optional string or null`

          Name of the automated process that performed the action, when known.

      - `AgentActor object`

        An agent acting under its own identity rather than a user's.

        - `type: optional "agent_actor"`

          default: agent_actor

        - `agent_id: string`

          The agent's ID, such as "cagt_01HX...".

      - `AdminAPIKeyActor object`

        - `type: optional "admin_api_key_actor"`

          default: admin_api_key_actor

        - `admin_api_key_id: string`

        - `ip_address: string`

        - `user_agent: string`

      - `ServiceAccountActor object`

        - `type: optional "service_account_actor"`

          default: service_account_actor

        - `ip_address: string`

        - `service_account_id: string`

        - `user_agent: string`

      - `ScimDirectorySyncActor object`

        - `type: optional "scim_directory_sync_actor"`

          default: scim_directory_sync_actor

        - `directory_id: string`

        - `workos_event_id: string`

        - `idp_connection_type: optional string or null`

      - `FederatedIdentityActor object`

        A federated external workload authenticated via a verified OIDC token.

        Carries the verified issuer, subject, and audience claims from the
        presented JWT.

        - `type: optional "federated_identity_actor"`

          default: federated_identity_actor

        - `issuer: string`

        - `subject: string`

        - `audience: optional array of string`

        - `ip_address: optional string or null`

        - `user_agent: optional string or null`

      - `FederatedActor object`

        An external identity asserted by a trusted provider — a cloud-provider
        gateway or a customer-registered federation issuer — acting without an
        Anthropic-provisioned account or service account.

        - `type: optional "federated_actor"`

          default: federated_actor

        - `provider: Aws or Azure or Gcp or Oidc`

          - `Aws object`

            Asserting party: the AWS account the organization is bound to.

            - `type: optional "aws"`

              default: aws

            - `account_id: string`

            - `signed_principal: string`

              The AWS-signed ARN of the IAM principal that requested the token.

          - `Azure object`

            Asserting party: the Azure subscription the organization is bound to.

            - `type: optional "azure"`

              default: azure

            - `subscription_id: string`

          - `Gcp object`

            Asserting party: the GCP project the organization is bound to.

            - `type: optional "gcp"`

              default: gcp

            - `project_number: string`

          - `Oidc object`

            Asserting party: a customer-registered OIDC federation issuer.

            - `type: optional "oidc"`

              default: oidc

            - `issuer: optional string or null`

              The federation issuer's URL. Null when the presented credential failed verification.

        - `ip_address: optional string or null`

        - `subject: optional string or null`

          The provider's verified identifier for the caller; its form depends on the provider.

        - `user_agent: optional string or null`

      - `AttestedDeviceActor object`

        An attested mobile device authenticated via Apple App Attest.

        - `type: optional "attested_device_actor"`

          default: attested_device_actor

        - `external_client_id: string`

        - `kid_hash: string`

        - `ip_address: optional string or null`

        - `user_agent: optional string or null`

    - `id: optional string`

      Unique identifier for the activity, for example "activity_abcd1234".

    - `created_at: optional string`

      When this activity occurred.

      format: date-time

    - `idp_connection_id: optional string or null`

      Identifies the identity provider connection the sign-in came through. `null` or absent when the sign-in was not matched to one of the parent organization's identity provider connections. Absent on activities recorded before this field was introduced.

    - `organization_id: optional string or null`

      ID of the organization this activity is associated with.

    - `organization_uuid: optional string or null`

      Organization UUID where the activity occurred. Null when the activity is not tied to an organization (for example, login and logout events or calls to the Compliance API).
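
    An explicit `null` in `idp_connection_id` means the sign-in was not matched, while an absent value can mean either that or an older activity. A minimal sketch that counts failures per connection and keeps the two cases apart; the helper, bucket names, and sample IDs are hypothetical.

    ```typescript
    // Hypothetical local type: only the field this sketch reads.
    interface SsoFailure {
      idp_connection_id?: string | null;
    }

    // Hypothetical helper: counts failed sign-ins per identity provider connection.
    function countFailuresByConnection(failures: SsoFailure[]): Record<string, number> {
      const counts: Record<string, number> = {};
      for (const failure of failures) {
        const id = failure.idp_connection_id;
        // null: not matched. Absent: not matched, or recorded before the field existed.
        const bucket = id === null ? "unmatched" : id === undefined ? "unmatched-or-older" : id;
        counts[bucket] = (counts[bucket] ?? 0) + 1;
      }
      return counts;
    }

    // "conn-a" is a made-up connection ID.
    const failureCounts = countFailuresByConnection([
      { idp_connection_id: "conn-a" },
      { idp_connection_id: "conn-a" },
      { idp_connection_id: null },
      {},
    ]);
    console.log(JSON.stringify(failureCounts));
    // {"conn-a":2,"unmatched":1,"unmatched-or-older":1}
    ```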

  - `SSOLoginInitiated object`

    A user started an SSO sign-in flow.

    - `type: optional "sso_login_initiated"`

      default: sso_login_initiated

    - `actor: APIActor or UserActor or UnauthenticatedUserActor or 9 more`

      - `APIActor object`

        - `type: optional "api_actor"`

          default: api_actor

        - `api_key_id: string`

        - `ip_address: string`

        - `user_agent: string`

      - `UserActor object`

        - `type: optional "user_actor"`

          default: user_actor

        - `email_address: string`

          format: email

        - `ip_address: string`

        - `user_agent: string`

        - `user_id: string`

      - `UnauthenticatedUserActor object`

        - `type: optional "unauthenticated_user_actor"`

          default: unauthenticated_user_actor

        - `ip_address: string`

        - `user_agent: string`

        - `unauthenticated_email_address: optional string or null`

          format: email

      - `AnthropicActor object`

        - `type: optional "anthropic_actor"`

          default: anthropic_actor

        - `email_address: optional string or null`

          format: email

      - `SystemActor object`

        Automated background processing performed by Anthropic systems, acting
        without a user or customer credential.

        - `type: optional "system_actor"`

          default: system_actor

        - `service: optional string or null`

          Name of the automated process that performed the action, when known.

      - `AgentActor object`

        An agent acting under its own identity rather than a user's.

        - `type: optional "agent_actor"`

          default: agent_actor

        - `agent_id: string`

          The agent's ID, such as "cagt_01HX...".

      - `AdminAPIKeyActor object`

        - `type: optional "admin_api_key_actor"`

          default: admin_api_key_actor

        - `admin_api_key_id: string`

        - `ip_address: string`

        - `user_agent: string`

      - `ServiceAccountActor object`

        - `type: optional "service_account_actor"`

          default: service_account_actor

        - `ip_address: string`

        - `service_account_id: string`

        - `user_agent: string`

      - `ScimDirectorySyncActor object`

        - `type: optional "scim_directory_sync_actor"`

          default: scim_directory_sync_actor

        - `directory_id: string`

        - `workos_event_id: string`

        - `idp_connection_type: optional string or null`

      - `FederatedIdentityActor object`

        A federated external workload authenticated via a verified OIDC token.

        Carries the verified issuer, subject, and audience claims from the
        presented JWT.

        - `type: optional "federated_identity_actor"`

          default: federated_identity_actor

        - `issuer: string`

        - `subject: string`

        - `audience: optional array of string`

        - `ip_address: optional string or null`

        - `user_agent: optional string or null`

      - `FederatedActor object`

        An external identity asserted by a trusted provider — a cloud-provider
        gateway or a customer-registered federation issuer — acting without an
        Anthropic-provisioned account or service account.

        - `type: optional "federated_actor"`

          default: federated_actor

        - `provider: Aws or Azure or Gcp or Oidc`

          - `Aws object`

            Asserting party: the AWS account the organization is bound to.

            - `type: optional "aws"`

              default: aws

            - `account_id: string`

            - `signed_principal: string`

              The AWS-signed ARN of the IAM principal that requested the token.

          - `Azure object`

            Asserting party: the Azure subscription the organization is bound to.

            - `type: optional "azure"`

              default: azure

            - `subscription_id: string`

          - `Gcp object`

            Asserting party: the GCP project the organization is bound to.

            - `type: optional "gcp"`

              default: gcp

            - `project_number: string`

          - `Oidc object`

            Asserting party: a customer-registered OIDC federation issuer.

            - `type: optional "oidc"`

              default: oidc

            - `issuer: optional string or null`

              The federation issuer's URL. Null when the presented credential failed verification.

        - `ip_address: optional string or null`

        - `subject: optional string or null`

          The provider's verified identifier for the caller; its form depends on the provider.

        - `user_agent: optional string or null`

      - `AttestedDeviceActor object`

        An attested mobile device authenticated via Apple App Attest.

        - `type: optional "attested_device_actor"`

          default: attested_device_actor

        - `external_client_id: string`

        - `kid_hash: string`

        - `ip_address: optional string or null`

        - `user_agent: optional string or null`

    - `id: optional string`

      Unique identifier for the activity, for example "activity_abcd1234".

    - `created_at: optional string`

      When this activity occurred.

      format: date-time

    - `idp_connection_id: optional string or null`

      Identifies the identity provider connection the user was sent to. `null` or absent when the user was not sent to a single connection, for example when they choose one on the next page. Absent on activities recorded before this field was introduced.

    - `organization_id: optional string or null`

      ID of the organization this activity is associated with.

    - `organization_uuid: optional string or null`

      Organization UUID where the activity occurred. Null when the activity is not tied to an organization (for example, login and logout events or calls to the Compliance API).

  - `SSOLoginSucceeded object`

    A user successfully signed in with SSO.

    - `type: optional "sso_login_succeeded"`

      default: sso_login_succeeded

    - `actor: APIActor or UserActor or UnauthenticatedUserActor or 9 more`

      - `APIActor object`

        - `type: optional "api_actor"`

          default: api_actor

        - `api_key_id: string`

        - `ip_address: string`

        - `user_agent: string`

      - `UserActor object`

        - `type: optional "user_actor"`

          default: user_actor

        - `email_address: string`

          format: email

        - `ip_address: string`

        - `user_agent: string`

        - `user_id: string`

      - `UnauthenticatedUserActor object`

        - `type: optional "unauthenticated_user_actor"`

          default: unauthenticated_user_actor

        - `ip_address: string`

        - `user_agent: string`

        - `unauthenticated_email_address: optional string or null`

          format: email

      - `AnthropicActor object`

        - `type: optional "anthropic_actor"`

          default: anthropic_actor

        - `email_address: optional string or null`

          format: email

      - `SystemActor object`

        Automated background processing performed by Anthropic systems, acting
        without a user or customer credential.

        - `type: optional "system_actor"`

          default: system_actor

        - `service: optional string or null`

          Name of the automated process that performed the action, when known.

      - `AgentActor object`

        An agent acting under its own identity rather than a user's.

        - `type: optional "agent_actor"`

          default: agent_actor

        - `agent_id: string`

          The agent's ID, such as "cagt_01HX...".

      - `AdminAPIKeyActor object`

        - `type: optional "admin_api_key_actor"`

          default: admin_api_key_actor

        - `admin_api_key_id: string`

        - `ip_address: string`

        - `user_agent: string`

      - `ServiceAccountActor object`

        - `type: optional "service_account_actor"`

          default: service_account_actor

        - `ip_address: string`

        - `service_account_id: string`

        - `user_agent: string`

      - `ScimDirectorySyncActor object`

        - `type: optional "scim_directory_sync_actor"`

          default: scim_directory_sync_actor

        - `directory_id: string`

        - `workos_event_id: string`

        - `idp_connection_type: optional string or null`

      - `FederatedIdentityActor object`

        A federated external workload authenticated via a verified OIDC token.

        Carries the verified issuer, subject, and audience claims from the
        presented JWT.

        - `type: optional "federated_identity_actor"`

          default: federated_identity_actor

        - `issuer: string`

        - `subject: string`

        - `audience: optional array of string`

        - `ip_address: optional string or null`

        - `user_agent: optional string or null`

      - `FederatedActor object`

        An external identity asserted by a trusted provider — a cloud-provider
        gateway or a customer-registered federation issuer — acting without an
        Anthropic-provisioned account or service account.

        - `type: optional "federated_actor"`

          default: federated_actor

        - `provider: Aws or Azure or Gcp or Oidc`

          - `Aws object`

            Asserting party: the AWS account the organization is bound to.

            - `type: optional "aws"`

              default: aws

            - `account_id: string`

            - `signed_principal: string`

              The AWS-signed ARN of the IAM principal that requested the token.

          - `Azure object`

            Asserting party: the Azure subscription the organization is bound to.

            - `type: optional "azure"`

              default: azure

            - `subscription_id: string`

          - `Gcp object`

            Asserting party: the GCP project the organization is bound to.

            - `type: optional "gcp"`

              default: gcp

            - `project_number: string`

          - `Oidc object`

            Asserting party: a customer-registered OIDC federation issuer.

            - `type: optional "oidc"`

              default: oidc

            - `issuer: optional string or null`

              The federation issuer's URL. Null when the presented credential failed verification.

        - `ip_address: optional string or null`

        - `subject: optional string or null`

          The provider's verified identifier for the caller; its form depends on the provider.

        - `user_agent: optional string or null`

      - `AttestedDeviceActor object`

        An attested mobile device authenticated via Apple App Attest.

        - `type: optional "attested_device_actor"`

          default: attested_device_actor

        - `external_client_id: string`

        - `kid_hash: string`

        - `ip_address: optional string or null`

        - `user_agent: optional string or null`

    - `id: optional string`

      Unique identifier for the activity, for example "activity_abcd1234".

    - `auth_method: optional "sso" or "unspecified" or null`

      The method the user used to authenticate. May be absent on activities recorded before this field was introduced.

      - `"sso"`

      - `"unspecified"`

    - `created_at: optional string`

      When this activity occurred.

      format: date-time

    - `idp_connection_id: optional string or null`

      Identifies the identity provider connection the user signed in through. `null` or absent when the sign-in was not matched to one of the parent organization's identity provider connections. Absent on activities recorded before this field was introduced.

    - `mfa_method: optional "not_used" or "unspecified" or null`

      The second authentication factor performed during this login, if any. `null` when the second-factor status is not recorded on this event — for example, when authentication was delegated to an external identity provider and any second factor is not visible to Anthropic, or when this event is one step of a multistep login whose MFA is reported on another activity. May be absent on activities recorded before this field was introduced.

      - `"not_used"`

      - `"unspecified"`

    - `organization_id: optional string or null`

      ID of the organization this activity is associated with.

    - `organization_uuid: optional string or null`

      Organization UUID where the activity occurred. Null when the activity is not tied to an organization (for example, login and logout events or calls to the Compliance API).
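
    A `null` or absent `mfa_method` does not show that the user skipped a second factor. A minimal sketch that keeps the four cases separate. The helper and its return strings are hypothetical.

    ```typescript
    // Hypothetical local type: only the field this sketch reads.
    interface SsoSuccess {
      mfa_method?: "not_used" | "unspecified" | null;
    }

    // Hypothetical helper: maps mfa_method to a reviewer-facing status.
    function mfaStatus(activity: SsoSuccess): string {
      switch (activity.mfa_method) {
        case "not_used":
          return "not used";
        case "unspecified":
          return "unspecified";
        case null:
          // For example, MFA handled by the external IdP or reported on another activity.
          return "not recorded on this activity";
        default:
          // Field absent, as on activities recorded before it was introduced.
          return "field absent";
      }
    }

    console.log(mfaStatus({ mfa_method: null })); // not recorded on this activity
    ```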

  - `SSOSecondFactorMagicLink object`

    An SSO second-factor magic link was used.

    - `type: optional "sso_second_factor_magic_link"`

      default: sso_second_factor_magic_link

    - `actor: APIActor or UserActor or UnauthenticatedUserActor or 9 more`

      - `APIActor object`

        - `type: optional "api_actor"`

          default: api_actor

        - `api_key_id: string`

        - `ip_address: string`

        - `user_agent: string`

      - `UserActor object`

        - `type: optional "user_actor"`

          default: user_actor

        - `email_address: string`

          format: email

        - `ip_address: string`

        - `user_agent: string`

        - `user_id: string`

      - `UnauthenticatedUserActor object`

        - `type: optional "unauthenticated_user_actor"`

          default: unauthenticated_user_actor

        - `ip_address: string`

        - `user_agent: string`

        - `unauthenticated_email_address: optional string or null`

          format: email

      - `AnthropicActor object`

        - `type: optional "anthropic_actor"`

          default: anthropic_actor

        - `email_address: optional string or null`

          format: email

      - `SystemActor object`

        Automated background processing performed by Anthropic systems, acting
        without a user or customer credential.

        - `type: optional "system_actor"`

          default: system_actor

        - `service: optional string or null`

          Name of the automated process that performed the action, when known.

      - `AgentActor object`

        An agent acting under its own identity rather than a user's.

        - `type: optional "agent_actor"`

          default: agent_actor

        - `agent_id: string`

          The agent's ID, such as "cagt_01HX...".

      - `AdminAPIKeyActor object`

        - `type: optional "admin_api_key_actor"`

          default: admin_api_key_actor

        - `admin_api_key_id: string`

        - `ip_address: string`

        - `user_agent: string`

      - `ServiceAccountActor object`

        - `type: optional "service_account_actor"`

          default: service_account_actor

        - `ip_address: string`

        - `service_account_id: string`

        - `user_agent: string`

      - `ScimDirectorySyncActor object`

        - `type: optional "scim_directory_sync_actor"`

          default: scim_directory_sync_actor

        - `directory_id: string`

        - `workos_event_id: string`

        - `idp_connection_type: optional string or null`

      - `FederatedIdentityActor object`

        A federated external workload authenticated via a verified OIDC token.

        Carries the verified issuer, subject, and audience claims from the
        presented JWT.

        - `type: optional "federated_identity_actor"`

          default: federated_identity_actor

        - `issuer: string`

        - `subject: string`

        - `audience: optional array of string`

        - `ip_address: optional string or null`

        - `user_agent: optional string or null`

      - `FederatedActor object`

        An external identity asserted by a trusted provider — a cloud-provider
        gateway or a customer-registered federation issuer — acting without an
        Anthropic-provisioned account or service account.

        - `type: optional "federated_actor"`

          default: federated_actor

        - `provider: Aws or Azure or Gcp or Oidc`

          - `Aws object`

            Asserting party: the AWS account the organization is bound to.

            - `type: optional "aws"`

              default: aws

            - `account_id: string`

            - `signed_principal: string`

              The AWS-signed ARN of the IAM principal that requested the token.

          - `Azure object`

            Asserting party: the Azure subscription the organization is bound to.

            - `type: optional "azure"`

              default: azure

            - `subscription_id: string`

          - `Gcp object`

            Asserting party: the GCP project the organization is bound to.

            - `type: optional "gcp"`

              default: gcp

            - `project_number: string`

          - `Oidc object`

            Asserting party: a customer-registered OIDC federation issuer.

            - `type: optional "oidc"`

              default: oidc

            - `issuer: optional string or null`

              The federation issuer's URL. Null when the presented credential failed verification.

        - `ip_address: optional string or null`

        - `subject: optional string or null`

          The provider's verified identifier for the caller; its form depends on the provider.

        - `user_agent: optional string or null`

      - `AttestedDeviceActor object`

        An attested mobile device authenticated via Apple App Attest.

        - `type: optional "attested_device_actor"`

          default: attested_device_actor

        - `external_client_id: string`

        - `kid_hash: string`

        - `ip_address: optional string or null`

        - `user_agent: optional string or null`

    - `id: optional string`

      Unique identifier for the activity, for example "activity_abcd1234".

    - `created_at: optional string`

      When this activity occurred.

      format: date-time

    - `organization_id: optional string or null`

      ID of the organization this activity is associated with.

    - `organization_uuid: optional string or null`

      Organization UUID where the activity occurred. Null when the activity is not tied to an organization (for example, login and logout events or calls to the Compliance API).
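
    The `provider` field of a federated actor takes one of four shapes, and its `type` is optional. A minimal sketch of telling them apart, assuming the field unique to each variant is enough to identify it; the `Provider` type, the `assertingParty` helper, and the label format are hypothetical.

    ```typescript
    // Field names follow the `provider` schema; the type name is hypothetical.
    type Provider =
      | { type?: "aws"; account_id: string; signed_principal: string }
      | { type?: "azure"; subscription_id: string }
      | { type?: "gcp"; project_number: string }
      | { type?: "oidc"; issuer?: string | null };

    // Hypothetical helper: builds a short label for the asserting party.
    // Assumption: a variant's required field identifies it even when `type` is absent.
    function assertingParty(p: Provider): string {
      if ("account_id" in p) return `aws:${p.account_id}`;
      if ("subscription_id" in p) return `azure:${p.subscription_id}`;
      if ("project_number" in p) return `gcp:${p.project_number}`;
      // A null issuer means the presented credential failed verification.
      if (p.issuer === null) return "oidc:unverified";
      return p.issuer === undefined ? "oidc:unknown" : `oidc:${p.issuer}`;
    }
    ```

    The OIDC case is checked last because it has no required field to test for.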

  - `ScimUserCreated object`

    A SCIM user was provisioned.

    - `type: optional "scim_user_created"`

      default: scim_user_created

    - `actor: APIActor or UserActor or UnauthenticatedUserActor or 9 more`

      - `APIActor object`

        - `type: optional "api_actor"`

          default: api_actor

        - `api_key_id: string`

        - `ip_address: string`

        - `user_agent: string`

      - `UserActor object`

        - `type: optional "user_actor"`

          default: user_actor

        - `email_address: string`

          format: email

        - `ip_address: string`

        - `user_agent: string`

        - `user_id: string`

      - `UnauthenticatedUserActor object`

        - `type: optional "unauthenticated_user_actor"`

          default: unauthenticated_user_actor

        - `ip_address: string`

        - `user_agent: string`

        - `unauthenticated_email_address: optional string or null`

          format: email

      - `AnthropicActor object`

        - `type: optional "anthropic_actor"`

          default: anthropic_actor

        - `email_address: optional string or null`

          format: email

      - `SystemActor object`

        Automated background processing performed by Anthropic systems, acting
        without a user or customer credential.

        - `type: optional "system_actor"`

          default: system_actor

        - `service: optional string or null`

          Name of the automated process that performed the action, when known.

      - `AgentActor object`

        An agent acting under its own identity rather than a user's.

        - `type: optional "agent_actor"`

          default: agent_actor

        - `agent_id: string`

          The agent's ID, such as "cagt_01HX...".

      - `AdminAPIKeyActor object`

        - `type: optional "admin_api_key_actor"`

          default: admin_api_key_actor

        - `admin_api_key_id: string`

        - `ip_address: string`

        - `user_agent: string`

      - `ServiceAccountActor object`

        - `type: optional "service_account_actor"`

          default: service_account_actor

        - `ip_address: string`

        - `service_account_id: string`

        - `user_agent: string`

      - `ScimDirectorySyncActor object`

        - `type: optional "scim_directory_sync_actor"`

          default: scim_directory_sync_actor

        - `directory_id: string`

        - `workos_event_id: string`

        - `idp_connection_type: optional string or null`

      - `FederatedIdentityActor object`

        A federated external workload authenticated via a verified OIDC token.

        Carries the verified issuer, subject, and audience claims from the
        presented JWT.

        - `type: optional "federated_identity_actor"`

          default: federated_identity_actor

        - `issuer: string`

        - `subject: string`

        - `audience: optional array of string`

        - `ip_address: optional string or null`

        - `user_agent: optional string or null`

      - `FederatedActor object`

        An external identity asserted by a trusted provider — a cloud-provider
        gateway or a customer-registered federation issuer — acting without an
        Anthropic-provisioned account or service account.

        - `type: optional "federated_actor"`

          default: federated_actor

        - `provider: Aws or Azure or Gcp or Oidc`

          - `Aws object`

            Asserting party: the AWS account the organization is bound to.

            - `type: optional "aws"`

              default: aws

            - `account_id: string`

            - `signed_principal: string`

              The AWS-signed ARN of the IAM principal that requested the token.

          - `Azure object`

            Asserting party: the Azure subscription the organization is bound to.

            - `type: optional "azure"`

              default: azure

            - `subscription_id: string`

          - `Gcp object`

            Asserting party: the GCP project the organization is bound to.

            - `type: optional "gcp"`

              default: gcp

            - `project_number: string`

          - `Oidc object`

            Asserting party: a customer-registered OIDC federation issuer.

            - `type: optional "oidc"`

              default: oidc

            - `issuer: optional string or null`

              The federation issuer's URL. Null when the presented credential failed verification.

        - `ip_address: optional string or null`

        - `subject: optional string or null`

          The provider's verified identifier for the caller; its form depends on the provider.

        - `user_agent: optional string or null`

      - `AttestedDeviceActor object`

        An attested mobile device authenticated via Apple App Attest.

        - `type: optional "attested_device_actor"`

          default: attested_device_actor

        - `external_client_id: string`

        - `kid_hash: string`

        - `ip_address: optional string or null`

        - `user_agent: optional string or null`

    - `user_id: string`

    - `id: optional string`

      Unique identifier for the activity, e.g. `activity_abcd1234`.

    - `created_at: optional string`

      When this activity occurred.

      format: date-time

    - `organization_id: optional string or null`

      ID of the organization this activity is associated with.

    - `organization_uuid: optional string or null`

      UUID of the organization where the activity occurred. Null when the activity is not tied to an organization (for example, login and logout events or calls to the Compliance API).
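
    Of the listed actor variants, only `ScimDirectorySyncActor` carries a `directory_id`, so the activities' `user_id` values can be grouped by the actor's `directory_id`. A minimal sketch; the trimmed interface and the `usersByDirectory` helper are hypothetical.

    ```typescript
    // Trimmed to the fields this sketch reads.
    interface ScimUserCreated {
      type?: "scim_user_created";
      user_id: string;
      actor: { type?: string; directory_id?: string };
    }

    // Hypothetical helper: maps each directory ID to the `user_id` values of its activities.
    function usersByDirectory(activities: ScimUserCreated[]): Record<string, string[]> {
      const result: Record<string, string[]> = {};
      for (const activity of activities) {
        const directoryId = activity.actor.directory_id;
        // Skip actors that are not a SCIM directory sync.
        if (directoryId === undefined) continue;
        const users = result[directoryId] ?? [];
        users.push(activity.user_id);
        result[directoryId] = users;
      }
      return result;
    }
    ```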

  - `ScimUserDeleted object`

    A SCIM user was deleted.

    - `type: optional "scim_user_deleted"`

      default: scim_user_deleted

    - `actor: APIActor or UserActor or UnauthenticatedUserActor or 9 more`

      - `APIActor object`

        - `type: optional "api_actor"`

          default: api_actor

        - `api_key_id: string`

        - `ip_address: string`

        - `user_agent: string`

      - `UserActor object`

        - `type: optional "user_actor"`

          default: user_actor

        - `email_address: string`

          format: email

        - `ip_address: string`

        - `user_agent: string`

        - `user_id: string`

      - `UnauthenticatedUserActor object`

        - `type: optional "unauthenticated_user_actor"`

          default: unauthenticated_user_actor

        - `ip_address: string`

        - `user_agent: string`

        - `unauthenticated_email_address: optional string or null`

          format: email

      - `AnthropicActor object`

        - `type: optional "anthropic_actor"`

          default: anthropic_actor

        - `email_address: optional string or null`

          format: email

      - `SystemActor object`

        Automated background processing performed by Anthropic systems, acting
        without a user or customer credential.

        - `type: optional "system_actor"`

          default: system_actor

        - `service: optional string or null`

          Name of the automated process that performed the action, when known.

      - `AgentActor object`

        An agent acting under its own identity rather than a user's.

        - `type: optional "agent_actor"`

          default: agent_actor

        - `agent_id: string`

          The agent's ID, such as "cagt_01HX...".

      - `AdminAPIKeyActor object`

        - `type: optional "admin_api_key_actor"`

          default: admin_api_key_actor

        - `admin_api_key_id: string`

        - `ip_address: string`

        - `user_agent: string`

      - `ServiceAccountActor object`

        - `type: optional "service_account_actor"`

          default: service_account_actor

        - `ip_address: string`

        - `service_account_id: string`

        - `user_agent: string`

      - `ScimDirectorySyncActor object`

        - `type: optional "scim_directory_sync_actor"`

          default: scim_directory_sync_actor

        - `directory_id: string`

        - `workos_event_id: string`

        - `idp_connection_type: optional string or null`

      - `FederatedIdentityActor object`

        A federated external workload authenticated via a verified OIDC token.

        Carries the verified issuer, subject, and audience claims from the
        presented JWT.

        - `type: optional "federated_identity_actor"`

          default: federated_identity_actor

        - `issuer: string`

        - `subject: string`

        - `audience: optional array of string`

        - `ip_address: optional string or null`

        - `user_agent: optional string or null`

      - `FederatedActor object`

        An external identity asserted by a trusted provider — a cloud-provider
        gateway or a customer-registered federation issuer — acting without an
        Anthropic-provisioned account or service account.

        - `type: optional "federated_actor"`

          default: federated_actor

        - `provider: Aws or Azure or Gcp or Oidc`

          - `Aws object`

            Asserting party: the AWS account the organization is bound to.

            - `type: optional "aws"`

              default: aws

            - `account_id: string`

            - `signed_principal: string`

              The AWS-signed ARN of the IAM principal that requested the token.

          - `Azure object`

            Asserting party: the Azure subscription the organization is bound to.

            - `type: optional "azure"`

              default: azure

            - `subscription_id: string`

          - `Gcp object`

            Asserting party: the GCP project the organization is bound to.

            - `type: optional "gcp"`

              default: gcp

            - `project_number: string`

          - `Oidc object`

            Asserting party: a customer-registered OIDC federation issuer.

            - `type: optional "oidc"`

              default: oidc

            - `issuer: optional string or null`

              The federation issuer's URL. Null when the presented credential failed verification.

        - `ip_address: optional string or null`

        - `subject: optional string or null`

          The provider's verified identifier for the caller; its form depends on the provider.

        - `user_agent: optional string or null`

      - `AttestedDeviceActor object`

        An attested mobile device authenticated via Apple App Attest.

        - `type: optional "attested_device_actor"`

          default: attested_device_actor

        - `external_client_id: string`

        - `kid_hash: string`

        - `ip_address: optional string or null`

        - `user_agent: optional string or null`

    - `user_id: string`

    - `id: optional string`

      Unique identifier for the activity, e.g. `activity_abcd1234`.

    - `created_at: optional string`

      When this activity occurred.

      format: date-time

    - `organization_id: optional string or null`

      ID of the organization this activity is associated with.

    - `organization_uuid: optional string or null`

      UUID of the organization where the activity occurred. Null when the activity is not tied to an organization (for example, login and logout events or calls to the Compliance API).

    - `retained_by_another_directory: optional boolean or null`

      `true` if this deletion did not remove any of the user's organization memberships because another SCIM directory still lists the user. `null` or absent if the deletion removed a membership, if the user had no memberships to remove, or if this was not determined.

    - `retained_by_idp_connection_ids: optional array of string`

      The identity provider connections (e.g. "idpc_01Ab...") whose SCIM directories still list the user. Empty or absent unless `retained_by_another_directory` is `true`.
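
    The two `retained_by_*` fields can be read together to find deletions that left the user's memberships in place. A minimal sketch; the trimmed interface and the `retainedUsers` helper are hypothetical.

    ```typescript
    // Trimmed to the fields this sketch reads.
    interface ScimUserDeleted {
      user_id: string;
      retained_by_another_directory?: boolean | null;
      retained_by_idp_connection_ids?: string[];
    }

    // Hypothetical helper: lists deletions where another SCIM directory still lists the user.
    function retainedUsers(
      activities: ScimUserDeleted[],
    ): { userId: string; connectionIds: string[] }[] {
      return activities
        // Only an explicit `true` signals retention.
        .filter((a) => a.retained_by_another_directory === true)
        .map((a) => ({
          userId: a.user_id,
          // Treat a missing connection list as empty.
          connectionIds: a.retained_by_idp_connection_ids ?? [],
        }));
    }
    ```

    A `null` or absent value covers three different outcomes, so it does not confirm on its own that a membership was removed.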

  - `ScimUserUpdated object`

    A SCIM user was updated.

    - `type: optional "scim_user_updated"`

      default: scim_user_updated

    - `actor: APIActor or UserActor or UnauthenticatedUserActor or 9 more`

      - `APIActor object`

        - `type: optional "api_actor"`

          default: api_actor

        - `api_key_id: string`

        - `ip_address: string`

        - `user_agent: string`

      - `UserActor object`

        - `type: optional "user_actor"`

          default: user_actor

        - `email_address: string`

          format: email

        - `ip_address: string`

        - `user_agent: string`

        - `user_id: string`

      - `UnauthenticatedUserActor object`

        - `type: optional "unauthenticated_user_actor"`

          default: unauthenticated_user_actor

        - `ip_address: string`

        - `user_agent: string`

        - `unauthenticated_email_address: optional string or null`

          format: email

      - `AnthropicActor object`

        - `type: optional "anthropic_actor"`

          default: anthropic_actor

        - `email_address: optional string or null`

          format: email

      - `SystemActor object`

        Automated background processing performed by Anthropic systems, acting
        without a user or customer credential.

        - `type: optional "system_actor"`

          default: system_actor

        - `service: optional string or null`

          Name of the automated process that performed the action, when known.

      - `AgentActor object`

        An agent acting under its own identity rather than a user's.

        - `type: optional "agent_actor"`

          default: agent_actor

        - `agent_id: string`

          The agent's ID, such as "cagt_01HX...".

      - `AdminAPIKeyActor object`

        - `type: optional "admin_api_key_actor"`

          default: admin_api_key_actor

        - `admin_api_key_id: string`

        - `ip_address: string`

        - `user_agent: string`

      - `ServiceAccountActor object`

        - `type: optional "service_account_actor"`

          default: service_account_actor

        - `ip_address: string`

        - `service_account_id: string`

        - `user_agent: string`

      - `ScimDirectorySyncActor object`

        - `type: optional "scim_directory_sync_actor"`

          default: scim_directory_sync_actor

        - `directory_id: string`

        - `workos_event_id: string`

        - `idp_connection_type: optional string or null`

      - `FederatedIdentityActor object`

        A federated external workload authenticated via a verified OIDC token.

        Carries the verified issuer, subject, and audience claims from the
        presented JWT.

        - `type: optional "federated_identity_actor"`

          default: federated_identity_actor

        - `issuer: string`

        - `subject: string`

        - `audience: optional array of string`

        - `ip_address: optional string or null`

        - `user_agent: optional string or null`

      - `FederatedActor object`

        An external identity asserted by a trusted provider — a cloud-provider
        gateway or a customer-registered federation issuer — acting without an
        Anthropic-provisioned account or service account.

        - `type: optional "federated_actor"`

          default: federated_actor

        - `provider: Aws or Azure or Gcp or Oidc`

          - `Aws object`

            Asserting party: the AWS account the organization is bound to.

            - `type: optional "aws"`

              default: aws

            - `account_id: string`

            - `signed_principal: string`

              The AWS-signed ARN of the IAM principal that requested the token.

          - `Azure object`

            Asserting party: the Azure subscription the organization is bound to.

            - `type: optional "azure"`

              default: azure

            - `subscription_id: string`

          - `Gcp object`

            Asserting party: the GCP project the organization is bound to.

            - `type: optional "gcp"`

              default: gcp

            - `project_number: string`

          - `Oidc object`

            Asserting party: a customer-registered OIDC federation issuer.

            - `type: optional "oidc"`

              default: oidc

            - `issuer: optional string or null`

              The federation issuer's URL. Null when the presented credential failed verification.

        - `ip_address: optional string or null`

        - `subject: optional string or null`

          The provider's verified identifier for the caller; its form depends on the provider.

        - `user_agent: optional string or null`

      - `AttestedDeviceActor object`

        An attested mobile device authenticated via Apple App Attest.

        - `type: optional "attested_device_actor"`

          default: attested_device_actor

        - `external_client_id: string`

        - `kid_hash: string`

        - `ip_address: optional string or null`

        - `user_agent: optional string or null`

    - `user_id: string`

    - `id: optional string`

      Unique identifier for the activity, e.g. `activity_abcd1234`.

    - `created_at: optional string`

      When this activity occurred.

      format: date-time

    - `organization_id: optional string or null`

      ID of the organization this activity is associated with.

    - `organization_uuid: optional string or null`

      UUID of the organization where the activity occurred. Null when the activity is not tied to an organization (for example, login and logout events or calls to the Compliance API).
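
    The created, updated, and deleted SCIM user activities all carry `user_id` and `created_at`, which is enough to find the most recent one per user. A minimal sketch, assuming `created_at` is in a form `Date.parse` accepts; the `ScimUserActivity` interface and the `latestByUser` helper are hypothetical.

    ```typescript
    // Hypothetical type covering the fields the three SCIM user activities share.
    interface ScimUserActivity {
      type?: "scim_user_created" | "scim_user_updated" | "scim_user_deleted";
      user_id: string;
      created_at?: string;
    }

    // Hypothetical helper: keeps the newest activity for each user.
    function latestByUser(activities: ScimUserActivity[]): Record<string, ScimUserActivity> {
      const latest: Record<string, ScimUserActivity> = {};
      const latestTime: Record<string, number> = {};
      for (const activity of activities) {
        // `created_at` is optional, so undated activities are skipped.
        if (activity.created_at === undefined) continue;
        // Assumption: the timestamp parses with Date.parse.
        const time = Date.parse(activity.created_at);
        const previous = latestTime[activity.user_id];
        if (previous === undefined || time > previous) {
          latest[activity.user_id] = activity;
          latestTime[activity.user_id] = time;
        }
      }
      return latest;
    }
    ```

    Comparing parsed timestamps keeps the result independent of the order in which activities were fetched, except for ties.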

  - `ScopedAPIKeyDeleted object`

    A scoped API key was deleted.

    - `type: optional "scoped_api_key_deleted"`

      default: scoped_api_key_deleted

    - `actor: APIActor or UserActor or UnauthenticatedUserActor or 9 more`

      - `APIActor object`

        - `type: optional "api_actor"`

          default: api_actor

        - `api_key_id: string`

        - `ip_address: string`

        - `user_agent: string`

      - `UserActor object`

        - `type: optional "user_actor"`

          default: user_actor

        - `email_address: string`

          format: email

        - `ip_address: string`

        - `user_agent: string`

        - `user_id: string`

      - `UnauthenticatedUserActor object`

        - `type: optional "unauthenticated_user_actor"`

          default: unauthenticated_user_actor

        - `ip_address: string`

        - `user_agent: string`

        - `unauthenticated_email_address: optional string or null`

          format: email

      - `AnthropicActor object`

        - `type: optional "anthropic_actor"`

          default: anthropic_actor

        - `email_address: optional string or null`

          format: email

      - `SystemActor object`

        Automated background processing performed by Anthropic systems, acting
        without a user or customer credential.

        - `type: optional "system_actor"`

          default: system_actor

        - `service: optional string or null`

          Name of the automated process that performed the action, when known.

      - `AgentActor object`

        An agent acting under its own identity rather than a user's.

        - `type: optional "agent_actor"`

          default: agent_actor

        - `agent_id: string`

          The agent's ID, such as "cagt_01HX...".

      - `AdminAPIKeyActor object`

        - `type: optional "admin_api_key_actor"`

          default: admin_api_key_actor

        - `admin_api_key_id: string`

        - `ip_address: string`

        - `user_agent: string`

      - `ServiceAccountActor object`

        - `type: optional "service_account_actor"`

          default: service_account_actor

        - `ip_address: string`

        - `service_account_id: string`

        - `user_agent: string`

      - `ScimDirectorySyncActor object`

        - `type: optional "scim_directory_sync_actor"`

          default: scim_directory_sync_actor

        - `directory_id: string`

        - `workos_event_id: string`

        - `idp_connection_type: optional string or null`

      - `FederatedIdentityActor object`

        A federated external workload authenticated via a verified OIDC token.

        Carries the verified issuer, subject, and audience claims from the
        presented JWT.

        - `type: optional "federated_identity_actor"`

          default: federated_identity_actor

        - `issuer: string`

        - `subject: string`

        - `audience: optional array of string`

        - `ip_address: optional string or null`

        - `user_agent: optional string or null`

      - `FederatedActor object`

        An external identity asserted by a trusted provider — a cloud-provider
        gateway or a customer-registered federation issuer — acting without an
        Anthropic-provisioned account or service account.

        - `type: optional "federated_actor"`

          default: federated_actor

        - `provider: Aws or Azure or Gcp or Oidc`

          - `Aws object`

            Asserting party: the AWS account the organization is bound to.

            - `type: optional "aws"`

              default: aws

            - `account_id: string`

            - `signed_principal: string`

              The AWS-signed ARN of the IAM principal that requested the token.

          - `Azure object`

            Asserting party: the Azure subscription the organization is bound to.

            - `type: optional "azure"`

              default: azure

            - `subscription_id: string`

          - `Gcp object`

            Asserting party: the GCP project the organization is bound to.

            - `type: optional "gcp"`

              default: gcp

            - `project_number: string`

          - `Oidc object`

            Asserting party: a customer-registered OIDC federation issuer.

            - `type: optional "oidc"`

              default: oidc

            - `issuer: optional string or null`

              The federation issuer's URL. Null when the presented credential failed verification.

        - `ip_address: optional string or null`

        - `subject: optional string or null`

          The provider's verified identifier for the caller; its form depends on the provider.

        - `user_agent: optional string or null`

      - `AttestedDeviceActor object`

        An attested mobile device authenticated via Apple App Attest.

        - `type: optional "attested_device_actor"`

          default: attested_device_actor

        - `external_client_id: string`

        - `kid_hash: string`

        - `ip_address: optional string or null`

        - `user_agent: optional string or null`

    - `api_key_id: string`

      Tagged ID of the deleted scoped API key.

    - `api_key_name: string`

      Name of the deleted scoped API key.

    - `id: optional string`

      Unique identifier for the activity, e.g. `activity_abcd1234`.

    - `created_at: optional string`

      When this activity occurred.

      format: date-time

    - `organization_id: optional string or null`

      ID of the organization this activity is associated with.

    - `organization_uuid: optional string or null`

      UUID of the organization where the activity occurred. Null when the activity is not tied to an organization (for example, login and logout events or calls to the Compliance API).

    - `scopes: optional array of string`

      Scopes the deleted key had.
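
    This activity can hold two fields named `api_key_id`: the top-level one identifies the deleted key, and an `APIActor` has its own. A minimal sketch that keeps them apart in a one-line summary; the trimmed interface, the `describeKeyDeletion` helper, and the message format are hypothetical.

    ```typescript
    // Trimmed to the fields this sketch reads.
    interface ScopedAPIKeyDeleted {
      api_key_id: string; // the key that was deleted
      api_key_name: string;
      scopes?: string[];
      // An `APIActor` has its own `api_key_id`.
      actor: { type?: string; api_key_id?: string };
    }

    // Hypothetical helper: formats a one-line summary of the deletion.
    function describeKeyDeletion(a: ScopedAPIKeyDeleted): string {
      // Prefer the actor's key ID, then the actor type, then a placeholder.
      const caller = a.actor.api_key_id ?? a.actor.type ?? "unknown actor";
      const scopes = a.scopes && a.scopes.length > 0 ? a.scopes.join(", ") : "none reported";
      return `${a.api_key_name} (${a.api_key_id}) deleted by ${caller}; scopes: ${scopes}`;
    }
    ```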

  - `ScopedAPIKeyUpdated object`

    A scoped API key was renamed or its activation state changed.

    - `type: optional "scoped_api_key_updated"`

      default: scoped_api_key_updated

    - `actor: APIActor or UserActor or UnauthenticatedUserActor or 9 more`

      - `APIActor object`

        - `type: optional "api_actor"`

          default: api_actor

        - `api_key_id: string`

        - `ip_address: string`

        - `user_agent: string`

      - `UserActor object`

        - `type: optional "user_actor"`

          default: user_actor

        - `email_address: string`

          format: email

        - `ip_address: string`

        - `user_agent: string`

        - `user_id: string`

      - `UnauthenticatedUserActor object`

        - `type: optional "unauthenticated_user_actor"`

          default: unauthenticated_user_actor

        - `ip_address: string`

        - `user_agent: string`

        - `unauthenticated_email_address: optional string or null`

          format: email

      - `AnthropicActor object`

        - `type: optional "anthropic_actor"`

          default: anthropic_actor

        - `email_address: optional string or null`

          format: email

      - `SystemActor object`

        Automated background processing performed by Anthropic systems, acting
        without a user or customer credential.

        - `type: optional "system_actor"`

          default: system_actor

        - `service: optional string or null`

          Name of the automated process that performed the action, when known.

      - `AgentActor object`

        An agent acting under its own identity rather than a user's.

        - `type: optional "agent_actor"`

          default: agent_actor

        - `agent_id: string`

          The agent's ID, such as "cagt_01HX...".

      - `AdminAPIKeyActor object`

        - `type: optional "admin_api_key_actor"`

          default: admin_api_key_actor

        - `admin_api_key_id: string`

        - `ip_address: string`

        - `user_agent: string`

      - `ServiceAccountActor object`

        - `type: optional "service_account_actor"`

          default: service_account_actor

        - `ip_address: string`

        - `service_account_id: string`

        - `user_agent: string`

      - `ScimDirectorySyncActor object`

        - `type: optional "scim_directory_sync_actor"`

          default: scim_directory_sync_actor

        - `directory_id: string`

        - `workos_event_id: string`

        - `idp_connection_type: optional string or null`

      - `FederatedIdentityActor object`

        A federated external workload authenticated via a verified OIDC token.

        Carries the verified issuer, subject, and audience claims from the
        presented JWT.

        - `type: optional "federated_identity_actor"`

          default: federated_identity_actor

        - `issuer: string`

        - `subject: string`

        - `audience: optional array of string`

        - `ip_address: optional string or null`

        - `user_agent: optional string or null`

      - `FederatedActor object`

        An external identity asserted by a trusted provider — a cloud-provider
        gateway or a customer-registered federation issuer — acting without an
        Anthropic-provisioned account or service account.

        - `type: optional "federated_actor"`

          default: federated_actor

        - `provider: Aws or Azure or Gcp or Oidc`

          - `Aws object`

            Asserting party: the AWS account the organization is bound to.

            - `type: optional "aws"`

              default: aws

            - `account_id: string`

            - `signed_principal: string`

              The AWS-signed ARN of the IAM principal that requested the token.

          - `Azure object`

            Asserting party: the Azure subscription the organization is bound to.

            - `type: optional "azure"`

              default: azure

            - `subscription_id: string`

          - `Gcp object`

            Asserting party: the GCP project the organization is bound to.

            - `type: optional "gcp"`

              default: gcp

            - `project_number: string`

          - `Oidc object`

            Asserting party: a customer-registered OIDC federation issuer.

            - `type: optional "oidc"`

              default: oidc

            - `issuer: optional string or null`

              The federation issuer's URL. Null when the presented credential failed verification.

        - `ip_address: optional string or null`

        - `subject: optional string or null`

          The provider's verified identifier for the caller; its form depends on the provider.

        - `user_agent: optional string or null`

      - `AttestedDeviceActor object`

        An attested mobile device authenticated via Apple App Attest.

        - `type: optional "attested_device_actor"`

          default: attested_device_actor

        - `external_client_id: string`

        - `kid_hash: string`

        - `ip_address: optional string or null`

        - `user_agent: optional string or null`

    - `api_key_id: string`

      Tagged ID of the updated scoped API key.

    - `id: optional string`

      Unique identifier for the activity, e.g. `activity_abcd1234`.

    - `created_at: optional string`

      When this activity occurred.

      format: date-time

    - `organization_id: optional string or null`

      ID of the organization this activity is associated with.

    - `organization_uuid: optional string or null`

      UUID of the organization where the activity occurred. Null when the activity is not tied to an organization (for example, login and logout events or calls to the Compliance API).

    - `updates: optional array of object`

      The field-level changes applied in this update.

      - `type: "activation_state" or "name" or "unspecified"`

        The scoped API key field that changed.

        - `"activation_state"`

        - `"name"`

        - `"unspecified"`

      - `current_value: string`

        Field value immediately after this change.

      - `previous_value: string`

        Field value immediately before this change.
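
    Each entry in `updates` names the changed field and holds its value before and after the change. A minimal sketch of rendering those entries as a change log; the interface names, the `formatUpdates` helper, and the line format are hypothetical.

    ```typescript
    // Field names follow the `updates` schema; the interface names are hypothetical.
    interface KeyFieldUpdate {
      type: "activation_state" | "name" | "unspecified";
      previous_value: string;
      current_value: string;
    }

    interface ScopedKeyUpdate {
      api_key_id: string;
      updates?: KeyFieldUpdate[];
    }

    // Hypothetical helper: returns one line per changed field.
    function formatUpdates(activity: ScopedKeyUpdate): string[] {
      // `updates` is optional, so a missing array yields no lines.
      return (activity.updates ?? []).map((u) => {
        // JSON.stringify quotes the values so empty strings stay visible.
        const before = JSON.stringify(u.previous_value);
        const after = JSON.stringify(u.current_value);
        return `${activity.api_key_id} ${u.type}: ${before} -> ${after}`;
      });
    }
    ```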

  - `SeatTierChangesCancelled object`

    Scheduled seat tier downgrades were cancelled.

    - `type: optional "seat_tier_changes_cancelled"`

      default: seat_tier_changes_cancelled

    - `actor: APIActor or UserActor or UnauthenticatedUserActor or 9 more`

      - `APIActor object`

        - `type: optional "api_actor"`

          default: api_actor

        - `api_key_id: string`

        - `ip_address: string`

        - `user_agent: string`

      - `UserActor object`

        - `type: optional "user_actor"`

          default: user_actor

        - `email_address: string`

          format: email

        - `ip_address: string`

        - `user_agent: string`

        - `user_id: string`

      - `UnauthenticatedUserActor object`

        - `type: optional "unauthenticated_user_actor"`

          default: unauthenticated_user_actor

        - `ip_address: string`

        - `user_agent: string`

        - `unauthenticated_email_address: optional string or null`

          format: email

      - `AnthropicActor object`

        - `type: optional "anthropic_actor"`

          default: anthropic_actor

        - `email_address: optional string or null`

          format: email

      - `SystemActor object`

        Automated background processing performed by Anthropic systems, acting
        without a user or customer credential.

        - `type: optional "system_actor"`

          default: system_actor

        - `service: optional string or null`

          Name of the automated process that performed the action, when known.

      - `AgentActor object`

        An agent acting under its own identity rather than a user's.

        - `type: optional "agent_actor"`

          default: agent_actor

        - `agent_id: string`

          The agent's ID, such as "cagt_01HX...".

      - `AdminAPIKeyActor object`

        - `type: optional "admin_api_key_actor"`

          default: admin_api_key_actor

        - `admin_api_key_id: string`

        - `ip_address: string`

        - `user_agent: string`

      - `ServiceAccountActor object`

        - `type: optional "service_account_actor"`

          default: service_account_actor

        - `ip_address: string`

        - `service_account_id: string`

        - `user_agent: string`

      - `ScimDirectorySyncActor object`

        - `type: optional "scim_directory_sync_actor"`

          default: scim_directory_sync_actor

        - `directory_id: string`

        - `workos_event_id: string`

        - `idp_connection_type: optional string or null`

      - `FederatedIdentityActor object`

        A federated external workload authenticated via a verified OIDC token.

        Carries the verified issuer, subject, and audience claims from the
        presented JWT.

        - `type: optional "federated_identity_actor"`

          default: federated_identity_actor

        - `issuer: string`

        - `subject: string`

        - `audience: optional array of string`

        - `ip_address: optional string or null`

        - `user_agent: optional string or null`

      - `FederatedActor object`

        An external identity asserted by a trusted provider — a cloud-provider
        gateway or a customer-registered federation issuer — acting without an
        Anthropic-provisioned account or service account.

        - `type: optional "federated_actor"`

          default: federated_actor

        - `provider: Aws or Azure or Gcp or Oidc`

          - `Aws object`

            Asserting party: the AWS account the organization is bound to.

            - `type: optional "aws"`

              default: aws

            - `account_id: string`

            - `signed_principal: string`

              The AWS-signed ARN of the IAM principal that requested the token.

          - `Azure object`

            Asserting party: the Azure subscription the organization is bound to.

            - `type: optional "azure"`

              default: azure

            - `subscription_id: string`

          - `Gcp object`

            Asserting party: the GCP project the organization is bound to.

            - `type: optional "gcp"`

              default: gcp

            - `project_number: string`

          - `Oidc object`

            Asserting party: a customer-registered OIDC federation issuer.

            - `type: optional "oidc"`

              default: oidc

            - `issuer: optional string or null`

              The federation issuer's URL. Null when the presented credential failed verification.

        - `ip_address: optional string or null`

        - `subject: optional string or null`

          The provider's verified identifier for the caller; its form depends on the provider.

        - `user_agent: optional string or null`

      - `AttestedDeviceActor object`

        An attested mobile device authenticated via Apple App Attest.

        - `type: optional "attested_device_actor"`

          default: attested_device_actor

        - `external_client_id: string`

        - `kid_hash: string`

        - `ip_address: optional string or null`

        - `user_agent: optional string or null`

    - `id: optional string`

      Unique identifier for the activity, such as "activity_abcd1234".

    - `created_at: optional string`

      When this activity occurred.

      format: date-time

    - `organization_id: optional string or null`

      ID of the organization this activity is associated with.

    - `organization_uuid: optional string or null`

      UUID of the organization where the activity occurred. Null when the activity is not tied to an organization (for example, login and logout events or calls to the Compliance API).
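
    The `actor` variants above can be told apart by their `type` value. The following is a minimal sketch of turning an actor into a readable label, covering only four of the twelve variants. The field names come from the schema; `describeActor`, the label wording, and the sample values are hypothetical.

    ```typescript
    // Subset of the `actor` union. Field names follow the schema above.
    type Actor =
      | { type?: "api_actor"; api_key_id: string; ip_address: string; user_agent: string }
      | { type?: "user_actor"; email_address: string; ip_address: string; user_agent: string; user_id: string }
      | { type?: "system_actor"; service?: string | null }
      | { type?: "agent_actor"; agent_id: string };

    // Hypothetical helper: builds a short label for an audit report.
    function describeActor(actor: Actor): string {
      switch (actor.type) {
        case "api_actor":
          return `API key ${actor.api_key_id}`;
        case "user_actor":
          return `user ${actor.email_address}`;
        case "system_actor":
          // `service` is only populated when the process name is known.
          return `system (${actor.service ?? "unknown process"})`;
        case "agent_actor":
          return `agent ${actor.agent_id}`;
        default:
          // Reached when `type` is absent or names a variant not modeled here.
          return "unrecognized actor";
      }
    }

    // Made-up sample value.
    const systemLabel = describeActor({ type: "system_actor", service: null });
    // systemLabel is "system (unknown process)"
    ```

    The `default` branch matters because `type` is marked optional in every variant.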

  - `SeatTiersPurchased object`

    Seat tiers were purchased or upgraded on a subscription.

    - `type: optional "seat_tiers_purchased"`

      default: seat_tiers_purchased

    - `actor: APIActor or UserActor or UnauthenticatedUserActor or 9 more`

      - `APIActor object`

        - `type: optional "api_actor"`

          default: api_actor

        - `api_key_id: string`

        - `ip_address: string`

        - `user_agent: string`

      - `UserActor object`

        - `type: optional "user_actor"`

          default: user_actor

        - `email_address: string`

          format: email

        - `ip_address: string`

        - `user_agent: string`

        - `user_id: string`

      - `UnauthenticatedUserActor object`

        - `type: optional "unauthenticated_user_actor"`

          default: unauthenticated_user_actor

        - `ip_address: string`

        - `user_agent: string`

        - `unauthenticated_email_address: optional string or null`

          format: email

      - `AnthropicActor object`

        - `type: optional "anthropic_actor"`

          default: anthropic_actor

        - `email_address: optional string or null`

          format: email

      - `SystemActor object`

        Automated background processing performed by Anthropic systems, acting
        without a user or customer credential.

        - `type: optional "system_actor"`

          default: system_actor

        - `service: optional string or null`

          Name of the automated process that performed the action, when known.

      - `AgentActor object`

        An agent acting under its own identity rather than a user's.

        - `type: optional "agent_actor"`

          default: agent_actor

        - `agent_id: string`

          The agent's ID, such as "cagt_01HX...".

      - `AdminAPIKeyActor object`

        - `type: optional "admin_api_key_actor"`

          default: admin_api_key_actor

        - `admin_api_key_id: string`

        - `ip_address: string`

        - `user_agent: string`

      - `ServiceAccountActor object`

        - `type: optional "service_account_actor"`

          default: service_account_actor

        - `ip_address: string`

        - `service_account_id: string`

        - `user_agent: string`

      - `ScimDirectorySyncActor object`

        - `type: optional "scim_directory_sync_actor"`

          default: scim_directory_sync_actor

        - `directory_id: string`

        - `workos_event_id: string`

        - `idp_connection_type: optional string or null`

      - `FederatedIdentityActor object`

        A federated external workload authenticated via a verified OIDC token.

        Carries the verified issuer, subject, and audience claims from the
        presented JWT.

        - `type: optional "federated_identity_actor"`

          default: federated_identity_actor

        - `issuer: string`

        - `subject: string`

        - `audience: optional array of string`

        - `ip_address: optional string or null`

        - `user_agent: optional string or null`

      - `FederatedActor object`

        An external identity asserted by a trusted provider — a cloud-provider
        gateway or a customer-registered federation issuer — acting without an
        Anthropic-provisioned account or service account.

        - `type: optional "federated_actor"`

          default: federated_actor

        - `provider: Aws or Azure or Gcp or Oidc`

          - `Aws object`

            Asserting party: the AWS account the organization is bound to.

            - `type: optional "aws"`

              default: aws

            - `account_id: string`

            - `signed_principal: string`

              The AWS-signed ARN of the IAM principal that requested the token.

          - `Azure object`

            Asserting party: the Azure subscription the organization is bound to.

            - `type: optional "azure"`

              default: azure

            - `subscription_id: string`

          - `Gcp object`

            Asserting party: the GCP project the organization is bound to.

            - `type: optional "gcp"`

              default: gcp

            - `project_number: string`

          - `Oidc object`

            Asserting party: a customer-registered OIDC federation issuer.

            - `type: optional "oidc"`

              default: oidc

            - `issuer: optional string or null`

              The federation issuer's URL. Null when the presented credential failed verification.

        - `ip_address: optional string or null`

        - `subject: optional string or null`

          The provider's verified identifier for the caller; its form depends on the provider.

        - `user_agent: optional string or null`

      - `AttestedDeviceActor object`

        An attested mobile device authenticated via Apple App Attest.

        - `type: optional "attested_device_actor"`

          default: attested_device_actor

        - `external_client_id: string`

        - `kid_hash: string`

        - `ip_address: optional string or null`

        - `user_agent: optional string or null`

    - `id: optional string`

      Unique identifier for the activity, such as "activity_abcd1234".

    - `created_at: optional string`

      When this activity occurred.

      format: date-time

    - `item_allocations: optional map[number] or null`

      Desired seat tier allocations, as a map from item type to quantity.

    - `organization_id: optional string or null`

      ID of the organization this activity is associated with.

    - `organization_uuid: optional string or null`

      UUID of the organization where the activity occurred. Null when the activity is not tied to an organization (for example, login and logout events or calls to the Compliance API).
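
    One way to read `item_allocations` is to sum its quantities into a desired seat total. This is a sketch that assumes each quantity counts seats; `totalDesiredSeats` and the item type keys `tier_a` and `tier_b` are hypothetical, since the schema does not list the actual keys.

    ```typescript
    // Only the fields this sketch reads from a `seat_tiers_purchased` activity.
    interface SeatTiersPurchased {
      type?: "seat_tiers_purchased";
      item_allocations?: Record<string, number> | null;
    }

    // Hypothetical helper. Assumption: every quantity is a seat count.
    // Returns null when allocations are absent, so "unknown" is not reported as 0.
    function totalDesiredSeats(activity: SeatTiersPurchased): number | null {
      const allocations = activity.item_allocations;
      if (allocations == null) {
        return null;
      }
      return Object.values(allocations).reduce((sum, quantity) => sum + quantity, 0);
    }

    // The item type keys below are made up for illustration.
    const total = totalDesiredSeats({
      type: "seat_tiers_purchased",
      item_allocations: { tier_a: 10, tier_b: 5 },
    });
    // total is 15
    ```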

  - `ServiceCreated object`

    Activity logged when an org service is explicitly created.

    - `type: optional "service_created"`

      default: service_created

    - `actor: APIActor or UserActor or UnauthenticatedUserActor or 9 more`

      - `APIActor object`

        - `type: optional "api_actor"`

          default: api_actor

        - `api_key_id: string`

        - `ip_address: string`

        - `user_agent: string`

      - `UserActor object`

        - `type: optional "user_actor"`

          default: user_actor

        - `email_address: string`

          format: email

        - `ip_address: string`

        - `user_agent: string`

        - `user_id: string`

      - `UnauthenticatedUserActor object`

        - `type: optional "unauthenticated_user_actor"`

          default: unauthenticated_user_actor

        - `ip_address: string`

        - `user_agent: string`

        - `unauthenticated_email_address: optional string or null`

          format: email

      - `AnthropicActor object`

        - `type: optional "anthropic_actor"`

          default: anthropic_actor

        - `email_address: optional string or null`

          format: email

      - `SystemActor object`

        Automated background processing performed by Anthropic systems, acting
        without a user or customer credential.

        - `type: optional "system_actor"`

          default: system_actor

        - `service: optional string or null`

          Name of the automated process that performed the action, when known.

      - `AgentActor object`

        An agent acting under its own identity rather than a user's.

        - `type: optional "agent_actor"`

          default: agent_actor

        - `agent_id: string`

          The agent's ID, such as "cagt_01HX...".

      - `AdminAPIKeyActor object`

        - `type: optional "admin_api_key_actor"`

          default: admin_api_key_actor

        - `admin_api_key_id: string`

        - `ip_address: string`

        - `user_agent: string`

      - `ServiceAccountActor object`

        - `type: optional "service_account_actor"`

          default: service_account_actor

        - `ip_address: string`

        - `service_account_id: string`

        - `user_agent: string`

      - `ScimDirectorySyncActor object`

        - `type: optional "scim_directory_sync_actor"`

          default: scim_directory_sync_actor

        - `directory_id: string`

        - `workos_event_id: string`

        - `idp_connection_type: optional string or null`

      - `FederatedIdentityActor object`

        A federated external workload authenticated via a verified OIDC token.

        Carries the verified issuer, subject, and audience claims from the
        presented JWT.

        - `type: optional "federated_identity_actor"`

          default: federated_identity_actor

        - `issuer: string`

        - `subject: string`

        - `audience: optional array of string`

        - `ip_address: optional string or null`

        - `user_agent: optional string or null`

      - `FederatedActor object`

        An external identity asserted by a trusted provider — a cloud-provider
        gateway or a customer-registered federation issuer — acting without an
        Anthropic-provisioned account or service account.

        - `type: optional "federated_actor"`

          default: federated_actor

        - `provider: Aws or Azure or Gcp or Oidc`

          - `Aws object`

            Asserting party: the AWS account the organization is bound to.

            - `type: optional "aws"`

              default: aws

            - `account_id: string`

            - `signed_principal: string`

              The AWS-signed ARN of the IAM principal that requested the token.

          - `Azure object`

            Asserting party: the Azure subscription the organization is bound to.

            - `type: optional "azure"`

              default: azure

            - `subscription_id: string`

          - `Gcp object`

            Asserting party: the GCP project the organization is bound to.

            - `type: optional "gcp"`

              default: gcp

            - `project_number: string`

          - `Oidc object`

            Asserting party: a customer-registered OIDC federation issuer.

            - `type: optional "oidc"`

              default: oidc

            - `issuer: optional string or null`

              The federation issuer's URL. Null when the presented credential failed verification.

        - `ip_address: optional string or null`

        - `subject: optional string or null`

          The provider's verified identifier for the caller; its form depends on the provider.

        - `user_agent: optional string or null`

      - `AttestedDeviceActor object`

        An attested mobile device authenticated via Apple App Attest.

        - `type: optional "attested_device_actor"`

          default: attested_device_actor

        - `external_client_id: string`

        - `kid_hash: string`

        - `ip_address: optional string or null`

        - `user_agent: optional string or null`

    - `service_name: string`

      The org service name, such as "external:my-service".

    - `id: optional string`

      Unique identifier for the activity, such as "activity_abcd1234".

    - `created_at: optional string`

      When this activity occurred.

      format: date-time

    - `organization_id: optional string or null`

      ID of the organization this activity is associated with.

    - `organization_uuid: optional string or null`

      UUID of the organization where the activity occurred. Null when the activity is not tied to an organization (for example, login and logout events or calls to the Compliance API).
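
    When the actor is a `FederatedActor`, the asserting party sits in the nested `provider` union, and each provider uses a different identifying field. A minimal sketch of extracting it follows; `assertingParty`, the output format, and the sample value are hypothetical.

    ```typescript
    // The `provider` union of a `federated_actor`, per the schema above.
    type Provider =
      | { type?: "aws"; account_id: string; signed_principal: string }
      | { type?: "azure"; subscription_id: string }
      | { type?: "gcp"; project_number: string }
      | { type?: "oidc"; issuer?: string | null };

    // Hypothetical helper: names the party that asserted the identity.
    function assertingParty(provider: Provider): string {
      switch (provider.type) {
        case "aws":
          return `aws:${provider.account_id}`;
        case "azure":
          return `azure:${provider.subscription_id}`;
        case "gcp":
          return `gcp:${provider.project_number}`;
        case "oidc":
          // Null means the credential failed verification.
          if (provider.issuer === null) return "oidc:unverified";
          // `issuer` is optional, so it may be absent.
          return `oidc:${provider.issuer ?? "unknown"}`;
        default:
          // `type` is optional, so it may be absent.
          return "unknown provider";
      }
    }

    // Made-up sample value.
    const party = assertingParty({ type: "oidc", issuer: null });
    // party is "oidc:unverified"
    ```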

  - `ServiceDeleted object`

    Activity logged when an org service is deleted.

    - `type: optional "service_deleted"`

      default: service_deleted

    - `actor: APIActor or UserActor or UnauthenticatedUserActor or 9 more`

      - `APIActor object`

        - `type: optional "api_actor"`

          default: api_actor

        - `api_key_id: string`

        - `ip_address: string`

        - `user_agent: string`

      - `UserActor object`

        - `type: optional "user_actor"`

          default: user_actor

        - `email_address: string`

          format: email

        - `ip_address: string`

        - `user_agent: string`

        - `user_id: string`

      - `UnauthenticatedUserActor object`

        - `type: optional "unauthenticated_user_actor"`

          default: unauthenticated_user_actor

        - `ip_address: string`

        - `user_agent: string`

        - `unauthenticated_email_address: optional string or null`

          format: email

      - `AnthropicActor object`

        - `type: optional "anthropic_actor"`

          default: anthropic_actor

        - `email_address: optional string or null`

          format: email

      - `SystemActor object`

        Automated background processing performed by Anthropic systems, acting
        without a user or customer credential.

        - `type: optional "system_actor"`

          default: system_actor

        - `service: optional string or null`

          Name of the automated process that performed the action, when known.

      - `AgentActor object`

        An agent acting under its own identity rather than a user's.

        - `type: optional "agent_actor"`

          default: agent_actor

        - `agent_id: string`

          The agent's ID, such as "cagt_01HX...".

      - `AdminAPIKeyActor object`

        - `type: optional "admin_api_key_actor"`

          default: admin_api_key_actor

        - `admin_api_key_id: string`

        - `ip_address: string`

        - `user_agent: string`

      - `ServiceAccountActor object`

        - `type: optional "service_account_actor"`

          default: service_account_actor

        - `ip_address: string`

        - `service_account_id: string`

        - `user_agent: string`

      - `ScimDirectorySyncActor object`

        - `type: optional "scim_directory_sync_actor"`

          default: scim_directory_sync_actor

        - `directory_id: string`

        - `workos_event_id: string`

        - `idp_connection_type: optional string or null`

      - `FederatedIdentityActor object`

        A federated external workload authenticated via a verified OIDC token.

        Carries the verified issuer, subject, and audience claims from the
        presented JWT.

        - `type: optional "federated_identity_actor"`

          default: federated_identity_actor

        - `issuer: string`

        - `subject: string`

        - `audience: optional array of string`

        - `ip_address: optional string or null`

        - `user_agent: optional string or null`

      - `FederatedActor object`

        An external identity asserted by a trusted provider — a cloud-provider
        gateway or a customer-registered federation issuer — acting without an
        Anthropic-provisioned account or service account.

        - `type: optional "federated_actor"`

          default: federated_actor

        - `provider: Aws or Azure or Gcp or Oidc`

          - `Aws object`

            Asserting party: the AWS account the organization is bound to.

            - `type: optional "aws"`

              default: aws

            - `account_id: string`

            - `signed_principal: string`

              The AWS-signed ARN of the IAM principal that requested the token.

          - `Azure object`

            Asserting party: the Azure subscription the organization is bound to.

            - `type: optional "azure"`

              default: azure

            - `subscription_id: string`

          - `Gcp object`

            Asserting party: the GCP project the organization is bound to.

            - `type: optional "gcp"`

              default: gcp

            - `project_number: string`

          - `Oidc object`

            Asserting party: a customer-registered OIDC federation issuer.

            - `type: optional "oidc"`

              default: oidc

            - `issuer: optional string or null`

              The federation issuer's URL. Null when the presented credential failed verification.

        - `ip_address: optional string or null`

        - `subject: optional string or null`

          The provider's verified identifier for the caller; its form depends on the provider.

        - `user_agent: optional string or null`

      - `AttestedDeviceActor object`

        An attested mobile device authenticated via Apple App Attest.

        - `type: optional "attested_device_actor"`

          default: attested_device_actor

        - `external_client_id: string`

        - `kid_hash: string`

        - `ip_address: optional string or null`

        - `user_agent: optional string or null`

    - `service_name: string`

      The org service name, such as "external:my-service".

    - `id: optional string`

      Unique identifier for the activity, such as "activity_abcd1234".

    - `created_at: optional string`

      When this activity occurred.

      format: date-time

    - `organization_id: optional string or null`

      ID of the organization this activity is associated with.

    - `organization_uuid: optional string or null`

      UUID of the organization where the activity occurred. Null when the activity is not tied to an organization (for example, login and logout events or calls to the Compliance API).
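
    Because `service_created` and `service_deleted` share `service_name`, replaying them in time order gives a rough list of explicitly created services that have not been deleted. This sketch assumes all activities belong to one organization and cover the full period of interest; `remainingServices` and the sample activities are hypothetical.

    ```typescript
    // Only the fields this sketch reads from either activity type.
    interface ServiceActivity {
      type?: "service_created" | "service_deleted";
      service_name: string;
      created_at?: string; // date-time
    }

    // Hypothetical helper. Assumption: the input covers a single organization.
    function remainingServices(activities: ServiceActivity[]): string[] {
      // Activities without `created_at` cannot be ordered, so they are skipped.
      const ordered = activities
        .filter((a) => a.created_at !== undefined)
        .sort((a, b) => Date.parse(a.created_at!) - Date.parse(b.created_at!));

      const live = new Set<string>();
      for (const activity of ordered) {
        if (activity.type === "service_created") {
          live.add(activity.service_name);
        } else if (activity.type === "service_deleted") {
          live.delete(activity.service_name);
        }
      }
      return Array.from(live).sort();
    }

    // Made-up activities, deliberately out of order.
    const remaining = remainingServices([
      { type: "service_deleted", service_name: "external:old", created_at: "2025-01-03T00:00:00Z" },
      { type: "service_created", service_name: "external:old", created_at: "2025-01-01T00:00:00Z" },
      { type: "service_created", service_name: "external:my-service", created_at: "2025-01-02T00:00:00Z" },
    ]);
    // remaining is ["external:my-service"]
    ```

    Sorting locally keeps the result independent of the order in which pages arrive.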

  - `ServiceKeyCreated object`

    Activity logged when a new org service key is created.

    - `type: optional "service_key_created"`

      default: service_key_created

    - `actor: APIActor or UserActor or UnauthenticatedUserActor or 9 more`

      - `APIActor object`

        - `type: optional "api_actor"`

          default: api_actor

        - `api_key_id: string`

        - `ip_address: string`

        - `user_agent: string`

      - `UserActor object`

        - `type: optional "user_actor"`

          default: user_actor

        - `email_address: string`

          format: email

        - `ip_address: string`

        - `user_agent: string`

        - `user_id: string`

      - `UnauthenticatedUserActor object`

        - `type: optional "unauthenticated_user_actor"`

          default: unauthenticated_user_actor

        - `ip_address: string`

        - `user_agent: string`

        - `unauthenticated_email_address: optional string or null`

          format: email

      - `AnthropicActor object`

        - `type: optional "anthropic_actor"`

          default: anthropic_actor

        - `email_address: optional string or null`

          format: email

      - `SystemActor object`

        Automated background processing performed by Anthropic systems, acting
        without a user or customer credential.

        - `type: optional "system_actor"`

          default: system_actor

        - `service: optional string or null`

          Name of the automated process that performed the action, when known.

      - `AgentActor object`

        An agent acting under its own identity rather than a user's.

        - `type: optional "agent_actor"`

          default: agent_actor

        - `agent_id: string`

          The agent's ID, such as "cagt_01HX...".

      - `AdminAPIKeyActor object`

        - `type: optional "admin_api_key_actor"`

          default: admin_api_key_actor

        - `admin_api_key_id: string`

        - `ip_address: string`

        - `user_agent: string`

      - `ServiceAccountActor object`

        - `type: optional "service_account_actor"`

          default: service_account_actor

        - `ip_address: string`

        - `service_account_id: string`

        - `user_agent: string`

      - `ScimDirectorySyncActor object`

        - `type: optional "scim_directory_sync_actor"`

          default: scim_directory_sync_actor

        - `directory_id: string`

        - `workos_event_id: string`

        - `idp_connection_type: optional string or null`

      - `FederatedIdentityActor object`

        A federated external workload authenticated via a verified OIDC token.

        Carries the verified issuer, subject, and audience claims from the
        presented JWT.

        - `type: optional "federated_identity_actor"`

          default: federated_identity_actor

        - `issuer: string`

        - `subject: string`

        - `audience: optional array of string`

        - `ip_address: optional string or null`

        - `user_agent: optional string or null`

      - `FederatedActor object`

        An external identity asserted by a trusted provider — a cloud-provider
        gateway or a customer-registered federation issuer — acting without an
        Anthropic-provisioned account or service account.

        - `type: optional "federated_actor"`

          default: federated_actor

        - `provider: Aws or Azure or Gcp or Oidc`

          - `Aws object`

            Asserting party: the AWS account the organization is bound to.

            - `type: optional "aws"`

              default: aws

            - `account_id: string`

            - `signed_principal: string`

              The AWS-signed ARN of the IAM principal that requested the token.

          - `Azure object`

            Asserting party: the Azure subscription the organization is bound to.

            - `type: optional "azure"`

              default: azure

            - `subscription_id: string`

          - `Gcp object`

            Asserting party: the GCP project the organization is bound to.

            - `type: optional "gcp"`

              default: gcp

            - `project_number: string`

          - `Oidc object`

            Asserting party: a customer-registered OIDC federation issuer.

            - `type: optional "oidc"`

              default: oidc

            - `issuer: optional string or null`

              The federation issuer's URL. Null when the presented credential failed verification.

        - `ip_address: optional string or null`

        - `subject: optional string or null`

          The provider's verified identifier for the caller; its form depends on the provider.

        - `user_agent: optional string or null`

      - `AttestedDeviceActor object`

        An attested mobile device authenticated via Apple App Attest.

        - `type: optional "attested_device_actor"`

          default: attested_device_actor

        - `external_client_id: string`

        - `kid_hash: string`

        - `ip_address: optional string or null`

        - `user_agent: optional string or null`

    - `is_service_created: boolean`

      Whether the org service was implicitly created by the same request.

    - `key_name: string`

      The human-readable name of the key.

    - `service_name: string`

      The name of the service this key belongs to.

    - `id: optional string`

      Unique identifier for the activity, such as "activity_abcd1234".

    - `created_at: optional string`

      When this activity occurred.

      format: date-time

    - `organization_id: optional string or null`

      ID of the organization this activity is associated with.

    - `organization_uuid: optional string or null`

      UUID of the organization where the activity occurred. Null when the activity is not tied to an organization (for example, login and logout events or calls to the Compliance API).

    - `scopes: optional array of string`

      The scopes granted to this service key.

    - `service_key_id: optional string or null`

      The ID of the created service key.
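
    A service can appear explicitly, through `service_created`, or implicitly, through a `service_key_created` activity whose `is_service_created` is `true`. The sketch below collects service names from both paths; `createdServiceNames` and the sample activities are hypothetical, and only the fields it needs are modeled.

    ```typescript
    // Only the fields this sketch reads from each activity type.
    type Activity =
      | { type?: "service_created"; service_name: string }
      | { type?: "service_key_created"; is_service_created: boolean; key_name: string; service_name: string };

    // Hypothetical helper: unique names of services created by either path.
    function createdServiceNames(activities: Activity[]): string[] {
      const names = new Set<string>();
      for (const activity of activities) {
        if (activity.type === "service_created") {
          names.add(activity.service_name); // explicit creation
        } else if (activity.type === "service_key_created" && activity.is_service_created) {
          names.add(activity.service_name); // implicit creation alongside the key
        }
      }
      return Array.from(names).sort();
    }

    // Made-up activities.
    const createdNames = createdServiceNames([
      { type: "service_created", service_name: "external:a" },
      { type: "service_key_created", is_service_created: true, key_name: "first key", service_name: "external:b" },
      { type: "service_key_created", is_service_created: false, key_name: "extra key", service_name: "external:c" },
    ]);
    // createdNames is ["external:a", "external:b"]
    ```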

  - `ServiceKeyRevoked object`

    Activity logged when an org service key is revoked.

    - `type: optional "service_key_revoked"`

      default: service_key_revoked

    - `actor: APIActor or UserActor or UnauthenticatedUserActor or 9 more`

      - `APIActor object`

        - `type: optional "api_actor"`

          default: api_actor

        - `api_key_id: string`

        - `ip_address: string`

        - `user_agent: string`

      - `UserActor object`

        - `type: optional "user_actor"`

          default: user_actor

        - `email_address: string`

          format: email

        - `ip_address: string`

        - `user_agent: string`

        - `user_id: string`

      - `UnauthenticatedUserActor object`

        - `type: optional "unauthenticated_user_actor"`

          default: unauthenticated_user_actor

        - `ip_address: string`

        - `user_agent: string`

        - `unauthenticated_email_address: optional string or null`

          format: email

      - `AnthropicActor object`

        - `type: optional "anthropic_actor"`

          default: anthropic_actor

        - `email_address: optional string or null`

          format: email

      - `SystemActor object`

        Automated background processing performed by Anthropic systems, acting
        without a user or customer credential.

        - `type: optional "system_actor"`

          default: system_actor

        - `service: optional string or null`

          Name of the automated process that performed the action, when known.

      - `AgentActor object`

        An agent acting under its own identity rather than a user's.

        - `type: optional "agent_actor"`

          default: agent_actor

        - `agent_id: string`

          The agent's ID, such as "cagt_01HX...".

      - `AdminAPIKeyActor object`

        - `type: optional "admin_api_key_actor"`

          default: admin_api_key_actor

        - `admin_api_key_id: string`

        - `ip_address: string`

        - `user_agent: string`

      - `ServiceAccountActor object`

        - `type: optional "service_account_actor"`

          default: service_account_actor

        - `ip_address: string`

        - `service_account_id: string`

        - `user_agent: string`

      - `ScimDirectorySyncActor object`

        - `type: optional "scim_directory_sync_actor"`

          default: scim_directory_sync_actor

        - `directory_id: string`

        - `workos_event_id: string`

        - `idp_connection_type: optional string or null`

      - `FederatedIdentityActor object`

        A federated external workload authenticated via a verified OIDC token.

        Carries the verified issuer, subject, and audience claims from the
        presented JWT.

        - `type: optional "federated_identity_actor"`

          default: federated_identity_actor

        - `issuer: string`

        - `subject: string`

        - `audience: optional array of string`

        - `ip_address: optional string or null`

        - `user_agent: optional string or null`

      - `FederatedActor object`

        An external identity asserted by a trusted provider — a cloud-provider
        gateway or a customer-registered federation issuer — acting without an
        Anthropic-provisioned account or service account.

        - `type: optional "federated_actor"`

          default: federated_actor

        - `provider: Aws or Azure or Gcp or Oidc`

          - `Aws object`

            Asserting party: the AWS account the organization is bound to.

            - `type: optional "aws"`

              default: aws

            - `account_id: string`

            - `signed_principal: string`

              The AWS-signed ARN of the IAM principal that requested the token.

          - `Azure object`

            Asserting party: the Azure subscription the organization is bound to.

            - `type: optional "azure"`

              default: azure

            - `subscription_id: string`

          - `Gcp object`

            Asserting party: the GCP project the organization is bound to.

            - `type: optional "gcp"`

              default: gcp

            - `project_number: string`

          - `Oidc object`

            Asserting party: a customer-registered OIDC federation issuer.

            - `type: optional "oidc"`

              default: oidc

            - `issuer: optional string or null`

              The federation issuer's URL. Null when the presented credential failed verification.

        - `ip_address: optional string or null`

        - `subject: optional string or null`

          The provider's verified identifier for the caller; its form depends on the provider.

        - `user_agent: optional string or null`

      - `AttestedDeviceActor object`

        An attested mobile device authenticated via Apple App Attest.

        - `type: optional "attested_device_actor"`

          default: attested_device_actor

        - `external_client_id: string`

        - `kid_hash: string`

        - `ip_address: optional string or null`

        - `user_agent: optional string or null`

    - `service_key_id: string`

      The tagged ID of the revoked service key.

    - `service_name: string`

      The name of the service this key belongs to.

    - `id: optional string`

      Unique identifier for the activity, e.g. `activity_abcd1234`.

    - `created_at: optional string`

      When this activity occurred.

      format: date-time

    - `organization_id: optional string or null`

      ID of the organization this activity is associated with.

    - `organization_uuid: optional string or null`

      UUID of the organization where the activity occurred. Null when the activity is not tied to an organization (for example, login and logout events or calls to the Compliance API).
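
A `FederatedActor` names its asserting party in a different field for each `provider` variant. A minimal sketch of reading that field, assuming the actor is already decoded from JSON into a dict. The helper name `asserting_party`, the label format, and the sample values are hypothetical. Inferring the variant from its required field when `type` is absent, and treating an absent `issuer` like a null one, are also assumptions.

```python
def asserting_party(actor: dict) -> str:
    """Hypothetical helper: label the party that asserted a federated actor."""
    provider = actor["provider"]
    kind = provider.get("type")  # `type` is optional in the schema

    # Assumption: a variant's required field identifies it when `type` is absent.
    if kind == "aws" or "account_id" in provider:
        return f"aws:{provider['account_id']}"
    if kind == "azure" or "subscription_id" in provider:
        return f"azure:{provider['subscription_id']}"
    if kind == "gcp" or "project_number" in provider:
        return f"gcp:{provider['project_number']}"
    if kind not in (None, "oidc"):
        return f"unknown:{kind}"

    # A null issuer means the credential failed verification.
    # Assumption: an absent issuer is treated the same way.
    issuer = provider.get("issuer")
    return f"oidc:{issuer}" if issuer else "oidc:unverified"


# Hypothetical sample actor whose credential failed verification.
failed = {"type": "federated_actor", "provider": {"type": "oidc", "issuer": None}}
print(asserting_party(failed))  # oidc:unverified
```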

  - `SessionRevoked object`

    A user revoked a specific session.

    - `type: optional "session_revoked"`

      default: session_revoked

    - `actor: APIActor or UserActor or UnauthenticatedUserActor or 9 more`

      - `APIActor object`

        - `type: optional "api_actor"`

          default: api_actor

        - `api_key_id: string`

        - `ip_address: string`

        - `user_agent: string`

      - `UserActor object`

        - `type: optional "user_actor"`

          default: user_actor

        - `email_address: string`

          format: email

        - `ip_address: string`

        - `user_agent: string`

        - `user_id: string`

      - `UnauthenticatedUserActor object`

        - `type: optional "unauthenticated_user_actor"`

          default: unauthenticated_user_actor

        - `ip_address: string`

        - `user_agent: string`

        - `unauthenticated_email_address: optional string or null`

          format: email

      - `AnthropicActor object`

        - `type: optional "anthropic_actor"`

          default: anthropic_actor

        - `email_address: optional string or null`

          format: email

      - `SystemActor object`

        Automated background processing performed by Anthropic systems, acting
        without a user or customer credential.

        - `type: optional "system_actor"`

          default: system_actor

        - `service: optional string or null`

          Name of the automated process that performed the action, when known.

      - `AgentActor object`

        An agent acting under its own identity rather than a user's.

        - `type: optional "agent_actor"`

          default: agent_actor

        - `agent_id: string`

          The agent's ID, such as "cagt_01HX...".

      - `AdminAPIKeyActor object`

        - `type: optional "admin_api_key_actor"`

          default: admin_api_key_actor

        - `admin_api_key_id: string`

        - `ip_address: string`

        - `user_agent: string`

      - `ServiceAccountActor object`

        - `type: optional "service_account_actor"`

          default: service_account_actor

        - `ip_address: string`

        - `service_account_id: string`

        - `user_agent: string`

      - `ScimDirectorySyncActor object`

        - `type: optional "scim_directory_sync_actor"`

          default: scim_directory_sync_actor

        - `directory_id: string`

        - `workos_event_id: string`

        - `idp_connection_type: optional string or null`

      - `FederatedIdentityActor object`

        A federated external workload authenticated via a verified OIDC token.

        Carries the verified issuer, subject, and audience claims from the
        presented JWT.

        - `type: optional "federated_identity_actor"`

          default: federated_identity_actor

        - `issuer: string`

        - `subject: string`

        - `audience: optional array of string`

        - `ip_address: optional string or null`

        - `user_agent: optional string or null`

      - `FederatedActor object`

        An external identity asserted by a trusted provider — a cloud-provider
        gateway or a customer-registered federation issuer — acting without an
        Anthropic-provisioned account or service account.

        - `type: optional "federated_actor"`

          default: federated_actor

        - `provider: Aws or Azure or Gcp or Oidc`

          - `Aws object`

            Asserting party: the AWS account the organization is bound to.

            - `type: optional "aws"`

              default: aws

            - `account_id: string`

            - `signed_principal: string`

              The AWS-signed ARN of the IAM principal that requested the token.

          - `Azure object`

            Asserting party: the Azure subscription the organization is bound to.

            - `type: optional "azure"`

              default: azure

            - `subscription_id: string`

          - `Gcp object`

            Asserting party: the GCP project the organization is bound to.

            - `type: optional "gcp"`

              default: gcp

            - `project_number: string`

          - `Oidc object`

            Asserting party: a customer-registered OIDC federation issuer.

            - `type: optional "oidc"`

              default: oidc

            - `issuer: optional string or null`

              The federation issuer's URL. Null when the presented credential failed verification.

        - `ip_address: optional string or null`

        - `subject: optional string or null`

          The provider's verified identifier for the caller; its form depends on the provider.

        - `user_agent: optional string or null`

      - `AttestedDeviceActor object`

        An attested mobile device authenticated via Apple App Attest.

        - `type: optional "attested_device_actor"`

          default: attested_device_actor

        - `external_client_id: string`

        - `kid_hash: string`

        - `ip_address: optional string or null`

        - `user_agent: optional string or null`

    - `id: optional string`

      Unique identifier for the activity, e.g. `activity_abcd1234`.

    - `created_at: optional string`

      When this activity occurred.

      format: date-time

    - `organization_id: optional string or null`

      ID of the organization this activity is associated with.

    - `organization_uuid: optional string or null`

      UUID of the organization where the activity occurred. Null when the activity is not tied to an organization (for example, login and logout events or calls to the Compliance API).
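
The `actor` field is a union of twelve variants distinguished by `type`, and they share no common identifier field. One way to reduce an actor to a single label is sketched here. The choice of identifying field per variant is an assumption, and the names `ACTOR_ID_FIELD` and `actor_label` and the sample values are hypothetical.

```python
# Assumption: the field chosen for each variant is the most useful identifier.
ACTOR_ID_FIELD = {
    "api_actor": "api_key_id",
    "user_actor": "user_id",
    "unauthenticated_user_actor": "unauthenticated_email_address",
    "anthropic_actor": "email_address",
    "system_actor": "service",
    "agent_actor": "agent_id",
    "admin_api_key_actor": "admin_api_key_id",
    "service_account_actor": "service_account_id",
    "scim_directory_sync_actor": "directory_id",
    "federated_identity_actor": "subject",
    "federated_actor": "subject",
    "attested_device_actor": "external_client_id",
}


def actor_label(actor: dict) -> str:
    """Hypothetical helper: return 'type:identifier', or just the type."""
    kind = actor.get("type", "unknown")
    field = ACTOR_ID_FIELD.get(kind)
    value = actor.get(field) if field else None
    # Several identifying fields are optional or nullable.
    return f"{kind}:{value}" if value else kind


# Hypothetical sample activity, trimmed to the fields this sketch reads.
activity = {
    "type": "session_revoked",
    "actor": {"type": "user_actor", "user_id": "example-user"},
}
print(actor_label(activity["actor"]))  # user_actor:example-user
```

Falling back to the bare type keeps the helper from failing on a null identifier or an unrecognized variant.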

  - `SessionShareAccessed object`

    A session share was accessed.

    - `type: optional "session_share_accessed"`

      default: session_share_accessed

    - `actor: APIActor or UserActor or UnauthenticatedUserActor or 9 more`

      - `APIActor object`

        - `type: optional "api_actor"`

          default: api_actor

        - `api_key_id: string`

        - `ip_address: string`

        - `user_agent: string`

      - `UserActor object`

        - `type: optional "user_actor"`

          default: user_actor

        - `email_address: string`

          format: email

        - `ip_address: string`

        - `user_agent: string`

        - `user_id: string`

      - `UnauthenticatedUserActor object`

        - `type: optional "unauthenticated_user_actor"`

          default: unauthenticated_user_actor

        - `ip_address: string`

        - `user_agent: string`

        - `unauthenticated_email_address: optional string or null`

          format: email

      - `AnthropicActor object`

        - `type: optional "anthropic_actor"`

          default: anthropic_actor

        - `email_address: optional string or null`

          format: email

      - `SystemActor object`

        Automated background processing performed by Anthropic systems, acting
        without a user or customer credential.

        - `type: optional "system_actor"`

          default: system_actor

        - `service: optional string or null`

          Name of the automated process that performed the action, when known.

      - `AgentActor object`

        An agent acting under its own identity rather than a user's.

        - `type: optional "agent_actor"`

          default: agent_actor

        - `agent_id: string`

          The agent's ID, such as "cagt_01HX...".

      - `AdminAPIKeyActor object`

        - `type: optional "admin_api_key_actor"`

          default: admin_api_key_actor

        - `admin_api_key_id: string`

        - `ip_address: string`

        - `user_agent: string`

      - `ServiceAccountActor object`

        - `type: optional "service_account_actor"`

          default: service_account_actor

        - `ip_address: string`

        - `service_account_id: string`

        - `user_agent: string`

      - `ScimDirectorySyncActor object`

        - `type: optional "scim_directory_sync_actor"`

          default: scim_directory_sync_actor

        - `directory_id: string`

        - `workos_event_id: string`

        - `idp_connection_type: optional string or null`

      - `FederatedIdentityActor object`

        A federated external workload authenticated via a verified OIDC token.

        Carries the verified issuer, subject, and audience claims from the
        presented JWT.

        - `type: optional "federated_identity_actor"`

          default: federated_identity_actor

        - `issuer: string`

        - `subject: string`

        - `audience: optional array of string`

        - `ip_address: optional string or null`

        - `user_agent: optional string or null`

      - `FederatedActor object`

        An external identity asserted by a trusted provider — a cloud-provider
        gateway or a customer-registered federation issuer — acting without an
        Anthropic-provisioned account or service account.

        - `type: optional "federated_actor"`

          default: federated_actor

        - `provider: Aws or Azure or Gcp or Oidc`

          - `Aws object`

            Asserting party: the AWS account the organization is bound to.

            - `type: optional "aws"`

              default: aws

            - `account_id: string`

            - `signed_principal: string`

              The AWS-signed ARN of the IAM principal that requested the token.

          - `Azure object`

            Asserting party: the Azure subscription the organization is bound to.

            - `type: optional "azure"`

              default: azure

            - `subscription_id: string`

          - `Gcp object`

            Asserting party: the GCP project the organization is bound to.

            - `type: optional "gcp"`

              default: gcp

            - `project_number: string`

          - `Oidc object`

            Asserting party: a customer-registered OIDC federation issuer.

            - `type: optional "oidc"`

              default: oidc

            - `issuer: optional string or null`

              The federation issuer's URL. Null when the presented credential failed verification.

        - `ip_address: optional string or null`

        - `subject: optional string or null`

          The provider's verified identifier for the caller; its form depends on the provider.

        - `user_agent: optional string or null`

      - `AttestedDeviceActor object`

        An attested mobile device authenticated via Apple App Attest.

        - `type: optional "attested_device_actor"`

          default: attested_device_actor

        - `external_client_id: string`

        - `kid_hash: string`

        - `ip_address: optional string or null`

        - `user_agent: optional string or null`

    - `id: optional string`

      Unique identifier for the activity, e.g. `activity_abcd1234`.

    - `created_at: optional string`

      When this activity occurred.

      format: date-time

    - `organization_id: optional string or null`

      ID of the organization this activity is associated with.

    - `organization_uuid: optional string or null`

      UUID of the organization where the activity occurred. Null when the activity is not tied to an organization (for example, login and logout events or calls to the Compliance API).

    - `share_id: optional string or null`
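
Because `share_id` can be null or absent, code that groups `session_share_accessed` activities needs a bucket for those cases. A minimal sketch that counts accesses per share and actor type, assuming the activities are already decoded into dicts. The helper name `accesses_by_share` and the sample `share_id` values are hypothetical.

```python
from collections import Counter, defaultdict


def accesses_by_share(activities: list) -> dict:
    """Hypothetical helper: map share_id to access counts per actor type."""
    counts = defaultdict(Counter)
    for activity in activities:
        if activity.get("type") != "session_share_accessed":
            continue
        # Null and absent share_id values both land under the key None.
        share_id = activity.get("share_id")
        counts[share_id][activity["actor"].get("type", "unknown")] += 1
    return dict(counts)


# Hypothetical sample data, trimmed to the fields this sketch reads.
sample = [
    {"type": "session_share_accessed", "share_id": "share-1",
     "actor": {"type": "user_actor"}},
    {"type": "session_share_accessed", "share_id": "share-1",
     "actor": {"type": "unauthenticated_user_actor"}},
    {"type": "session_share_accessed", "share_id": None,
     "actor": {"type": "user_actor"}},
]
result = accesses_by_share(sample)
print(result["share-1"]["unauthenticated_user_actor"])  # 1
```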

  - `SessionShareCreated object`

    A session share was created.

    - `type: optional "session_share_created"`

      default: session_share_created

    - `actor: APIActor or UserActor or UnauthenticatedUserActor or 9 more`

      - `APIActor object`

        - `type: optional "api_actor"`

          default: api_actor

        - `api_key_id: string`

        - `ip_address: string`

        - `user_agent: string`

      - `UserActor object`

        - `type: optional "user_actor"`

          default: user_actor

        - `email_address: string`

          format: email

        - `ip_address: string`

        - `user_agent: string`

        - `user_id: string`

      - `UnauthenticatedUserActor object`

        - `type: optional "unauthenticated_user_actor"`

          default: unauthenticated_user_actor

        - `ip_address: string`

        - `user_agent: string`

        - `unauthenticated_email_address: optional string or null`

          format: email

      - `AnthropicActor object`

        - `type: optional "anthropic_actor"`

          default: anthropic_actor

        - `email_address: optional string or null`

          format: email

      - `SystemActor object`

        Automated background processing performed by Anthropic systems, acting
        without a user or customer credential.

        - `type: optional "system_actor"`

          default: system_actor

        - `service: optional string or null`

          Name of the automated process that performed the action, when known.

      - `AgentActor object`

        An agent acting under its own identity rather than a user's.

        - `type: optional "agent_actor"`

          default: agent_actor

        - `agent_id: string`

          The agent's ID, such as "cagt_01HX...".

      - `AdminAPIKeyActor object`

        - `type: optional "admin_api_key_actor"`

          default: admin_api_key_actor

        - `admin_api_key_id: string`

        - `ip_address: string`

        - `user_agent: string`

      - `ServiceAccountActor object`

        - `type: optional "service_account_actor"`

          default: service_account_actor

        - `ip_address: string`

        - `service_account_id: string`

        - `user_agent: string`

      - `ScimDirectorySyncActor object`

        - `type: optional "scim_directory_sync_actor"`

          default: scim_directory_sync_actor

        - `directory_id: string`

        - `workos_event_id: string`

        - `idp_connection_type: optional string or null`

      - `FederatedIdentityActor object`

        A federated external workload authenticated via a verified OIDC token.

        Carries the verified issuer, subject, and audience claims from the
        presented JWT.

        - `type: optional "federated_identity_actor"`

          default: federated_identity_actor

        - `issuer: string`

        - `subject: string`

        - `audience: optional array of string`

        - `ip_address: optional string or null`

        - `user_agent: optional string or null`

      - `FederatedActor object`

        An external identity asserted by a trusted provider — a cloud-provider
        gateway or a customer-registered federation issuer — acting without an
        Anthropic-provisioned account or service account.

        - `type: optional "federated_actor"`

          default: federated_actor

        - `provider: Aws or Azure or Gcp or Oidc`

          - `Aws object`

            Asserting party: the AWS account the organization is bound to.

            - `type: optional "aws"`

              default: aws

            - `account_id: string`

            - `signed_principal: string`

              The AWS-signed ARN of the IAM principal that requested the token.

          - `Azure object`

            Asserting party: the Azure subscription the organization is bound to.

            - `type: optional "azure"`

              default: azure

            - `subscription_id: string`

          - `Gcp object`

            Asserting party: the GCP project the organization is bound to.

            - `type: optional "gcp"`

              default: gcp

            - `project_number: string`

          - `Oidc object`

            Asserting party: a customer-registered OIDC federation issuer.

            - `type: optional "oidc"`

              default: oidc

            - `issuer: optional string or null`

              The federation issuer's URL. Null when the presented credential failed verification.

        - `ip_address: optional string or null`

        - `subject: optional string or null`

          The provider's verified identifier for the caller; its form depends on the provider.

        - `user_agent: optional string or null`

      - `AttestedDeviceActor object`

        An attested mobile device authenticated via Apple App Attest.

        - `type: optional "attested_device_actor"`

          default: attested_device_actor

        - `external_client_id: string`

        - `kid_hash: string`

        - `ip_address: optional string or null`

        - `user_agent: optional string or null`

    - `id: optional string`

      Unique identifier for the activity, e.g. `activity_abcd1234`.

    - `access_level: optional string or null`

      Access level granted for the share.

    - `created_at: optional string`

      When this activity occurred.

      format: date-time

    - `organization_id: optional string or null`

      ID of the organization this activity is associated with.

    - `organization_uuid: optional string or null`

      UUID of the organization where the activity occurred. Null when the activity is not tied to an organization (for example, login and logout events or calls to the Compliance API).

    - `share_id: optional string or null`
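
Every top-level field of `SessionShareCreated` except `actor` is optional, so a typed record has to tolerate missing values. A minimal sketch, assuming `created_at` is an RFC 3339 timestamp such as the one in the sample. The `ShareCreated` class, the `parse_share_created` helper, and the sample values are hypothetical.

```python
from dataclasses import dataclass
from datetime import datetime
from typing import Optional


@dataclass
class ShareCreated:
    """Hypothetical record holding a subset of the activity's fields."""
    activity_id: Optional[str]
    share_id: Optional[str]
    access_level: Optional[str]
    created_at: Optional[datetime]


def parse_share_created(activity: dict) -> ShareCreated:
    """Hypothetical helper: build a ShareCreated from a decoded activity."""
    raw = activity.get("created_at")
    # Assumption: RFC 3339 input. Python before 3.11 rejects a trailing "Z",
    # so it is rewritten as an explicit UTC offset.
    when = datetime.fromisoformat(raw.replace("Z", "+00:00")) if raw else None
    return ShareCreated(
        activity_id=activity.get("id"),
        share_id=activity.get("share_id"),
        access_level=activity.get("access_level"),
        created_at=when,
    )


# Hypothetical sample activity with share_id and access_level omitted.
record = parse_share_created(
    {"id": "activity_abcd1234", "created_at": "2025-01-15T09:30:00Z"}
)
print(record.created_at.isoformat())  # 2025-01-15T09:30:00+00:00
```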

  - `SessionShareRevoked object`

    A session share was revoked.

    - `type: optional "session_share_revoked"`

      default: session_share_revoked

    - `actor: APIActor or UserActor or UnauthenticatedUserActor or 9 more`

      - `APIActor object`

        - `type: optional "api_actor"`

          default: api_actor

        - `api_key_id: string`

        - `ip_address: string`

        - `user_agent: string`

      - `UserActor object`

        - `type: optional "user_actor"`

          default: user_actor

        - `email_address: string`

          format: email

        - `ip_address: string`

        - `user_agent: string`

        - `user_id: string`

      - `UnauthenticatedUserActor object`

        - `type: optional "unauthenticated_user_actor"`

          default: unauthenticated_user_actor

        - `ip_address: string`

        - `user_agent: string`

        - `unauthenticated_email_address: optional string or null`

          format: email

      - `AnthropicActor object`

        - `type: optional "anthropic_actor"`

          default: anthropic_actor

        - `email_address: optional string or null`

          format: email

      - `SystemActor object`

        Automated background processing performed by Anthropic systems, acting
        without a user or customer credential.

        - `type: optional "system_actor"`

          default: system_actor

        - `service: optional string or null`

          Name of the automated process that performed the action, when known.

      - `AgentActor object`

        An agent acting under its own identity rather than a user's.

        - `type: optional "agent_actor"`

          default: agent_actor

        - `agent_id: string`

          The agent's ID, such as "cagt_01HX...".

      - `AdminAPIKeyActor object`

        - `type: optional "admin_api_key_actor"`

          default: admin_api_key_actor

        - `admin_api_key_id: string`

        - `ip_address: string`

        - `user_agent: string`

      - `ServiceAccountActor object`

        - `type: optional "service_account_actor"`

          default: service_account_actor

        - `ip_address: string`

        - `service_account_id: string`

        - `user_agent: string`

      - `ScimDirectorySyncActor object`

        - `type: optional "scim_directory_sync_actor"`

          default: scim_directory_sync_actor

        - `directory_id: string`

        - `workos_event_id: string`

        - `idp_connection_type: optional string or null`

      - `FederatedIdentityActor object`

        A federated external workload authenticated via a verified OIDC token.

        Carries the verified issuer, subject, and audience claims from the
        presented JWT.

        - `type: optional "federated_identity_actor"`

          default: federated_identity_actor

        - `issuer: string`

        - `subject: string`

        - `audience: optional array of string`

        - `ip_address: optional string or null`

        - `user_agent: optional string or null`

      - `FederatedActor object`

        An external identity asserted by a trusted provider — a cloud-provider
        gateway or a customer-registered federation issuer — acting without an
        Anthropic-provisioned account or service account.

        - `type: optional "federated_actor"`

          default: federated_actor

        - `provider: Aws or Azure or Gcp or Oidc`

          - `Aws object`

            Asserting party: the AWS account the organization is bound to.

            - `type: optional "aws"`

              default: aws

            - `account_id: string`

            - `signed_principal: string`

              The AWS-signed ARN of the IAM principal that requested the token.

          - `Azure object`

            Asserting party: the Azure subscription the organization is bound to.

            - `type: optional "azure"`

              default: azure

            - `subscription_id: string`

          - `Gcp object`

            Asserting party: the GCP project the organization is bound to.

            - `type: optional "gcp"`

              default: gcp

            - `project_number: string`

          - `Oidc object`

            Asserting party: a customer-registered OIDC federation issuer.

            - `type: optional "oidc"`

              default: oidc

            - `issuer: optional string or null`

              The federation issuer's URL. Null when the presented credential failed verification.

        - `ip_address: optional string or null`

        - `subject: optional string or null`

          The provider's verified identifier for the caller; its form depends on the provider.

        - `user_agent: optional string or null`

      - `AttestedDeviceActor object`

        An attested mobile device authenticated via Apple App Attest.

        - `type: optional "attested_device_actor"`

          default: attested_device_actor

        - `external_client_id: string`

        - `kid_hash: string`

        - `ip_address: optional string or null`

        - `user_agent: optional string or null`

    - `id: optional string`

      Unique identifier for the activity, e.g. `activity_abcd1234`.

    - `created_at: optional string`

      When this activity occurred.

      format: date-time

    - `organization_id: optional string or null`

      ID of the organization this activity is associated with.

    - `organization_uuid: optional string or null`

      UUID of the organization where the activity occurred. Null when the activity is not tied to an organization (for example, login and logout events or calls to the Compliance API).

    - `reason: optional string or null`

      Why the share was revoked.

    - `share_id: optional string or null`

  - `ClaudeSkillCreated object`

    A skill was created.

    For a skill that works as a plugin, `claude_plugin_created` is recorded
    instead.

    - `type: optional "claude_skill_created"`

      default: claude_skill_created

    - `actor: APIActor or UserActor or UnauthenticatedUserActor or 9 more`

      - `APIActor object`

        - `type: optional "api_actor"`

          default: api_actor

        - `api_key_id: string`

        - `ip_address: string`

        - `user_agent: string`

      - `UserActor object`

        - `type: optional "user_actor"`

          default: user_actor

        - `email_address: string`

          format: email

        - `ip_address: string`

        - `user_agent: string`

        - `user_id: string`

      - `UnauthenticatedUserActor object`

        - `type: optional "unauthenticated_user_actor"`

          default: unauthenticated_user_actor

        - `ip_address: string`

        - `user_agent: string`

        - `unauthenticated_email_address: optional string or null`

          format: email

      - `AnthropicActor object`

        - `type: optional "anthropic_actor"`

          default: anthropic_actor

        - `email_address: optional string or null`

          format: email

      - `SystemActor object`

        Automated background processing performed by Anthropic systems, acting
        without a user or customer credential.

        - `type: optional "system_actor"`

          default: system_actor

        - `service: optional string or null`

          Name of the automated process that performed the action, when known.

      - `AgentActor object`

        An agent acting under its own identity rather than a user's.

        - `type: optional "agent_actor"`

          default: agent_actor

        - `agent_id: string`

          The agent's ID, such as "cagt_01HX...".

      - `AdminAPIKeyActor object`

        - `type: optional "admin_api_key_actor"`

          default: admin_api_key_actor

        - `admin_api_key_id: string`

        - `ip_address: string`

        - `user_agent: string`

      - `ServiceAccountActor object`

        - `type: optional "service_account_actor"`

          default: service_account_actor

        - `ip_address: string`

        - `service_account_id: string`

        - `user_agent: string`

      - `ScimDirectorySyncActor object`

        - `type: optional "scim_directory_sync_actor"`

          default: scim_directory_sync_actor

        - `directory_id: string`

        - `workos_event_id: string`

        - `idp_connection_type: optional string or null`

      - `FederatedIdentityActor object`

        A federated external workload authenticated via a verified OIDC token.

        Carries the verified issuer, subject, and audience claims from the
        presented JWT.

        - `type: optional "federated_identity_actor"`

          default: federated_identity_actor

        - `issuer: string`

        - `subject: string`

        - `audience: optional array of string`

        - `ip_address: optional string or null`

        - `user_agent: optional string or null`

      - `FederatedActor object`

        An external identity asserted by a trusted provider — a cloud-provider
        gateway or a customer-registered federation issuer — acting without an
        Anthropic-provisioned account or service account.

        - `type: optional "federated_actor"`

          default: federated_actor

        - `provider: Aws or Azure or Gcp or Oidc`

          - `Aws object`

            Asserting party: the AWS account the organization is bound to.

            - `type: optional "aws"`

              default: aws

            - `account_id: string`

            - `signed_principal: string`

              The AWS-signed ARN of the IAM principal that requested the token.

          - `Azure object`

            Asserting party: the Azure subscription the organization is bound to.

            - `type: optional "azure"`

              default: azure

            - `subscription_id: string`

          - `Gcp object`

            Asserting party: the GCP project the organization is bound to.

            - `type: optional "gcp"`

              default: gcp

            - `project_number: string`

          - `Oidc object`

            Asserting party: a customer-registered OIDC federation issuer.

            - `type: optional "oidc"`

              default: oidc

            - `issuer: optional string or null`

              The federation issuer's URL. Null when the presented credential failed verification.

        - `ip_address: optional string or null`

        - `subject: optional string or null`

          The provider's verified identifier for the caller; its form depends on the provider.

        - `user_agent: optional string or null`

      - `AttestedDeviceActor object`

        An attested mobile device authenticated via Apple App Attest.

        - `type: optional "attested_device_actor"`

          default: attested_device_actor

        - `external_client_id: string`

        - `kid_hash: string`

        - `ip_address: optional string or null`

        - `user_agent: optional string or null`

    - `id: optional string`

      Unique identifier for the activity, e.g. `activity_abcd1234`.

    - `created_at: optional string`

      When this activity occurred.

      format: date-time

    - `organization_id: optional string or null`

      ID of the organization this activity is associated with.

    - `organization_uuid: optional string or null`

      UUID of the organization where the activity occurred. Null when the activity is not tied to an organization (for example, login and logout events or calls to the Compliance API).

    - `owner_user_id: optional string or null`

      The member who owns the skill; unset for an organization-owned skill.

    - `scope: optional "organization" or "personal" or "unspecified" or null`

      Whether the skill belongs to the member or to the organization.

      - `"organization"`

      - `"personal"`

      - `"unspecified"`

    - `skill_id: optional string or null`

    - `skill_name: optional string or null`

    - `skill_version: optional string or null`

      Version of the skill that was created.
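
Skills that work as plugins are recorded as `claude_plugin_created`, so filtering on `claude_skill_created` alone misses them. A minimal sketch that builds a request path for both types and labels a skill's owner from `scope` and `owner_user_id`. It assumes array filters are sent by repeating the `activity_types[]` key. The helper name `skill_owner`, its labels, and the sample values are hypothetical.

```python
from urllib.parse import urlencode

# Assumption: array filters repeat the key once per value.
types = ["claude_skill_created", "claude_plugin_created"]
query = urlencode([("activity_types[]", t) for t in types])
path = f"/v1/compliance/activities?{query}"


def skill_owner(activity: dict) -> str:
    """Hypothetical helper: label who owns the created skill."""
    if activity.get("scope") == "organization":
        return "organization"
    owner = activity.get("owner_user_id")
    if owner:
        return f"member:{owner}"
    # No organization scope and no owner: avoid guessing.
    return "unknown"


# Hypothetical sample activity for a member's personal skill.
created = {
    "type": "claude_skill_created",
    "scope": "personal",
    "owner_user_id": "example-user",
}
print(skill_owner(created))  # member:example-user
```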

  - `ClaudeSkillDeleted object`

    A skill was deleted.

    For a skill that works as a plugin, `claude_plugin_deleted` is recorded
    instead.

    - `type: optional "claude_skill_deleted"`

      default: claude_skill_deleted

    - `actor: APIActor or UserActor or UnauthenticatedUserActor or 9 more`

      - `APIActor object`

        - `type: optional "api_actor"`

          default: api_actor

        - `api_key_id: string`

        - `ip_address: string`

        - `user_agent: string`

      - `UserActor object`

        - `type: optional "user_actor"`

          default: user_actor

        - `email_address: string`

          format: email

        - `ip_address: string`

        - `user_agent: string`

        - `user_id: string`

      - `UnauthenticatedUserActor object`

        - `type: optional "unauthenticated_user_actor"`

          default: unauthenticated_user_actor

        - `ip_address: string`

        - `user_agent: string`

        - `unauthenticated_email_address: optional string or null`

          format: email

      - `AnthropicActor object`

        - `type: optional "anthropic_actor"`

          default: anthropic_actor

        - `email_address: optional string or null`

          format: email

      - `SystemActor object`

        Automated background processing performed by Anthropic systems, acting
        without a user or customer credential.

        - `type: optional "system_actor"`

          default: system_actor

        - `service: optional string or null`

          Name of the automated process that performed the action, when known.

      - `AgentActor object`

        An agent acting under its own identity rather than a user's.

        - `type: optional "agent_actor"`

          default: agent_actor

        - `agent_id: string`

          The agent's ID, such as "cagt_01HX...".

      - `AdminAPIKeyActor object`

        - `type: optional "admin_api_key_actor"`

          default: admin_api_key_actor

        - `admin_api_key_id: string`

        - `ip_address: string`

        - `user_agent: string`

      - `ServiceAccountActor object`

        - `type: optional "service_account_actor"`

          default: service_account_actor

        - `ip_address: string`

        - `service_account_id: string`

        - `user_agent: string`

      - `ScimDirectorySyncActor object`

        - `type: optional "scim_directory_sync_actor"`

          default: scim_directory_sync_actor

        - `directory_id: string`

        - `workos_event_id: string`

        - `idp_connection_type: optional string or null`

      - `FederatedIdentityActor object`

        A federated external workload authenticated via a verified OIDC token.

        Carries the verified issuer, subject, and audience claims from the
        presented JWT.

        - `type: optional "federated_identity_actor"`

          default: federated_identity_actor

        - `issuer: string`

        - `subject: string`

        - `audience: optional array of string`

        - `ip_address: optional string or null`

        - `user_agent: optional string or null`

      - `FederatedActor object`

        An external identity asserted by a trusted provider — a cloud-provider
        gateway or a customer-registered federation issuer — acting without an
        Anthropic-provisioned account or service account.

        - `type: optional "federated_actor"`

          default: federated_actor

        - `provider: Aws or Azure or Gcp or Oidc`

          - `Aws object`

            Asserting party: the AWS account the organization is bound to.

            - `type: optional "aws"`

              default: aws

            - `account_id: string`

            - `signed_principal: string`

              The AWS-signed ARN of the IAM principal that requested the token.

          - `Azure object`

            Asserting party: the Azure subscription the organization is bound to.

            - `type: optional "azure"`

              default: azure

            - `subscription_id: string`

          - `Gcp object`

            Asserting party: the GCP project the organization is bound to.

            - `type: optional "gcp"`

              default: gcp

            - `project_number: string`

          - `Oidc object`

            Asserting party: a customer-registered OIDC federation issuer.

            - `type: optional "oidc"`

              default: oidc

            - `issuer: optional string or null`

              The federation issuer's URL. Null when the presented credential failed verification.

        - `ip_address: optional string or null`

        - `subject: optional string or null`

          The provider's verified identifier for the caller; its form depends on the provider.

        - `user_agent: optional string or null`

      - `AttestedDeviceActor object`

        An attested mobile device authenticated via Apple App Attest.

        - `type: optional "attested_device_actor"`

          default: attested_device_actor

        - `external_client_id: string`

        - `kid_hash: string`

        - `ip_address: optional string or null`

        - `user_agent: optional string or null`

    - `id: optional string`

      Unique identifier for the activity, e.g. `activity_abcd1234`.

    - `created_at: optional string`

      When this activity occurred.

      format: date-time

    - `deleted_version_ids: optional array of string`

    - `organization_id: optional string or null`

      ID of the organization this activity is associated with.

    - `organization_uuid: optional string or null`

      Organization UUID where the activity occurred. Null when the activity is not tied to an organization (for example, login and logout events or calls to the Compliance API).

    - `owner_user_id: optional string or null`

      The member who owns the skill; unset for an organization-owned skill.

    - `scope: optional "organization" or "personal" or "unspecified" or null`

      Whether the skill is the member's own or the organization's.

      - `"organization"`

      - `"personal"`

      - `"unspecified"`

    - `skill_id: optional string or null`

    - `skill_name: optional string or null`

    - `skill_version: optional string or null`

      Latest version of the skill when it was deleted.

    - `versions_deleted: optional number or null`

      Set when the deletion also removed the skill's versions in the same request (the public API's cascading skill delete). The activity is then one consolidated record of what was deleted with the skill, reconcilable against earlier version-created records, rather than one version-deleted activity per version. `versions_deleted` is the exact count; `deleted_version_ids` lists at most the newest 1000 and is truncated when `versions_deleted` exceeds its length.
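
Because `deleted_version_ids` is capped while `versions_deleted` is exact, a consumer can compare the two to detect a truncated list. A minimal sketch, assuming the activity has already been parsed from JSON into a `dict`; the helper name and the sample version IDs are hypothetical.

```python
def unlisted_version_count(activity: dict) -> int:
    """Hypothetical helper: count deleted versions missing from the ID list."""
    total = activity.get("versions_deleted")
    if total is None:
        # Unset or null: this record does not describe a cascading delete.
        return 0
    listed = activity.get("deleted_version_ids") or []
    # The list is truncated when the exact count exceeds its length.
    return max(total - len(listed), 0)


# Hypothetical record: 1200 versions deleted, only 1000 IDs listed.
activity = {
    "versions_deleted": 1200,
    "deleted_version_ids": [f"version_{n}" for n in range(1000)],
}
print(unlisted_version_count(activity))  # prints 200
```

A non-zero result suggests the remaining IDs have to be recovered from earlier version-created records.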

  - `ClaudeSkillDisabled object`

    A user disabled a skill for their account.

    For a skill that works as a plugin, `claude_plugin_disabled` is recorded
    instead.

    - `type: optional "claude_skill_disabled"`

      default: claude_skill_disabled

    - `actor: APIActor or UserActor or UnauthenticatedUserActor or 9 more`

      - `APIActor object`

        - `type: optional "api_actor"`

          default: api_actor

        - `api_key_id: string`

        - `ip_address: string`

        - `user_agent: string`

      - `UserActor object`

        - `type: optional "user_actor"`

          default: user_actor

        - `email_address: string`

          format: email

        - `ip_address: string`

        - `user_agent: string`

        - `user_id: string`

      - `UnauthenticatedUserActor object`

        - `type: optional "unauthenticated_user_actor"`

          default: unauthenticated_user_actor

        - `ip_address: string`

        - `user_agent: string`

        - `unauthenticated_email_address: optional string or null`

          format: email

      - `AnthropicActor object`

        - `type: optional "anthropic_actor"`

          default: anthropic_actor

        - `email_address: optional string or null`

          format: email

      - `SystemActor object`

        Automated background processing performed by Anthropic systems, acting
        without a user or customer credential.

        - `type: optional "system_actor"`

          default: system_actor

        - `service: optional string or null`

          Name of the automated process that performed the action, when known.

      - `AgentActor object`

        An agent acting under its own identity rather than a user's.

        - `type: optional "agent_actor"`

          default: agent_actor

        - `agent_id: string`

          The agent's ID, such as "cagt_01HX...".

      - `AdminAPIKeyActor object`

        - `type: optional "admin_api_key_actor"`

          default: admin_api_key_actor

        - `admin_api_key_id: string`

        - `ip_address: string`

        - `user_agent: string`

      - `ServiceAccountActor object`

        - `type: optional "service_account_actor"`

          default: service_account_actor

        - `ip_address: string`

        - `service_account_id: string`

        - `user_agent: string`

      - `ScimDirectorySyncActor object`

        - `type: optional "scim_directory_sync_actor"`

          default: scim_directory_sync_actor

        - `directory_id: string`

        - `workos_event_id: string`

        - `idp_connection_type: optional string or null`

      - `FederatedIdentityActor object`

        A federated external workload authenticated via a verified OIDC token.

        Carries the verified issuer, subject, and audience claims from the
        presented JWT.

        - `type: optional "federated_identity_actor"`

          default: federated_identity_actor

        - `issuer: string`

        - `subject: string`

        - `audience: optional array of string`

        - `ip_address: optional string or null`

        - `user_agent: optional string or null`

      - `FederatedActor object`

        An external identity asserted by a trusted provider — a cloud-provider
        gateway or a customer-registered federation issuer — acting without an
        Anthropic-provisioned account or service account.

        - `type: optional "federated_actor"`

          default: federated_actor

        - `provider: Aws or Azure or Gcp or Oidc`

          - `Aws object`

            Asserting party: the AWS account the organization is bound to.

            - `type: optional "aws"`

              default: aws

            - `account_id: string`

            - `signed_principal: string`

              The AWS-signed ARN of the IAM principal that requested the token.

          - `Azure object`

            Asserting party: the Azure subscription the organization is bound to.

            - `type: optional "azure"`

              default: azure

            - `subscription_id: string`

          - `Gcp object`

            Asserting party: the GCP project the organization is bound to.

            - `type: optional "gcp"`

              default: gcp

            - `project_number: string`

          - `Oidc object`

            Asserting party: a customer-registered OIDC federation issuer.

            - `type: optional "oidc"`

              default: oidc

            - `issuer: optional string or null`

              The federation issuer's URL. Null when the presented credential failed verification.

        - `ip_address: optional string or null`

        - `subject: optional string or null`

          The provider's verified identifier for the caller; its form depends on the provider.

        - `user_agent: optional string or null`

      - `AttestedDeviceActor object`

        An attested mobile device authenticated via Apple App Attest.

        - `type: optional "attested_device_actor"`

          default: attested_device_actor

        - `external_client_id: string`

        - `kid_hash: string`

        - `ip_address: optional string or null`

        - `user_agent: optional string or null`

    - `id: optional string`

      Unique identifier for the activity, e.g. `activity_abcd1234`.

    - `created_at: optional string`

      When this activity occurred.

      format: date-time

    - `organization_id: optional string or null`

      ID of the organization this activity is associated with.

    - `organization_uuid: optional string or null`

      Organization UUID where the activity occurred. Null when the activity is not tied to an organization (for example, login and logout events or calls to the Compliance API).

    - `skill_id: optional string or null`

    - `skill_name: optional string or null`
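
The `actor` variants above carry different identifying fields, so a consumer typically branches on `actor.type`. The sketch below shows one way to produce a short label per actor. Which field counts as the "primary" identifier for each variant is an assumption made for illustration, and the helper name and sample values are hypothetical.

```python
# Assumption: one representative identifier field chosen per actor type.
ACTOR_ID_FIELD = {
    "api_actor": "api_key_id",
    "user_actor": "user_id",
    "unauthenticated_user_actor": "unauthenticated_email_address",
    "anthropic_actor": "email_address",
    "system_actor": "service",
    "agent_actor": "agent_id",
    "admin_api_key_actor": "admin_api_key_id",
    "service_account_actor": "service_account_id",
    "scim_directory_sync_actor": "directory_id",
    "federated_identity_actor": "subject",
    "federated_actor": "subject",
    "attested_device_actor": "external_client_id",
}


def describe_actor(actor: dict) -> str:
    """Hypothetical helper: return a 'type:identifier' label for an actor."""
    # `type` is optional in the schema, so fall back when it is absent.
    actor_type = actor.get("type") or "unknown_actor"
    field = ACTOR_ID_FIELD.get(actor_type)
    # Several identifier fields are optional or nullable.
    identifier = actor.get(field) if field else None
    return f"{actor_type}:{identifier or 'unidentified'}"


# Hypothetical actors.
print(describe_actor({"type": "user_actor", "user_id": "user_example"}))
print(describe_actor({"type": "system_actor", "service": None}))
```

Falling back to a placeholder label keeps the code working when it meets an actor type missing from the table.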

  - `ClaudeSkillEnabled object`

    A user enabled a skill for their account.

    For a skill that works as a plugin, `claude_plugin_enabled` is recorded
    instead.

    - `type: optional "claude_skill_enabled"`

      default: claude_skill_enabled

    - `actor: APIActor or UserActor or UnauthenticatedUserActor or 9 more`

      - `APIActor object`

        - `type: optional "api_actor"`

          default: api_actor

        - `api_key_id: string`

        - `ip_address: string`

        - `user_agent: string`

      - `UserActor object`

        - `type: optional "user_actor"`

          default: user_actor

        - `email_address: string`

          format: email

        - `ip_address: string`

        - `user_agent: string`

        - `user_id: string`

      - `UnauthenticatedUserActor object`

        - `type: optional "unauthenticated_user_actor"`

          default: unauthenticated_user_actor

        - `ip_address: string`

        - `user_agent: string`

        - `unauthenticated_email_address: optional string or null`

          format: email

      - `AnthropicActor object`

        - `type: optional "anthropic_actor"`

          default: anthropic_actor

        - `email_address: optional string or null`

          format: email

      - `SystemActor object`

        Automated background processing performed by Anthropic systems, acting
        without a user or customer credential.

        - `type: optional "system_actor"`

          default: system_actor

        - `service: optional string or null`

          Name of the automated process that performed the action, when known.

      - `AgentActor object`

        An agent acting under its own identity rather than a user's.

        - `type: optional "agent_actor"`

          default: agent_actor

        - `agent_id: string`

          The agent's ID, such as "cagt_01HX...".

      - `AdminAPIKeyActor object`

        - `type: optional "admin_api_key_actor"`

          default: admin_api_key_actor

        - `admin_api_key_id: string`

        - `ip_address: string`

        - `user_agent: string`

      - `ServiceAccountActor object`

        - `type: optional "service_account_actor"`

          default: service_account_actor

        - `ip_address: string`

        - `service_account_id: string`

        - `user_agent: string`

      - `ScimDirectorySyncActor object`

        - `type: optional "scim_directory_sync_actor"`

          default: scim_directory_sync_actor

        - `directory_id: string`

        - `workos_event_id: string`

        - `idp_connection_type: optional string or null`

      - `FederatedIdentityActor object`

        A federated external workload authenticated via a verified OIDC token.

        Carries the verified issuer, subject, and audience claims from the
        presented JWT.

        - `type: optional "federated_identity_actor"`

          default: federated_identity_actor

        - `issuer: string`

        - `subject: string`

        - `audience: optional array of string`

        - `ip_address: optional string or null`

        - `user_agent: optional string or null`

      - `FederatedActor object`

        An external identity asserted by a trusted provider — a cloud-provider
        gateway or a customer-registered federation issuer — acting without an
        Anthropic-provisioned account or service account.

        - `type: optional "federated_actor"`

          default: federated_actor

        - `provider: Aws or Azure or Gcp or Oidc`

          - `Aws object`

            Asserting party: the AWS account the organization is bound to.

            - `type: optional "aws"`

              default: aws

            - `account_id: string`

            - `signed_principal: string`

              The AWS-signed ARN of the IAM principal that requested the token.

          - `Azure object`

            Asserting party: the Azure subscription the organization is bound to.

            - `type: optional "azure"`

              default: azure

            - `subscription_id: string`

          - `Gcp object`

            Asserting party: the GCP project the organization is bound to.

            - `type: optional "gcp"`

              default: gcp

            - `project_number: string`

          - `Oidc object`

            Asserting party: a customer-registered OIDC federation issuer.

            - `type: optional "oidc"`

              default: oidc

            - `issuer: optional string or null`

              The federation issuer's URL. Null when the presented credential failed verification.

        - `ip_address: optional string or null`

        - `subject: optional string or null`

          The provider's verified identifier for the caller; its form depends on the provider.

        - `user_agent: optional string or null`

      - `AttestedDeviceActor object`

        An attested mobile device authenticated via Apple App Attest.

        - `type: optional "attested_device_actor"`

          default: attested_device_actor

        - `external_client_id: string`

        - `kid_hash: string`

        - `ip_address: optional string or null`

        - `user_agent: optional string or null`

    - `id: optional string`

      Unique identifier for the activity, e.g. `activity_abcd1234`.

    - `created_at: optional string`

      When this activity occurred.

      format: date-time

    - `organization_id: optional string or null`

      ID of the organization this activity is associated with.

    - `organization_uuid: optional string or null`

      Organization UUID where the activity occurred. Null when the activity is not tied to an organization (for example, login and logout events or calls to the Compliance API).

    - `skill_id: optional string or null`

    - `skill_name: optional string or null`
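
A filter on skill activity types alone would miss skills that work as plugins, since those record a plugin activity instead. A minimal sketch that adds each plugin counterpart to `activity_types[]`, assuming the parameter is sent as a repeated query key and accepts the plugin type names; the helper name is hypothetical.

```python
from urllib.parse import urlencode

# Skill activity type -> type recorded instead for a skill that works as a plugin.
PLUGIN_COUNTERPART = {
    "claude_skill_disabled": "claude_plugin_disabled",
    "claude_skill_enabled": "claude_plugin_enabled",
    "claude_skill_replaced": "claude_plugin_version_created",
    "claude_skill_security_scan_completed": "claude_plugin_security_scan_completed",
}


def build_request_path(skill_types: list) -> str:
    """Hypothetical helper: build a path filtering on skill and plugin types."""
    types = []
    for skill_type in skill_types:
        types.append(skill_type)
        counterpart = PLUGIN_COUNTERPART.get(skill_type)
        if counterpart:
            types.append(counterpart)
    # Assumption: array parameters are encoded as repeated keys.
    query = urlencode([("activity_types[]", t) for t in types])
    return f"/v1/compliance/activities?{query}"


path = build_request_path(["claude_skill_enabled"])
print(path)
```

`urlencode` percent-encodes the brackets, so the key appears as `activity_types%5B%5D` in the resulting path.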

  - `ClaudeSkillReplaced object`

    A skill was replaced.

    For a skill that works as a plugin, `claude_plugin_version_created` is
    recorded instead.

    - `type: optional "claude_skill_replaced"`

      default: claude_skill_replaced

    - `actor: APIActor or UserActor or UnauthenticatedUserActor or 9 more`

      - `APIActor object`

        - `type: optional "api_actor"`

          default: api_actor

        - `api_key_id: string`

        - `ip_address: string`

        - `user_agent: string`

      - `UserActor object`

        - `type: optional "user_actor"`

          default: user_actor

        - `email_address: string`

          format: email

        - `ip_address: string`

        - `user_agent: string`

        - `user_id: string`

      - `UnauthenticatedUserActor object`

        - `type: optional "unauthenticated_user_actor"`

          default: unauthenticated_user_actor

        - `ip_address: string`

        - `user_agent: string`

        - `unauthenticated_email_address: optional string or null`

          format: email

      - `AnthropicActor object`

        - `type: optional "anthropic_actor"`

          default: anthropic_actor

        - `email_address: optional string or null`

          format: email

      - `SystemActor object`

        Automated background processing performed by Anthropic systems, acting
        without a user or customer credential.

        - `type: optional "system_actor"`

          default: system_actor

        - `service: optional string or null`

          Name of the automated process that performed the action, when known.

      - `AgentActor object`

        An agent acting under its own identity rather than a user's.

        - `type: optional "agent_actor"`

          default: agent_actor

        - `agent_id: string`

          The agent's ID, such as "cagt_01HX...".

      - `AdminAPIKeyActor object`

        - `type: optional "admin_api_key_actor"`

          default: admin_api_key_actor

        - `admin_api_key_id: string`

        - `ip_address: string`

        - `user_agent: string`

      - `ServiceAccountActor object`

        - `type: optional "service_account_actor"`

          default: service_account_actor

        - `ip_address: string`

        - `service_account_id: string`

        - `user_agent: string`

      - `ScimDirectorySyncActor object`

        - `type: optional "scim_directory_sync_actor"`

          default: scim_directory_sync_actor

        - `directory_id: string`

        - `workos_event_id: string`

        - `idp_connection_type: optional string or null`

      - `FederatedIdentityActor object`

        A federated external workload authenticated via a verified OIDC token.

        Carries the verified issuer, subject, and audience claims from the
        presented JWT.

        - `type: optional "federated_identity_actor"`

          default: federated_identity_actor

        - `issuer: string`

        - `subject: string`

        - `audience: optional array of string`

        - `ip_address: optional string or null`

        - `user_agent: optional string or null`

      - `FederatedActor object`

        An external identity asserted by a trusted provider — a cloud-provider
        gateway or a customer-registered federation issuer — acting without an
        Anthropic-provisioned account or service account.

        - `type: optional "federated_actor"`

          default: federated_actor

        - `provider: Aws or Azure or Gcp or Oidc`

          - `Aws object`

            Asserting party: the AWS account the organization is bound to.

            - `type: optional "aws"`

              default: aws

            - `account_id: string`

            - `signed_principal: string`

              The AWS-signed ARN of the IAM principal that requested the token.

          - `Azure object`

            Asserting party: the Azure subscription the organization is bound to.

            - `type: optional "azure"`

              default: azure

            - `subscription_id: string`

          - `Gcp object`

            Asserting party: the GCP project the organization is bound to.

            - `type: optional "gcp"`

              default: gcp

            - `project_number: string`

          - `Oidc object`

            Asserting party: a customer-registered OIDC federation issuer.

            - `type: optional "oidc"`

              default: oidc

            - `issuer: optional string or null`

              The federation issuer's URL. Null when the presented credential failed verification.

        - `ip_address: optional string or null`

        - `subject: optional string or null`

          The provider's verified identifier for the caller; its form depends on the provider.

        - `user_agent: optional string or null`

      - `AttestedDeviceActor object`

        An attested mobile device authenticated via Apple App Attest.

        - `type: optional "attested_device_actor"`

          default: attested_device_actor

        - `external_client_id: string`

        - `kid_hash: string`

        - `ip_address: optional string or null`

        - `user_agent: optional string or null`

    - `id: optional string`

      Unique identifier for the activity, e.g. `activity_abcd1234`.

    - `created_at: optional string`

      When this activity occurred.

      format: date-time

    - `organization_id: optional string or null`

      ID of the organization this activity is associated with.

    - `organization_uuid: optional string or null`

      Organization UUID where the activity occurred. Null when the activity is not tied to an organization (for example, login and logout events or calls to the Compliance API).

    - `owner_user_id: optional string or null`

      The member who owns the skill; unset for an organization-owned skill.

    - `scope: optional "organization" or "personal" or "unspecified" or null`

      Whether the skill is the member's own or the organization's.

      - `"organization"`

      - `"personal"`

      - `"unspecified"`

    - `skill_id: optional string or null`

    - `skill_name: optional string or null`

    - `skill_version: optional string or null`

      Version of the skill after it was replaced.
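
`scope` and `owner_user_id` together describe who owns the skill. The sketch below shows one cautious way to read them, assuming the activity is a parsed `dict`; treating a missing or `"unspecified"` scope as unknown is a choice made here, and the helper name and user ID are hypothetical.

```python
def skill_owner(activity: dict) -> str:
    """Hypothetical helper: summarize who owns the skill in an activity."""
    scope = activity.get("scope")
    if scope == "organization":
        # owner_user_id is unset for an organization-owned skill.
        return "organization"
    owner = activity.get("owner_user_id")
    if scope == "personal" and owner:
        return f"member:{owner}"
    # Assumption: null, "unspecified", or incomplete data is reported as unknown.
    return "unknown"


# Hypothetical record for a member-owned skill.
print(skill_owner({"scope": "personal", "owner_user_id": "user_example"}))
```

Checking `scope` first avoids reading an absent `owner_user_id` as proof of organization ownership, since the field is optional.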

  - `ClaudeSkillSecurityScanCompleted object`

    A security scan of a skill completed and produced a verdict.

    For a skill that works as a plugin, `claude_plugin_security_scan_completed`
    is recorded instead.

    - `type: optional "claude_skill_security_scan_completed"`

      default: claude_skill_security_scan_completed

    - `actor: APIActor or UserActor or UnauthenticatedUserActor or 9 more`

      - `APIActor object`

        - `type: optional "api_actor"`

          default: api_actor

        - `api_key_id: string`

        - `ip_address: string`

        - `user_agent: string`

      - `UserActor object`

        - `type: optional "user_actor"`

          default: user_actor

        - `email_address: string`

          format: email

        - `ip_address: string`

        - `user_agent: string`

        - `user_id: string`

      - `UnauthenticatedUserActor object`

        - `type: optional "unauthenticated_user_actor"`

          default: unauthenticated_user_actor

        - `ip_address: string`

        - `user_agent: string`

        - `unauthenticated_email_address: optional string or null`

          format: email

      - `AnthropicActor object`

        - `type: optional "anthropic_actor"`

          default: anthropic_actor

        - `email_address: optional string or null`

          format: email

      - `SystemActor object`

        Automated background processing performed by Anthropic systems, acting
        without a user or customer credential.

        - `type: optional "system_actor"`

          default: system_actor

        - `service: optional string or null`

          Name of the automated process that performed the action, when known.

      - `AgentActor object`

        An agent acting under its own identity rather than a user's.

        - `type: optional "agent_actor"`

          default: agent_actor

        - `agent_id: string`

          The agent's ID, such as "cagt_01HX...".

      - `AdminAPIKeyActor object`

        - `type: optional "admin_api_key_actor"`

          default: admin_api_key_actor

        - `admin_api_key_id: string`

        - `ip_address: string`

        - `user_agent: string`

      - `ServiceAccountActor object`

        - `type: optional "service_account_actor"`

          default: service_account_actor

        - `ip_address: string`

        - `service_account_id: string`

        - `user_agent: string`

      - `ScimDirectorySyncActor object`

        - `type: optional "scim_directory_sync_actor"`

          default: scim_directory_sync_actor

        - `directory_id: string`

        - `workos_event_id: string`

        - `idp_connection_type: optional string or null`

      - `FederatedIdentityActor object`

        A federated external workload authenticated via a verified OIDC token.

        Carries the verified issuer, subject, and audience claims from the
        presented JWT.

        - `type: optional "federated_identity_actor"`

          default: federated_identity_actor

        - `issuer: string`

        - `subject: string`

        - `audience: optional array of string`

        - `ip_address: optional string or null`

        - `user_agent: optional string or null`

      - `FederatedActor object`

        An external identity asserted by a trusted provider — a cloud-provider
        gateway or a customer-registered federation issuer — acting without an
        Anthropic-provisioned account or service account.

        - `type: optional "federated_actor"`

          default: federated_actor

        - `provider: Aws or Azure or Gcp or Oidc`

          - `Aws object`

            Asserting party: the AWS account the organization is bound to.

            - `type: optional "aws"`

              default: aws

            - `account_id: string`

            - `signed_principal: string`

              The AWS-signed ARN of the IAM principal that requested the token.

          - `Azure object`

            Asserting party: the Azure subscription the organization is bound to.

            - `type: optional "azure"`

              default: azure

            - `subscription_id: string`

          - `Gcp object`

            Asserting party: the GCP project the organization is bound to.

            - `type: optional "gcp"`

              default: gcp

            - `project_number: string`

          - `Oidc object`

            Asserting party: a customer-registered OIDC federation issuer.

            - `type: optional "oidc"`

              default: oidc

            - `issuer: optional string or null`

              The federation issuer's URL. Null when the presented credential failed verification.

        - `ip_address: optional string or null`

        - `subject: optional string or null`

          The provider's verified identifier for the caller; its form depends on the provider.

        - `user_agent: optional string or null`

      - `AttestedDeviceActor object`

        An attested mobile device authenticated via Apple App Attest.

        - `type: optional "attested_device_actor"`

          default: attested_device_actor

        - `external_client_id: string`

        - `kid_hash: string`

        - `ip_address: optional string or null`

        - `user_agent: optional string or null`

    - `scan_id: string`

      Identifier of the security scan.

    - `verdict: "fail" or "pass" or "unknown" or 2 more`

      Verdict the scan produced.

      - `"fail"`

      - `"pass"`

      - `"unknown"`

      - `"unspecified"`

      - `"warn"`

    - `id: optional string`

      Unique identifier for the activity, e.g. `activity_abcd1234`.

    - `created_at: optional string`

      When this activity occurred.

      format: date-time

    - `organization_id: optional string or null`

      ID of the organization this activity is associated with.

    - `organization_uuid: optional string or null`

      Organization UUID where the activity occurred. Null when the activity is not tied to an organization (for example, login and logout events or calls to the Compliance API).

    - `skill_id: optional string or null`

      Identifier of the skill that was scanned.

    - `skill_name: optional string or null`

      Name of the skill that was scanned.

    - `skill_version: optional string or null`

      Version of the skill that was scanned.
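
The `verdict` field lends itself to a simple triage pass over a page of activities. A minimal sketch, assuming a policy in which every verdict other than `"pass"` deserves review; that policy, the helper name, and the sample scan IDs are hypothetical.

```python
SCAN_TYPE = "claude_skill_security_scan_completed"


def scans_needing_review(activities: list) -> list:
    """Hypothetical helper: return (scan_id, verdict) for scans that did not pass."""
    flagged = []
    for activity in activities:
        if activity.get("type") != SCAN_TYPE:
            continue  # Skip other activity types on the page.
        # Assumed policy: fail, warn, unknown, and unspecified all need review.
        if activity["verdict"] != "pass":
            flagged.append((activity["scan_id"], activity["verdict"]))
    return flagged


# Hypothetical page of activities.
page = [
    {"type": SCAN_TYPE, "scan_id": "scan_a", "verdict": "pass"},
    {"type": SCAN_TYPE, "scan_id": "scan_b", "verdict": "warn"},
    {"type": "claude_skill_enabled"},
]
print(scans_needing_review(page))  # prints [('scan_b', 'warn')]
```

Comparing against `"pass"` rather than listing the other verdicts means an inconclusive result is surfaced instead of silently accepted.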

  - `SlackWorkspaceClaimRevoked object`

    A Slack workspace or Enterprise Grid organization was disconnected from the organization for Claude in Slack.

    - `type: optional "slack_workspace_claim_revoked"`

      default: slack_workspace_claim_revoked

    - `actor: APIActor or UserActor or UnauthenticatedUserActor or 9 more`

      - `APIActor object`

        - `type: optional "api_actor"`

          default: api_actor

        - `api_key_id: string`

        - `ip_address: string`

        - `user_agent: string`

      - `UserActor object`

        - `type: optional "user_actor"`

          default: user_actor

        - `email_address: string`

          format: email

        - `ip_address: string`

        - `user_agent: string`

        - `user_id: string`

      - `UnauthenticatedUserActor object`

        - `type: optional "unauthenticated_user_actor"`

          default: unauthenticated_user_actor

        - `ip_address: string`

        - `user_agent: string`

        - `unauthenticated_email_address: optional string or null`

          format: email

      - `AnthropicActor object`

        - `type: optional "anthropic_actor"`

          default: anthropic_actor

        - `email_address: optional string or null`

          format: email

      - `SystemActor object`

        Automated background processing performed by Anthropic systems, acting
        without a user or customer credential.

        - `type: optional "system_actor"`

          default: system_actor

        - `service: optional string or null`

          Name of the automated process that performed the action, when known.

      - `AgentActor object`

        An agent acting under its own identity rather than a user's.

        - `type: optional "agent_actor"`

          default: agent_actor

        - `agent_id: string`

          The agent's ID, such as "cagt_01HX...".

      - `AdminAPIKeyActor object`

        - `type: optional "admin_api_key_actor"`

          default: admin_api_key_actor

        - `admin_api_key_id: string`

        - `ip_address: string`

        - `user_agent: string`

      - `ServiceAccountActor object`

        - `type: optional "service_account_actor"`

          default: service_account_actor

        - `ip_address: string`

        - `service_account_id: string`

        - `user_agent: string`

      - `ScimDirectorySyncActor object`

        - `type: optional "scim_directory_sync_actor"`

          default: scim_directory_sync_actor

        - `directory_id: string`

        - `workos_event_id: string`

        - `idp_connection_type: optional string or null`

      - `FederatedIdentityActor object`

        A federated external workload authenticated via a verified OIDC token.

        Carries the verified issuer, subject, and audience claims from the
        presented JWT.

        - `type: optional "federated_identity_actor"`

          default: federated_identity_actor

        - `issuer: string`

        - `subject: string`

        - `audience: optional array of string`

        - `ip_address: optional string or null`

        - `user_agent: optional string or null`

      - `FederatedActor object`

        An external identity asserted by a trusted provider — a cloud-provider
        gateway or a customer-registered federation issuer — acting without an
        Anthropic-provisioned account or service account.

        - `type: optional "federated_actor"`

          default: federated_actor

        - `provider: Aws or Azure or Gcp or Oidc`

          - `Aws object`

            Asserting party: the AWS account the organization is bound to.

            - `type: optional "aws"`

              default: aws

            - `account_id: string`

            - `signed_principal: string`

              The AWS-signed ARN of the IAM principal that requested the token.

          - `Azure object`

            Asserting party: the Azure subscription the organization is bound to.

            - `type: optional "azure"`

              default: azure

            - `subscription_id: string`

          - `Gcp object`

            Asserting party: the GCP project the organization is bound to.

            - `type: optional "gcp"`

              default: gcp

            - `project_number: string`

          - `Oidc object`

            Asserting party: a customer-registered OIDC federation issuer.

            - `type: optional "oidc"`

              default: oidc

            - `issuer: optional string or null`

              The federation issuer's URL. Null when the presented credential failed verification.

        - `ip_address: optional string or null`

        - `subject: optional string or null`

          The provider's verified identifier for the caller; its form depends on the provider.

        - `user_agent: optional string or null`

      - `AttestedDeviceActor object`

        An attested mobile device authenticated via Apple App Attest.

        - `type: optional "attested_device_actor"`

          default: attested_device_actor

        - `external_client_id: string`

        - `kid_hash: string`

        - `ip_address: optional string or null`

        - `user_agent: optional string or null`

    - `slack_team_id: string`

      Claim subject: a Slack team ID when `scope` is 'workspace', or an Enterprise Grid organization ID when `scope` is 'enterprise_grid'. Use the `scope` field to tell which, never the value's prefix: some legacy workspaces have E-prefixed team IDs.

    - `id: optional string`

      Unique identifier for the activity, e.g. 'activity_abcd1234'.

    - `created_at: optional string`

      When this activity occurred.

      format: date-time

    - `organization_id: optional string or null`

      ID of the organization this activity is associated with.

    - `organization_uuid: optional string or null`

      Organization UUID where the activity occurred. Null when the activity is not tied to an organization (for example, login and logout events or calls to the Compliance API).

    - `scope: optional string or null`

      What the revocation covers: 'workspace' for one Slack workspace, or 'enterprise_grid' for every workspace in a Slack Enterprise Grid organization.
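
Because `slack_team_id` holds one of two kinds of ID, a consumer has to branch on `scope` rather than on the ID's prefix. A minimal sketch, assuming each activity is already parsed into a `dict`; the function name `claim_subject`, its return labels, and the sample ID are hypothetical.

```python
def claim_subject(activity: dict) -> tuple[str, str]:
    """Return (kind, id) for a Slack claim activity (hypothetical helper)."""
    subject_id = activity["slack_team_id"]
    scope = activity.get("scope")  # optional and nullable
    if scope == "workspace":
        return ("slack_team", subject_id)
    if scope == "enterprise_grid":
        return ("enterprise_grid_org", subject_id)
    # No usable scope: report it as unknown instead of guessing from the prefix.
    return ("unknown", subject_id)


# An E-prefixed ID (made-up value) is still a team ID when scope says so.
legacy = {"slack_team_id": "E0EXAMPLE", "scope": "workspace"}
print(claim_subject(legacy))  # ('slack_team', 'E0EXAMPLE')
```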

  - `SlackWorkspaceClaimed object`

    A Slack workspace or Enterprise Grid organization was connected to the organization for Claude in Slack.

    - `type: optional "slack_workspace_claimed"`

      default: slack_workspace_claimed

    - `actor: APIActor or UserActor or UnauthenticatedUserActor or 9 more`

      - `APIActor object`

        - `type: optional "api_actor"`

          default: api_actor

        - `api_key_id: string`

        - `ip_address: string`

        - `user_agent: string`

      - `UserActor object`

        - `type: optional "user_actor"`

          default: user_actor

        - `email_address: string`

          format: email

        - `ip_address: string`

        - `user_agent: string`

        - `user_id: string`

      - `UnauthenticatedUserActor object`

        - `type: optional "unauthenticated_user_actor"`

          default: unauthenticated_user_actor

        - `ip_address: string`

        - `user_agent: string`

        - `unauthenticated_email_address: optional string or null`

          format: email

      - `AnthropicActor object`

        - `type: optional "anthropic_actor"`

          default: anthropic_actor

        - `email_address: optional string or null`

          format: email

      - `SystemActor object`

        Automated background processing performed by Anthropic systems, acting
        without a user or customer credential.

        - `type: optional "system_actor"`

          default: system_actor

        - `service: optional string or null`

          Name of the automated process that performed the action, when known.

      - `AgentActor object`

        An agent acting under its own identity rather than a user's.

        - `type: optional "agent_actor"`

          default: agent_actor

        - `agent_id: string`

          The agent's ID, such as "cagt_01HX...".

      - `AdminAPIKeyActor object`

        - `type: optional "admin_api_key_actor"`

          default: admin_api_key_actor

        - `admin_api_key_id: string`

        - `ip_address: string`

        - `user_agent: string`

      - `ServiceAccountActor object`

        - `type: optional "service_account_actor"`

          default: service_account_actor

        - `ip_address: string`

        - `service_account_id: string`

        - `user_agent: string`

      - `ScimDirectorySyncActor object`

        - `type: optional "scim_directory_sync_actor"`

          default: scim_directory_sync_actor

        - `directory_id: string`

        - `workos_event_id: string`

        - `idp_connection_type: optional string or null`

      - `FederatedIdentityActor object`

        A federated external workload authenticated via a verified OIDC token.

        Carries the verified issuer, subject, and audience claims from the
        presented JWT.

        - `type: optional "federated_identity_actor"`

          default: federated_identity_actor

        - `issuer: string`

        - `subject: string`

        - `audience: optional array of string`

        - `ip_address: optional string or null`

        - `user_agent: optional string or null`

      - `FederatedActor object`

        An external identity asserted by a trusted provider — a cloud-provider
        gateway or a customer-registered federation issuer — acting without an
        Anthropic-provisioned account or service account.

        - `type: optional "federated_actor"`

          default: federated_actor

        - `provider: Aws or Azure or Gcp or Oidc`

          - `Aws object`

            Asserting party: the AWS account the organization is bound to.

            - `type: optional "aws"`

              default: aws

            - `account_id: string`

            - `signed_principal: string`

              The AWS-signed ARN of the IAM principal that requested the token.

          - `Azure object`

            Asserting party: the Azure subscription the organization is bound to.

            - `type: optional "azure"`

              default: azure

            - `subscription_id: string`

          - `Gcp object`

            Asserting party: the GCP project the organization is bound to.

            - `type: optional "gcp"`

              default: gcp

            - `project_number: string`

          - `Oidc object`

            Asserting party: a customer-registered OIDC federation issuer.

            - `type: optional "oidc"`

              default: oidc

            - `issuer: optional string or null`

              The federation issuer's URL. Null when the presented credential failed verification.

        - `ip_address: optional string or null`

        - `subject: optional string or null`

          The provider's verified identifier for the caller; its form depends on the provider.

        - `user_agent: optional string or null`

      - `AttestedDeviceActor object`

        An attested mobile device authenticated via Apple App Attest.

        - `type: optional "attested_device_actor"`

          default: attested_device_actor

        - `external_client_id: string`

        - `kid_hash: string`

        - `ip_address: optional string or null`

        - `user_agent: optional string or null`

    - `slack_team_id: string`

      Claim subject: a Slack team ID when `scope` is 'workspace', or an Enterprise Grid organization ID when `scope` is 'enterprise_grid'. Use the `scope` field to tell which, never the value's prefix: some legacy workspaces have E-prefixed team IDs.

    - `id: optional string`

      Unique identifier for the activity, e.g. 'activity_abcd1234'.

    - `created_at: optional string`

      When this activity occurred.

      format: date-time

    - `organization_id: optional string or null`

      ID of the organization this activity is associated with.

    - `organization_uuid: optional string or null`

      Organization UUID where the activity occurred. Null when the activity is not tied to an organization (for example, login and logout events or calls to the Compliance API).

    - `scope: optional string or null`

      What the claim covers: 'workspace' for one Slack workspace, or 'enterprise_grid' for every workspace in a Slack Enterprise Grid organization.
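
The `actor` field is a union distinguished by `type`, and `FederatedActor` nests a second union in `provider`. One possible way to reduce any actor to a display label is sketched here. The field names come from the schema, but the choice of which field identifies each variant, the label format, and the name `actor_label` are assumptions.

```python
# Assumption: the field picked as the identifier for each actor variant.
ACTOR_ID_FIELDS = {
    "api_actor": "api_key_id",
    "user_actor": "user_id",
    "unauthenticated_user_actor": "unauthenticated_email_address",
    "anthropic_actor": "email_address",
    "system_actor": "service",
    "agent_actor": "agent_id",
    "admin_api_key_actor": "admin_api_key_id",
    "service_account_actor": "service_account_id",
    "scim_directory_sync_actor": "directory_id",
    "attested_device_actor": "external_client_id",
}

# Assumption: the field picked to name the asserting party for each provider.
PROVIDER_ID_FIELDS = {
    "aws": "account_id",
    "azure": "subscription_id",
    "gcp": "project_number",
    "oidc": "issuer",
}


def actor_label(actor: dict) -> str:
    """Build a short label for an actor object (hypothetical helper)."""
    actor_type = actor.get("type") or "unknown"
    if actor_type == "federated_identity_actor":
        # An OIDC subject is only unique within its issuer, so keep both.
        return f"{actor_type}:{actor['issuer']}:{actor['subject']}"
    if actor_type == "federated_actor":
        provider = actor["provider"]
        provider_type = provider.get("type") or "unknown"
        field = PROVIDER_ID_FIELDS.get(provider_type)
        party = provider.get(field) if field else None
        subject = actor.get("subject")
        return f"{actor_type}:{provider_type}:{party or '-'}:{subject or '-'}"
    # Missing, null, or unrecognized identifiers fall back to "-".
    field = ACTOR_ID_FIELDS.get(actor_type)
    value = actor.get(field) if field else None
    return f"{actor_type}:{value or '-'}"


print(actor_label({"type": "system_actor", "service": None}))  # system_actor:-
```

Falling back to `-` keeps the helper from raising on nullable fields such as `service` or the OIDC `issuer`.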

  - `SocialLoginSucceeded object`

    A user successfully signed in with a social identity provider (Google, Apple, or Microsoft).

    - `type: optional "social_login_succeeded"`

      default: social_login_succeeded

    - `actor: APIActor or UserActor or UnauthenticatedUserActor or 9 more`

      - `APIActor object`

        - `type: optional "api_actor"`

          default: api_actor

        - `api_key_id: string`

        - `ip_address: string`

        - `user_agent: string`

      - `UserActor object`

        - `type: optional "user_actor"`

          default: user_actor

        - `email_address: string`

          format: email

        - `ip_address: string`

        - `user_agent: string`

        - `user_id: string`

      - `UnauthenticatedUserActor object`

        - `type: optional "unauthenticated_user_actor"`

          default: unauthenticated_user_actor

        - `ip_address: string`

        - `user_agent: string`

        - `unauthenticated_email_address: optional string or null`

          format: email

      - `AnthropicActor object`

        - `type: optional "anthropic_actor"`

          default: anthropic_actor

        - `email_address: optional string or null`

          format: email

      - `SystemActor object`

        Automated background processing performed by Anthropic systems, acting
        without a user or customer credential.

        - `type: optional "system_actor"`

          default: system_actor

        - `service: optional string or null`

          Name of the automated process that performed the action, when known.

      - `AgentActor object`

        An agent acting under its own identity rather than a user's.

        - `type: optional "agent_actor"`

          default: agent_actor

        - `agent_id: string`

          The agent's ID, such as "cagt_01HX...".

      - `AdminAPIKeyActor object`

        - `type: optional "admin_api_key_actor"`

          default: admin_api_key_actor

        - `admin_api_key_id: string`

        - `ip_address: string`

        - `user_agent: string`

      - `ServiceAccountActor object`

        - `type: optional "service_account_actor"`

          default: service_account_actor

        - `ip_address: string`

        - `service_account_id: string`

        - `user_agent: string`

      - `ScimDirectorySyncActor object`

        - `type: optional "scim_directory_sync_actor"`

          default: scim_directory_sync_actor

        - `directory_id: string`

        - `workos_event_id: string`

        - `idp_connection_type: optional string or null`

      - `FederatedIdentityActor object`

        A federated external workload authenticated via a verified OIDC token.

        Carries the verified issuer, subject, and audience claims from the
        presented JWT.

        - `type: optional "federated_identity_actor"`

          default: federated_identity_actor

        - `issuer: string`

        - `subject: string`

        - `audience: optional array of string`

        - `ip_address: optional string or null`

        - `user_agent: optional string or null`

      - `FederatedActor object`

        An external identity asserted by a trusted provider — a cloud-provider
        gateway or a customer-registered federation issuer — acting without an
        Anthropic-provisioned account or service account.

        - `type: optional "federated_actor"`

          default: federated_actor

        - `provider: Aws or Azure or Gcp or Oidc`

          - `Aws object`

            Asserting party: the AWS account the organization is bound to.

            - `type: optional "aws"`

              default: aws

            - `account_id: string`

            - `signed_principal: string`

              The AWS-signed ARN of the IAM principal that requested the token.

          - `Azure object`

            Asserting party: the Azure subscription the organization is bound to.

            - `type: optional "azure"`

              default: azure

            - `subscription_id: string`

          - `Gcp object`

            Asserting party: the GCP project the organization is bound to.

            - `type: optional "gcp"`

              default: gcp

            - `project_number: string`

          - `Oidc object`

            Asserting party: a customer-registered OIDC federation issuer.

            - `type: optional "oidc"`

              default: oidc

            - `issuer: optional string or null`

              The federation issuer's URL. Null when the presented credential failed verification.

        - `ip_address: optional string or null`

        - `subject: optional string or null`

          The provider's verified identifier for the caller; its form depends on the provider.

        - `user_agent: optional string or null`

      - `AttestedDeviceActor object`

        An attested mobile device authenticated via Apple App Attest.

        - `type: optional "attested_device_actor"`

          default: attested_device_actor

        - `external_client_id: string`

        - `kid_hash: string`

        - `ip_address: optional string or null`

        - `user_agent: optional string or null`

    - `provider: "apple" or "google" or "microsoft" or "unspecified"`

      The social identity provider the user signed in with: "google", "apple", or "microsoft". The value can also be "unspecified".

      - `"apple"`

      - `"google"`

      - `"microsoft"`

      - `"unspecified"`

    - `id: optional string`

      Unique identifier for the activity, e.g. 'activity_abcd1234'.

    - `auth_method: optional "social" or "unspecified" or null`

      The method the user used to authenticate. May be absent on activities recorded before this field was introduced.

      - `"social"`

      - `"unspecified"`

    - `created_at: optional string`

      When this activity occurred.

      format: date-time

    - `mfa_method: optional "not_used" or "unspecified" or null`

      The second authentication factor used during this login, if any. `null` when this event does not record the second-factor status. That happens, for example, when authentication was delegated to an external identity provider and any second factor is not visible to Anthropic, or when this event is one step of a multistep login whose MFA is reported on another activity. May be absent on activities recorded before this field was introduced.

      - `"not_used"`

      - `"unspecified"`

    - `organization_id: optional string or null`

      ID of the organization this activity is associated with.

    - `organization_uuid: optional string or null`

      Organization UUID where the activity occurred. Null when the activity is not tied to an organization (for example, login and logout events or calls to the Compliance API).
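
For `mfa_method`, a missing key and a `null` value mean different things, and neither says that the login skipped a second factor. A minimal sketch that keeps the cases apart; the name `mfa_status` and its return labels are hypothetical.

```python
def mfa_status(activity: dict) -> str:
    """Classify mfa_method on a social_login_succeeded activity (hypothetical helper)."""
    if "mfa_method" not in activity:
        # The activity may predate the field.
        return "field_absent"
    method = activity["mfa_method"]
    if method is None:
        # Status is not recorded on this event (e.g. delegated to an external IdP).
        return "not_recorded"
    if method == "not_used":
        return "not_used"
    # Covers "unspecified" and any value this sketch does not recognize.
    return "unclassified"


print(mfa_status({"type": "social_login_succeeded", "mfa_method": None}))  # not_recorded
```

Checking `"mfa_method" not in activity` before reading the value matters because `dict.get` returns `None` for both an absent key and a `null` value.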

  - `StepUpAuthenticationFailed object`

    An additional identity check failed.

    - `type: optional "step_up_authentication_failed"`

      default: step_up_authentication_failed

    - `actor: APIActor or UserActor or UnauthenticatedUserActor or 9 more`

      - `APIActor object`

        - `type: optional "api_actor"`

          default: api_actor

        - `api_key_id: string`

        - `ip_address: string`

        - `user_agent: string`

      - `UserActor object`

        - `type: optional "user_actor"`

          default: user_actor

        - `email_address: string`

          format: email

        - `ip_address: string`

        - `user_agent: string`

        - `user_id: string`

      - `UnauthenticatedUserActor object`

        - `type: optional "unauthenticated_user_actor"`

          default: unauthenticated_user_actor

        - `ip_address: string`

        - `user_agent: string`

        - `unauthenticated_email_address: optional string or null`

          format: email

      - `AnthropicActor object`

        - `type: optional "anthropic_actor"`

          default: anthropic_actor

        - `email_address: optional string or null`

          format: email

      - `SystemActor object`

        Automated background processing performed by Anthropic systems, acting
        without a user or customer credential.

        - `type: optional "system_actor"`

          default: system_actor

        - `service: optional string or null`

          Name of the automated process that performed the action, when known.

      - `AgentActor object`

        An agent acting under its own identity rather than a user's.

        - `type: optional "agent_actor"`

          default: agent_actor

        - `agent_id: string`

          The agent's ID, such as "cagt_01HX...".

      - `AdminAPIKeyActor object`

        - `type: optional "admin_api_key_actor"`

          default: admin_api_key_actor

        - `admin_api_key_id: string`

        - `ip_address: string`

        - `user_agent: string`

      - `ServiceAccountActor object`

        - `type: optional "service_account_actor"`

          default: service_account_actor

        - `ip_address: string`

        - `service_account_id: string`

        - `user_agent: string`

      - `ScimDirectorySyncActor object`

        - `type: optional "scim_directory_sync_actor"`

          default: scim_directory_sync_actor

        - `directory_id: string`

        - `workos_event_id: string`

        - `idp_connection_type: optional string or null`

      - `FederatedIdentityActor object`

        A federated external workload authenticated via a verified OIDC token.

        Carries the verified issuer, subject, and audience claims from the
        presented JWT.

        - `type: optional "federated_identity_actor"`

          default: federated_identity_actor

        - `issuer: string`

        - `subject: string`

        - `audience: optional array of string`

        - `ip_address: optional string or null`

        - `user_agent: optional string or null`

      - `FederatedActor object`

        An external identity asserted by a trusted provider — a cloud-provider
        gateway or a customer-registered federation issuer — acting without an
        Anthropic-provisioned account or service account.

        - `type: optional "federated_actor"`

          default: federated_actor

        - `provider: Aws or Azure or Gcp or Oidc`

          - `Aws object`

            Asserting party: the AWS account the organization is bound to.

            - `type: optional "aws"`

              default: aws

            - `account_id: string`

            - `signed_principal: string`

              The AWS-signed ARN of the IAM principal that requested the token.

          - `Azure object`

            Asserting party: the Azure subscription the organization is bound to.

            - `type: optional "azure"`

              default: azure

            - `subscription_id: string`

          - `Gcp object`

            Asserting party: the GCP project the organization is bound to.

            - `type: optional "gcp"`

              default: gcp

            - `project_number: string`

          - `Oidc object`

            Asserting party: a customer-registered OIDC federation issuer.

            - `type: optional "oidc"`

              default: oidc

            - `issuer: optional string or null`

              The federation issuer's URL. Null when the presented credential failed verification.

        - `ip_address: optional string or null`

        - `subject: optional string or null`

          The provider's verified identifier for the caller; its form depends on the provider.

        - `user_agent: optional string or null`

      - `AttestedDeviceActor object`

        An attested mobile device authenticated via Apple App Attest.

        - `type: optional "attested_device_actor"`

          default: attested_device_actor

        - `external_client_id: string`

        - `kid_hash: string`

        - `ip_address: optional string or null`

        - `user_agent: optional string or null`

    - `method: "device_key" or "unspecified" or "webauthn"`

      The verification method the user attempted.

      - `"device_key"`

      - `"unspecified"`

      - `"webauthn"`

    - `reason: "challenge_rejected" or "unspecified" or "verification_failed"`

      Why the attempt failed.

      - `"challenge_rejected"`

      - `"unspecified"`

      - `"verification_failed"`

    - `id: optional string`

      Unique identifier for the activity, e.g. 'activity_abcd1234'.

    - `created_at: optional string`

      When this activity occurred.

      format: date-time

    - `organization_id: optional string or null`

      ID of the organization this activity is associated with.

    - `organization_uuid: optional string or null`

      Organization UUID where the activity occurred. Null when the activity is not tied to an organization (for example, login and logout events or calls to the Compliance API).

    - `trusted_device_id: optional string or null`

      Identifier of the trusted device the attempt referenced, e.g. "tdev_...". Present only when `method` is `"device_key"`.
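
The `method`, `reason`, and `trusted_device_id` fields are enough to summarize failed checks. A minimal sketch, assuming the activities are already fetched and parsed and that `type` is populated on each one; the name `summarize_step_up_failures` and the sample values are hypothetical.

```python
from collections import Counter


def summarize_step_up_failures(activities: list[dict]) -> tuple[Counter, Counter]:
    """Count failures by (method, reason) and by trusted device (hypothetical helper)."""
    by_cause: Counter = Counter()
    by_device: Counter = Counter()
    for activity in activities:
        # Assumption: `type` is present; other activity types are skipped.
        if activity.get("type") != "step_up_authentication_failed":
            continue
        by_cause[(activity["method"], activity["reason"])] += 1
        # Only device key attempts carry a trusted device ID.
        device_id = activity.get("trusted_device_id")
        if device_id is not None:
            by_device[device_id] += 1
    return by_cause, by_device


# Made-up activities, trimmed to the fields this sketch reads.
sample = [
    {"type": "step_up_authentication_failed", "method": "webauthn",
     "reason": "verification_failed"},
    {"type": "step_up_authentication_failed", "method": "device_key",
     "reason": "challenge_rejected", "trusted_device_id": "tdev_example"},
]
causes, devices = summarize_step_up_failures(sample)
print(devices["tdev_example"])  # 1
```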

  - `StepUpAuthenticationSucceeded object`

    The user completed an additional identity check to confirm a sensitive action.

    - `type: optional "step_up_authentication_succeeded"`

      default: step_up_authentication_succeeded

    - `actor: APIActor or UserActor or UnauthenticatedUserActor or 9 more`

      - `APIActor object`

        - `type: optional "api_actor"`

          default: api_actor

        - `api_key_id: string`

        - `ip_address: string`

        - `user_agent: string`

      - `UserActor object`

        - `type: optional "user_actor"`

          default: user_actor

        - `email_address: string`

          format: email

        - `ip_address: string`

        - `user_agent: string`

        - `user_id: string`

      - `UnauthenticatedUserActor object`

        - `type: optional "unauthenticated_user_actor"`

          default: unauthenticated_user_actor

        - `ip_address: string`

        - `user_agent: string`

        - `unauthenticated_email_address: optional string or null`

          format: email

      - `AnthropicActor object`

        - `type: optional "anthropic_actor"`

          default: anthropic_actor

        - `email_address: optional string or null`

          format: email

      - `SystemActor object`

        Automated background processing performed by Anthropic systems, acting
        without a user or customer credential.

        - `type: optional "system_actor"`

          default: system_actor

        - `service: optional string or null`

          Name of the automated process that performed the action, when known.

      - `AgentActor object`

        An agent acting under its own identity rather than a user's.

        - `type: optional "agent_actor"`

          default: agent_actor

        - `agent_id: string`

          The agent's ID, such as "cagt_01HX...".

      - `AdminAPIKeyActor object`

        - `type: optional "admin_api_key_actor"`

          default: admin_api_key_actor

        - `admin_api_key_id: string`

        - `ip_address: string`

        - `user_agent: string`

      - `ServiceAccountActor object`

        - `type: optional "service_account_actor"`

          default: service_account_actor

        - `ip_address: string`

        - `service_account_id: string`

        - `user_agent: string`

      - `ScimDirectorySyncActor object`

        - `type: optional "scim_directory_sync_actor"`

          default: scim_directory_sync_actor

        - `directory_id: string`

        - `workos_event_id: string`

        - `idp_connection_type: optional string or null`

      - `FederatedIdentityActor object`

        A federated external workload authenticated via a verified OIDC token.

        Carries the verified issuer, subject, and audience claims from the
        presented JWT.

        - `type: optional "federated_identity_actor"`

          default: federated_identity_actor

        - `issuer: string`

        - `subject: string`

        - `audience: optional array of string`

        - `ip_address: optional string or null`

        - `user_agent: optional string or null`

      - `FederatedActor object`

        An external identity asserted by a trusted provider — a cloud-provider
        gateway or a customer-registered federation issuer — acting without an
        Anthropic-provisioned account or service account.

        - `type: optional "federated_actor"`

          default: federated_actor

        - `provider: Aws or Azure or Gcp or Oidc`

          - `Aws object`

            Asserting party: the AWS account the organization is bound to.

            - `type: optional "aws"`

              default: aws

            - `account_id: string`

            - `signed_principal: string`

              The AWS-signed ARN of the IAM principal that requested the token.

          - `Azure object`

            Asserting party: the Azure subscription the organization is bound to.

            - `type: optional "azure"`

              default: azure

            - `subscription_id: string`

          - `Gcp object`

            Asserting party: the GCP project the organization is bound to.

            - `type: optional "gcp"`

              default: gcp

            - `project_number: string`

          - `Oidc object`

            Asserting party: a customer-registered OIDC federation issuer.

            - `type: optional "oidc"`

              default: oidc

            - `issuer: optional string or null`

              The federation issuer's URL. Null when the presented credential failed verification.

        - `ip_address: optional string or null`

        - `subject: optional string or null`

          The provider's verified identifier for the caller; its form depends on the provider.

        - `user_agent: optional string or null`

      - `AttestedDeviceActor object`

        An attested mobile device authenticated via Apple App Attest.

        - `type: optional "attested_device_actor"`

          default: attested_device_actor

        - `external_client_id: string`

        - `kid_hash: string`

        - `ip_address: optional string or null`

        - `user_agent: optional string or null`

    - `method: "device_key" or "unspecified" or "webauthn"`

      The verification method the user completed.

      - `"device_key"`

      - `"unspecified"`

      - `"webauthn"`

    - `id: optional string`

      Unique identifier for the activity, e.g. 'activity_abcd1234'.

    - `created_at: optional string`

      When this activity occurred.

      format: date-time

    - `organization_id: optional string or null`

      ID of the organization this activity is associated with.

    - `organization_uuid: optional string or null`

      Organization UUID where the activity occurred. Null when the activity is not tied to an organization (for example, login and logout events or calls to the Compliance API).

    - `trusted_device_id: optional string or null`

      Identifier of the trusted device used, e.g. "tdev_...". Present only when `method` is `"device_key"`.
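
The listed fields do not link a successful check to earlier failed ones, but a consumer could correlate them by `actor.user_id` and `created_at`. A rough sketch under that assumption; the name `failures_before_success` and the 10-minute window are hypothetical, and timestamps are assumed to be ISO 8601 strings with a UTC offset or a trailing `Z`.

```python
from collections import defaultdict
from datetime import datetime, timedelta

FAILED = "step_up_authentication_failed"
SUCCEEDED = "step_up_authentication_succeeded"


def parse_time(value: str) -> datetime:
    # Assumption: ISO 8601 input; "Z" is rewritten for Python versions before 3.11.
    return datetime.fromisoformat(value.replace("Z", "+00:00"))


def failures_before_success(
    activities: list[dict], window: timedelta = timedelta(minutes=10)
) -> list[tuple[str, int]]:
    """For each success, count that user's recent failures (hypothetical helper)."""
    # Keep only timestamped step-up events performed by a user.
    events = [
        a for a in activities
        if a.get("type") in (FAILED, SUCCEEDED)
        and a.get("created_at")
        and a["actor"].get("type") == "user_actor"
    ]
    events.sort(key=lambda a: parse_time(a["created_at"]))

    pending: dict[str, list[datetime]] = defaultdict(list)
    results = []
    for event in events:
        user_id = event["actor"]["user_id"]
        when = parse_time(event["created_at"])
        if event["type"] == FAILED:
            pending[user_id].append(when)
        else:
            # A success clears the user's pending failures after counting them.
            earlier = pending.pop(user_id, [])
            results.append((user_id, sum(1 for t in earlier if when - t <= window)))
    return results
```

Sorting by `created_at` first means the result does not depend on the order in which pages were collected.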

  - `StepUpCredentialEnrolled object`

    A user enrolled a passkey for confirming sensitive actions on their account.

    - `type: optional "step_up_credential_enrolled"`

      default: step_up_credential_enrolled

    - `actor: APIActor or UserActor or UnauthenticatedUserActor or 9 more`

      - `APIActor object`

        - `type: optional "api_actor"`

          default: api_actor

        - `api_key_id: string`

        - `ip_address: string`

        - `user_agent: string`

      - `UserActor object`

        - `type: optional "user_actor"`

          default: user_actor

        - `email_address: string`

          format: email

        - `ip_address: string`

        - `user_agent: string`

        - `user_id: string`

      - `UnauthenticatedUserActor object`

        - `type: optional "unauthenticated_user_actor"`

          default: unauthenticated_user_actor

        - `ip_address: string`

        - `user_agent: string`

        - `unauthenticated_email_address: optional string or null`

          format: email

      - `AnthropicActor object`

        - `type: optional "anthropic_actor"`

          default: anthropic_actor

        - `email_address: optional string or null`

          format: email

      - `SystemActor object`

        Automated background processing performed by Anthropic systems, acting
        without a user or customer credential.

        - `type: optional "system_actor"`

          default: system_actor

        - `service: optional string or null`

          Name of the automated process that performed the action, when known.

      - `AgentActor object`

        An agent acting under its own identity rather than a user's.

        - `type: optional "agent_actor"`

          default: agent_actor

        - `agent_id: string`

          The agent's ID, such as "cagt_01HX...".

      - `AdminAPIKeyActor object`

        - `type: optional "admin_api_key_actor"`

          default: admin_api_key_actor

        - `admin_api_key_id: string`

        - `ip_address: string`

        - `user_agent: string`

      - `ServiceAccountActor object`

        - `type: optional "service_account_actor"`

          default: service_account_actor

        - `ip_address: string`

        - `service_account_id: string`

        - `user_agent: string`

      - `ScimDirectorySyncActor object`

        - `type: optional "scim_directory_sync_actor"`

          default: scim_directory_sync_actor

        - `directory_id: string`

        - `workos_event_id: string`

        - `idp_connection_type: optional string or null`

      - `FederatedIdentityActor object`

        A federated external workload authenticated via a verified OIDC token.

        Carries the verified issuer, subject, and audience claims from the
        presented JWT.

        - `type: optional "federated_identity_actor"`

          default: federated_identity_actor

        - `issuer: string`

        - `subject: string`

        - `audience: optional array of string`

        - `ip_address: optional string or null`

        - `user_agent: optional string or null`

      - `FederatedActor object`

        An external identity asserted by a trusted provider — a cloud-provider
        gateway or a customer-registered federation issuer — acting without an
        Anthropic-provisioned account or service account.

        - `type: optional "federated_actor"`

          default: federated_actor

        - `provider: Aws or Azure or Gcp or Oidc`

          - `Aws object`

            Asserting party: the AWS account the organization is bound to.

            - `type: optional "aws"`

              default: aws

            - `account_id: string`

            - `signed_principal: string`

              The AWS-signed ARN of the IAM principal that requested the token.

          - `Azure object`

            Asserting party: the Azure subscription the organization is bound to.

            - `type: optional "azure"`

              default: azure

            - `subscription_id: string`

          - `Gcp object`

            Asserting party: the GCP project the organization is bound to.

            - `type: optional "gcp"`

              default: gcp

            - `project_number: string`

          - `Oidc object`

            Asserting party: a customer-registered OIDC federation issuer.

            - `type: optional "oidc"`

              default: oidc

            - `issuer: optional string or null`

              The federation issuer's URL. Null when the presented credential failed verification.

        - `ip_address: optional string or null`

        - `subject: optional string or null`

          The provider's verified identifier for the caller; its form depends on the provider.

        - `user_agent: optional string or null`

      - `AttestedDeviceActor object`

        An attested mobile device authenticated via Apple App Attest.

        - `type: optional "attested_device_actor"`

          default: attested_device_actor

        - `external_client_id: string`

        - `kid_hash: string`

        - `ip_address: optional string or null`

        - `user_agent: optional string or null`

    - `credential_id: string`

      Identifier of the enrolled credential, e.g. "sucr_...".

    - `id: optional string`

      Unique identifier for the activity, e.g. "activity_abcd1234".

    - `created_at: optional string`

      When this activity occurred.

      format: date-time

    - `organization_id: optional string or null`

      ID of the organization this activity is associated with.

    - `organization_uuid: optional string or null`

      UUID of the organization where the activity occurred. Null when the activity is not tied to an organization (for example, login and logout events or calls to the Compliance API).
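
    When the actor is a `FederatedActor`, the fields of `provider` depend on the asserting party. This minimal sketch shows one way to tell the four variants apart. Because the schema marks `type` as optional, it checks each variant's required fields instead. The helper `describeProvider`, its label format, and the sample values are illustrative assumptions, not part of the API.

    ```typescript
    // Shapes transcribed from the `provider` schema.
    type Provider =
      | { type?: "aws"; account_id: string; signed_principal: string }
      | { type?: "azure"; subscription_id: string }
      | { type?: "gcp"; project_number: string }
      | { type?: "oidc"; issuer?: string | null };

    // Hypothetical helper: builds a short label for the asserting party.
    function describeProvider(p: Provider): string {
      if ("signed_principal" in p) return `aws:${p.account_id} (${p.signed_principal})`;
      if ("subscription_id" in p) return `azure:${p.subscription_id}`;
      if ("project_number" in p) return `gcp:${p.project_number}`;
      // Only the OIDC variant remains; a null issuer means verification failed.
      if (p.issuer === null) return "oidc:verification failed";
      return `oidc:${p.issuer ?? "issuer not recorded"}`;
    }

    // Placeholder value, not real activity data.
    const providerLabel = describeProvider({ type: "gcp", project_number: "123456789012" });
    // providerLabel is "gcp:123456789012"
    ```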

  - `StepUpCredentialRevoked object`

    A passkey for confirming sensitive actions was removed from a user's account.

    - `type: optional "step_up_credential_revoked"`

      default: step_up_credential_revoked

    - `actor: APIActor or UserActor or UnauthenticatedUserActor or 9 more`

      - `APIActor object`

        - `type: optional "api_actor"`

          default: api_actor

        - `api_key_id: string`

        - `ip_address: string`

        - `user_agent: string`

      - `UserActor object`

        - `type: optional "user_actor"`

          default: user_actor

        - `email_address: string`

          format: email

        - `ip_address: string`

        - `user_agent: string`

        - `user_id: string`

      - `UnauthenticatedUserActor object`

        - `type: optional "unauthenticated_user_actor"`

          default: unauthenticated_user_actor

        - `ip_address: string`

        - `user_agent: string`

        - `unauthenticated_email_address: optional string or null`

          format: email

      - `AnthropicActor object`

        - `type: optional "anthropic_actor"`

          default: anthropic_actor

        - `email_address: optional string or null`

          format: email

      - `SystemActor object`

        Automated background processing performed by Anthropic systems, acting
        without a user or customer credential.

        - `type: optional "system_actor"`

          default: system_actor

        - `service: optional string or null`

          Name of the automated process that performed the action, when known.

      - `AgentActor object`

        An agent acting under its own identity rather than a user's.

        - `type: optional "agent_actor"`

          default: agent_actor

        - `agent_id: string`

          The agent's ID, such as "cagt_01HX...".

      - `AdminAPIKeyActor object`

        - `type: optional "admin_api_key_actor"`

          default: admin_api_key_actor

        - `admin_api_key_id: string`

        - `ip_address: string`

        - `user_agent: string`

      - `ServiceAccountActor object`

        - `type: optional "service_account_actor"`

          default: service_account_actor

        - `ip_address: string`

        - `service_account_id: string`

        - `user_agent: string`

      - `ScimDirectorySyncActor object`

        - `type: optional "scim_directory_sync_actor"`

          default: scim_directory_sync_actor

        - `directory_id: string`

        - `workos_event_id: string`

        - `idp_connection_type: optional string or null`

      - `FederatedIdentityActor object`

        A federated external workload authenticated via a verified OIDC token.

        Carries the verified issuer, subject, and audience claims from the
        presented JWT.

        - `type: optional "federated_identity_actor"`

          default: federated_identity_actor

        - `issuer: string`

        - `subject: string`

        - `audience: optional array of string`

        - `ip_address: optional string or null`

        - `user_agent: optional string or null`

      - `FederatedActor object`

        An external identity asserted by a trusted provider — a cloud-provider
        gateway or a customer-registered federation issuer — acting without an
        Anthropic-provisioned account or service account.

        - `type: optional "federated_actor"`

          default: federated_actor

        - `provider: Aws or Azure or Gcp or Oidc`

          - `Aws object`

            Asserting party: the AWS account the organization is bound to.

            - `type: optional "aws"`

              default: aws

            - `account_id: string`

            - `signed_principal: string`

              The AWS-signed ARN of the IAM principal that requested the token.

          - `Azure object`

            Asserting party: the Azure subscription the organization is bound to.

            - `type: optional "azure"`

              default: azure

            - `subscription_id: string`

          - `Gcp object`

            Asserting party: the GCP project the organization is bound to.

            - `type: optional "gcp"`

              default: gcp

            - `project_number: string`

          - `Oidc object`

            Asserting party: a customer-registered OIDC federation issuer.

            - `type: optional "oidc"`

              default: oidc

            - `issuer: optional string or null`

              The federation issuer's URL. Null when the presented credential failed verification.

        - `ip_address: optional string or null`

        - `subject: optional string or null`

          The provider's verified identifier for the caller; its form depends on the provider.

        - `user_agent: optional string or null`

      - `AttestedDeviceActor object`

        An attested mobile device authenticated via Apple App Attest.

        - `type: optional "attested_device_actor"`

          default: attested_device_actor

        - `external_client_id: string`

        - `kid_hash: string`

        - `ip_address: optional string or null`

        - `user_agent: optional string or null`

    - `credential_id: string`

      Identifier of the removed credential, e.g. "sucr_...".

    - `id: optional string`

      Unique identifier for the activity, e.g. "activity_abcd1234".

    - `created_at: optional string`

      When this activity occurred.

      format: date-time

    - `organization_id: optional string or null`

      ID of the organization this activity is associated with.

    - `organization_uuid: optional string or null`

      UUID of the organization where the activity occurred. Null when the activity is not tied to an organization (for example, login and logout events or calls to the Compliance API).
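
    The twelve `actor` variants don't share one identifying field, so reporting who removed a passkey usually means looking up a field by `actor.type`. A minimal sketch follows. The choice of field per variant, the helpers `actorLabel` and `describeRevocation`, and the sample IDs are this example's own.

    ```typescript
    interface Actor {
      type?: string;
      [field: string]: unknown;
    }

    // Only the fields used here are transcribed from the schema.
    interface StepUpCredentialRevoked {
      type?: "step_up_credential_revoked";
      actor: Actor;
      credential_id: string;
    }

    // The field this sketch uses to label each actor variant.
    // anthropic_actor is left out because its email_address is always null.
    const ACTOR_ID_FIELD: Record<string, string | undefined> = {
      api_actor: "api_key_id",
      user_actor: "user_id",
      unauthenticated_user_actor: "unauthenticated_email_address",
      system_actor: "service",
      agent_actor: "agent_id",
      admin_api_key_actor: "admin_api_key_id",
      service_account_actor: "service_account_id",
      scim_directory_sync_actor: "directory_id",
      federated_identity_actor: "subject",
      federated_actor: "subject",
      attested_device_actor: "external_client_id",
    };

    // Hypothetical helper: "type:id", or just the type when the field is null or absent.
    function actorLabel(actor: Actor): string {
      const kind = actor.type ?? "unknown_actor";
      const field = ACTOR_ID_FIELD[kind];
      const value = field === undefined ? undefined : actor[field];
      return typeof value === "string" ? `${kind}:${value}` : kind;
    }

    // Hypothetical helper: one audit line per revocation.
    function describeRevocation(a: StepUpCredentialRevoked): string {
      return `${a.credential_id} removed by ${actorLabel(a.actor)}`;
    }

    // Placeholder IDs, not real activity data.
    const auditLine = describeRevocation({
      actor: { type: "user_actor", user_id: "example-user" },
      credential_id: "sucr_example",
    });
    // auditLine is "sucr_example removed by user_actor:example-user"
    ```

    Falling back to the bare type covers variants whose identifying field is nullable, such as `service` on `SystemActor`.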

  - `SubscriptionCancellationScheduled object`

    A subscription cancellation was scheduled for the end of the billing period.

    - `type: optional "subscription_cancellation_scheduled"`

      default: subscription_cancellation_scheduled

    - `actor: APIActor or UserActor or UnauthenticatedUserActor or 9 more`

      - `APIActor object`

        - `type: optional "api_actor"`

          default: api_actor

        - `api_key_id: string`

        - `ip_address: string`

        - `user_agent: string`

      - `UserActor object`

        - `type: optional "user_actor"`

          default: user_actor

        - `email_address: string`

          format: email

        - `ip_address: string`

        - `user_agent: string`

        - `user_id: string`

      - `UnauthenticatedUserActor object`

        - `type: optional "unauthenticated_user_actor"`

          default: unauthenticated_user_actor

        - `ip_address: string`

        - `user_agent: string`

        - `unauthenticated_email_address: optional string or null`

          format: email

      - `AnthropicActor object`

        - `type: optional "anthropic_actor"`

          default: anthropic_actor

        - `email_address: optional string or null`

          format: email

      - `SystemActor object`

        Automated background processing performed by Anthropic systems, acting
        without a user or customer credential.

        - `type: optional "system_actor"`

          default: system_actor

        - `service: optional string or null`

          Name of the automated process that performed the action, when known.

      - `AgentActor object`

        An agent acting under its own identity rather than a user's.

        - `type: optional "agent_actor"`

          default: agent_actor

        - `agent_id: string`

          The agent's ID, such as "cagt_01HX...".

      - `AdminAPIKeyActor object`

        - `type: optional "admin_api_key_actor"`

          default: admin_api_key_actor

        - `admin_api_key_id: string`

        - `ip_address: string`

        - `user_agent: string`

      - `ServiceAccountActor object`

        - `type: optional "service_account_actor"`

          default: service_account_actor

        - `ip_address: string`

        - `service_account_id: string`

        - `user_agent: string`

      - `ScimDirectorySyncActor object`

        - `type: optional "scim_directory_sync_actor"`

          default: scim_directory_sync_actor

        - `directory_id: string`

        - `workos_event_id: string`

        - `idp_connection_type: optional string or null`

      - `FederatedIdentityActor object`

        A federated external workload authenticated via a verified OIDC token.

        Carries the verified issuer, subject, and audience claims from the
        presented JWT.

        - `type: optional "federated_identity_actor"`

          default: federated_identity_actor

        - `issuer: string`

        - `subject: string`

        - `audience: optional array of string`

        - `ip_address: optional string or null`

        - `user_agent: optional string or null`

      - `FederatedActor object`

        An external identity asserted by a trusted provider — a cloud-provider
        gateway or a customer-registered federation issuer — acting without an
        Anthropic-provisioned account or service account.

        - `type: optional "federated_actor"`

          default: federated_actor

        - `provider: Aws or Azure or Gcp or Oidc`

          - `Aws object`

            Asserting party: the AWS account the organization is bound to.

            - `type: optional "aws"`

              default: aws

            - `account_id: string`

            - `signed_principal: string`

              The AWS-signed ARN of the IAM principal that requested the token.

          - `Azure object`

            Asserting party: the Azure subscription the organization is bound to.

            - `type: optional "azure"`

              default: azure

            - `subscription_id: string`

          - `Gcp object`

            Asserting party: the GCP project the organization is bound to.

            - `type: optional "gcp"`

              default: gcp

            - `project_number: string`

          - `Oidc object`

            Asserting party: a customer-registered OIDC federation issuer.

            - `type: optional "oidc"`

              default: oidc

            - `issuer: optional string or null`

              The federation issuer's URL. Null when the presented credential failed verification.

        - `ip_address: optional string or null`

        - `subject: optional string or null`

          The provider's verified identifier for the caller; its form depends on the provider.

        - `user_agent: optional string or null`

      - `AttestedDeviceActor object`

        An attested mobile device authenticated via Apple App Attest.

        - `type: optional "attested_device_actor"`

          default: attested_device_actor

        - `external_client_id: string`

        - `kid_hash: string`

        - `ip_address: optional string or null`

        - `user_agent: optional string or null`

    - `id: optional string`

      Unique identifier for the activity, e.g. "activity_abcd1234".

    - `created_at: optional string`

      When this activity occurred.

      format: date-time

    - `organization_id: optional string or null`

      ID of the organization this activity is associated with.

    - `organization_uuid: optional string or null`

      UUID of the organization where the activity occurred. Null when the activity is not tied to an organization (for example, login and logout events or calls to the Compliance API).
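
    To list only activities of this type, pass its `type` value in the `activity_types[]` query parameter. This sketch builds the request path. It assumes the array is sent by repeating the parameter once per value with percent-encoded brackets; the helper `activitiesPath` is hypothetical, and the host and authentication are omitted.

    ```typescript
    // Hypothetical helper: builds the list path filtered to the given activity types.
    function activitiesPath(activityTypes: string[]): string {
      const base = "/v1/compliance/activities";
      // Assumption: one percent-encoded `activity_types[]` parameter per value.
      const key = encodeURIComponent("activity_types[]");
      const query = activityTypes
        .map((t) => `${key}=${encodeURIComponent(t)}`)
        .join("&");
      return query ? `${base}?${query}` : base;
    }

    const cancellationPath = activitiesPath(["subscription_cancellation_scheduled"]);
    // "/v1/compliance/activities?activity_types%5B%5D=subscription_cancellation_scheduled"
    ```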

  - `SubscriptionQuantityUpdated object`

    The subscription's contracted seat quantity was updated.

    - `type: optional "subscription_quantity_updated"`

      default: subscription_quantity_updated

    - `actor: APIActor or UserActor or UnauthenticatedUserActor or 9 more`

      - `APIActor object`

        - `type: optional "api_actor"`

          default: api_actor

        - `api_key_id: string`

        - `ip_address: string`

        - `user_agent: string`

      - `UserActor object`

        - `type: optional "user_actor"`

          default: user_actor

        - `email_address: string`

          format: email

        - `ip_address: string`

        - `user_agent: string`

        - `user_id: string`

      - `UnauthenticatedUserActor object`

        - `type: optional "unauthenticated_user_actor"`

          default: unauthenticated_user_actor

        - `ip_address: string`

        - `user_agent: string`

        - `unauthenticated_email_address: optional string or null`

          format: email

      - `AnthropicActor object`

        - `type: optional "anthropic_actor"`

          default: anthropic_actor

        - `email_address: optional string or null`

          format: email

      - `SystemActor object`

        Automated background processing performed by Anthropic systems, acting
        without a user or customer credential.

        - `type: optional "system_actor"`

          default: system_actor

        - `service: optional string or null`

          Name of the automated process that performed the action, when known.

      - `AgentActor object`

        An agent acting under its own identity rather than a user's.

        - `type: optional "agent_actor"`

          default: agent_actor

        - `agent_id: string`

          The agent's ID, such as "cagt_01HX...".

      - `AdminAPIKeyActor object`

        - `type: optional "admin_api_key_actor"`

          default: admin_api_key_actor

        - `admin_api_key_id: string`

        - `ip_address: string`

        - `user_agent: string`

      - `ServiceAccountActor object`

        - `type: optional "service_account_actor"`

          default: service_account_actor

        - `ip_address: string`

        - `service_account_id: string`

        - `user_agent: string`

      - `ScimDirectorySyncActor object`

        - `type: optional "scim_directory_sync_actor"`

          default: scim_directory_sync_actor

        - `directory_id: string`

        - `workos_event_id: string`

        - `idp_connection_type: optional string or null`

      - `FederatedIdentityActor object`

        A federated external workload authenticated via a verified OIDC token.

        Carries the verified issuer, subject, and audience claims from the
        presented JWT.

        - `type: optional "federated_identity_actor"`

          default: federated_identity_actor

        - `issuer: string`

        - `subject: string`

        - `audience: optional array of string`

        - `ip_address: optional string or null`

        - `user_agent: optional string or null`

      - `FederatedActor object`

        An external identity asserted by a trusted provider — a cloud-provider
        gateway or a customer-registered federation issuer — acting without an
        Anthropic-provisioned account or service account.

        - `type: optional "federated_actor"`

          default: federated_actor

        - `provider: Aws or Azure or Gcp or Oidc`

          - `Aws object`

            Asserting party: the AWS account the organization is bound to.

            - `type: optional "aws"`

              default: aws

            - `account_id: string`

            - `signed_principal: string`

              The AWS-signed ARN of the IAM principal that requested the token.

          - `Azure object`

            Asserting party: the Azure subscription the organization is bound to.

            - `type: optional "azure"`

              default: azure

            - `subscription_id: string`

          - `Gcp object`

            Asserting party: the GCP project the organization is bound to.

            - `type: optional "gcp"`

              default: gcp

            - `project_number: string`

          - `Oidc object`

            Asserting party: a customer-registered OIDC federation issuer.

            - `type: optional "oidc"`

              default: oidc

            - `issuer: optional string or null`

              The federation issuer's URL. Null when the presented credential failed verification.

        - `ip_address: optional string or null`

        - `subject: optional string or null`

          The provider's verified identifier for the caller; its form depends on the provider.

        - `user_agent: optional string or null`

      - `AttestedDeviceActor object`

        An attested mobile device authenticated via Apple App Attest.

        - `type: optional "attested_device_actor"`

          default: attested_device_actor

        - `external_client_id: string`

        - `kid_hash: string`

        - `ip_address: optional string or null`

        - `user_agent: optional string or null`

    - `added_seats: number`

      The number of seats added by this change.

    - `new_quantity: number`

      The contracted seat quantity after this change.

    - `id: optional string`

      Unique identifier for the activity, e.g. "activity_abcd1234".

    - `created_at: optional string`

      When this activity occurred.

      format: date-time

    - `organization_id: optional string or null`

      ID of the organization this activity is associated with.

    - `organization_uuid: optional string or null`

      UUID of the organization where the activity occurred. Null when the activity is not tied to an organization (for example, login and logout events or calls to the Compliance API).

    - `previous_quantity: optional number or null`

      The contracted seat quantity before this change.
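
    Because `previous_quantity` can be null or absent while `added_seats` and `new_quantity` are always present, a consumer may want a fallback for the earlier seat count. This sketch assumes `new_quantity` equals the previous quantity plus `added_seats`, which the schema implies but does not state. The helper `seatsBefore` and the sample numbers are illustrative.

    ```typescript
    // Only the seat fields are transcribed from the schema.
    interface SubscriptionQuantityUpdated {
      added_seats: number;
      new_quantity: number;
      previous_quantity?: number | null;
    }

    // Hypothetical helper: prefers the reported value over the derived one.
    function seatsBefore(a: SubscriptionQuantityUpdated): number {
      // Assumption: new_quantity = previous quantity + added_seats.
      return a.previous_quantity ?? a.new_quantity - a.added_seats;
    }

    // Placeholder numbers, not real activity data.
    const derivedBefore = seatsBefore({ added_seats: 5, new_quantity: 25, previous_quantity: null });
    // derivedBefore is 20
    ```

    Using `??` rather than `||` keeps a reported `previous_quantity` of `0` instead of treating it as missing.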

  - `SubscriptionRenewed object`

    A subscription was renewed.

    - `type: optional "subscription_renewed"`

      default: subscription_renewed

    - `actor: APIActor or UserActor or UnauthenticatedUserActor or 9 more`

      - `APIActor object`

        - `type: optional "api_actor"`

          default: api_actor

        - `api_key_id: string`

        - `ip_address: string`

        - `user_agent: string`

      - `UserActor object`

        - `type: optional "user_actor"`

          default: user_actor

        - `email_address: string`

          format: email

        - `ip_address: string`

        - `user_agent: string`

        - `user_id: string`

      - `UnauthenticatedUserActor object`

        - `type: optional "unauthenticated_user_actor"`

          default: unauthenticated_user_actor

        - `ip_address: string`

        - `user_agent: string`

        - `unauthenticated_email_address: optional string or null`

          format: email

      - `AnthropicActor object`

        - `type: optional "anthropic_actor"`

          default: anthropic_actor

        - `email_address: optional string or null`

          format: email

      - `SystemActor object`

        Automated background processing performed by Anthropic systems, acting
        without a user or customer credential.

        - `type: optional "system_actor"`

          default: system_actor

        - `service: optional string or null`

          Name of the automated process that performed the action, when known.

      - `AgentActor object`

        An agent acting under its own identity rather than a user's.

        - `type: optional "agent_actor"`

          default: agent_actor

        - `agent_id: string`

          The agent's ID, such as "cagt_01HX...".

      - `AdminAPIKeyActor object`

        - `type: optional "admin_api_key_actor"`

          default: admin_api_key_actor

        - `admin_api_key_id: string`

        - `ip_address: string`

        - `user_agent: string`

      - `ServiceAccountActor object`

        - `type: optional "service_account_actor"`

          default: service_account_actor

        - `ip_address: string`

        - `service_account_id: string`

        - `user_agent: string`

      - `ScimDirectorySyncActor object`

        - `type: optional "scim_directory_sync_actor"`

          default: scim_directory_sync_actor

        - `directory_id: string`

        - `workos_event_id: string`

        - `idp_connection_type: optional string or null`

      - `FederatedIdentityActor object`

        A federated external workload authenticated via a verified OIDC token.

        Carries the verified issuer, subject, and audience claims from the
        presented JWT.

        - `type: optional "federated_identity_actor"`

          default: federated_identity_actor

        - `issuer: string`

        - `subject: string`

        - `audience: optional array of string`

        - `ip_address: optional string or null`

        - `user_agent: optional string or null`

      - `FederatedActor object`

        An external identity asserted by a trusted provider — a cloud-provider
        gateway or a customer-registered federation issuer — acting without an
        Anthropic-provisioned account or service account.

        - `type: optional "federated_actor"`

          default: federated_actor

        - `provider: Aws or Azure or Gcp or Oidc`

          - `Aws object`

            Asserting party: the AWS account the organization is bound to.

            - `type: optional "aws"`

              default: aws

            - `account_id: string`

            - `signed_principal: string`

              The AWS-signed ARN of the IAM principal that requested the token.

          - `Azure object`

            Asserting party: the Azure subscription the organization is bound to.

            - `type: optional "azure"`

              default: azure

            - `subscription_id: string`

          - `Gcp object`

            Asserting party: the GCP project the organization is bound to.

            - `type: optional "gcp"`

              default: gcp

            - `project_number: string`

          - `Oidc object`

            Asserting party: a customer-registered OIDC federation issuer.

            - `type: optional "oidc"`

              default: oidc

            - `issuer: optional string or null`

              The federation issuer's URL. Null when the presented credential failed verification.

        - `ip_address: optional string or null`

        - `subject: optional string or null`

          The provider's verified identifier for the caller; its form depends on the provider.

        - `user_agent: optional string or null`

      - `AttestedDeviceActor object`

        An attested mobile device authenticated via Apple App Attest.

        - `type: optional "attested_device_actor"`

          default: attested_device_actor

        - `external_client_id: string`

        - `kid_hash: string`

        - `ip_address: optional string or null`

        - `user_agent: optional string or null`

    - `id: optional string`

      Unique identifier for the activity, e.g. "activity_abcd1234".

    - `billing_interval: optional string or null`

      Billing interval (e.g. monthly, annual).

    - `created_at: optional string`

      When this activity occurred.

      format: date-time

    - `organization_id: optional string or null`

      ID of the organization this activity is associated with.

    - `organization_uuid: optional string or null`

      UUID of the organization where the activity occurred. Null when the activity is not tied to an organization (for example, login and logout events or calls to the Compliance API).

    - `plan_type: optional string or null`

      Plan type the subscription was renewed into (e.g. team).
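
    Both `plan_type` and `billing_interval` are free-form strings that may be null or absent, so code that groups renewals needs a bucket for missing values. A minimal sketch, in which the helper `countRenewals`, the `"unknown"` bucket, the key format, and the sample records are assumptions:

    ```typescript
    // Only the plan fields are transcribed from the schema.
    interface SubscriptionRenewed {
      plan_type?: string | null;
      billing_interval?: string | null;
    }

    // Hypothetical helper: counts renewals per "plan/interval" key.
    function countRenewals(renewals: SubscriptionRenewed[]): Record<string, number> {
      const counts: Record<string, number> = {};
      for (const r of renewals) {
        // Null and absent values both fall into the assumed "unknown" bucket.
        const key = `${r.plan_type ?? "unknown"}/${r.billing_interval ?? "unknown"}`;
        counts[key] = (counts[key] ?? 0) + 1;
      }
      return counts;
    }

    // Placeholder records, not real activity data.
    const renewalCounts = countRenewals([
      { plan_type: "team", billing_interval: "annual" },
      { plan_type: "team", billing_interval: "annual" },
      { plan_type: "team", billing_interval: null },
    ]);
    // { "team/annual": 2, "team/unknown": 1 }
    ```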

  - `SubscriptionResumed object`

    A scheduled subscription cancellation was reversed.

    - `type: optional "subscription_resumed"`

      default: subscription_resumed

    - `actor: APIActor or UserActor or UnauthenticatedUserActor or 9 more`

      - `APIActor object`

        - `type: optional "api_actor"`

          default: api_actor

        - `api_key_id: string`

        - `ip_address: string`

        - `user_agent: string`

      - `UserActor object`

        - `type: optional "user_actor"`

          default: user_actor

        - `email_address: string`

          format: email

        - `ip_address: string`

        - `user_agent: string`

        - `user_id: string`

      - `UnauthenticatedUserActor object`

        - `type: optional "unauthenticated_user_actor"`

          default: unauthenticated_user_actor

        - `ip_address: string`

        - `user_agent: string`

        - `unauthenticated_email_address: optional string or null`

          format: email

      - `AnthropicActor object`

        - `type: optional "anthropic_actor"`

          default: anthropic_actor

        - `email_address: optional string or null`

          format: email

      - `SystemActor object`

        Automated background processing performed by Anthropic systems, acting
        without a user or customer credential.

        - `type: optional "system_actor"`

          default: system_actor

        - `service: optional string or null`

          Name of the automated process that performed the action, when known.

      - `AgentActor object`

        An agent acting under its own identity rather than a user's.

        - `type: optional "agent_actor"`

          default: agent_actor

        - `agent_id: string`

          The agent's ID, such as "cagt_01HX...".

      - `AdminAPIKeyActor object`

        - `type: optional "admin_api_key_actor"`

          default: admin_api_key_actor

        - `admin_api_key_id: string`

        - `ip_address: string`

        - `user_agent: string`

      - `ServiceAccountActor object`

        - `type: optional "service_account_actor"`

          default: service_account_actor

        - `ip_address: string`

        - `service_account_id: string`

        - `user_agent: string`

      - `ScimDirectorySyncActor object`

        - `type: optional "scim_directory_sync_actor"`

          default: scim_directory_sync_actor

        - `directory_id: string`

        - `workos_event_id: string`

        - `idp_connection_type: optional string or null`

      - `FederatedIdentityActor object`

        A federated external workload authenticated via a verified OIDC token.

        Carries the verified issuer, subject, and audience claims from the
        presented JWT.

        - `type: optional "federated_identity_actor"`

          default: federated_identity_actor

        - `issuer: string`

        - `subject: string`

        - `audience: optional array of string`

        - `ip_address: optional string or null`

        - `user_agent: optional string or null`

      - `FederatedActor object`

        An external identity asserted by a trusted provider — a cloud-provider
        gateway or a customer-registered federation issuer — acting without an
        Anthropic-provisioned account or service account.

        - `type: optional "federated_actor"`

          default: federated_actor

        - `provider: Aws or Azure or Gcp or Oidc`

          - `Aws object`

            Asserting party: the AWS account the organization is bound to.

            - `type: optional "aws"`

              default: aws

            - `account_id: string`

            - `signed_principal: string`

              The AWS-signed ARN of the IAM principal that requested the token.

          - `Azure object`

            Asserting party: the Azure subscription the organization is bound to.

            - `type: optional "azure"`

              default: azure

            - `subscription_id: string`

          - `Gcp object`

            Asserting party: the GCP project the organization is bound to.

            - `type: optional "gcp"`

              default: gcp

            - `project_number: string`

          - `Oidc object`

            Asserting party: a customer-registered OIDC federation issuer.

            - `type: optional "oidc"`

              default: oidc

            - `issuer: optional string or null`

              The federation issuer's URL. Null when the presented credential failed verification.

        - `ip_address: optional string or null`

        - `subject: optional string or null`

          The provider's verified identifier for the caller; its form depends on the provider.

        - `user_agent: optional string or null`

      - `AttestedDeviceActor object`

        An attested mobile device authenticated via Apple App Attest.

        - `type: optional "attested_device_actor"`

          default: attested_device_actor

        - `external_client_id: string`

        - `kid_hash: string`

        - `ip_address: optional string or null`

        - `user_agent: optional string or null`

    - `id: optional string`

      Unique identifier for the activity, e.g. "activity_abcd1234".

    - `created_at: optional string`

      When this activity occurred.

      format: date-time

    - `organization_id: optional string or null`

      ID of the organization this activity is associated with.

    - `organization_uuid: optional string or null`

      UUID of the organization where the activity occurred. Null when the activity is not tied to an organization (for example, login and logout events or calls to the Compliance API).
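
    Since this activity reverses a `subscription_cancellation_scheduled` activity, comparing the two types by `created_at` suggests whether a scheduled cancellation still stands. This sketch assumes the input covers a single subscription and that the most recent of the two types wins. The helper `cancellationStands` and the sample timestamps are hypothetical.

    ```typescript
    interface Activity {
      type?: string;
      created_at?: string; // date-time
    }

    // Hypothetical helper: true when the latest relevant activity is a scheduled cancellation.
    function cancellationStands(activities: Activity[]): boolean {
      let latest = -Infinity;
      let stands = false;
      for (const a of activities) {
        const scheduled = a.type === "subscription_cancellation_scheduled";
        const resumed = a.type === "subscription_resumed";
        // Skip unrelated types and activities without a timestamp.
        if ((!scheduled && !resumed) || a.created_at === undefined) continue;
        const time = Date.parse(a.created_at);
        // Assumption: the most recent of the two types wins.
        if (time > latest) {
          latest = time;
          stands = scheduled;
        }
      }
      return stands;
    }

    // Placeholder timestamps, not real activity data.
    const stillScheduled = cancellationStands([
      { type: "subscription_resumed", created_at: "2025-03-10T09:00:00Z" },
      { type: "subscription_cancellation_scheduled", created_at: "2025-03-01T09:00:00Z" },
    ]);
    // stillScheduled is false
    ```

    Comparing timestamps avoids depending on the order in which activities are returned. A `true` result does not indicate whether the billing period has already ended.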

  - `SubscriptionStarted object`

    A new subscription was created (Team or Enterprise).

    - `type: optional "subscription_started"`

      default: subscription_started

    - `actor: APIActor or UserActor or UnauthenticatedUserActor or 9 more`

      - `APIActor object`

        - `type: optional "api_actor"`

          default: api_actor

        - `api_key_id: string`

        - `ip_address: string`

        - `user_agent: string`

      - `UserActor object`

        - `type: optional "user_actor"`

          default: user_actor

        - `email_address: string`

          format: email

        - `ip_address: string`

        - `user_agent: string`

        - `user_id: string`

      - `UnauthenticatedUserActor object`

        - `type: optional "unauthenticated_user_actor"`

          default: unauthenticated_user_actor

        - `ip_address: string`

        - `user_agent: string`

        - `unauthenticated_email_address: optional string or null`

          format: email

      - `AnthropicActor object`

        - `type: optional "anthropic_actor"`

          default: anthropic_actor

        - `email_address: optional string or null`

          format: email

      - `SystemActor object`

        Automated background processing performed by Anthropic systems, acting
        without a user or customer credential.

        - `type: optional "system_actor"`

          default: system_actor

        - `service: optional string or null`

          Name of the automated process that performed the action, when known.

      - `AgentActor object`

        An agent acting under its own identity rather than a user's.

        - `type: optional "agent_actor"`

          default: agent_actor

        - `agent_id: string`

          The agent's ID, such as "cagt_01HX...".

      - `AdminAPIKeyActor object`

        - `type: optional "admin_api_key_actor"`

          default: admin_api_key_actor

        - `admin_api_key_id: string`

        - `ip_address: string`

        - `user_agent: string`

      - `ServiceAccountActor object`

        - `type: optional "service_account_actor"`

          default: service_account_actor

        - `ip_address: string`

        - `service_account_id: string`

        - `user_agent: string`

      - `ScimDirectorySyncActor object`

        - `type: optional "scim_directory_sync_actor"`

          default: scim_directory_sync_actor

        - `directory_id: string`

        - `workos_event_id: string`

        - `idp_connection_type: optional string or null`

      - `FederatedIdentityActor object`

        A federated external workload authenticated via a verified OIDC token.

        Carries the verified issuer, subject, and audience claims from the
        presented JWT.

        - `type: optional "federated_identity_actor"`

          default: federated_identity_actor

        - `issuer: string`

        - `subject: string`

        - `audience: optional array of string`

        - `ip_address: optional string or null`

        - `user_agent: optional string or null`

      - `FederatedActor object`

        An external identity asserted by a trusted provider — a cloud-provider
        gateway or a customer-registered federation issuer — acting without an
        Anthropic-provisioned account or service account.

        - `type: optional "federated_actor"`

          default: federated_actor

        - `provider: Aws or Azure or Gcp or Oidc`

          - `Aws object`

            Asserting party: the AWS account the organization is bound to.

            - `type: optional "aws"`

              default: aws

            - `account_id: string`

            - `signed_principal: string`

              The AWS-signed ARN of the IAM principal that requested the token.

          - `Azure object`

            Asserting party: the Azure subscription the organization is bound to.

            - `type: optional "azure"`

              default: azure

            - `subscription_id: string`

          - `Gcp object`

            Asserting party: the GCP project the organization is bound to.

            - `type: optional "gcp"`

              default: gcp

            - `project_number: string`

          - `Oidc object`

            Asserting party: a customer-registered OIDC federation issuer.

            - `type: optional "oidc"`

              default: oidc

            - `issuer: optional string or null`

              The federation issuer's URL. Null when the presented credential failed verification.

        - `ip_address: optional string or null`

        - `subject: optional string or null`

          The provider's verified identifier for the caller; its form depends on the provider.

        - `user_agent: optional string or null`

      - `AttestedDeviceActor object`

        An attested mobile device authenticated via Apple App Attest.

        - `type: optional "attested_device_actor"`

          default: attested_device_actor

        - `external_client_id: string`

        - `kid_hash: string`

        - `ip_address: optional string or null`

        - `user_agent: optional string or null`

    - `id: optional string`

      Unique identifier for the activity, e.g. `activity_abcd1234`.

    - `billing_interval: optional string or null`

      Billing interval (e.g. monthly, annual).

    - `created_at: optional string`

      When this activity occurred.

      format: date-time

    - `organization_id: optional string or null`

      ID of the organization this activity is associated with.

    - `organization_uuid: optional string or null`

      Organization UUID where the activity occurred. Null when the activity is not tied to an organization (for example, login and logout events or calls to the Compliance API).

    - `plan_type: optional string or null`

      Type of subscription started (e.g. team, enterprise).

    - `seat_count: optional number or null`

      Number of seats purchased.
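
    The `actor` field is a union of twelve variants, and `FederatedActor` nests a second union in `provider`. One way to reduce it to a readable label is to switch on `type`. This is a sketch that models only the identifying fields of each variant; `describeProvider`, `describeActor`, and the label format are hypothetical.

    ```typescript
    // Partial models of the schema: only the identifying fields are listed.
    type Provider =
      | { type?: "aws"; account_id: string; signed_principal: string }
      | { type?: "azure"; subscription_id: string }
      | { type?: "gcp"; project_number: string }
      | { type?: "oidc"; issuer?: string | null };

    type Actor =
      | { type?: "api_actor"; api_key_id: string }
      | { type?: "user_actor"; user_id: string; email_address: string }
      | { type?: "unauthenticated_user_actor"; ip_address: string; unauthenticated_email_address?: string | null }
      | { type?: "anthropic_actor"; email_address?: string | null }
      | { type?: "system_actor"; service?: string | null }
      | { type?: "agent_actor"; agent_id: string }
      | { type?: "admin_api_key_actor"; admin_api_key_id: string }
      | { type?: "service_account_actor"; service_account_id: string }
      | { type?: "scim_directory_sync_actor"; directory_id: string }
      | { type?: "federated_identity_actor"; issuer: string; subject: string }
      | { type?: "federated_actor"; provider: Provider; subject?: string | null }
      | { type?: "attested_device_actor"; external_client_id: string };

    // Hypothetical helper: names the party that asserted a federated identity.
    function describeProvider(provider: Provider): string {
      switch (provider.type) {
        case "aws":
          return `aws:${provider.account_id}`;
        case "azure":
          return `azure:${provider.subscription_id}`;
        case "gcp":
          return `gcp:${provider.project_number}`;
        case "oidc":
          // The issuer is null when the credential failed verification.
          return `oidc:${provider.issuer ?? "unverified"}`;
        default:
          return "unknown";
      }
    }

    // Hypothetical helper: builds a short "kind:identifier" label for an actor.
    function describeActor(actor: Actor): string {
      switch (actor.type) {
        case "api_actor":
          return `api_key:${actor.api_key_id}`;
        case "user_actor":
          return `user:${actor.email_address}`;
        case "unauthenticated_user_actor":
          // Fall back to the IP address when no email address was supplied.
          return `unauthenticated:${actor.unauthenticated_email_address ?? actor.ip_address}`;
        case "anthropic_actor":
          return `anthropic:${actor.email_address ?? "unknown"}`;
        case "system_actor":
          return `system:${actor.service ?? "unknown"}`;
        case "agent_actor":
          return `agent:${actor.agent_id}`;
        case "admin_api_key_actor":
          return `admin_key:${actor.admin_api_key_id}`;
        case "service_account_actor":
          return `service_account:${actor.service_account_id}`;
        case "scim_directory_sync_actor":
          return `scim:${actor.directory_id}`;
        case "federated_identity_actor":
          return `federated_identity:${actor.issuer}#${actor.subject}`;
        case "federated_actor":
          return `federated:${describeProvider(actor.provider)}#${actor.subject ?? "unknown"}`;
        case "attested_device_actor":
          return `device:${actor.external_client_id}`;
        default:
          // Reached when `type` is missing or holds a value not modeled here.
          return "unknown";
      }
    }
    ```

    The `default` branches matter because the schema marks `type` as optional, so a missing discriminator produces a label instead of an exception.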

  - `SubscriptionUpgraded object`

    A subscription plan was upgraded (e.g. Team to Enterprise).

    - `type: optional "subscription_upgraded"`

      default: subscription_upgraded

    - `actor: APIActor or UserActor or UnauthenticatedUserActor or 9 more`

      - `APIActor object`

        - `type: optional "api_actor"`

          default: api_actor

        - `api_key_id: string`

        - `ip_address: string`

        - `user_agent: string`

      - `UserActor object`

        - `type: optional "user_actor"`

          default: user_actor

        - `email_address: string`

          format: email

        - `ip_address: string`

        - `user_agent: string`

        - `user_id: string`

      - `UnauthenticatedUserActor object`

        - `type: optional "unauthenticated_user_actor"`

          default: unauthenticated_user_actor

        - `ip_address: string`

        - `user_agent: string`

        - `unauthenticated_email_address: optional string or null`

          format: email

      - `AnthropicActor object`

        - `type: optional "anthropic_actor"`

          default: anthropic_actor

        - `email_address: optional string or null`

          format: email

      - `SystemActor object`

        Automated background processing performed by Anthropic systems, acting
        without a user or customer credential.

        - `type: optional "system_actor"`

          default: system_actor

        - `service: optional string or null`

          Name of the automated process that performed the action, when known.

      - `AgentActor object`

        An agent acting under its own identity rather than a user's.

        - `type: optional "agent_actor"`

          default: agent_actor

        - `agent_id: string`

          The agent's ID, such as "cagt_01HX...".

      - `AdminAPIKeyActor object`

        - `type: optional "admin_api_key_actor"`

          default: admin_api_key_actor

        - `admin_api_key_id: string`

        - `ip_address: string`

        - `user_agent: string`

      - `ServiceAccountActor object`

        - `type: optional "service_account_actor"`

          default: service_account_actor

        - `ip_address: string`

        - `service_account_id: string`

        - `user_agent: string`

      - `ScimDirectorySyncActor object`

        - `type: optional "scim_directory_sync_actor"`

          default: scim_directory_sync_actor

        - `directory_id: string`

        - `workos_event_id: string`

        - `idp_connection_type: optional string or null`

      - `FederatedIdentityActor object`

        A federated external workload authenticated via a verified OIDC token.

        Carries the verified issuer, subject, and audience claims from the
        presented JWT.

        - `type: optional "federated_identity_actor"`

          default: federated_identity_actor

        - `issuer: string`

        - `subject: string`

        - `audience: optional array of string`

        - `ip_address: optional string or null`

        - `user_agent: optional string or null`

      - `FederatedActor object`

        An external identity asserted by a trusted provider — a cloud-provider
        gateway or a customer-registered federation issuer — acting without an
        Anthropic-provisioned account or service account.

        - `type: optional "federated_actor"`

          default: federated_actor

        - `provider: Aws or Azure or Gcp or Oidc`

          - `Aws object`

            Asserting party: the AWS account the organization is bound to.

            - `type: optional "aws"`

              default: aws

            - `account_id: string`

            - `signed_principal: string`

              The AWS-signed ARN of the IAM principal that requested the token.

          - `Azure object`

            Asserting party: the Azure subscription the organization is bound to.

            - `type: optional "azure"`

              default: azure

            - `subscription_id: string`

          - `Gcp object`

            Asserting party: the GCP project the organization is bound to.

            - `type: optional "gcp"`

              default: gcp

            - `project_number: string`

          - `Oidc object`

            Asserting party: a customer-registered OIDC federation issuer.

            - `type: optional "oidc"`

              default: oidc

            - `issuer: optional string or null`

              The federation issuer's URL. Null when the presented credential failed verification.

        - `ip_address: optional string or null`

        - `subject: optional string or null`

          The provider's verified identifier for the caller; its form depends on the provider.

        - `user_agent: optional string or null`

      - `AttestedDeviceActor object`

        An attested mobile device authenticated via Apple App Attest.

        - `type: optional "attested_device_actor"`

          default: attested_device_actor

        - `external_client_id: string`

        - `kid_hash: string`

        - `ip_address: optional string or null`

        - `user_agent: optional string or null`

    - `id: optional string`

      Unique identifier for the activity, e.g. `activity_abcd1234`.

    - `created_at: optional string`

      When this activity occurred.

      format: date-time

    - `new_plan: optional string or null`

      Plan type after the upgrade.

    - `old_plan: optional string or null`

      Plan type before the upgrade.

    - `organization_id: optional string or null`

      ID of the organization this activity is associated with.

    - `organization_uuid: optional string or null`

      Organization UUID where the activity occurred. Null when the activity is not tied to an organization (for example, login and logout events or calls to the Compliance API).
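
    `subscription_started` reports the plan in `plan_type`, while `subscription_upgraded` reports it in `new_plan`. A rough sketch of reading the most recently recorded plan from both, assuming the activities belong to one organization. It ignores every other activity type that might change a subscription; `PlanActivity` and `latestPlan` are hypothetical names.

    ```typescript
    // Hypothetical type; `type` is optional in the schema.
    type PlanActivity =
      | { type?: "subscription_started"; created_at?: string; plan_type?: string | null }
      | {
          type?: "subscription_upgraded";
          created_at?: string;
          old_plan?: string | null;
          new_plan?: string | null;
        };

    // Hypothetical helper: returns the plan named by the newest usable activity, or null.
    function latestPlan(activities: PlanActivity[]): string | null {
      let plan: string | null = null;
      let latest = -Infinity;
      for (const activity of activities) {
        // Without a timestamp the activity cannot be ordered, so skip it.
        if (!activity.created_at) continue;
        const at = Date.parse(activity.created_at);
        const candidate =
          activity.type === "subscription_started"
            ? activity.plan_type
            : activity.type === "subscription_upgraded"
              ? activity.new_plan
              : null;
        if (candidate != null && at > latest) {
          plan = candidate;
          latest = at;
        }
      }
      return plan;
    }
    ```

    Comparing parsed timestamps means the result does not depend on the order in which activities were fetched.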

  - `TrustedDeviceCredentialRotated object`

    The identity-verification credential of a trusted device was rotated to a new key.

    - `type: optional "trusted_device_credential_rotated"`

      default: trusted_device_credential_rotated

    - `actor: APIActor or UserActor or UnauthenticatedUserActor or 9 more`

      - `APIActor object`

        - `type: optional "api_actor"`

          default: api_actor

        - `api_key_id: string`

        - `ip_address: string`

        - `user_agent: string`

      - `UserActor object`

        - `type: optional "user_actor"`

          default: user_actor

        - `email_address: string`

          format: email

        - `ip_address: string`

        - `user_agent: string`

        - `user_id: string`

      - `UnauthenticatedUserActor object`

        - `type: optional "unauthenticated_user_actor"`

          default: unauthenticated_user_actor

        - `ip_address: string`

        - `user_agent: string`

        - `unauthenticated_email_address: optional string or null`

          format: email

      - `AnthropicActor object`

        - `type: optional "anthropic_actor"`

          default: anthropic_actor

        - `email_address: optional string or null`

          format: email

      - `SystemActor object`

        Automated background processing performed by Anthropic systems, acting
        without a user or customer credential.

        - `type: optional "system_actor"`

          default: system_actor

        - `service: optional string or null`

          Name of the automated process that performed the action, when known.

      - `AgentActor object`

        An agent acting under its own identity rather than a user's.

        - `type: optional "agent_actor"`

          default: agent_actor

        - `agent_id: string`

          The agent's ID, such as "cagt_01HX...".

      - `AdminAPIKeyActor object`

        - `type: optional "admin_api_key_actor"`

          default: admin_api_key_actor

        - `admin_api_key_id: string`

        - `ip_address: string`

        - `user_agent: string`

      - `ServiceAccountActor object`

        - `type: optional "service_account_actor"`

          default: service_account_actor

        - `ip_address: string`

        - `service_account_id: string`

        - `user_agent: string`

      - `ScimDirectorySyncActor object`

        - `type: optional "scim_directory_sync_actor"`

          default: scim_directory_sync_actor

        - `directory_id: string`

        - `workos_event_id: string`

        - `idp_connection_type: optional string or null`

      - `FederatedIdentityActor object`

        A federated external workload authenticated via a verified OIDC token.

        Carries the verified issuer, subject, and audience claims from the
        presented JWT.

        - `type: optional "federated_identity_actor"`

          default: federated_identity_actor

        - `issuer: string`

        - `subject: string`

        - `audience: optional array of string`

        - `ip_address: optional string or null`

        - `user_agent: optional string or null`

      - `FederatedActor object`

        An external identity asserted by a trusted provider — a cloud-provider
        gateway or a customer-registered federation issuer — acting without an
        Anthropic-provisioned account or service account.

        - `type: optional "federated_actor"`

          default: federated_actor

        - `provider: Aws or Azure or Gcp or Oidc`

          - `Aws object`

            Asserting party: the AWS account the organization is bound to.

            - `type: optional "aws"`

              default: aws

            - `account_id: string`

            - `signed_principal: string`

              The AWS-signed ARN of the IAM principal that requested the token.

          - `Azure object`

            Asserting party: the Azure subscription the organization is bound to.

            - `type: optional "azure"`

              default: azure

            - `subscription_id: string`

          - `Gcp object`

            Asserting party: the GCP project the organization is bound to.

            - `type: optional "gcp"`

              default: gcp

            - `project_number: string`

          - `Oidc object`

            Asserting party: a customer-registered OIDC federation issuer.

            - `type: optional "oidc"`

              default: oidc

            - `issuer: optional string or null`

              The federation issuer's URL. Null when the presented credential failed verification.

        - `ip_address: optional string or null`

        - `subject: optional string or null`

          The provider's verified identifier for the caller; its form depends on the provider.

        - `user_agent: optional string or null`

      - `AttestedDeviceActor object`

        An attested mobile device authenticated via Apple App Attest.

        - `type: optional "attested_device_actor"`

          default: attested_device_actor

        - `external_client_id: string`

        - `kid_hash: string`

        - `ip_address: optional string or null`

        - `user_agent: optional string or null`

    - `trusted_device_id: string`

      Identifier of the device whose credential was rotated, e.g. "tdev_...".

    - `id: optional string`

      Unique identifier for the activity, e.g. `activity_abcd1234`.

    - `created_at: optional string`

      When this activity occurred.

      format: date-time

    - `organization_id: optional string or null`

      ID of the organization this activity is associated with.

    - `organization_uuid: optional string or null`

      Organization UUID where the activity occurred. Null when the activity is not tied to an organization (for example, login and logout events or calls to the Compliance API).
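
    Since `trusted_device_id` is required and `created_at` is optional, one possible way to find the last recorded rotation per device is to keep the newest timestamp for each ID. A minimal sketch; `CredentialRotated` and `lastRotationByDevice` are hypothetical names.

    ```typescript
    // Hypothetical type covering only the fields this example reads.
    interface CredentialRotated {
      trusted_device_id: string;
      created_at?: string;
    }

    // Hypothetical helper: maps each device ID to its newest rotation timestamp.
    function lastRotationByDevice(activities: CredentialRotated[]): Record<string, string> {
      const latest: Record<string, string> = {};
      for (const { trusted_device_id, created_at } of activities) {
        // Skip activities that carry no timestamp.
        if (!created_at) continue;
        const previous = latest[trusted_device_id];
        // Compare parsed instants so differing UTC offsets still order correctly.
        if (previous === undefined || Date.parse(created_at) > Date.parse(previous)) {
          latest[trusted_device_id] = created_at;
        }
      }
      return latest;
    }
    ```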

  - `TrustedDeviceEnrolled object`

    A device was enrolled as a trusted device for the user's account. Trusted devices can be used to confirm the user's identity for sensitive actions.

    - `type: optional "trusted_device_enrolled"`

      default: trusted_device_enrolled

    - `actor: APIActor or UserActor or UnauthenticatedUserActor or 9 more`

      - `APIActor object`

        - `type: optional "api_actor"`

          default: api_actor

        - `api_key_id: string`

        - `ip_address: string`

        - `user_agent: string`

      - `UserActor object`

        - `type: optional "user_actor"`

          default: user_actor

        - `email_address: string`

          format: email

        - `ip_address: string`

        - `user_agent: string`

        - `user_id: string`

      - `UnauthenticatedUserActor object`

        - `type: optional "unauthenticated_user_actor"`

          default: unauthenticated_user_actor

        - `ip_address: string`

        - `user_agent: string`

        - `unauthenticated_email_address: optional string or null`

          format: email

      - `AnthropicActor object`

        - `type: optional "anthropic_actor"`

          default: anthropic_actor

        - `email_address: optional string or null`

          format: email

      - `SystemActor object`

        Automated background processing performed by Anthropic systems, acting
        without a user or customer credential.

        - `type: optional "system_actor"`

          default: system_actor

        - `service: optional string or null`

          Name of the automated process that performed the action, when known.

      - `AgentActor object`

        An agent acting under its own identity rather than a user's.

        - `type: optional "agent_actor"`

          default: agent_actor

        - `agent_id: string`

          The agent's ID, such as "cagt_01HX...".

      - `AdminAPIKeyActor object`

        - `type: optional "admin_api_key_actor"`

          default: admin_api_key_actor

        - `admin_api_key_id: string`

        - `ip_address: string`

        - `user_agent: string`

      - `ServiceAccountActor object`

        - `type: optional "service_account_actor"`

          default: service_account_actor

        - `ip_address: string`

        - `service_account_id: string`

        - `user_agent: string`

      - `ScimDirectorySyncActor object`

        - `type: optional "scim_directory_sync_actor"`

          default: scim_directory_sync_actor

        - `directory_id: string`

        - `workos_event_id: string`

        - `idp_connection_type: optional string or null`

      - `FederatedIdentityActor object`

        A federated external workload authenticated via a verified OIDC token.

        Carries the verified issuer, subject, and audience claims from the
        presented JWT.

        - `type: optional "federated_identity_actor"`

          default: federated_identity_actor

        - `issuer: string`

        - `subject: string`

        - `audience: optional array of string`

        - `ip_address: optional string or null`

        - `user_agent: optional string or null`

      - `FederatedActor object`

        An external identity asserted by a trusted provider — a cloud-provider
        gateway or a customer-registered federation issuer — acting without an
        Anthropic-provisioned account or service account.

        - `type: optional "federated_actor"`

          default: federated_actor

        - `provider: Aws or Azure or Gcp or Oidc`

          - `Aws object`

            Asserting party: the AWS account the organization is bound to.

            - `type: optional "aws"`

              default: aws

            - `account_id: string`

            - `signed_principal: string`

              The AWS-signed ARN of the IAM principal that requested the token.

          - `Azure object`

            Asserting party: the Azure subscription the organization is bound to.

            - `type: optional "azure"`

              default: azure

            - `subscription_id: string`

          - `Gcp object`

            Asserting party: the GCP project the organization is bound to.

            - `type: optional "gcp"`

              default: gcp

            - `project_number: string`

          - `Oidc object`

            Asserting party: a customer-registered OIDC federation issuer.

            - `type: optional "oidc"`

              default: oidc

            - `issuer: optional string or null`

              The federation issuer's URL. Null when the presented credential failed verification.

        - `ip_address: optional string or null`

        - `subject: optional string or null`

          The provider's verified identifier for the caller; its form depends on the provider.

        - `user_agent: optional string or null`

      - `AttestedDeviceActor object`

        An attested mobile device authenticated via Apple App Attest.

        - `type: optional "attested_device_actor"`

          default: attested_device_actor

        - `external_client_id: string`

        - `kid_hash: string`

        - `ip_address: optional string or null`

        - `user_agent: optional string or null`

    - `enrollment_method: "oauth" or "session" or "unspecified"`

      How the user confirmed their identity when enrolling the device.

      - `"oauth"`

      - `"session"`

      - `"unspecified"`

    - `platform: "android" or "claude_in_slack" or "desktop_app" or 4 more`

      The kind of client the enrollment request came from.

      - `"android"`

      - `"claude_in_slack"`

      - `"desktop_app"`

      - `"ios"`

      - `"unspecified"`

      - `"web_claude_ai"`

      - `"web_console"`

    - `trusted_device_id: string`

      Identifier of the device that was enrolled, e.g. "tdev_...".

    - `id: optional string`

      Unique identifier for the activity, e.g. `activity_abcd1234`.

    - `created_at: optional string`

      When this activity occurred.

      format: date-time

    - `organization_id: optional string or null`

      ID of the organization this activity is associated with.

    - `organization_uuid: optional string or null`

      Organization UUID where the activity occurred. Null when the activity is not tied to an organization (for example, login and logout events or calls to the Compliance API).
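
    `enrollment_method` and `platform` are enumerations, so they can be modeled as string-literal unions. A sketch that counts enrollments per platform and collects devices whose method is `"unspecified"`; `DeviceEnrolled` and `summarizeEnrollments` are hypothetical names, and singling out `"unspecified"` is an illustrative choice.

    ```typescript
    // Enum values copied from the schema.
    type EnrollmentMethod = "oauth" | "session" | "unspecified";
    type Platform =
      | "android"
      | "claude_in_slack"
      | "desktop_app"
      | "ios"
      | "unspecified"
      | "web_claude_ai"
      | "web_console";

    // Hypothetical type covering only the fields this example reads.
    interface DeviceEnrolled {
      enrollment_method: EnrollmentMethod;
      platform: Platform;
      trusted_device_id: string;
    }

    // Hypothetical helper: tallies platforms and lists devices with no stated method.
    function summarizeEnrollments(activities: DeviceEnrolled[]) {
      const byPlatform: Partial<Record<Platform, number>> = {};
      const unspecifiedMethod: string[] = [];
      for (const activity of activities) {
        byPlatform[activity.platform] = (byPlatform[activity.platform] ?? 0) + 1;
        if (activity.enrollment_method === "unspecified") {
          unspecifiedMethod.push(activity.trusted_device_id);
        }
      }
      return { byPlatform, unspecifiedMethod };
    }
    ```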

  - `TrustedDeviceRevoked object`

    A trusted device was removed from the user's account.

    - `type: optional "trusted_device_revoked"`

      default: trusted_device_revoked

    - `actor: APIActor or UserActor or UnauthenticatedUserActor or 9 more`

      - `APIActor object`

        - `type: optional "api_actor"`

          default: api_actor

        - `api_key_id: string`

        - `ip_address: string`

        - `user_agent: string`

      - `UserActor object`

        - `type: optional "user_actor"`

          default: user_actor

        - `email_address: string`

          format: email

        - `ip_address: string`

        - `user_agent: string`

        - `user_id: string`

      - `UnauthenticatedUserActor object`

        - `type: optional "unauthenticated_user_actor"`

          default: unauthenticated_user_actor

        - `ip_address: string`

        - `user_agent: string`

        - `unauthenticated_email_address: optional string or null`

          format: email

      - `AnthropicActor object`

        - `type: optional "anthropic_actor"`

          default: anthropic_actor

        - `email_address: optional string or null`

          format: email

      - `SystemActor object`

        Automated background processing performed by Anthropic systems, acting
        without a user or customer credential.

        - `type: optional "system_actor"`

          default: system_actor

        - `service: optional string or null`

          Name of the automated process that performed the action, when known.

      - `AgentActor object`

        An agent acting under its own identity rather than a user's.

        - `type: optional "agent_actor"`

          default: agent_actor

        - `agent_id: string`

          The agent's ID, such as "cagt_01HX...".

      - `AdminAPIKeyActor object`

        - `type: optional "admin_api_key_actor"`

          default: admin_api_key_actor

        - `admin_api_key_id: string`

        - `ip_address: string`

        - `user_agent: string`

      - `ServiceAccountActor object`

        - `type: optional "service_account_actor"`

          default: service_account_actor

        - `ip_address: string`

        - `service_account_id: string`

        - `user_agent: string`

      - `ScimDirectorySyncActor object`

        - `type: optional "scim_directory_sync_actor"`

          default: scim_directory_sync_actor

        - `directory_id: string`

        - `workos_event_id: string`

        - `idp_connection_type: optional string or null`

      - `FederatedIdentityActor object`

        A federated external workload authenticated via a verified OIDC token.

        Carries the verified issuer, subject, and audience claims from the
        presented JWT.

        - `type: optional "federated_identity_actor"`

          default: federated_identity_actor

        - `issuer: string`

        - `subject: string`

        - `audience: optional array of string`

        - `ip_address: optional string or null`

        - `user_agent: optional string or null`

      - `FederatedActor object`

        An external identity asserted by a trusted provider — a cloud-provider
        gateway or a customer-registered federation issuer — acting without an
        Anthropic-provisioned account or service account.

        - `type: optional "federated_actor"`

          default: federated_actor

        - `provider: Aws or Azure or Gcp or Oidc`

          - `Aws object`

            Asserting party: the AWS account the organization is bound to.

            - `type: optional "aws"`

              default: aws

            - `account_id: string`

            - `signed_principal: string`

              The AWS-signed ARN of the IAM principal that requested the token.

          - `Azure object`

            Asserting party: the Azure subscription the organization is bound to.

            - `type: optional "azure"`

              default: azure

            - `subscription_id: string`

          - `Gcp object`

            Asserting party: the GCP project the organization is bound to.

            - `type: optional "gcp"`

              default: gcp

            - `project_number: string`

          - `Oidc object`

            Asserting party: a customer-registered OIDC federation issuer.

            - `type: optional "oidc"`

              default: oidc

            - `issuer: optional string or null`

              The federation issuer's URL. Null when the presented credential failed verification.

        - `ip_address: optional string or null`

        - `subject: optional string or null`

          The provider's verified identifier for the caller; its form depends on the provider.

        - `user_agent: optional string or null`

      - `AttestedDeviceActor object`

        An attested mobile device authenticated via Apple App Attest.

        - `type: optional "attested_device_actor"`

          default: attested_device_actor

        - `external_client_id: string`

        - `kid_hash: string`

        - `ip_address: optional string or null`

        - `user_agent: optional string or null`

    - `reason: "org_member_removed" or "superseded" or "unspecified" or "user_revoked"`

      Why the device trust was removed.

      - `"org_member_removed"`

      - `"superseded"`

      - `"unspecified"`

      - `"user_revoked"`

    - `id: optional string`

      Unique identifier for the activity, e.g. `activity_abcd1234`.

    - `created_at: optional string`

      When this activity occurred.

      format: date-time

    - `organization_id: optional string or null`

      ID of the organization this activity is associated with.

    - `organization_uuid: optional string or null`

      Organization UUID where the activity occurred. Null when the activity is not tied to an organization (for example, login and logout events or calls to the Compliance API).

    - `revoked_count: optional number or null`

      Number of devices removed. Set when a security action removed all of the user's trusted devices at once; absent when a single device was removed (see `trusted_device_id`).

    - `trusted_device_id: optional string or null`

      Identifier of the device that was removed, e.g. "tdev_...". Set when a single device was removed; absent when several devices were removed at once (see `revoked_count`).
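
    `trusted_device_id` and `revoked_count` cover two different cases: one device removed, or all of a user's devices removed at once. A minimal sketch of telling them apart, treating null the same as absent; `DeviceRevoked`, `RevocationScope`, and `revocationScope` are hypothetical names.

    ```typescript
    // Hypothetical type covering only the fields this example needs.
    interface DeviceRevoked {
      reason: "org_member_removed" | "superseded" | "unspecified" | "user_revoked";
      revoked_count?: number | null;
      trusted_device_id?: string | null;
    }

    // Hypothetical result type, not part of the API.
    type RevocationScope =
      | { kind: "single"; deviceId: string }
      | { kind: "all"; count: number }
      | { kind: "unknown" };

    // Hypothetical helper: classifies a revocation by which field is set.
    function revocationScope(activity: DeviceRevoked): RevocationScope {
      // `!= null` rejects both null and undefined.
      if (activity.trusted_device_id != null) {
        return { kind: "single", deviceId: activity.trusted_device_id };
      }
      if (activity.revoked_count != null) {
        return { kind: "all", count: activity.revoked_count };
      }
      // Both fields are optional, so handle the case where neither is set.
      return { kind: "unknown" };
    }
    ```

    A bulk revocation carries a count but no device IDs, so the activity alone does not say which devices were removed.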

  - `TunnelArchived object`

    An MCP tunnel was archived.

    - `type: optional "tunnel_archived"`

      default: tunnel_archived

    - `actor: APIActor or UserActor or UnauthenticatedUserActor or 9 more`

      - `APIActor object`

        - `type: optional "api_actor"`

          default: api_actor

        - `api_key_id: string`

        - `ip_address: string`

        - `user_agent: string`

      - `UserActor object`

        - `type: optional "user_actor"`

          default: user_actor

        - `email_address: string`

          format: email

        - `ip_address: string`

        - `user_agent: string`

        - `user_id: string`

      - `UnauthenticatedUserActor object`

        - `type: optional "unauthenticated_user_actor"`

          default: unauthenticated_user_actor

        - `ip_address: string`

        - `user_agent: string`

        - `unauthenticated_email_address: optional string or null`

          format: email

      - `AnthropicActor object`

        - `type: optional "anthropic_actor"`

          default: anthropic_actor

        - `email_address: optional string or null`

          format: email

      - `SystemActor object`

        Automated background processing performed by Anthropic systems, acting
        without a user or customer credential.

        - `type: optional "system_actor"`

          default: system_actor

        - `service: optional string or null`

          Name of the automated process that performed the action, when known.

      - `AgentActor object`

        An agent acting under its own identity rather than a user's.

        - `type: optional "agent_actor"`

          default: agent_actor

        - `agent_id: string`

          The agent's ID, such as "cagt_01HX...".

      - `AdminAPIKeyActor object`

        - `type: optional "admin_api_key_actor"`

          default: admin_api_key_actor

        - `admin_api_key_id: string`

        - `ip_address: string`

        - `user_agent: string`

      - `ServiceAccountActor object`

        - `type: optional "service_account_actor"`

          default: service_account_actor

        - `ip_address: string`

        - `service_account_id: string`

        - `user_agent: string`

      - `ScimDirectorySyncActor object`

        - `type: optional "scim_directory_sync_actor"`

          default: scim_directory_sync_actor

        - `directory_id: string`

        - `workos_event_id: string`

        - `idp_connection_type: optional string or null`

      - `FederatedIdentityActor object`

        A federated external workload authenticated via a verified OIDC token.

        Carries the verified issuer, subject, and audience claims from the
        presented JWT.

        - `type: optional "federated_identity_actor"`

          default: federated_identity_actor

        - `issuer: string`

        - `subject: string`

        - `audience: optional array of string`

        - `ip_address: optional string or null`

        - `user_agent: optional string or null`

      - `FederatedActor object`

        An external identity asserted by a trusted provider — a cloud-provider
        gateway or a customer-registered federation issuer — acting without an
        Anthropic-provisioned account or service account.

        - `type: optional "federated_actor"`

          default: federated_actor

        - `provider: Aws or Azure or Gcp or Oidc`

          - `Aws object`

            Asserting party: the AWS account the organization is bound to.

            - `type: optional "aws"`

              default: aws

            - `account_id: string`

            - `signed_principal: string`

              The AWS-signed ARN of the IAM principal that requested the token.

          - `Azure object`

            Asserting party: the Azure subscription the organization is bound to.

            - `type: optional "azure"`

              default: azure

            - `subscription_id: string`

          - `Gcp object`

            Asserting party: the GCP project the organization is bound to.

            - `type: optional "gcp"`

              default: gcp

            - `project_number: string`

          - `Oidc object`

            Asserting party: a customer-registered OIDC federation issuer.

            - `type: optional "oidc"`

              default: oidc

            - `issuer: optional string or null`

              The federation issuer's URL. Null when the presented credential failed verification.

        - `ip_address: optional string or null`

        - `subject: optional string or null`

          The provider's verified identifier for the caller; its form depends on the provider.

        - `user_agent: optional string or null`

      - `AttestedDeviceActor object`

        An attested mobile device authenticated via Apple App Attest.

        - `type: optional "attested_device_actor"`

          default: attested_device_actor

        - `external_client_id: string`

        - `kid_hash: string`

        - `ip_address: optional string or null`

        - `user_agent: optional string or null`

    - `tunnel_id: string`

    - `id: optional string`

      Unique identifier for the activity, e.g. `activity_abcd1234`.

    - `created_at: optional string`

      When this activity occurred.

      format: date-time

    - `organization_id: optional string or null`

      ID of the organization this activity is associated with.

    - `organization_uuid: optional string or null`

      Organization UUID where the activity occurred. Null when the activity is not tied to an organization (for example, login and logout events or calls to the Compliance API).
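
The `actor` variants carry different fields, so a client usually branches on `actor.type`. The following is a minimal sketch, assuming the activity has been decoded from JSON into a dict. The helper name `actor_identifier`, the choice of one field per actor type, and the sample values are hypothetical.

```python
from typing import Optional

# Assumption: one "most identifying" field is chosen per actor type.
# The field names come from the schema; the choice is illustrative.
# `anthropic_actor` is left out because its `email_address` is always null.
ID_FIELD_BY_ACTOR_TYPE = {
    "api_actor": "api_key_id",
    "user_actor": "user_id",
    "unauthenticated_user_actor": "unauthenticated_email_address",
    "system_actor": "service",
    "agent_actor": "agent_id",
    "admin_api_key_actor": "admin_api_key_id",
    "service_account_actor": "service_account_id",
    "scim_directory_sync_actor": "directory_id",
    "federated_identity_actor": "subject",
    "federated_actor": "subject",
    "attested_device_actor": "external_client_id",
}


def actor_identifier(actor: dict) -> Optional[str]:
    """Hypothetical helper: return the actor's identifying value, or None."""
    # `type` is optional, so it may be missing or unrecognized.
    field = ID_FIELD_BY_ACTOR_TYPE.get(actor.get("type"))
    if field is None:
        return None
    # Some chosen fields are optional or nullable, so use .get().
    return actor.get(field)


# Hypothetical sample value.
print(actor_identifier({"type": "agent_actor", "agent_id": "cagt_example"}))
```

Returning `None` for an unrecognized type keeps the client working if it meets an actor variant it does not handle.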

  - `TunnelCertificateAdded object`

    An inner-TLS CA certificate was added to a tunnel.

    - `type: optional "tunnel_certificate_added"`

      default: tunnel_certificate_added

    - `actor: APIActor or UserActor or UnauthenticatedUserActor or 9 more`

      - `APIActor object`

        - `type: optional "api_actor"`

          default: api_actor

        - `api_key_id: string`

        - `ip_address: string`

        - `user_agent: string`

      - `UserActor object`

        - `type: optional "user_actor"`

          default: user_actor

        - `email_address: string`

          format: email

        - `ip_address: string`

        - `user_agent: string`

        - `user_id: string`

      - `UnauthenticatedUserActor object`

        - `type: optional "unauthenticated_user_actor"`

          default: unauthenticated_user_actor

        - `ip_address: string`

        - `user_agent: string`

        - `unauthenticated_email_address: optional string or null`

          format: email

      - `AnthropicActor object`

        - `type: optional "anthropic_actor"`

          default: anthropic_actor

        - `email_address: optional string or null`

          format: email

      - `SystemActor object`

        Automated background processing performed by Anthropic systems, acting
        without a user or customer credential.

        - `type: optional "system_actor"`

          default: system_actor

        - `service: optional string or null`

          Name of the automated process that performed the action, when known.

      - `AgentActor object`

        An agent acting under its own identity rather than a user's.

        - `type: optional "agent_actor"`

          default: agent_actor

        - `agent_id: string`

          The agent's ID, such as "cagt_01HX...".

      - `AdminAPIKeyActor object`

        - `type: optional "admin_api_key_actor"`

          default: admin_api_key_actor

        - `admin_api_key_id: string`

        - `ip_address: string`

        - `user_agent: string`

      - `ServiceAccountActor object`

        - `type: optional "service_account_actor"`

          default: service_account_actor

        - `ip_address: string`

        - `service_account_id: string`

        - `user_agent: string`

      - `ScimDirectorySyncActor object`

        - `type: optional "scim_directory_sync_actor"`

          default: scim_directory_sync_actor

        - `directory_id: string`

        - `workos_event_id: string`

        - `idp_connection_type: optional string or null`

      - `FederatedIdentityActor object`

        A federated external workload authenticated via a verified OIDC token.

        Carries the verified issuer, subject, and audience claims from the
        presented JWT.

        - `type: optional "federated_identity_actor"`

          default: federated_identity_actor

        - `issuer: string`

        - `subject: string`

        - `audience: optional array of string`

        - `ip_address: optional string or null`

        - `user_agent: optional string or null`

      - `FederatedActor object`

        An external identity asserted by a trusted provider — a cloud-provider
        gateway or a customer-registered federation issuer — acting without an
        Anthropic-provisioned account or service account.

        - `type: optional "federated_actor"`

          default: federated_actor

        - `provider: Aws or Azure or Gcp or Oidc`

          - `Aws object`

            Asserting party: the AWS account the organization is bound to.

            - `type: optional "aws"`

              default: aws

            - `account_id: string`

            - `signed_principal: string`

              The AWS-signed ARN of the IAM principal that requested the token.

          - `Azure object`

            Asserting party: the Azure subscription the organization is bound to.

            - `type: optional "azure"`

              default: azure

            - `subscription_id: string`

          - `Gcp object`

            Asserting party: the GCP project the organization is bound to.

            - `type: optional "gcp"`

              default: gcp

            - `project_number: string`

          - `Oidc object`

            Asserting party: a customer-registered OIDC federation issuer.

            - `type: optional "oidc"`

              default: oidc

            - `issuer: optional string or null`

              The federation issuer's URL. Null when the presented credential failed verification.

        - `ip_address: optional string or null`

        - `subject: optional string or null`

          The provider's verified identifier for the caller; its form depends on the provider.

        - `user_agent: optional string or null`

      - `AttestedDeviceActor object`

        An attested mobile device authenticated via Apple App Attest.

        - `type: optional "attested_device_actor"`

          default: attested_device_actor

        - `external_client_id: string`

        - `kid_hash: string`

        - `ip_address: optional string or null`

        - `user_agent: optional string or null`

    - `certificate_id: string`

    - `tunnel_id: string`

    - `id: optional string`

      Unique identifier for the activity, e.g. `activity_abcd1234`.

    - `certificate_fingerprint: optional string or null`

    - `created_at: optional string`

      When this activity occurred.

      format: date-time

    - `organization_id: optional string or null`

      ID of the organization this activity is associated with.

    - `organization_uuid: optional string or null`

      Organization UUID where the activity occurred. Null when the activity is not tied to an organization (for example, login and logout events or calls to the Compliance API).
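
A `FederatedActor` nests a second union under `provider`, and each provider names its asserting party with a different field. A minimal sketch of reading it, assuming a decoded JSON dict; the helper name `describe_provider`, the output strings, and the sample values are hypothetical.

```python
def describe_provider(provider: dict) -> str:
    """Hypothetical helper: summarize the asserting party of a FederatedActor."""
    kind = provider.get("type")
    if kind == "aws":
        return f"aws account {provider['account_id']} ({provider['signed_principal']})"
    if kind == "azure":
        return f"azure subscription {provider['subscription_id']}"
    if kind == "gcp":
        return f"gcp project {provider['project_number']}"
    if kind == "oidc":
        # Assumption: an absent issuer is reported separately from a null one.
        if "issuer" not in provider:
            return "oidc issuer not reported"
        # A null issuer means the presented credential failed verification.
        if provider["issuer"] is None:
            return "oidc credential failed verification"
        return f"oidc issuer {provider['issuer']}"
    return "unknown provider"


# Hypothetical sample actor.
actor = {"type": "federated_actor", "provider": {"type": "gcp", "project_number": "123"}}
print(describe_provider(actor["provider"]))  # gcp project 123
```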

  - `TunnelCertificateRevoked object`

    A tunnel's inner-TLS CA certificate was revoked.

    - `type: optional "tunnel_certificate_revoked"`

      default: tunnel_certificate_revoked

    - `actor: APIActor or UserActor or UnauthenticatedUserActor or 9 more`

      - `APIActor object`

        - `type: optional "api_actor"`

          default: api_actor

        - `api_key_id: string`

        - `ip_address: string`

        - `user_agent: string`

      - `UserActor object`

        - `type: optional "user_actor"`

          default: user_actor

        - `email_address: string`

          format: email

        - `ip_address: string`

        - `user_agent: string`

        - `user_id: string`

      - `UnauthenticatedUserActor object`

        - `type: optional "unauthenticated_user_actor"`

          default: unauthenticated_user_actor

        - `ip_address: string`

        - `user_agent: string`

        - `unauthenticated_email_address: optional string or null`

          format: email

      - `AnthropicActor object`

        - `type: optional "anthropic_actor"`

          default: anthropic_actor

        - `email_address: optional string or null`

          format: email

      - `SystemActor object`

        Automated background processing performed by Anthropic systems, acting
        without a user or customer credential.

        - `type: optional "system_actor"`

          default: system_actor

        - `service: optional string or null`

          Name of the automated process that performed the action, when known.

      - `AgentActor object`

        An agent acting under its own identity rather than a user's.

        - `type: optional "agent_actor"`

          default: agent_actor

        - `agent_id: string`

          The agent's ID, such as "cagt_01HX...".

      - `AdminAPIKeyActor object`

        - `type: optional "admin_api_key_actor"`

          default: admin_api_key_actor

        - `admin_api_key_id: string`

        - `ip_address: string`

        - `user_agent: string`

      - `ServiceAccountActor object`

        - `type: optional "service_account_actor"`

          default: service_account_actor

        - `ip_address: string`

        - `service_account_id: string`

        - `user_agent: string`

      - `ScimDirectorySyncActor object`

        - `type: optional "scim_directory_sync_actor"`

          default: scim_directory_sync_actor

        - `directory_id: string`

        - `workos_event_id: string`

        - `idp_connection_type: optional string or null`

      - `FederatedIdentityActor object`

        A federated external workload authenticated via a verified OIDC token.

        Carries the verified issuer, subject, and audience claims from the
        presented JWT.

        - `type: optional "federated_identity_actor"`

          default: federated_identity_actor

        - `issuer: string`

        - `subject: string`

        - `audience: optional array of string`

        - `ip_address: optional string or null`

        - `user_agent: optional string or null`

      - `FederatedActor object`

        An external identity asserted by a trusted provider — a cloud-provider
        gateway or a customer-registered federation issuer — acting without an
        Anthropic-provisioned account or service account.

        - `type: optional "federated_actor"`

          default: federated_actor

        - `provider: Aws or Azure or Gcp or Oidc`

          - `Aws object`

            Asserting party: the AWS account the organization is bound to.

            - `type: optional "aws"`

              default: aws

            - `account_id: string`

            - `signed_principal: string`

              The AWS-signed ARN of the IAM principal that requested the token.

          - `Azure object`

            Asserting party: the Azure subscription the organization is bound to.

            - `type: optional "azure"`

              default: azure

            - `subscription_id: string`

          - `Gcp object`

            Asserting party: the GCP project the organization is bound to.

            - `type: optional "gcp"`

              default: gcp

            - `project_number: string`

          - `Oidc object`

            Asserting party: a customer-registered OIDC federation issuer.

            - `type: optional "oidc"`

              default: oidc

            - `issuer: optional string or null`

              The federation issuer's URL. Null when the presented credential failed verification.

        - `ip_address: optional string or null`

        - `subject: optional string or null`

          The provider's verified identifier for the caller; its form depends on the provider.

        - `user_agent: optional string or null`

      - `AttestedDeviceActor object`

        An attested mobile device authenticated via Apple App Attest.

        - `type: optional "attested_device_actor"`

          default: attested_device_actor

        - `external_client_id: string`

        - `kid_hash: string`

        - `ip_address: optional string or null`

        - `user_agent: optional string or null`

    - `certificate_id: string`

    - `tunnel_id: string`

    - `id: optional string`

      Unique identifier for the activity, e.g. `activity_abcd1234`.

    - `certificate_fingerprint: optional string or null`

    - `created_at: optional string`

      When this activity occurred.

      format: date-time

    - `organization_id: optional string or null`

      ID of the organization this activity is associated with.

    - `organization_uuid: optional string or null`

      Organization UUID where the activity occurred. Null when the activity is not tied to an organization (for example, login and logout events or calls to the Compliance API).
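
`tunnel_certificate_added` and `tunnel_certificate_revoked` both carry `tunnel_id` and `certificate_id`, so the two can be paired. A minimal sketch, assuming that the input covers the period of interest; the helper name `unrevoked_certificates` and the sample IDs are hypothetical.

```python
def unrevoked_certificates(activities: list) -> set:
    """Hypothetical helper: (tunnel_id, certificate_id) pairs added but not revoked."""
    added, revoked = set(), set()
    for activity in activities:
        kind = activity.get("type")
        if kind == "tunnel_certificate_added":
            added.add((activity["tunnel_id"], activity["certificate_id"]))
        elif kind == "tunnel_certificate_revoked":
            revoked.add((activity["tunnel_id"], activity["certificate_id"]))
    return added - revoked


# Hypothetical sample activities, trimmed to the fields used here.
sample = [
    {"type": "tunnel_certificate_added", "tunnel_id": "t1", "certificate_id": "c1"},
    {"type": "tunnel_certificate_added", "tunnel_id": "t1", "certificate_id": "c2"},
    {"type": "tunnel_certificate_revoked", "tunnel_id": "t1", "certificate_id": "c1"},
]
print(unrevoked_certificates(sample))  # {('t1', 'c2')}
```

The result reflects only the activities passed in: a certificate added before the fetched range does not appear.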

  - `TunnelCreated object`

    An MCP tunnel was created.

    - `type: optional "tunnel_created"`

      default: tunnel_created

    - `actor: APIActor or UserActor or UnauthenticatedUserActor or 9 more`

      - `APIActor object`

        - `type: optional "api_actor"`

          default: api_actor

        - `api_key_id: string`

        - `ip_address: string`

        - `user_agent: string`

      - `UserActor object`

        - `type: optional "user_actor"`

          default: user_actor

        - `email_address: string`

          format: email

        - `ip_address: string`

        - `user_agent: string`

        - `user_id: string`

      - `UnauthenticatedUserActor object`

        - `type: optional "unauthenticated_user_actor"`

          default: unauthenticated_user_actor

        - `ip_address: string`

        - `user_agent: string`

        - `unauthenticated_email_address: optional string or null`

          format: email

      - `AnthropicActor object`

        - `type: optional "anthropic_actor"`

          default: anthropic_actor

        - `email_address: optional string or null`

          format: email

      - `SystemActor object`

        Automated background processing performed by Anthropic systems, acting
        without a user or customer credential.

        - `type: optional "system_actor"`

          default: system_actor

        - `service: optional string or null`

          Name of the automated process that performed the action, when known.

      - `AgentActor object`

        An agent acting under its own identity rather than a user's.

        - `type: optional "agent_actor"`

          default: agent_actor

        - `agent_id: string`

          The agent's ID, such as "cagt_01HX...".

      - `AdminAPIKeyActor object`

        - `type: optional "admin_api_key_actor"`

          default: admin_api_key_actor

        - `admin_api_key_id: string`

        - `ip_address: string`

        - `user_agent: string`

      - `ServiceAccountActor object`

        - `type: optional "service_account_actor"`

          default: service_account_actor

        - `ip_address: string`

        - `service_account_id: string`

        - `user_agent: string`

      - `ScimDirectorySyncActor object`

        - `type: optional "scim_directory_sync_actor"`

          default: scim_directory_sync_actor

        - `directory_id: string`

        - `workos_event_id: string`

        - `idp_connection_type: optional string or null`

      - `FederatedIdentityActor object`

        A federated external workload authenticated via a verified OIDC token.

        Carries the verified issuer, subject, and audience claims from the
        presented JWT.

        - `type: optional "federated_identity_actor"`

          default: federated_identity_actor

        - `issuer: string`

        - `subject: string`

        - `audience: optional array of string`

        - `ip_address: optional string or null`

        - `user_agent: optional string or null`

      - `FederatedActor object`

        An external identity asserted by a trusted provider — a cloud-provider
        gateway or a customer-registered federation issuer — acting without an
        Anthropic-provisioned account or service account.

        - `type: optional "federated_actor"`

          default: federated_actor

        - `provider: Aws or Azure or Gcp or Oidc`

          - `Aws object`

            Asserting party: the AWS account the organization is bound to.

            - `type: optional "aws"`

              default: aws

            - `account_id: string`

            - `signed_principal: string`

              The AWS-signed ARN of the IAM principal that requested the token.

          - `Azure object`

            Asserting party: the Azure subscription the organization is bound to.

            - `type: optional "azure"`

              default: azure

            - `subscription_id: string`

          - `Gcp object`

            Asserting party: the GCP project the organization is bound to.

            - `type: optional "gcp"`

              default: gcp

            - `project_number: string`

          - `Oidc object`

            Asserting party: a customer-registered OIDC federation issuer.

            - `type: optional "oidc"`

              default: oidc

            - `issuer: optional string or null`

              The federation issuer's URL. Null when the presented credential failed verification.

        - `ip_address: optional string or null`

        - `subject: optional string or null`

          The provider's verified identifier for the caller; its form depends on the provider.

        - `user_agent: optional string or null`

      - `AttestedDeviceActor object`

        An attested mobile device authenticated via Apple App Attest.

        - `type: optional "attested_device_actor"`

          default: attested_device_actor

        - `external_client_id: string`

        - `kid_hash: string`

        - `ip_address: optional string or null`

        - `user_agent: optional string or null`

    - `tunnel_id: string`

    - `id: optional string`

      Unique identifier for the activity, e.g. `activity_abcd1234`.

    - `created_at: optional string`

      When this activity occurred.

      format: date-time

    - `organization_id: optional string or null`

      ID of the organization this activity is associated with.

    - `organization_uuid: optional string or null`

      Organization UUID where the activity occurred. Null when the activity is not tied to an organization (for example, login and logout events or calls to the Compliance API).

    - `tunnel_token_id: optional string or null`

      ID of the tunnel token issued with the tunnel and returned once in the create response. Set only when creating the tunnel also issued its token; absent for a tunnel whose token is revealed separately.
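
The presence of `tunnel_token_id` tells you whether a tunnel's token was issued at creation. A minimal sketch that groups `tunnel_created` activities on that field, assuming a null value is treated the same as an absent one; the helper name `group_by_token_issuance` and the sample IDs are hypothetical.

```python
def group_by_token_issuance(activities: list) -> dict:
    """Hypothetical helper: split created tunnels by when their token was issued."""
    groups = {"issued_at_creation": [], "revealed_separately": []}
    for activity in activities:
        if activity.get("type") != "tunnel_created":
            continue
        # Assumption: null and absent both mean no token was issued at creation.
        if activity.get("tunnel_token_id") is not None:
            groups["issued_at_creation"].append(activity["tunnel_id"])
        else:
            groups["revealed_separately"].append(activity["tunnel_id"])
    return groups


# Hypothetical sample activities, trimmed to the fields used here.
sample = [
    {"type": "tunnel_created", "tunnel_id": "t1", "tunnel_token_id": "tok1"},
    {"type": "tunnel_created", "tunnel_id": "t2"},
]
print(group_by_token_issuance(sample))
```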

  - `TunnelTokenMinted object`

    An access token for MCP tunnels was created.

    - `type: optional "tunnel_token_minted"`

      default: tunnel_token_minted

    - `actor: APIActor or UserActor or UnauthenticatedUserActor or 9 more`

      - `APIActor object`

        - `type: optional "api_actor"`

          default: api_actor

        - `api_key_id: string`

        - `ip_address: string`

        - `user_agent: string`

      - `UserActor object`

        - `type: optional "user_actor"`

          default: user_actor

        - `email_address: string`

          format: email

        - `ip_address: string`

        - `user_agent: string`

        - `user_id: string`

      - `UnauthenticatedUserActor object`

        - `type: optional "unauthenticated_user_actor"`

          default: unauthenticated_user_actor

        - `ip_address: string`

        - `user_agent: string`

        - `unauthenticated_email_address: optional string or null`

          format: email

      - `AnthropicActor object`

        - `type: optional "anthropic_actor"`

          default: anthropic_actor

        - `email_address: optional string or null`

          format: email

      - `SystemActor object`

        Automated background processing performed by Anthropic systems, acting
        without a user or customer credential.

        - `type: optional "system_actor"`

          default: system_actor

        - `service: optional string or null`

          Name of the automated process that performed the action, when known.

      - `AgentActor object`

        An agent acting under its own identity rather than a user's.

        - `type: optional "agent_actor"`

          default: agent_actor

        - `agent_id: string`

          The agent's ID, such as "cagt_01HX...".

      - `AdminAPIKeyActor object`

        - `type: optional "admin_api_key_actor"`

          default: admin_api_key_actor

        - `admin_api_key_id: string`

        - `ip_address: string`

        - `user_agent: string`

      - `ServiceAccountActor object`

        - `type: optional "service_account_actor"`

          default: service_account_actor

        - `ip_address: string`

        - `service_account_id: string`

        - `user_agent: string`

      - `ScimDirectorySyncActor object`

        - `type: optional "scim_directory_sync_actor"`

          default: scim_directory_sync_actor

        - `directory_id: string`

        - `workos_event_id: string`

        - `idp_connection_type: optional string or null`

      - `FederatedIdentityActor object`

        A federated external workload authenticated via a verified OIDC token.

        Carries the verified issuer, subject, and audience claims from the
        presented JWT.

        - `type: optional "federated_identity_actor"`

          default: federated_identity_actor

        - `issuer: string`

        - `subject: string`

        - `audience: optional array of string`

        - `ip_address: optional string or null`

        - `user_agent: optional string or null`

      - `FederatedActor object`

        An external identity asserted by a trusted provider — a cloud-provider
        gateway or a customer-registered federation issuer — acting without an
        Anthropic-provisioned account or service account.

        - `type: optional "federated_actor"`

          default: federated_actor

        - `provider: Aws or Azure or Gcp or Oidc`

          - `Aws object`

            Asserting party: the AWS account the organization is bound to.

            - `type: optional "aws"`

              default: aws

            - `account_id: string`

            - `signed_principal: string`

              The AWS-signed ARN of the IAM principal that requested the token.

          - `Azure object`

            Asserting party: the Azure subscription the organization is bound to.

            - `type: optional "azure"`

              default: azure

            - `subscription_id: string`

          - `Gcp object`

            Asserting party: the GCP project the organization is bound to.

            - `type: optional "gcp"`

              default: gcp

            - `project_number: string`

          - `Oidc object`

            Asserting party: a customer-registered OIDC federation issuer.

            - `type: optional "oidc"`

              default: oidc

            - `issuer: optional string or null`

              The federation issuer's URL. Null when the presented credential failed verification.

        - `ip_address: optional string or null`

        - `subject: optional string or null`

          The provider's verified identifier for the caller; its form depends on the provider.

        - `user_agent: optional string or null`

      - `AttestedDeviceActor object`

        An attested mobile device authenticated via Apple App Attest.

        - `type: optional "attested_device_actor"`

          default: attested_device_actor

        - `external_client_id: string`

        - `kid_hash: string`

        - `ip_address: optional string or null`

        - `user_agent: optional string or null`

    - `token_id: string`

    - `id: optional string`

      Unique identifier for the activity, e.g. `activity_abcd1234`.

    - `created_at: optional string`

      When this activity occurred.

      format: date-time

    - `organization_id: optional string or null`

      ID of the organization this activity is associated with.

    - `organization_uuid: optional string or null`

      Organization UUID where the activity occurred. Null when the activity is not tied to an organization (for example, login and logout events or calls to the Compliance API).

    - `token_name: optional string or null`

    - `tunnel_id: optional string or null`

      ID of the single tunnel the token is limited to; absent for a token that is not limited to one tunnel.
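
Because `tunnel_id` is absent for a token that is not limited to one tunnel, a review can use it to find those tokens. A minimal sketch, assuming a null `tunnel_id` means the same as an absent one; the helper name `unscoped_tokens` and the sample values are hypothetical.

```python
def unscoped_tokens(activities: list) -> list:
    """Hypothetical helper: label minted tokens not limited to one tunnel."""
    return [
        # `token_name` is optional, so fall back to the required `token_id`.
        activity.get("token_name") or activity["token_id"]
        for activity in activities
        if activity.get("type") == "tunnel_token_minted"
        # Assumption: null and absent both mean "not limited to one tunnel".
        and activity.get("tunnel_id") is None
    ]


# Hypothetical sample activities, trimmed to the fields used here.
sample = [
    {"type": "tunnel_token_minted", "token_id": "tok1", "tunnel_id": "t1"},
    {"type": "tunnel_token_minted", "token_id": "tok2", "token_name": "ci"},
    {"type": "tunnel_token_minted", "token_id": "tok3", "token_name": None},
]
print(unscoped_tokens(sample))  # ['ci', 'tok3']
```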

  - `TunnelTokenRevealed object`

    The Cloudflare connector secret for a tunnel was revealed to the caller.

    - `type: optional "tunnel_token_revealed"`

      default: tunnel_token_revealed

    - `actor: APIActor or UserActor or UnauthenticatedUserActor or 9 more`

      - `APIActor object`

        - `type: optional "api_actor"`

          default: api_actor

        - `api_key_id: string`

        - `ip_address: string`

        - `user_agent: string`

      - `UserActor object`

        - `type: optional "user_actor"`

          default: user_actor

        - `email_address: string`

          format: email

        - `ip_address: string`

        - `user_agent: string`

        - `user_id: string`

      - `UnauthenticatedUserActor object`

        - `type: optional "unauthenticated_user_actor"`

          default: unauthenticated_user_actor

        - `ip_address: string`

        - `user_agent: string`

        - `unauthenticated_email_address: optional string or null`

          format: email

      - `AnthropicActor object`

        - `type: optional "anthropic_actor"`

          default: anthropic_actor

        - `email_address: optional string or null`

          format: email

      - `SystemActor object`

        Automated background processing performed by Anthropic systems, acting
        without a user or customer credential.

        - `type: optional "system_actor"`

          default: system_actor

        - `service: optional string or null`

          Name of the automated process that performed the action, when known.

      - `AgentActor object`

        An agent acting under its own identity rather than a user's.

        - `type: optional "agent_actor"`

          default: agent_actor

        - `agent_id: string`

          The agent's ID, such as "cagt_01HX...".

      - `AdminAPIKeyActor object`

        - `type: optional "admin_api_key_actor"`

          default: admin_api_key_actor

        - `admin_api_key_id: string`

        - `ip_address: string`

        - `user_agent: string`

      - `ServiceAccountActor object`

        - `type: optional "service_account_actor"`

          default: service_account_actor

        - `ip_address: string`

        - `service_account_id: string`

        - `user_agent: string`

      - `ScimDirectorySyncActor object`

        - `type: optional "scim_directory_sync_actor"`

          default: scim_directory_sync_actor

        - `directory_id: string`

        - `workos_event_id: string`

        - `idp_connection_type: optional string or null`

      - `FederatedIdentityActor object`

        A federated external workload authenticated via a verified OIDC token.

        Carries the verified issuer, subject, and audience claims from the
        presented JWT.

        - `type: optional "federated_identity_actor"`

          default: federated_identity_actor

        - `issuer: string`

        - `subject: string`

        - `audience: optional array of string`

        - `ip_address: optional string or null`

        - `user_agent: optional string or null`

      - `FederatedActor object`

        An external identity asserted by a trusted provider — a cloud-provider
        gateway or a customer-registered federation issuer — acting without an
        Anthropic-provisioned account or service account.

        - `type: optional "federated_actor"`

          default: federated_actor

        - `provider: Aws or Azure or Gcp or Oidc`

          - `Aws object`

            Asserting party: the AWS account the organization is bound to.

            - `type: optional "aws"`

              default: aws

            - `account_id: string`

            - `signed_principal: string`

              The AWS-signed ARN of the IAM principal that requested the token.

          - `Azure object`

            Asserting party: the Azure subscription the organization is bound to.

            - `type: optional "azure"`

              default: azure

            - `subscription_id: string`

          - `Gcp object`

            Asserting party: the GCP project the organization is bound to.

            - `type: optional "gcp"`

              default: gcp

            - `project_number: string`

          - `Oidc object`

            Asserting party: a customer-registered OIDC federation issuer.

            - `type: optional "oidc"`

              default: oidc

            - `issuer: optional string or null`

              The federation issuer's URL. Null when the presented credential failed verification.

        - `ip_address: optional string or null`

        - `subject: optional string or null`

          The provider's verified identifier for the caller; its form depends on the provider.

        - `user_agent: optional string or null`

      - `AttestedDeviceActor object`

        An attested mobile device authenticated via Apple App Attest.

        - `type: optional "attested_device_actor"`

          default: attested_device_actor

        - `external_client_id: string`

        - `kid_hash: string`

        - `ip_address: optional string or null`

        - `user_agent: optional string or null`

    - `tunnel_id: string`

    - `tunnel_token_id: string`

    - `id: optional string`

      Unique identifier for the activity, e.g. `activity_abcd1234`.

    - `created_at: optional string`

      When this activity occurred.

      format: date-time

    - `organization_id: optional string or null`

      ID of the organization this activity is associated with.

    - `organization_uuid: optional string or null`

      Organization UUID where the activity occurred. Null when the activity is not tied to an organization (for example, login and logout events or calls to the Compliance API).
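
To audit how often a connector secret was revealed, you can filter on `tunnel_token_revealed` and count the results per token. A minimal sketch, assuming `activity_types[]` is sent as a repeated, percent-encoded query parameter; the helper names `activities_path` and `reveal_counts` and the sample IDs are hypothetical, and authentication and paging are left out.

```python
from collections import Counter
from urllib.parse import urlencode


def activities_path(activity_types: list) -> str:
    """Hypothetical helper: build the request path with a type filter."""
    # Assumption: the array filter is one repeated key per value.
    query = urlencode([("activity_types[]", t) for t in activity_types])
    return f"/v1/compliance/activities?{query}"


def reveal_counts(activities: list) -> Counter:
    """Hypothetical helper: count reveals per (tunnel_id, tunnel_token_id)."""
    return Counter(
        (activity["tunnel_id"], activity["tunnel_token_id"])
        for activity in activities
        if activity.get("type") == "tunnel_token_revealed"
    )


# Hypothetical sample activities, trimmed to the fields used here.
sample = [
    {"type": "tunnel_token_revealed", "tunnel_id": "t1", "tunnel_token_id": "tok1"},
    {"type": "tunnel_token_revealed", "tunnel_id": "t1", "tunnel_token_id": "tok1"},
]
print(activities_path(["tunnel_token_revealed"]))
print(reveal_counts(sample)[("t1", "tok1")])  # 2
```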

  - `TunnelTokenRevoked object`

    An access token for MCP tunnels was revoked.

    - `type: optional "tunnel_token_revoked"`

      default: tunnel_token_revoked

    - `actor: APIActor or UserActor or UnauthenticatedUserActor or 9 more`

      - `APIActor object`

        - `type: optional "api_actor"`

          default: api_actor

        - `api_key_id: string`

        - `ip_address: string`

        - `user_agent: string`

      - `UserActor object`

        - `type: optional "user_actor"`

          default: user_actor

        - `email_address: string`

          format: email

        - `ip_address: string`

        - `user_agent: string`

        - `user_id: string`

      - `UnauthenticatedUserActor object`

        - `type: optional "unauthenticated_user_actor"`

          default: unauthenticated_user_actor

        - `ip_address: string`

        - `user_agent: string`

        - `unauthenticated_email_address: optional string or null`

          format: email

      - `AnthropicActor object`

        - `type: optional "anthropic_actor"`

          default: anthropic_actor

        - `email_address: optional string or null`

          format: email

      - `SystemActor object`

        Automated background processing performed by Anthropic systems, acting
        without a user or customer credential.

        - `type: optional "system_actor"`

          default: system_actor

        - `service: optional string or null`

          Name of the automated process that performed the action, when known.

      - `AgentActor object`

        An agent acting under its own identity rather than a user's.

        - `type: optional "agent_actor"`

          default: agent_actor

        - `agent_id: string`

          The agent's ID, such as "cagt_01HX...".

      - `AdminAPIKeyActor object`

        - `type: optional "admin_api_key_actor"`

          default: admin_api_key_actor

        - `admin_api_key_id: string`

        - `ip_address: string`

        - `user_agent: string`

      - `ServiceAccountActor object`

        - `type: optional "service_account_actor"`

          default: service_account_actor

        - `ip_address: string`

        - `service_account_id: string`

        - `user_agent: string`

      - `ScimDirectorySyncActor object`

        - `type: optional "scim_directory_sync_actor"`

          default: scim_directory_sync_actor

        - `directory_id: string`

        - `workos_event_id: string`

        - `idp_connection_type: optional string or null`

      - `FederatedIdentityActor object`

        A federated external workload authenticated via a verified OIDC token.

        Carries the verified issuer, subject, and audience claims from the
        presented JWT.

        - `type: optional "federated_identity_actor"`

          default: federated_identity_actor

        - `issuer: string`

        - `subject: string`

        - `audience: optional array of string`

        - `ip_address: optional string or null`

        - `user_agent: optional string or null`

      - `FederatedActor object`

        An external identity asserted by a trusted provider — a cloud-provider
        gateway or a customer-registered federation issuer — acting without an
        Anthropic-provisioned account or service account.

        - `type: optional "federated_actor"`

          default: federated_actor

        - `provider: Aws or Azure or Gcp or Oidc`

          - `Aws object`

            Asserting party: the AWS account the organization is bound to.

            - `type: optional "aws"`

              default: aws

            - `account_id: string`

            - `signed_principal: string`

              The AWS-signed ARN of the IAM principal that requested the token.

          - `Azure object`

            Asserting party: the Azure subscription the organization is bound to.

            - `type: optional "azure"`

              default: azure

            - `subscription_id: string`

          - `Gcp object`

            Asserting party: the GCP project the organization is bound to.

            - `type: optional "gcp"`

              default: gcp

            - `project_number: string`

          - `Oidc object`

            Asserting party: a customer-registered OIDC federation issuer.

            - `type: optional "oidc"`

              default: oidc

            - `issuer: optional string or null`

              The federation issuer's URL. Null when the presented credential failed verification.

        - `ip_address: optional string or null`

        - `subject: optional string or null`

          The provider's verified identifier for the caller; its form depends on the provider.

        - `user_agent: optional string or null`

      - `AttestedDeviceActor object`

        An attested mobile device authenticated via Apple App Attest.

        - `type: optional "attested_device_actor"`

          default: attested_device_actor

        - `external_client_id: string`

        - `kid_hash: string`

        - `ip_address: optional string or null`

        - `user_agent: optional string or null`

    - `token_id: string`

    - `id: optional string`

      Unique identifier for the activity, e.g. `activity_abcd1234`.

    - `created_at: optional string`

      When this activity occurred.

      format: date-time

    - `organization_id: optional string or null`

      ID of the organization this activity is associated with.

    - `organization_uuid: optional string or null`

      Organization UUID where the activity occurred. Null when the activity is not tied to an organization (for example, login and logout events or calls to the Compliance API).

    - `token_name: optional string or null`

      Name the administrator gave the token when it was created, if any.
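
    To show who revoked which token, a consumer has to handle both the `actor` union and the optional `token_name`. The sketch below is one way to do that, covering only three actor variants and falling back to the raw `type` for the rest. The helper names and the summary wording are hypothetical.

    ```typescript
    // Only the actor fields this sketch reads; the full schema has more.
    interface ActorFields {
      type?: string;
      email_address?: string | null;
      admin_api_key_id?: string;
      service?: string | null;
    }

    interface TunnelTokenRevoked {
      actor: ActorFields;
      token_id: string;
      token_name?: string | null;
    }

    // Hypothetical helper: picks the most readable identifier for the actor.
    function actorLabel(actor: ActorFields): string {
      switch (actor.type) {
        case "user_actor":
          return actor.email_address ?? "unknown user";
        case "admin_api_key_actor":
          return `admin key ${actor.admin_api_key_id ?? "unknown"}`;
        case "system_actor":
          return actor.service ?? "Anthropic system";
        default:
          // Variants not handled here are shown by their type string.
          return actor.type ?? "unknown actor";
      }
    }

    // Hypothetical helper: includes the name when set, and always keeps the ID.
    function summarizeRevocation(activity: TunnelTokenRevoked): string {
      const token = activity.token_name
        ? `${activity.token_name} (${activity.token_id})`
        : activity.token_id;
      return `${actorLabel(activity.actor)} revoked ${token}`;
    }
    ```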

  - `TunnelTokenRotated object`

    The Cloudflare connector secret for a tunnel was rotated.

    `tunnel_token_id` is the ID of the *newly issued* token. The rotation
    invalidates the previous token, whose ID is not recorded here.

    - `type: optional "tunnel_token_rotated"`

      default: tunnel_token_rotated

    - `actor: APIActor or UserActor or UnauthenticatedUserActor or 9 more`

      - `APIActor object`

        - `type: optional "api_actor"`

          default: api_actor

        - `api_key_id: string`

        - `ip_address: string`

        - `user_agent: string`

      - `UserActor object`

        - `type: optional "user_actor"`

          default: user_actor

        - `email_address: string`

          format: email

        - `ip_address: string`

        - `user_agent: string`

        - `user_id: string`

      - `UnauthenticatedUserActor object`

        - `type: optional "unauthenticated_user_actor"`

          default: unauthenticated_user_actor

        - `ip_address: string`

        - `user_agent: string`

        - `unauthenticated_email_address: optional string or null`

          format: email

      - `AnthropicActor object`

        - `type: optional "anthropic_actor"`

          default: anthropic_actor

        - `email_address: optional string or null`

          format: email

      - `SystemActor object`

        Automated background processing performed by Anthropic systems, acting
        without a user or customer credential.

        - `type: optional "system_actor"`

          default: system_actor

        - `service: optional string or null`

          Name of the automated process that performed the action, when known.

      - `AgentActor object`

        An agent acting under its own identity rather than a user's.

        - `type: optional "agent_actor"`

          default: agent_actor

        - `agent_id: string`

          The agent's ID, such as "cagt_01HX...".

      - `AdminAPIKeyActor object`

        - `type: optional "admin_api_key_actor"`

          default: admin_api_key_actor

        - `admin_api_key_id: string`

        - `ip_address: string`

        - `user_agent: string`

      - `ServiceAccountActor object`

        - `type: optional "service_account_actor"`

          default: service_account_actor

        - `ip_address: string`

        - `service_account_id: string`

        - `user_agent: string`

      - `ScimDirectorySyncActor object`

        - `type: optional "scim_directory_sync_actor"`

          default: scim_directory_sync_actor

        - `directory_id: string`

        - `workos_event_id: string`

        - `idp_connection_type: optional string or null`

      - `FederatedIdentityActor object`

        A federated external workload authenticated via a verified OIDC token.

        Carries the verified issuer, subject, and audience claims from the
        presented JWT.

        - `type: optional "federated_identity_actor"`

          default: federated_identity_actor

        - `issuer: string`

        - `subject: string`

        - `audience: optional array of string`

        - `ip_address: optional string or null`

        - `user_agent: optional string or null`

      - `FederatedActor object`

        An external identity asserted by a trusted provider — a cloud-provider
        gateway or a customer-registered federation issuer — acting without an
        Anthropic-provisioned account or service account.

        - `type: optional "federated_actor"`

          default: federated_actor

        - `provider: Aws or Azure or Gcp or Oidc`

          - `Aws object`

            Asserting party: the AWS account the organization is bound to.

            - `type: optional "aws"`

              default: aws

            - `account_id: string`

            - `signed_principal: string`

              The AWS-signed ARN of the IAM principal that requested the token.

          - `Azure object`

            Asserting party: the Azure subscription the organization is bound to.

            - `type: optional "azure"`

              default: azure

            - `subscription_id: string`

          - `Gcp object`

            Asserting party: the GCP project the organization is bound to.

            - `type: optional "gcp"`

              default: gcp

            - `project_number: string`

          - `Oidc object`

            Asserting party: a customer-registered OIDC federation issuer.

            - `type: optional "oidc"`

              default: oidc

            - `issuer: optional string or null`

              The federation issuer's URL. Null when the presented credential failed verification.

        - `ip_address: optional string or null`

        - `subject: optional string or null`

          The provider's verified identifier for the caller; its form depends on the provider.

        - `user_agent: optional string or null`

      - `AttestedDeviceActor object`

        An attested mobile device authenticated via Apple App Attest.

        - `type: optional "attested_device_actor"`

          default: attested_device_actor

        - `external_client_id: string`

        - `kid_hash: string`

        - `ip_address: optional string or null`

        - `user_agent: optional string or null`

    - `tunnel_id: string`

    - `tunnel_token_id: string`

    - `id: optional string`

      Unique identifier for the activity, e.g. `activity_abcd1234`.

    - `created_at: optional string`

      When this activity occurred.

      format: date-time

    - `organization_id: optional string or null`

      ID of the organization this activity is associated with.

    - `organization_uuid: optional string or null`

      Organization UUID where the activity occurred. Null when the activity is not tied to an organization (for example, login and logout events or calls to the Compliance API).

    - `reason: optional string or null`
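
    Since a rotation records only the new token's ID, the invalidated ID can at best be inferred from the preceding rotation of the same tunnel. This sketch does so under two assumptions: a tunnel has one current token at a time, and no rotation is missing from the input. The `linkRotations` helper and its output shape are hypothetical.

    ```typescript
    interface TunnelTokenRotated {
      tunnel_id: string;
      tunnel_token_id: string; // ID of the newly issued token
      created_at?: string; // date-time
    }

    // Hypothetical output shape.
    interface RotationLink {
      tunnelId: string;
      newTokenId: string;
      previousTokenId: string | null; // null when no earlier rotation was seen
    }

    function linkRotations(rotations: TunnelTokenRotated[]): RotationLink[] {
      // Activities without a timestamp cannot be ordered, so they are skipped.
      const dated = rotations.filter((r) => r.created_at !== undefined);
      dated.sort((a, b) => Date.parse(a.created_at!) - Date.parse(b.created_at!));

      // Assumption: each rotation replaces the token from the previous rotation.
      const lastToken: Record<string, string> = {};
      return dated.map((r) => {
        const previousTokenId = lastToken[r.tunnel_id] ?? null;
        lastToken[r.tunnel_id] = r.tunnel_token_id;
        return { tunnelId: r.tunnel_id, newTokenId: r.tunnel_token_id, previousTokenId };
      });
    }
    ```

    The earliest rotation seen for each tunnel always yields `null`, because the token it replaced was issued outside the input.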

  - `TwoStepVerificationMethodAdded object`

    A two-step verification method was added to a user's account.

    - `type: optional "two_step_verification_method_added"`

      default: two_step_verification_method_added

    - `actor: APIActor or UserActor or UnauthenticatedUserActor or 9 more`

      - `APIActor object`

        - `type: optional "api_actor"`

          default: api_actor

        - `api_key_id: string`

        - `ip_address: string`

        - `user_agent: string`

      - `UserActor object`

        - `type: optional "user_actor"`

          default: user_actor

        - `email_address: string`

          format: email

        - `ip_address: string`

        - `user_agent: string`

        - `user_id: string`

      - `UnauthenticatedUserActor object`

        - `type: optional "unauthenticated_user_actor"`

          default: unauthenticated_user_actor

        - `ip_address: string`

        - `user_agent: string`

        - `unauthenticated_email_address: optional string or null`

          format: email

      - `AnthropicActor object`

        - `type: optional "anthropic_actor"`

          default: anthropic_actor

        - `email_address: optional string or null`

          format: email

      - `SystemActor object`

        Automated background processing performed by Anthropic systems, acting
        without a user or customer credential.

        - `type: optional "system_actor"`

          default: system_actor

        - `service: optional string or null`

          Name of the automated process that performed the action, when known.

      - `AgentActor object`

        An agent acting under its own identity rather than a user's.

        - `type: optional "agent_actor"`

          default: agent_actor

        - `agent_id: string`

          The agent's ID, such as "cagt_01HX...".

      - `AdminAPIKeyActor object`

        - `type: optional "admin_api_key_actor"`

          default: admin_api_key_actor

        - `admin_api_key_id: string`

        - `ip_address: string`

        - `user_agent: string`

      - `ServiceAccountActor object`

        - `type: optional "service_account_actor"`

          default: service_account_actor

        - `ip_address: string`

        - `service_account_id: string`

        - `user_agent: string`

      - `ScimDirectorySyncActor object`

        - `type: optional "scim_directory_sync_actor"`

          default: scim_directory_sync_actor

        - `directory_id: string`

        - `workos_event_id: string`

        - `idp_connection_type: optional string or null`

      - `FederatedIdentityActor object`

        A federated external workload authenticated via a verified OIDC token.

        Carries the verified issuer, subject, and audience claims from the
        presented JWT.

        - `type: optional "federated_identity_actor"`

          default: federated_identity_actor

        - `issuer: string`

        - `subject: string`

        - `audience: optional array of string`

        - `ip_address: optional string or null`

        - `user_agent: optional string or null`

      - `FederatedActor object`

        An external identity asserted by a trusted provider — a cloud-provider
        gateway or a customer-registered federation issuer — acting without an
        Anthropic-provisioned account or service account.

        - `type: optional "federated_actor"`

          default: federated_actor

        - `provider: Aws or Azure or Gcp or Oidc`

          - `Aws object`

            Asserting party: the AWS account the organization is bound to.

            - `type: optional "aws"`

              default: aws

            - `account_id: string`

            - `signed_principal: string`

              The AWS-signed ARN of the IAM principal that requested the token.

          - `Azure object`

            Asserting party: the Azure subscription the organization is bound to.

            - `type: optional "azure"`

              default: azure

            - `subscription_id: string`

          - `Gcp object`

            Asserting party: the GCP project the organization is bound to.

            - `type: optional "gcp"`

              default: gcp

            - `project_number: string`

          - `Oidc object`

            Asserting party: a customer-registered OIDC federation issuer.

            - `type: optional "oidc"`

              default: oidc

            - `issuer: optional string or null`

              The federation issuer's URL. Null when the presented credential failed verification.

        - `ip_address: optional string or null`

        - `subject: optional string or null`

          The provider's verified identifier for the caller; its form depends on the provider.

        - `user_agent: optional string or null`

      - `AttestedDeviceActor object`

        An attested mobile device authenticated via Apple App Attest.

        - `type: optional "attested_device_actor"`

          default: attested_device_actor

        - `external_client_id: string`

        - `kid_hash: string`

        - `ip_address: optional string or null`

        - `user_agent: optional string or null`

    - `method_id: string`

      Tagged ID of the two-step verification method that was added, e.g. "tsvm_...".

    - `method_type: "sms" or "unspecified"`

      The kind of two-step verification method that was added. `sms` means codes sent by text message. New values may be added over time.

      - `"sms"`

      - `"unspecified"`

    - `user_id: string`

      Tagged ID of the user whose two-step verification method was added, e.g. "user_01HX...".

    - `id: optional string`

      Unique identifier for the activity, e.g. `activity_abcd1234`.

    - `created_at: optional string`

      When this activity occurred.

      format: date-time

    - `organization_id: optional string or null`

      ID of the organization this activity is associated with.

    - `organization_uuid: optional string or null`

      Organization UUID where the activity occurred. Null when the activity is not tied to an organization (for example, login and logout events or calls to the Compliance API).
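
    Because `method_type` may gain values over time, it is safer to treat it as an open string than as a closed enum. A minimal sketch follows; the `methodTypeLabel` helper and its display strings are hypothetical.

    ```typescript
    // Hypothetical helper: maps `method_type` to display text.
    // The parameter is a plain string so future values do not break parsing.
    function methodTypeLabel(methodType: string): string {
      switch (methodType) {
        case "sms":
          return "Text message code";
        case "unspecified":
          return "Unspecified method";
        default:
          // Keep the raw value visible instead of dropping the activity.
          return `Unrecognized method (${methodType})`;
      }
    }
    ```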

  - `TwoStepVerificationMethodRemoved object`

    A two-step verification method was removed from a user's account.

    - `type: optional "two_step_verification_method_removed"`

      default: two_step_verification_method_removed

    - `actor: APIActor or UserActor or UnauthenticatedUserActor or 9 more`

      - `APIActor object`

        - `type: optional "api_actor"`

          default: api_actor

        - `api_key_id: string`

        - `ip_address: string`

        - `user_agent: string`

      - `UserActor object`

        - `type: optional "user_actor"`

          default: user_actor

        - `email_address: string`

          format: email

        - `ip_address: string`

        - `user_agent: string`

        - `user_id: string`

      - `UnauthenticatedUserActor object`

        - `type: optional "unauthenticated_user_actor"`

          default: unauthenticated_user_actor

        - `ip_address: string`

        - `user_agent: string`

        - `unauthenticated_email_address: optional string or null`

          format: email

      - `AnthropicActor object`

        - `type: optional "anthropic_actor"`

          default: anthropic_actor

        - `email_address: optional string or null`

          format: email

      - `SystemActor object`

        Automated background processing performed by Anthropic systems, acting
        without a user or customer credential.

        - `type: optional "system_actor"`

          default: system_actor

        - `service: optional string or null`

          Name of the automated process that performed the action, when known.

      - `AgentActor object`

        An agent acting under its own identity rather than a user's.

        - `type: optional "agent_actor"`

          default: agent_actor

        - `agent_id: string`

          The agent's ID, such as "cagt_01HX...".

      - `AdminAPIKeyActor object`

        - `type: optional "admin_api_key_actor"`

          default: admin_api_key_actor

        - `admin_api_key_id: string`

        - `ip_address: string`

        - `user_agent: string`

      - `ServiceAccountActor object`

        - `type: optional "service_account_actor"`

          default: service_account_actor

        - `ip_address: string`

        - `service_account_id: string`

        - `user_agent: string`

      - `ScimDirectorySyncActor object`

        - `type: optional "scim_directory_sync_actor"`

          default: scim_directory_sync_actor

        - `directory_id: string`

        - `workos_event_id: string`

        - `idp_connection_type: optional string or null`

      - `FederatedIdentityActor object`

        A federated external workload authenticated via a verified OIDC token.

        Carries the verified issuer, subject, and audience claims from the
        presented JWT.

        - `type: optional "federated_identity_actor"`

          default: federated_identity_actor

        - `issuer: string`

        - `subject: string`

        - `audience: optional array of string`

        - `ip_address: optional string or null`

        - `user_agent: optional string or null`

      - `FederatedActor object`

        An external identity asserted by a trusted provider — a cloud-provider
        gateway or a customer-registered federation issuer — acting without an
        Anthropic-provisioned account or service account.

        - `type: optional "federated_actor"`

          default: federated_actor

        - `provider: Aws or Azure or Gcp or Oidc`

          - `Aws object`

            Asserting party: the AWS account the organization is bound to.

            - `type: optional "aws"`

              default: aws

            - `account_id: string`

            - `signed_principal: string`

              The AWS-signed ARN of the IAM principal that requested the token.

          - `Azure object`

            Asserting party: the Azure subscription the organization is bound to.

            - `type: optional "azure"`

              default: azure

            - `subscription_id: string`

          - `Gcp object`

            Asserting party: the GCP project the organization is bound to.

            - `type: optional "gcp"`

              default: gcp

            - `project_number: string`

          - `Oidc object`

            Asserting party: a customer-registered OIDC federation issuer.

            - `type: optional "oidc"`

              default: oidc

            - `issuer: optional string or null`

              The federation issuer's URL. Null when the presented credential failed verification.

        - `ip_address: optional string or null`

        - `subject: optional string or null`

          The provider's verified identifier for the caller; its form depends on the provider.

        - `user_agent: optional string or null`

      - `AttestedDeviceActor object`

        An attested mobile device authenticated via Apple App Attest.

        - `type: optional "attested_device_actor"`

          default: attested_device_actor

        - `external_client_id: string`

        - `kid_hash: string`

        - `ip_address: optional string or null`

        - `user_agent: optional string or null`

    - `method_id: string`

      Tagged ID of the two-step verification method that was removed, e.g. "tsvm_...".

    - `method_type: "sms" or "unspecified"`

      The kind of two-step verification method that was removed. `sms` means codes sent by text message. New values may be added over time.

      - `"sms"`

      - `"unspecified"`

    - `user_id: string`

      Tagged ID of the user whose two-step verification method was removed, e.g. "user_01HX...".

    - `id: optional string`

      Unique identifier for the activity, e.g. `activity_abcd1234`.

    - `created_at: optional string`

      When this activity occurred.

      format: date-time

    - `organization_id: optional string or null`

      ID of the organization this activity is associated with.

    - `organization_uuid: optional string or null`

      Organization UUID where the activity occurred. Null when the activity is not tied to an organization (for example, login and logout events or calls to the Compliance API).
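
    The added and removed activities both carry `user_id` and `method_id`, so replaying them can approximate which methods each user still has. This sketch assumes the input is sorted oldest first, that `type` is present, and that a removal reports the same `method_id` as the matching addition. The `activeMethods` helper is hypothetical.

    ```typescript
    interface MethodActivity {
      // Assumption: `type` is present (the schema marks it optional).
      type:
        | "two_step_verification_method_added"
        | "two_step_verification_method_removed";
      user_id: string;
      method_id: string;
    }

    // Hypothetical helper: returns the remaining method IDs for each user.
    function activeMethods(oldestFirst: MethodActivity[]): Record<string, string[]> {
      const byUser: Record<string, string[]> = {};
      for (const activity of oldestFirst) {
        // Drop any existing entry first, so repeated additions are not double counted.
        const others = (byUser[activity.user_id] ?? []).filter(
          (id) => id !== activity.method_id,
        );
        byUser[activity.user_id] =
          activity.type === "two_step_verification_method_added"
            ? [...others, activity.method_id]
            : others;
      }
      return byUser;
    }
    ```

    Methods added before the earliest fetched activity do not appear in the result, so an empty list does not prove that a user has no method.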

  - `UserConsentRecorded object`

    A user granted consent for a specific entity (e.g. consumer health consent for an MCP server).

    - `type: optional "user_consent_recorded"`

      default: user_consent_recorded

    - `actor: APIActor or UserActor or UnauthenticatedUserActor or 9 more`

      - `APIActor object`

        - `type: optional "api_actor"`

          default: api_actor

        - `api_key_id: string`

        - `ip_address: string`

        - `user_agent: string`

      - `UserActor object`

        - `type: optional "user_actor"`

          default: user_actor

        - `email_address: string`

          format: email

        - `ip_address: string`

        - `user_agent: string`

        - `user_id: string`

      - `UnauthenticatedUserActor object`

        - `type: optional "unauthenticated_user_actor"`

          default: unauthenticated_user_actor

        - `ip_address: string`

        - `user_agent: string`

        - `unauthenticated_email_address: optional string or null`

          format: email

      - `AnthropicActor object`

        - `type: optional "anthropic_actor"`

          default: anthropic_actor

        - `email_address: optional string or null`

          format: email

      - `SystemActor object`

        Automated background processing performed by Anthropic systems, acting
        without a user or customer credential.

        - `type: optional "system_actor"`

          default: system_actor

        - `service: optional string or null`

          Name of the automated process that performed the action, when known.

      - `AgentActor object`

        An agent acting under its own identity rather than a user's.

        - `type: optional "agent_actor"`

          default: agent_actor

        - `agent_id: string`

          The agent's ID, such as "cagt_01HX...".

      - `AdminAPIKeyActor object`

        - `type: optional "admin_api_key_actor"`

          default: admin_api_key_actor

        - `admin_api_key_id: string`

        - `ip_address: string`

        - `user_agent: string`

      - `ServiceAccountActor object`

        - `type: optional "service_account_actor"`

          default: service_account_actor

        - `ip_address: string`

        - `service_account_id: string`

        - `user_agent: string`

      - `ScimDirectorySyncActor object`

        - `type: optional "scim_directory_sync_actor"`

          default: scim_directory_sync_actor

        - `directory_id: string`

        - `workos_event_id: string`

        - `idp_connection_type: optional string or null`

      - `FederatedIdentityActor object`

        A federated external workload authenticated via a verified OIDC token.

        Carries the verified issuer, subject, and audience claims from the
        presented JWT.

        - `type: optional "federated_identity_actor"`

          default: federated_identity_actor

        - `issuer: string`

        - `subject: string`

        - `audience: optional array of string`

        - `ip_address: optional string or null`

        - `user_agent: optional string or null`

      - `FederatedActor object`

        An external identity asserted by a trusted provider — a cloud-provider
        gateway or a customer-registered federation issuer — acting without an
        Anthropic-provisioned account or service account.

        - `type: optional "federated_actor"`

          default: federated_actor

        - `provider: Aws or Azure or Gcp or Oidc`

          - `Aws object`

            Asserting party: the AWS account the organization is bound to.

            - `type: optional "aws"`

              default: aws

            - `account_id: string`

            - `signed_principal: string`

              The AWS-signed ARN of the IAM principal that requested the token.

          - `Azure object`

            Asserting party: the Azure subscription the organization is bound to.

            - `type: optional "azure"`

              default: azure

            - `subscription_id: string`

          - `Gcp object`

            Asserting party: the GCP project the organization is bound to.

            - `type: optional "gcp"`

              default: gcp

            - `project_number: string`

          - `Oidc object`

            Asserting party: a customer-registered OIDC federation issuer.

            - `type: optional "oidc"`

              default: oidc

            - `issuer: optional string or null`

              The federation issuer's URL. Null when the presented credential failed verification.

        - `ip_address: optional string or null`

        - `subject: optional string or null`

          The provider's verified identifier for the caller; its form depends on the provider.

        - `user_agent: optional string or null`

      - `AttestedDeviceActor object`

        An attested mobile device authenticated via Apple App Attest.

        - `type: optional "attested_device_actor"`

          default: attested_device_actor

        - `external_client_id: string`

        - `kid_hash: string`

        - `ip_address: optional string or null`

        - `user_agent: optional string or null`

    - `consent_type: string`

      What was consented to, e.g. `commercial_terms` when the organization's primary owner accepted the Commercial Terms.

    - `entity_id: string`

    - `entity_type: string`

    - `id: optional string`

      Unique identifier for the activity, e.g. `activity_abcd1234`.

    - `created_at: optional string`

      When this activity occurred.

      format: date-time

    - `organization_id: optional string or null`

      ID of the organization this activity is associated with.

    - `organization_uuid: optional string or null`

      Organization UUID where the activity occurred. Null when the activity is not tied to an organization (for example, login and logout events or calls to the Compliance API).
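
    A consent is described by `consent_type` together with the `entity_type` and `entity_id` it applies to, while `organization_uuid` may be null. As a rough sketch, the code below selects one consent type and groups the entities by organization. The `groupConsents` helper, the `no-organization` bucket, and the `type/id` key format are hypothetical.

    ```typescript
    interface UserConsentRecorded {
      consent_type: string; // e.g. "commercial_terms"
      entity_type: string;
      entity_id: string;
      organization_uuid?: string | null;
    }

    // Hypothetical bucket for activities not tied to an organization.
    const NO_ORGANIZATION = "no-organization";

    // Hypothetical helper: maps each organization to its consented entities.
    function groupConsents(
      activities: UserConsentRecorded[],
      consentType: string,
    ): Record<string, string[]> {
      const grouped: Record<string, string[]> = {};
      for (const activity of activities) {
        if (activity.consent_type !== consentType) continue;
        const org = activity.organization_uuid ?? NO_ORGANIZATION;
        const entity = `${activity.entity_type}/${activity.entity_id}`;
        grouped[org] = [...(grouped[org] ?? []), entity];
      }
      return grouped;
    }
    ```

    The result lists grants only; it does not account for later `user_consent_revoked` activities.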

  - `UserConsentRevoked object`

    A user revoked previously granted consent for a specific entity.

    - `type: optional "user_consent_revoked"`

      default: user_consent_revoked

    - `actor: APIActor or UserActor or UnauthenticatedUserActor or 9 more`

      - `APIActor object`

        - `type: optional "api_actor"`

          default: api_actor

        - `api_key_id: string`

        - `ip_address: string`

        - `user_agent: string`

      - `UserActor object`

        - `type: optional "user_actor"`

          default: user_actor

        - `email_address: string`

          format: email

        - `ip_address: string`

        - `user_agent: string`

        - `user_id: string`

      - `UnauthenticatedUserActor object`

        - `type: optional "unauthenticated_user_actor"`

          default: unauthenticated_user_actor

        - `ip_address: string`

        - `user_agent: string`

        - `unauthenticated_email_address: optional string or null`

          format: email

      - `AnthropicActor object`

        - `type: optional "anthropic_actor"`

          default: anthropic_actor

        - `email_address: optional string or null`

          format: email

      - `SystemActor object`

        Automated background processing performed by Anthropic systems, acting
        without a user or customer credential.

        - `type: optional "system_actor"`

          default: system_actor

        - `service: optional string or null`

          Name of the automated process that performed the action, when known.

      - `AgentActor object`

        An agent acting under its own identity rather than a user's.

        - `type: optional "agent_actor"`

          default: agent_actor

        - `agent_id: string`

          The agent's ID, such as "cagt_01HX...".

      - `AdminAPIKeyActor object`

        - `type: optional "admin_api_key_actor"`

          default: admin_api_key_actor

        - `admin_api_key_id: string`

        - `ip_address: string`

        - `user_agent: string`

      - `ServiceAccountActor object`

        - `type: optional "service_account_actor"`

          default: service_account_actor

        - `ip_address: string`

        - `service_account_id: string`

        - `user_agent: string`

      - `ScimDirectorySyncActor object`

        - `type: optional "scim_directory_sync_actor"`

          default: scim_directory_sync_actor

        - `directory_id: string`

        - `workos_event_id: string`

        - `idp_connection_type: optional string or null`

      - `FederatedIdentityActor object`

        A federated external workload authenticated via a verified OIDC token.

        Carries the verified issuer, subject, and audience claims from the
        presented JWT.

        - `type: optional "federated_identity_actor"`

          default: federated_identity_actor

        - `issuer: string`

        - `subject: string`

        - `audience: optional array of string`

        - `ip_address: optional string or null`

        - `user_agent: optional string or null`

      - `FederatedActor object`

        An external identity asserted by a trusted provider (a cloud-provider
        gateway or a customer-registered federation issuer), acting without an
        Anthropic-provisioned account or service account.

        - `type: optional "federated_actor"`

          default: federated_actor

        - `provider: Aws or Azure or Gcp or Oidc`

          - `Aws object`

            Asserting party: the AWS account the organization is bound to.

            - `type: optional "aws"`

              default: aws

            - `account_id: string`

            - `signed_principal: string`

              The AWS-signed ARN of the IAM principal that requested the token.

          - `Azure object`

            Asserting party: the Azure subscription the organization is bound to.

            - `type: optional "azure"`

              default: azure

            - `subscription_id: string`

          - `Gcp object`

            Asserting party: the GCP project the organization is bound to.

            - `type: optional "gcp"`

              default: gcp

            - `project_number: string`

          - `Oidc object`

            Asserting party: a customer-registered OIDC federation issuer.

            - `type: optional "oidc"`

              default: oidc

            - `issuer: optional string or null`

              The federation issuer's URL. Null when the presented credential failed verification.

        - `ip_address: optional string or null`

        - `subject: optional string or null`

          The provider's verified identifier for the caller; its form depends on the provider.

        - `user_agent: optional string or null`

      - `AttestedDeviceActor object`

        An attested mobile device authenticated via Apple App Attest.

        - `type: optional "attested_device_actor"`

          default: attested_device_actor

        - `external_client_id: string`

        - `kid_hash: string`

        - `ip_address: optional string or null`

        - `user_agent: optional string or null`
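
      The `actor` variants above carry different fields, so a consumer typically branches on `type`. A minimal sketch; `actorLabel`, `ID_FIELD`, and the choice of one identifying field per variant are illustrative assumptions, not part of the API.

      ```typescript
      // Loose actor shape: `type` plus whatever fields the variant carries.
      interface Actor {
        type?: string;
        [field: string]: unknown;
      }

      // Hypothetical mapping: which documented field to show for each variant.
      // `anthropic_actor` is left out because its `email_address` is always null.
      const ID_FIELD: Record<string, string | undefined> = {
        api_actor: "api_key_id",
        user_actor: "user_id",
        unauthenticated_user_actor: "unauthenticated_email_address",
        system_actor: "service",
        agent_actor: "agent_id",
        admin_api_key_actor: "admin_api_key_id",
        service_account_actor: "service_account_id",
        scim_directory_sync_actor: "directory_id",
        federated_identity_actor: "subject",
        federated_actor: "subject",
        attested_device_actor: "external_client_id",
      };

      // Hypothetical helper: "type:id" when an identifier exists, else the type.
      function actorLabel(actor: Actor): string {
        const kind = actor.type ?? "unknown_actor";
        const field = ID_FIELD[kind];
        const id = field === undefined ? undefined : actor[field];
        // Nullable fields (for example `service`) fall back to the bare type.
        return typeof id === "string" ? `${kind}:${id}` : kind;
      }
      ```

      Falling back to the bare `type` keeps the label usable when an optional field is null or the variant is not in the mapping.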

    - `id: optional string`

      Unique identifier for the activity, e.g. `activity_abcd1234`.

    - `consent_id: optional string or null`

    - `consent_type: optional string or null`

    - `created_at: optional string`

      When this activity occurred.

      format: date-time

    - `entity_id: optional string or null`

    - `entity_type: optional string or null`

    - `organization_id: optional string or null`

      ID of the organization this activity is associated with.

    - `organization_uuid: optional string or null`

      Organization UUID where the activity occurred. Null when the activity is not tied to an organization (for example, login and logout events or calls to the Compliance API).
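
    Because `entity_id` and `entity_type` are both optional and nullable, grouping revocations by entity needs a fallback. A minimal sketch, assuming the input is already filtered to `user_consent_revoked`; `revocationsByEntity`, the key format, and the `"unattributed"` and `"unknown"` placeholders are illustrative assumptions.

    ```typescript
    // Only the fields this sketch reads or carries along.
    interface UserConsentRevoked {
      id?: string;
      consent_id?: string | null;
      entity_id?: string | null;
      entity_type?: string | null;
    }

    // Hypothetical helper: buckets revocations under "entity_type:entity_id".
    function revocationsByEntity(
      activities: UserConsentRevoked[],
    ): Map<string, UserConsentRevoked[]> {
      const groups = new Map<string, UserConsentRevoked[]>();
      for (const activity of activities) {
        // Assumption: a null or absent `entity_id` goes into one shared bucket.
        const key =
          activity.entity_id == null
            ? "unattributed"
            : `${activity.entity_type ?? "unknown"}:${activity.entity_id}`;
        const bucket = groups.get(key) ?? [];
        bucket.push(activity);
        groups.set(key, bucket);
      }
      return groups;
    }
    ```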

  - `ClaudeUserRoleUpdated object`

    A user's role within the organization was changed, or the user was added to or removed from the organization.

    - `type: optional "claude_user_role_updated"`

      default: claude_user_role_updated

    - `actor: APIActor or UserActor or UnauthenticatedUserActor or 9 more`

      - `APIActor object`

        - `type: optional "api_actor"`

          default: api_actor

        - `api_key_id: string`

        - `ip_address: string`

        - `user_agent: string`

      - `UserActor object`

        - `type: optional "user_actor"`

          default: user_actor

        - `email_address: string`

          format: email

        - `ip_address: string`

        - `user_agent: string`

        - `user_id: string`

      - `UnauthenticatedUserActor object`

        - `type: optional "unauthenticated_user_actor"`

          default: unauthenticated_user_actor

        - `ip_address: string`

        - `user_agent: string`

        - `unauthenticated_email_address: optional string or null`

          format: email

      - `AnthropicActor object`

        - `type: optional "anthropic_actor"`

          default: anthropic_actor

        - `email_address: optional string or null`

          format: email

      - `SystemActor object`

        Automated background processing performed by Anthropic systems, acting
        without a user or customer credential.

        - `type: optional "system_actor"`

          default: system_actor

        - `service: optional string or null`

          Name of the automated process that performed the action, when known.

      - `AgentActor object`

        An agent acting under its own identity rather than a user's.

        - `type: optional "agent_actor"`

          default: agent_actor

        - `agent_id: string`

          The agent's ID, such as "cagt_01HX...".

      - `AdminAPIKeyActor object`

        - `type: optional "admin_api_key_actor"`

          default: admin_api_key_actor

        - `admin_api_key_id: string`

        - `ip_address: string`

        - `user_agent: string`

      - `ServiceAccountActor object`

        - `type: optional "service_account_actor"`

          default: service_account_actor

        - `ip_address: string`

        - `service_account_id: string`

        - `user_agent: string`

      - `ScimDirectorySyncActor object`

        - `type: optional "scim_directory_sync_actor"`

          default: scim_directory_sync_actor

        - `directory_id: string`

        - `workos_event_id: string`

        - `idp_connection_type: optional string or null`

      - `FederatedIdentityActor object`

        A federated external workload authenticated via a verified OIDC token.

        Carries the verified issuer, subject, and audience claims from the
        presented JWT.

        - `type: optional "federated_identity_actor"`

          default: federated_identity_actor

        - `issuer: string`

        - `subject: string`

        - `audience: optional array of string`

        - `ip_address: optional string or null`

        - `user_agent: optional string or null`

      - `FederatedActor object`

        An external identity asserted by a trusted provider (a cloud-provider
        gateway or a customer-registered federation issuer), acting without an
        Anthropic-provisioned account or service account.

        - `type: optional "federated_actor"`

          default: federated_actor

        - `provider: Aws or Azure or Gcp or Oidc`

          - `Aws object`

            Asserting party: the AWS account the organization is bound to.

            - `type: optional "aws"`

              default: aws

            - `account_id: string`

            - `signed_principal: string`

              The AWS-signed ARN of the IAM principal that requested the token.

          - `Azure object`

            Asserting party: the Azure subscription the organization is bound to.

            - `type: optional "azure"`

              default: azure

            - `subscription_id: string`

          - `Gcp object`

            Asserting party: the GCP project the organization is bound to.

            - `type: optional "gcp"`

              default: gcp

            - `project_number: string`

          - `Oidc object`

            Asserting party: a customer-registered OIDC federation issuer.

            - `type: optional "oidc"`

              default: oidc

            - `issuer: optional string or null`

              The federation issuer's URL. Null when the presented credential failed verification.

        - `ip_address: optional string or null`

        - `subject: optional string or null`

          The provider's verified identifier for the caller; its form depends on the provider.

        - `user_agent: optional string or null`

      - `AttestedDeviceActor object`

        An attested mobile device authenticated via Apple App Attest.

        - `type: optional "attested_device_actor"`

          default: attested_device_actor

        - `external_client_id: string`

        - `kid_hash: string`

        - `ip_address: optional string or null`

        - `user_agent: optional string or null`

    - `user_email: string`

      Email address of the user whose role was changed.

    - `user_id: string`

      ID of the user whose role was changed.

    - `id: optional string`

      Unique identifier for the activity, e.g. `activity_abcd1234`.

    - `created_at: optional string`

      When this activity occurred.

      format: date-time

    - `current_role: optional string or null`

      The user's role after this change. Null when the user was removed from the organization.

    - `organization_id: optional string or null`

      ID of the organization this activity is associated with.

    - `organization_uuid: optional string or null`

      Organization UUID where the activity occurred. Null when the activity is not tied to an organization (for example, login and logout events or calls to the Compliance API).

    - `previous_role: optional string or null`

      The user's role before this change. Null when the user was added to the organization.
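
    This activity type covers additions, removals, and role changes, and the nullness of `previous_role` and `current_role` tells them apart. A minimal sketch; `classifyRoleUpdate` is a hypothetical helper, and treating an absent field like null, or both roles being null as `"unknown"`, are assumptions this reference does not state.

    ```typescript
    interface ClaudeUserRoleUpdated {
      user_id: string;
      previous_role?: string | null;
      current_role?: string | null;
    }

    type RoleChange = "added" | "removed" | "changed" | "unknown";

    // Hypothetical helper: derives the kind of membership change.
    function classifyRoleUpdate(activity: ClaudeUserRoleUpdated): RoleChange {
      // Assumption: `== null` treats an absent field the same as null.
      const hadRole = activity.previous_role != null;
      const hasRole = activity.current_role != null;
      if (!hadRole && hasRole) return "added";
      if (hadRole && !hasRole) return "removed";
      if (hadRole && hasRole) return "changed";
      // Both roles null: not described in the schema, so do not guess.
      return "unknown";
    }
    ```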

  - `ClaudeUserSettingsUpdated object`

    A user updated their personal settings.

    Only changes to these settings are recorded: `account_advisor_memory_enabled`, `analysis_tool_enabled`, `artifacts_enabled`, `claude_code_pr_steward_enabled`, `claude_code_pr_steward_instructions`, `claude_code_workflows_enabled`, `cli_op_permissions_enabled`, `conversation_preferences`, `cowork_global_instructions`, `enabled_saffron` (memory, when saved for one organization), `google_calendar_integration_enabled`, `mcp_tools_enabled`, `past_chat_search_enabled` (when saved for one organization), and `web_search_enabled`. Older events may also list other settings.

    The `previous_value` and `current_value` of `mcp_tools_enabled` can be null or absent, and are always null when `organization_id` is null.

    - `type: optional "claude_user_settings_updated"`

      default: claude_user_settings_updated

    - `actor: APIActor or UserActor or UnauthenticatedUserActor or 9 more`

      - `APIActor object`

        - `type: optional "api_actor"`

          default: api_actor

        - `api_key_id: string`

        - `ip_address: string`

        - `user_agent: string`

      - `UserActor object`

        - `type: optional "user_actor"`

          default: user_actor

        - `email_address: string`

          format: email

        - `ip_address: string`

        - `user_agent: string`

        - `user_id: string`

      - `UnauthenticatedUserActor object`

        - `type: optional "unauthenticated_user_actor"`

          default: unauthenticated_user_actor

        - `ip_address: string`

        - `user_agent: string`

        - `unauthenticated_email_address: optional string or null`

          format: email

      - `AnthropicActor object`

        - `type: optional "anthropic_actor"`

          default: anthropic_actor

        - `email_address: optional string or null`

          format: email

      - `SystemActor object`

        Automated background processing performed by Anthropic systems, acting
        without a user or customer credential.

        - `type: optional "system_actor"`

          default: system_actor

        - `service: optional string or null`

          Name of the automated process that performed the action, when known.

      - `AgentActor object`

        An agent acting under its own identity rather than a user's.

        - `type: optional "agent_actor"`

          default: agent_actor

        - `agent_id: string`

          The agent's ID, such as "cagt_01HX...".

      - `AdminAPIKeyActor object`

        - `type: optional "admin_api_key_actor"`

          default: admin_api_key_actor

        - `admin_api_key_id: string`

        - `ip_address: string`

        - `user_agent: string`

      - `ServiceAccountActor object`

        - `type: optional "service_account_actor"`

          default: service_account_actor

        - `ip_address: string`

        - `service_account_id: string`

        - `user_agent: string`

      - `ScimDirectorySyncActor object`

        - `type: optional "scim_directory_sync_actor"`

          default: scim_directory_sync_actor

        - `directory_id: string`

        - `workos_event_id: string`

        - `idp_connection_type: optional string or null`

      - `FederatedIdentityActor object`

        A federated external workload authenticated via a verified OIDC token.

        Carries the verified issuer, subject, and audience claims from the
        presented JWT.

        - `type: optional "federated_identity_actor"`

          default: federated_identity_actor

        - `issuer: string`

        - `subject: string`

        - `audience: optional array of string`

        - `ip_address: optional string or null`

        - `user_agent: optional string or null`

      - `FederatedActor object`

        An external identity asserted by a trusted provider (a cloud-provider
        gateway or a customer-registered federation issuer), acting without an
        Anthropic-provisioned account or service account.

        - `type: optional "federated_actor"`

          default: federated_actor

        - `provider: Aws or Azure or Gcp or Oidc`

          - `Aws object`

            Asserting party: the AWS account the organization is bound to.

            - `type: optional "aws"`

              default: aws

            - `account_id: string`

            - `signed_principal: string`

              The AWS-signed ARN of the IAM principal that requested the token.

          - `Azure object`

            Asserting party: the Azure subscription the organization is bound to.

            - `type: optional "azure"`

              default: azure

            - `subscription_id: string`

          - `Gcp object`

            Asserting party: the GCP project the organization is bound to.

            - `type: optional "gcp"`

              default: gcp

            - `project_number: string`

          - `Oidc object`

            Asserting party: a customer-registered OIDC federation issuer.

            - `type: optional "oidc"`

              default: oidc

            - `issuer: optional string or null`

              The federation issuer's URL. Null when the presented credential failed verification.

        - `ip_address: optional string or null`

        - `subject: optional string or null`

          The provider's verified identifier for the caller; its form depends on the provider.

        - `user_agent: optional string or null`

      - `AttestedDeviceActor object`

        An attested mobile device authenticated via Apple App Attest.

        - `type: optional "attested_device_actor"`

          default: attested_device_actor

        - `external_client_id: string`

        - `kid_hash: string`

        - `ip_address: optional string or null`

        - `user_agent: optional string or null`

    - `updates: array of FullName or DisplayName or ArtifactsEnabled or 24 more`

      - `FullName object`

        The full name setting was changed.

        - `type: optional "full_name"`

          default: full_name

        - `current_value: optional string or null`

          Setting value immediately after this change

        - `previous_value: optional string or null`

          Setting value immediately before this change

      - `DisplayName object`

        The display name setting was changed.

        - `type: optional "display_name"`

          default: display_name

        - `current_value: optional string or null`

          Setting value immediately after this change

        - `previous_value: optional string or null`

          Setting value immediately before this change

      - `ArtifactsEnabled object`

        The artifacts setting was changed.

        - `type: optional "artifacts_enabled"`

          default: artifacts_enabled

        - `current_value: optional boolean or null`

          Setting value immediately after this change

        - `previous_value: optional boolean or null`

          Setting value immediately before this change

      - `LatexEnabled object`

        The LaTeX setting was changed.

        - `type: optional "latex_enabled"`

          default: latex_enabled

        - `current_value: optional boolean or null`

          Setting value immediately after this change

        - `previous_value: optional boolean or null`

          Setting value immediately before this change

      - `AnalysisToolEnabled object`

        The analysis tool setting was changed.

        - `type: optional "analysis_tool_enabled"`

          default: analysis_tool_enabled

        - `current_value: optional boolean or null`

          Setting value immediately after this change

        - `previous_value: optional boolean or null`

          Setting value immediately before this change

      - `ChatSuggestionsEnabled object`

        The chat suggestions setting was changed.

        - `type: optional "chat_suggestions_enabled"`

          default: chat_suggestions_enabled

        - `current_value: optional boolean or null`

          Setting value immediately after this change

        - `previous_value: optional boolean or null`

          Setting value immediately before this change

      - `MultimodalPdfsEnabled object`

        The multimodal PDFs setting was changed.

        - `type: optional "multimodal_pdfs_enabled"`

          default: multimodal_pdfs_enabled

        - `current_value: optional boolean or null`

          Setting value immediately after this change

        - `previous_value: optional boolean or null`

          Setting value immediately before this change

      - `GdriveEnabled object`

        The Google Drive setting was changed.

        - `type: optional "gdrive_enabled"`

          default: gdrive_enabled

        - `current_value: optional boolean or null`

          Setting value immediately after this change

        - `previous_value: optional boolean or null`

          Setting value immediately before this change

      - `WebSearchEnabled object`

        The web search setting was changed.

        - `type: optional "web_search_enabled"`

          default: web_search_enabled

        - `current_value: optional boolean or null`

          Setting value immediately after this change

        - `previous_value: optional boolean or null`

          Setting value immediately before this change

      - `GeolocationEnabled object`

        The geolocation setting was changed.

        - `type: optional "geolocation_enabled"`

          default: geolocation_enabled

        - `current_value: optional boolean or null`

          Setting value immediately after this change

        - `previous_value: optional boolean or null`

          Setting value immediately before this change

      - `EnabledSaffron object`

        The user's own memory setting changed in the organization that the event names. A missing or null value means the user's stored settings don't determine it, so the default applies. The organization's settings can keep memory off regardless.

        - `type: optional "enabled_saffron"`

          default: enabled_saffron

        - `current_value: optional boolean or null`

          Setting value immediately after this change

        - `previous_value: optional boolean or null`

          Setting value immediately before this change

      - `AccountAdvisorMemoryEnabled object`

        The user turned the account advisor's memory on or off in their own settings, for the organization that the event names.

        - `type: optional "account_advisor_memory_enabled"`

          default: account_advisor_memory_enabled

        - `current_value: optional boolean or null`

          Setting value immediately after this change

        - `previous_value: optional boolean or null`

          Setting value immediately before this change

      - `McpToolsEnabled object`

        The MCP tools setting was changed.

        When the activity's `organization_id` is null, `previous_value` and
        `current_value` are always null: the change is recorded, but its values are
        not returned. When `organization_id` is set, they may list only the tools
        that changed, or they may be null or absent. This setting covers all of the
        user's organizations, so some changes are recorded without their values.

        - `type: optional "mcp_tools_enabled"`

          default: mcp_tools_enabled

        - `current_value: optional map[boolean] or null`

          Setting value immediately after this change

        - `previous_value: optional map[boolean] or null`

          Setting value immediately before this change

      - `CliOpPermissionsEnabled object`

        The CLI operation permissions setting was changed.

        - `type: optional "cli_op_permissions_enabled"`

          default: cli_op_permissions_enabled

        - `current_value: optional map[string] or null`

          Setting value immediately after this change

        - `previous_value: optional map[string] or null`

          Setting value immediately before this change

      - `GoogleDriveSearchEnabled object`

        The Google Drive search setting was changed.

        - `type: optional "google_drive_search_enabled"`

          default: google_drive_search_enabled

        - `current_value: optional boolean or null`

          Setting value immediately after this change

        - `previous_value: optional boolean or null`

          Setting value immediately before this change

      - `GmailIntegrationEnabled object`

        The Gmail integration setting was changed.

        - `type: optional "gmail_integration_enabled"`

          default: gmail_integration_enabled

        - `current_value: optional boolean or null`

          Setting value immediately after this change

        - `previous_value: optional boolean or null`

          Setting value immediately before this change

      - `GoogleCalendarIntegrationEnabled object`

        The Google Calendar integration setting was changed.

        - `type: optional "google_calendar_integration_enabled"`

          default: google_calendar_integration_enabled

        - `current_value: optional boolean or null`

          Setting value immediately after this change

        - `previous_value: optional boolean or null`

          Setting value immediately before this change

      - `ThinkingModeEnabled object`

        The thinking mode setting was changed.

        - `type: optional "thinking_mode_enabled"`

          default: thinking_mode_enabled

        - `current_value: optional "adaptive" or "extended" or "off" or "unspecified" or null`

          Setting value immediately after this change

          - `"adaptive"`

          - `"extended"`

          - `"off"`

          - `"unspecified"`

        - `previous_value: optional "adaptive" or "extended" or "off" or "unspecified" or null`

          Setting value immediately before this change

          - `"adaptive"`

          - `"extended"`

          - `"off"`

          - `"unspecified"`

      - `ResearchModeEnabled object`

        The research mode setting was changed.

        - `type: optional "research_mode_enabled"`

          default: research_mode_enabled

        - `current_value: optional boolean or null`

          Setting value immediately after this change

        - `previous_value: optional boolean or null`

          Setting value immediately before this change

      - `ComputerUseEnabled object`

        The computer use setting was changed.

        - `type: optional "computer_use_enabled"`

          default: computer_use_enabled

        - `current_value: optional boolean or null`

          Setting value immediately after this change

        - `previous_value: optional boolean or null`

          Setting value immediately before this change

      - `ClaudeAPIInArtifactsEnabled object`

        The Claude API in Artifacts setting was changed.

        - `type: optional "claude_api_in_artifacts_enabled"`

          default: claude_api_in_artifacts_enabled

        - `current_value: optional boolean or null`

          Setting value immediately after this change

        - `previous_value: optional boolean or null`

          Setting value immediately before this change

      - `ConversationPreferences object`

        The user's `conversation_preferences` were updated. Values omitted.

        - `type: optional "conversation_preferences"`

          default: conversation_preferences

      - `CoworkGlobalInstructions object`

        The Cowork global instructions were updated. Values omitted.

        - `type: optional "cowork_global_instructions"`

          default: cowork_global_instructions

      - `PastChatSearchEnabled object`

        The user's own past-chat search setting, which lets Claude search and reference their past chats, changed in the organization that the event names. A missing or null value means the user has no on or off value stored for that organization, so a default applies. The feature can stay unavailable there regardless.

        - `type: optional "past_chat_search_enabled"`

          default: past_chat_search_enabled

        - `current_value: optional boolean or null`

          Setting value immediately after this change

        - `previous_value: optional boolean or null`

          Setting value immediately before this change

      - `ClaudeCodeWorkflowsEnabled object`

        The Claude Code Workflows setting for cloud sessions was changed for the user.

        - `type: optional "claude_code_workflows_enabled"`

          default: claude_code_workflows_enabled

        - `current_value: optional boolean or null`

          Setting value immediately after this change

        - `previous_value: optional boolean or null`

          Setting value immediately before this change

      - `ClaudeCodePrStewardEnabled object`

        The user's own PR Steward setting, which lets Claude look after their pull requests, was changed.

        - `type: optional "claude_code_pr_steward_enabled"`

          default: claude_code_pr_steward_enabled

        - `current_value: optional boolean or null`

          Setting value immediately after this change

        - `previous_value: optional boolean or null`

          Setting value immediately before this change. Missing or null means the user had saved no setting, so the organization's setting applied.

      - `ClaudeCodePrStewardInstructions object`

        The user's own instructions for PR Steward were updated. Values omitted.

        - `type: optional "claude_code_pr_steward_instructions"`

          default: claude_code_pr_steward_instructions

    - `id: optional string`

      Unique identifier for the activity, e.g. `activity_abcd1234`.

    - `created_at: optional string`

      When this activity occurred.

      format: date-time

    - `organization_id: optional string or null`

      ID of the organization this activity is associated with.

    - `organization_uuid: optional string or null`

      Organization UUID where the activity occurred. Null when the activity is not tied to an organization (for example, login and logout events or calls to the Compliance API).
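
    Whether an `mcp_tools_enabled` update includes values depends partly on the activity's `organization_id`. A minimal sketch that lists the tools whose value differs, or returns null when the values were not recorded; `changedMcpTools` is a hypothetical helper, and counting a tool that appears in only one map as changed is an assumption.

    ```typescript
    interface McpToolsEnabled {
      previous_value?: Record<string, boolean> | null;
      current_value?: Record<string, boolean> | null;
    }

    // Hypothetical helper: sorted tool names, or null when values are unavailable.
    function changedMcpTools(
      organizationId: string | null | undefined,
      update: McpToolsEnabled,
    ): string[] | null {
      const before = update.previous_value;
      const after = update.current_value;
      // No organization, or a missing map: the change has no usable values.
      if (organizationId == null || before == null || after == null) return null;
      const names = Array.from(
        new Set(Object.keys(before).concat(Object.keys(after))),
      );
      // Assumption: a tool present in only one map counts as changed.
      return names.filter((name) => before[name] !== after[name]).sort();
    }
    ```

    The maps may list only the tools that changed, so the result should not be read as the user's full tool configuration.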

  - `VerificationEvidenceSubmitted object`

    Evidence was submitted for an organization's verification.

    - `type: optional "verification_evidence_submitted"`

      default: verification_evidence_submitted

    - `actor: APIActor or UserActor or UnauthenticatedUserActor or 9 more`

      - `APIActor object`

        - `type: optional "api_actor"`

          default: api_actor

        - `api_key_id: string`

        - `ip_address: string`

        - `user_agent: string`

      - `UserActor object`

        - `type: optional "user_actor"`

          default: user_actor

        - `email_address: string`

          format: email

        - `ip_address: string`

        - `user_agent: string`

        - `user_id: string`

      - `UnauthenticatedUserActor object`

        - `type: optional "unauthenticated_user_actor"`

          default: unauthenticated_user_actor

        - `ip_address: string`

        - `user_agent: string`

        - `unauthenticated_email_address: optional string or null`

          format: email

      - `AnthropicActor object`

        - `type: optional "anthropic_actor"`

          default: anthropic_actor

        - `email_address: optional string or null`

          format: email

      - `SystemActor object`

        Automated background processing performed by Anthropic systems, acting
        without a user or customer credential.

        - `type: optional "system_actor"`

          default: system_actor

        - `service: optional string or null`

          Name of the automated process that performed the action, when known.

      - `AgentActor object`

        An agent acting under its own identity rather than a user's.

        - `type: optional "agent_actor"`

          default: agent_actor

        - `agent_id: string`

          The agent's ID, such as "cagt_01HX...".

      - `AdminAPIKeyActor object`

        - `type: optional "admin_api_key_actor"`

          default: admin_api_key_actor

        - `admin_api_key_id: string`

        - `ip_address: string`

        - `user_agent: string`

      - `ServiceAccountActor object`

        - `type: optional "service_account_actor"`

          default: service_account_actor

        - `ip_address: string`

        - `service_account_id: string`

        - `user_agent: string`

      - `ScimDirectorySyncActor object`

        - `type: optional "scim_directory_sync_actor"`

          default: scim_directory_sync_actor

        - `directory_id: string`

        - `workos_event_id: string`

        - `idp_connection_type: optional string or null`

      - `FederatedIdentityActor object`

        A federated external workload authenticated via a verified OIDC token.

        Carries the verified issuer, subject, and audience claims from the
        presented JWT.

        - `type: optional "federated_identity_actor"`

          default: federated_identity_actor

        - `issuer: string`

        - `subject: string`

        - `audience: optional array of string`

        - `ip_address: optional string or null`

        - `user_agent: optional string or null`

      - `FederatedActor object`

        An external identity asserted by a trusted provider (a cloud-provider
        gateway or a customer-registered federation issuer), acting without an
        Anthropic-provisioned account or service account.

        - `type: optional "federated_actor"`

          default: federated_actor

        - `provider: Aws or Azure or Gcp or Oidc`

          - `Aws object`

            Asserting party: the AWS account the organization is bound to.

            - `type: optional "aws"`

              default: aws

            - `account_id: string`

            - `signed_principal: string`

              The AWS-signed ARN of the IAM principal that requested the token.

          - `Azure object`

            Asserting party: the Azure subscription the organization is bound to.

            - `type: optional "azure"`

              default: azure

            - `subscription_id: string`

          - `Gcp object`

            Asserting party: the GCP project the organization is bound to.

            - `type: optional "gcp"`

              default: gcp

            - `project_number: string`

          - `Oidc object`

            Asserting party: a customer-registered OIDC federation issuer.

            - `type: optional "oidc"`

              default: oidc

            - `issuer: optional string or null`

              The federation issuer's URL. Null when the presented credential failed verification.

        - `ip_address: optional string or null`

        - `subject: optional string or null`

          The provider's verified identifier for the caller; its form depends on the provider.

        - `user_agent: optional string or null`

      - `AttestedDeviceActor object`

        An attested mobile device authenticated via Apple App Attest.

        - `type: optional "attested_device_actor"`

          default: attested_device_actor

        - `external_client_id: string`

        - `kid_hash: string`

        - `ip_address: optional string or null`

        - `user_agent: optional string or null`

    - `verification_id: string`

      Tagged ID of the verification the evidence was submitted for.

    - `verification_type: string`

      The type of verification the evidence was submitted for.

    - `id: optional string`

      Unique identifier for the activity, e.g. "activity_abcd1234".

    - `created_at: optional string`

      When this activity occurred.

      format: date-time

    - `organization_id: optional string or null`

      ID of the organization this activity is associated with.

    - `organization_uuid: optional string or null`

      Organization UUID where the activity occurred. Null when the activity is not tied to an organization (for example, login and logout events or calls to the Compliance API).
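
    The `provider` field of a `FederatedActor` is a union whose fields differ by asserting party, so a client typically branches on `type` before reading them. The following is a minimal sketch that also handles a missing `type`, which the schema marks optional. The `describeProvider` helper and its output format are hypothetical; the field names come from the schema.

    ```typescript
    // The schema marks `type` optional on every provider object.
    type FederatedProvider =
      | { type?: "aws"; account_id: string; signed_principal: string }
      | { type?: "azure"; subscription_id: string }
      | { type?: "gcp"; project_number: string }
      | { type?: "oidc"; issuer?: string | null };

    // Hypothetical helper: returns a short label for the asserting party.
    function describeProvider(provider: FederatedProvider): string {
      switch (provider.type) {
        case "aws":
          return `aws:${provider.account_id}`;
        case "azure":
          return `azure:${provider.subscription_id}`;
        case "gcp":
          return `gcp:${provider.project_number}`;
        case "oidc":
          // A null issuer means the presented credential failed verification.
          if (provider.issuer === null) return "oidc:verification-failed";
          return `oidc:${provider.issuer ?? "unknown"}`;
        default:
          return "unknown";
      }
    }
    ```

    Treating a null `issuer` separately from a missing one keeps failed verifications visible in reports.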

  - `VerificationPortalAccountLinked object`

    An account was linked to the organization in the Verification Portal.

    - `type: optional "verification_portal_account_linked"`

      default: verification_portal_account_linked

    - `account_id: string`

      The account that was linked: an AWS account ID, a Google Cloud project number, or a user profile ID, e.g. "uprof_01HX...".

    - `account_type: "aws_account" or "google_cloud_project" or "unspecified" or "user_profile"`

      The kind of account that was linked (values may be added over time).

      - `"aws_account"`

      - `"google_cloud_project"`

      - `"unspecified"`

      - `"user_profile"`

    - `actor: APIActor or UserActor or UnauthenticatedUserActor or 9 more`

      - `APIActor object`

        - `type: optional "api_actor"`

          default: api_actor

        - `api_key_id: string`

        - `ip_address: string`

        - `user_agent: string`

      - `UserActor object`

        - `type: optional "user_actor"`

          default: user_actor

        - `email_address: string`

          format: email

        - `ip_address: string`

        - `user_agent: string`

        - `user_id: string`

      - `UnauthenticatedUserActor object`

        - `type: optional "unauthenticated_user_actor"`

          default: unauthenticated_user_actor

        - `ip_address: string`

        - `user_agent: string`

        - `unauthenticated_email_address: optional string or null`

          format: email

      - `AnthropicActor object`

        - `type: optional "anthropic_actor"`

          default: anthropic_actor

        - `email_address: optional string or null`

          format: email

      - `SystemActor object`

        Automated background processing performed by Anthropic systems, acting
        without a user or customer credential.

        - `type: optional "system_actor"`

          default: system_actor

        - `service: optional string or null`

          Name of the automated process that performed the action, when known.

      - `AgentActor object`

        An agent acting under its own identity rather than a user's.

        - `type: optional "agent_actor"`

          default: agent_actor

        - `agent_id: string`

          The agent's ID, such as "cagt_01HX...".

      - `AdminAPIKeyActor object`

        - `type: optional "admin_api_key_actor"`

          default: admin_api_key_actor

        - `admin_api_key_id: string`

        - `ip_address: string`

        - `user_agent: string`

      - `ServiceAccountActor object`

        - `type: optional "service_account_actor"`

          default: service_account_actor

        - `ip_address: string`

        - `service_account_id: string`

        - `user_agent: string`

      - `ScimDirectorySyncActor object`

        - `type: optional "scim_directory_sync_actor"`

          default: scim_directory_sync_actor

        - `directory_id: string`

        - `workos_event_id: string`

        - `idp_connection_type: optional string or null`

      - `FederatedIdentityActor object`

        A federated external workload authenticated via a verified OIDC token.

        Carries the verified issuer, subject, and audience claims from the
        presented JWT.

        - `type: optional "federated_identity_actor"`

          default: federated_identity_actor

        - `issuer: string`

        - `subject: string`

        - `audience: optional array of string`

        - `ip_address: optional string or null`

        - `user_agent: optional string or null`

      - `FederatedActor object`

        An external identity asserted by a trusted provider (a cloud-provider
        gateway or a customer-registered federation issuer) that acts without an
        Anthropic-provisioned account or service account.

        - `type: optional "federated_actor"`

          default: federated_actor

        - `provider: Aws or Azure or Gcp or Oidc`

          - `Aws object`

            Asserting party: the AWS account the organization is bound to.

            - `type: optional "aws"`

              default: aws

            - `account_id: string`

            - `signed_principal: string`

              The AWS-signed ARN of the IAM principal that requested the token.

          - `Azure object`

            Asserting party: the Azure subscription the organization is bound to.

            - `type: optional "azure"`

              default: azure

            - `subscription_id: string`

          - `Gcp object`

            Asserting party: the GCP project the organization is bound to.

            - `type: optional "gcp"`

              default: gcp

            - `project_number: string`

          - `Oidc object`

            Asserting party: a customer-registered OIDC federation issuer.

            - `type: optional "oidc"`

              default: oidc

            - `issuer: optional string or null`

              The federation issuer's URL. Null when the presented credential failed verification.

        - `ip_address: optional string or null`

        - `subject: optional string or null`

          The provider's verified identifier for the caller; its form depends on the provider.

        - `user_agent: optional string or null`

      - `AttestedDeviceActor object`

        An attested mobile device authenticated via Apple App Attest.

        - `type: optional "attested_device_actor"`

          default: attested_device_actor

        - `external_client_id: string`

        - `kid_hash: string`

        - `ip_address: optional string or null`

        - `user_agent: optional string or null`

    - `id: optional string`

      Unique identifier for the activity, e.g. "activity_abcd1234".

    - `created_at: optional string`

      When this activity occurred.

      format: date-time

    - `organization_id: optional string or null`

      ID of the organization this activity is associated with.

    - `organization_uuid: optional string or null`

      Organization UUID where the activity occurred. Null when the activity is not tied to an organization (for example, login and logout events or calls to the Compliance API).
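
    Because `account_type` values may be added over time, a client should not fail on a value it does not recognize. The sketch below shows one way to handle that; the `labelLinkedAccount` helper and its label text are hypothetical, while the field names and known values come from the schema.

    ```typescript
    interface LinkedAccountFields {
      account_id: string;
      // Typed as string rather than a closed union, since values may be added.
      account_type: string;
    }

    // Hypothetical helper: builds a readable label for the linked account.
    function labelLinkedAccount(activity: LinkedAccountFields): string {
      switch (activity.account_type) {
        case "aws_account":
          return `AWS account ${activity.account_id}`;
        case "google_cloud_project":
          return `Google Cloud project ${activity.account_id}`;
        case "user_profile":
          return `User profile ${activity.account_id}`;
        default:
          // Covers "unspecified" and any value added later.
          return `${activity.account_type} ${activity.account_id}`;
      }
    }
    ```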

  - `VerificationPortalAccountUnlinked object`

    An account that had been linked in the Verification Portal was unlinked from the organization.

    - `type: optional "verification_portal_account_unlinked"`

      default: verification_portal_account_unlinked

    - `account_id: string`

      The account that was unlinked: an AWS account ID, a Google Cloud project number, or a user profile ID, e.g. "uprof_01HX...".

    - `account_type: "aws_account" or "google_cloud_project" or "unspecified" or "user_profile"`

      The kind of account that was unlinked (values may be added over time).

      - `"aws_account"`

      - `"google_cloud_project"`

      - `"unspecified"`

      - `"user_profile"`

    - `actor: APIActor or UserActor or UnauthenticatedUserActor or 9 more`

      - `APIActor object`

        - `type: optional "api_actor"`

          default: api_actor

        - `api_key_id: string`

        - `ip_address: string`

        - `user_agent: string`

      - `UserActor object`

        - `type: optional "user_actor"`

          default: user_actor

        - `email_address: string`

          format: email

        - `ip_address: string`

        - `user_agent: string`

        - `user_id: string`

      - `UnauthenticatedUserActor object`

        - `type: optional "unauthenticated_user_actor"`

          default: unauthenticated_user_actor

        - `ip_address: string`

        - `user_agent: string`

        - `unauthenticated_email_address: optional string or null`

          format: email

      - `AnthropicActor object`

        - `type: optional "anthropic_actor"`

          default: anthropic_actor

        - `email_address: optional string or null`

          format: email

      - `SystemActor object`

        Automated background processing performed by Anthropic systems, acting
        without a user or customer credential.

        - `type: optional "system_actor"`

          default: system_actor

        - `service: optional string or null`

          Name of the automated process that performed the action, when known.

      - `AgentActor object`

        An agent acting under its own identity rather than a user's.

        - `type: optional "agent_actor"`

          default: agent_actor

        - `agent_id: string`

          The agent's ID, such as "cagt_01HX...".

      - `AdminAPIKeyActor object`

        - `type: optional "admin_api_key_actor"`

          default: admin_api_key_actor

        - `admin_api_key_id: string`

        - `ip_address: string`

        - `user_agent: string`

      - `ServiceAccountActor object`

        - `type: optional "service_account_actor"`

          default: service_account_actor

        - `ip_address: string`

        - `service_account_id: string`

        - `user_agent: string`

      - `ScimDirectorySyncActor object`

        - `type: optional "scim_directory_sync_actor"`

          default: scim_directory_sync_actor

        - `directory_id: string`

        - `workos_event_id: string`

        - `idp_connection_type: optional string or null`

      - `FederatedIdentityActor object`

        A federated external workload authenticated via a verified OIDC token.

        Carries the verified issuer, subject, and audience claims from the
        presented JWT.

        - `type: optional "federated_identity_actor"`

          default: federated_identity_actor

        - `issuer: string`

        - `subject: string`

        - `audience: optional array of string`

        - `ip_address: optional string or null`

        - `user_agent: optional string or null`

      - `FederatedActor object`

        An external identity asserted by a trusted provider (a cloud-provider
        gateway or a customer-registered federation issuer) that acts without an
        Anthropic-provisioned account or service account.

        - `type: optional "federated_actor"`

          default: federated_actor

        - `provider: Aws or Azure or Gcp or Oidc`

          - `Aws object`

            Asserting party: the AWS account the organization is bound to.

            - `type: optional "aws"`

              default: aws

            - `account_id: string`

            - `signed_principal: string`

              The AWS-signed ARN of the IAM principal that requested the token.

          - `Azure object`

            Asserting party: the Azure subscription the organization is bound to.

            - `type: optional "azure"`

              default: azure

            - `subscription_id: string`

          - `Gcp object`

            Asserting party: the GCP project the organization is bound to.

            - `type: optional "gcp"`

              default: gcp

            - `project_number: string`

          - `Oidc object`

            Asserting party: a customer-registered OIDC federation issuer.

            - `type: optional "oidc"`

              default: oidc

            - `issuer: optional string or null`

              The federation issuer's URL. Null when the presented credential failed verification.

        - `ip_address: optional string or null`

        - `subject: optional string or null`

          The provider's verified identifier for the caller; its form depends on the provider.

        - `user_agent: optional string or null`

      - `AttestedDeviceActor object`

        An attested mobile device authenticated via Apple App Attest.

        - `type: optional "attested_device_actor"`

          default: attested_device_actor

        - `external_client_id: string`

        - `kid_hash: string`

        - `ip_address: optional string or null`

        - `user_agent: optional string or null`

    - `id: optional string`

      Unique identifier for the activity, e.g. "activity_abcd1234".

    - `created_at: optional string`

      When this activity occurred.

      format: date-time

    - `organization_id: optional string or null`

      ID of the organization this activity is associated with.

    - `organization_uuid: optional string or null`

      Organization UUID where the activity occurred. Null when the activity is not tied to an organization (for example, login and logout events or calls to the Compliance API).
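
    Link and unlink activities share `account_id` and `account_type`, so replaying them in time order can approximate which accounts remain linked. This is a minimal sketch, assuming `type` and `created_at` are present (both are optional in the schema) and that all activities belong to one organization. The `accountsStillLinked` helper and its key format are hypothetical.

    ```typescript
    // Assumption: `type` and `created_at` are populated on every activity.
    interface LinkActivity {
      type: "verification_portal_account_linked" | "verification_portal_account_unlinked";
      account_id: string;
      account_type: string;
      created_at: string;
    }

    // Hypothetical helper: replays activities oldest first and returns
    // "account_type:account_id" keys for accounts whose last event was a link.
    function accountsStillLinked(activities: LinkActivity[]): string[] {
      const ordered = activities
        .slice()
        .sort((a, b) => Date.parse(a.created_at) - Date.parse(b.created_at));
      const linked = new Set<string>();
      for (const activity of ordered) {
        // Include the type so equal IDs of different kinds do not collide.
        const key = `${activity.account_type}:${activity.account_id}`;
        if (activity.type === "verification_portal_account_linked") {
          linked.add(key);
        } else {
          linked.delete(key);
        }
      }
      return Array.from(linked);
    }
    ```

    The result reflects only the activities passed in, so an account linked before the earliest retrieved activity does not appear.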

  - `VerificationProgramApplicationCreated object`

    An organization applied to a verification program.

    - `type: optional "verification_program_application_created"`

      default: verification_program_application_created

    - `actor: APIActor or UserActor or UnauthenticatedUserActor or 9 more`

      - `APIActor object`

        - `type: optional "api_actor"`

          default: api_actor

        - `api_key_id: string`

        - `ip_address: string`

        - `user_agent: string`

      - `UserActor object`

        - `type: optional "user_actor"`

          default: user_actor

        - `email_address: string`

          format: email

        - `ip_address: string`

        - `user_agent: string`

        - `user_id: string`

      - `UnauthenticatedUserActor object`

        - `type: optional "unauthenticated_user_actor"`

          default: unauthenticated_user_actor

        - `ip_address: string`

        - `user_agent: string`

        - `unauthenticated_email_address: optional string or null`

          format: email

      - `AnthropicActor object`

        - `type: optional "anthropic_actor"`

          default: anthropic_actor

        - `email_address: optional string or null`

          format: email

      - `SystemActor object`

        Automated background processing performed by Anthropic systems, acting
        without a user or customer credential.

        - `type: optional "system_actor"`

          default: system_actor

        - `service: optional string or null`

          Name of the automated process that performed the action, when known.

      - `AgentActor object`

        An agent acting under its own identity rather than a user's.

        - `type: optional "agent_actor"`

          default: agent_actor

        - `agent_id: string`

          The agent's ID, such as "cagt_01HX...".

      - `AdminAPIKeyActor object`

        - `type: optional "admin_api_key_actor"`

          default: admin_api_key_actor

        - `admin_api_key_id: string`

        - `ip_address: string`

        - `user_agent: string`

      - `ServiceAccountActor object`

        - `type: optional "service_account_actor"`

          default: service_account_actor

        - `ip_address: string`

        - `service_account_id: string`

        - `user_agent: string`

      - `ScimDirectorySyncActor object`

        - `type: optional "scim_directory_sync_actor"`

          default: scim_directory_sync_actor

        - `directory_id: string`

        - `workos_event_id: string`

        - `idp_connection_type: optional string or null`

      - `FederatedIdentityActor object`

        A federated external workload authenticated via a verified OIDC token.

        Carries the verified issuer, subject, and audience claims from the
        presented JWT.

        - `type: optional "federated_identity_actor"`

          default: federated_identity_actor

        - `issuer: string`

        - `subject: string`

        - `audience: optional array of string`

        - `ip_address: optional string or null`

        - `user_agent: optional string or null`

      - `FederatedActor object`

        An external identity asserted by a trusted provider (a cloud-provider
        gateway or a customer-registered federation issuer) that acts without an
        Anthropic-provisioned account or service account.

        - `type: optional "federated_actor"`

          default: federated_actor

        - `provider: Aws or Azure or Gcp or Oidc`

          - `Aws object`

            Asserting party: the AWS account the organization is bound to.

            - `type: optional "aws"`

              default: aws

            - `account_id: string`

            - `signed_principal: string`

              The AWS-signed ARN of the IAM principal that requested the token.

          - `Azure object`

            Asserting party: the Azure subscription the organization is bound to.

            - `type: optional "azure"`

              default: azure

            - `subscription_id: string`

          - `Gcp object`

            Asserting party: the GCP project the organization is bound to.

            - `type: optional "gcp"`

              default: gcp

            - `project_number: string`

          - `Oidc object`

            Asserting party: a customer-registered OIDC federation issuer.

            - `type: optional "oidc"`

              default: oidc

            - `issuer: optional string or null`

              The federation issuer's URL. Null when the presented credential failed verification.

        - `ip_address: optional string or null`

        - `subject: optional string or null`

          The provider's verified identifier for the caller; its form depends on the provider.

        - `user_agent: optional string or null`

      - `AttestedDeviceActor object`

        An attested mobile device authenticated via Apple App Attest.

        - `type: optional "attested_device_actor"`

          default: attested_device_actor

        - `external_client_id: string`

        - `kid_hash: string`

        - `ip_address: optional string or null`

        - `user_agent: optional string or null`

    - `program_slug: string`

      The verification program the organization applied to.

    - `id: optional string`

      Unique identifier for the activity, e.g. "activity_abcd1234".

    - `created_at: optional string`

      When this activity occurred.

      format: date-time

    - `organization_id: optional string or null`

      ID of the organization this activity is associated with.

    - `organization_uuid: optional string or null`

      Organization UUID where the activity occurred. Null when the activity is not tied to an organization (for example, login and logout events or calls to the Compliance API).
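
    To retrieve only these activities, pass the type to the `activity_types[]` query parameter, then group the results by `program_slug`. The sketch below assumes that multiple types are sent by repeating the parameter; the helpers `activitiesPath` and `countByProgram` are hypothetical, and authentication and paging are left out.

    ```typescript
    // Hypothetical helper. Assumption: array values repeat the parameter name.
    function activitiesPath(types: string[]): string {
      const params = new URLSearchParams();
      for (const activityType of types) {
        params.append("activity_types[]", activityType);
      }
      // URLSearchParams percent-encodes the brackets as %5B%5D.
      return `/v1/compliance/activities?${params.toString()}`;
    }

    // Hypothetical helper: counts applications per verification program.
    function countByProgram(activities: { program_slug: string }[]): Record<string, number> {
      const counts: Record<string, number> = {};
      for (const { program_slug } of activities) {
        counts[program_slug] = (counts[program_slug] ?? 0) + 1;
      }
      return counts;
    }

    const applicationsPath = activitiesPath(["verification_program_application_created"]);
    ```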

  - `VerificationProgramRoleInviteSent object`

    A person was invited by email to hold a role in the organization's verification program.

    - `type: optional "verification_program_role_invite_sent"`

      default: verification_program_role_invite_sent

    - `actor: APIActor or UserActor or UnauthenticatedUserActor or 9 more`

      - `APIActor object`

        - `type: optional "api_actor"`

          default: api_actor

        - `api_key_id: string`

        - `ip_address: string`

        - `user_agent: string`

      - `UserActor object`

        - `type: optional "user_actor"`

          default: user_actor

        - `email_address: string`

          format: email

        - `ip_address: string`

        - `user_agent: string`

        - `user_id: string`

      - `UnauthenticatedUserActor object`

        - `type: optional "unauthenticated_user_actor"`

          default: unauthenticated_user_actor

        - `ip_address: string`

        - `user_agent: string`

        - `unauthenticated_email_address: optional string or null`

          format: email

      - `AnthropicActor object`

        - `type: optional "anthropic_actor"`

          default: anthropic_actor

        - `email_address: optional string or null`

          format: email

      - `SystemActor object`

        Automated background processing performed by Anthropic systems, acting
        without a user or customer credential.

        - `type: optional "system_actor"`

          default: system_actor

        - `service: optional string or null`

          Name of the automated process that performed the action, when known.

      - `AgentActor object`

        An agent acting under its own identity rather than a user's.

        - `type: optional "agent_actor"`

          default: agent_actor

        - `agent_id: string`

          The agent's ID, such as "cagt_01HX...".

      - `AdminAPIKeyActor object`

        - `type: optional "admin_api_key_actor"`

          default: admin_api_key_actor

        - `admin_api_key_id: string`

        - `ip_address: string`

        - `user_agent: string`

      - `ServiceAccountActor object`

        - `type: optional "service_account_actor"`

          default: service_account_actor

        - `ip_address: string`

        - `service_account_id: string`

        - `user_agent: string`

      - `ScimDirectorySyncActor object`

        - `type: optional "scim_directory_sync_actor"`

          default: scim_directory_sync_actor

        - `directory_id: string`

        - `workos_event_id: string`

        - `idp_connection_type: optional string or null`

      - `FederatedIdentityActor object`

        A federated external workload authenticated via a verified OIDC token.

        Carries the verified issuer, subject, and audience claims from the
        presented JWT.

        - `type: optional "federated_identity_actor"`

          default: federated_identity_actor

        - `issuer: string`

        - `subject: string`

        - `audience: optional array of string`

        - `ip_address: optional string or null`

        - `user_agent: optional string or null`

      - `FederatedActor object`

        An external identity asserted by a trusted provider (a cloud-provider
        gateway or a customer-registered federation issuer) that acts without an
        Anthropic-provisioned account or service account.

        - `type: optional "federated_actor"`

          default: federated_actor

        - `provider: Aws or Azure or Gcp or Oidc`

          - `Aws object`

            Asserting party: the AWS account the organization is bound to.

            - `type: optional "aws"`

              default: aws

            - `account_id: string`

            - `signed_principal: string`

              The AWS-signed ARN of the IAM principal that requested the token.

          - `Azure object`

            Asserting party: the Azure subscription the organization is bound to.

            - `type: optional "azure"`

              default: azure

            - `subscription_id: string`

          - `Gcp object`

            Asserting party: the GCP project the organization is bound to.

            - `type: optional "gcp"`

              default: gcp

            - `project_number: string`

          - `Oidc object`

            Asserting party: a customer-registered OIDC federation issuer.

            - `type: optional "oidc"`

              default: oidc

            - `issuer: optional string or null`

              The federation issuer's URL. Null when the presented credential failed verification.

        - `ip_address: optional string or null`

        - `subject: optional string or null`

          The provider's verified identifier for the caller; its form depends on the provider.

        - `user_agent: optional string or null`

      - `AttestedDeviceActor object`

        An attested mobile device authenticated via Apple App Attest.

        - `type: optional "attested_device_actor"`

          default: attested_device_actor

        - `external_client_id: string`

        - `kid_hash: string`

        - `ip_address: optional string or null`

        - `user_agent: optional string or null`

    - `program_slug: string`

      The verification program the role belongs to.

    - `role: "accountable_officer" or "unspecified"`

      The role the person was invited to hold, such as `accountable_officer` (values may be added over time).

      - `"accountable_officer"`

      - `"unspecified"`

    - `id: optional string`

      Unique identifier for the activity, e.g. "activity_abcd1234".

    - `created_at: optional string`

      When this activity occurred.

      format: date-time

    - `organization_id: optional string or null`

      ID of the organization this activity is associated with.

    - `organization_uuid: optional string or null`

      Organization UUID where the activity occurred. Null when the activity is not tied to an organization (for example, login and logout events or calls to the Compliance API).
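
    Actor variants carry different fields, so reporting who performed this activity means looking up a field by the actor's `type`. The following is a sketch under the assumption that the chosen field is the most useful identifier for each mapped variant; the mapping and the `actorIdentifier` helper are hypothetical, while the type values and field names come from the schema.

    ```typescript
    interface ActivityActor {
      type?: string;
      [field: string]: unknown;
    }

    // Hypothetical mapping: which field to report for an actor type.
    // `anthropic_actor` is left out because its `email_address` is always null.
    const ACTOR_ID_FIELD: Record<string, string | undefined> = {
      api_actor: "api_key_id",
      user_actor: "user_id",
      unauthenticated_user_actor: "unauthenticated_email_address",
      system_actor: "service",
      agent_actor: "agent_id",
      admin_api_key_actor: "admin_api_key_id",
      service_account_actor: "service_account_id",
      scim_directory_sync_actor: "directory_id",
      federated_identity_actor: "subject",
      federated_actor: "subject",
      attested_device_actor: "external_client_id",
    };

    // Hypothetical helper: returns null when the type is missing or
    // not in the mapping, or when the chosen field is absent or null.
    function actorIdentifier(actor: ActivityActor): string | null {
      const field = ACTOR_ID_FIELD[actor.type ?? ""];
      const value = field ? actor[field] : undefined;
      return typeof value === "string" ? value : null;
    }
    ```

    For federated actors, consider pairing `subject` with the issuer or provider, since an OIDC subject is unique only within its issuer.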

  - `WorkspaceMemberSpendLimitCreated object`

    A per-member or workspace-default Claude Code spend limit was created.

    - `type: optional "workspace_member_spend_limit_created"`

      default: workspace_member_spend_limit_created

    - `actor: APIActor or UserActor or UnauthenticatedUserActor or 9 more`

      - `APIActor object`

        - `type: optional "api_actor"`

          default: api_actor

        - `api_key_id: string`

        - `ip_address: string`

        - `user_agent: string`

      - `UserActor object`

        - `type: optional "user_actor"`

          default: user_actor

        - `email_address: string`

          format: email

        - `ip_address: string`

        - `user_agent: string`

        - `user_id: string`

      - `UnauthenticatedUserActor object`

        - `type: optional "unauthenticated_user_actor"`

          default: unauthenticated_user_actor

        - `ip_address: string`

        - `user_agent: string`

        - `unauthenticated_email_address: optional string or null`

          format: email

      - `AnthropicActor object`

        - `type: optional "anthropic_actor"`

          default: anthropic_actor

        - `email_address: optional string or null`

          format: email

      - `SystemActor object`

        Automated background processing performed by Anthropic systems, acting
        without a user or customer credential.

        - `type: optional "system_actor"`

          default: system_actor

        - `service: optional string or null`

          Name of the automated process that performed the action, when known.

      - `AgentActor object`

        An agent acting under its own identity rather than a user's.

        - `type: optional "agent_actor"`

          default: agent_actor

        - `agent_id: string`

          The agent's ID, such as "cagt_01HX...".

      - `AdminAPIKeyActor object`

        - `type: optional "admin_api_key_actor"`

          default: admin_api_key_actor

        - `admin_api_key_id: string`

        - `ip_address: string`

        - `user_agent: string`

      - `ServiceAccountActor object`

        - `type: optional "service_account_actor"`

          default: service_account_actor

        - `ip_address: string`

        - `service_account_id: string`

        - `user_agent: string`

      - `ScimDirectorySyncActor object`

        - `type: optional "scim_directory_sync_actor"`

          default: scim_directory_sync_actor

        - `directory_id: string`

        - `workos_event_id: string`

        - `idp_connection_type: optional string or null`

      - `FederatedIdentityActor object`

        A federated external workload authenticated via a verified OIDC token.

        Carries the verified issuer, subject, and audience claims from the
        presented JWT.

        - `type: optional "federated_identity_actor"`

          default: federated_identity_actor

        - `issuer: string`

        - `subject: string`

        - `audience: optional array of string`

        - `ip_address: optional string or null`

        - `user_agent: optional string or null`

      - `FederatedActor object`

        An external identity asserted by a trusted provider (a cloud-provider
        gateway or a customer-registered federation issuer) that acts without an
        Anthropic-provisioned account or service account.

        - `type: optional "federated_actor"`

          default: federated_actor

        - `provider: Aws or Azure or Gcp or Oidc`

          - `Aws object`

            Asserting party: the AWS account the organization is bound to.

            - `type: optional "aws"`

              default: aws

            - `account_id: string`

            - `signed_principal: string`

              The AWS-signed ARN of the IAM principal that requested the token.

          - `Azure object`

            Asserting party: the Azure subscription the organization is bound to.

            - `type: optional "azure"`

              default: azure

            - `subscription_id: string`

          - `Gcp object`

            Asserting party: the GCP project the organization is bound to.

            - `type: optional "gcp"`

              default: gcp

            - `project_number: string`

          - `Oidc object`

            Asserting party: a customer-registered OIDC federation issuer.

            - `type: optional "oidc"`

              default: oidc

            - `issuer: optional string or null`

              The federation issuer's URL. Null when the presented credential failed verification.

        - `ip_address: optional string or null`

        - `subject: optional string or null`

          The provider's verified identifier for the caller; its form depends on the provider.

        - `user_agent: optional string or null`

      - `AttestedDeviceActor object`

        An attested mobile device authenticated via Apple App Attest.

        - `type: optional "attested_device_actor"`

          default: attested_device_actor

        - `external_client_id: string`

        - `kid_hash: string`

        - `ip_address: optional string or null`

        - `user_agent: optional string or null`

    - `id: optional string`

      Unique identifier for the activity, e.g. "activity_abcd1234".

    - `account_id: optional string or null`

      Tagged ID of the user the limit applies to. Null for the workspace-wide default.

    - `created_at: optional string`

      When this activity occurred.

      format: date-time

    - `limit_action: optional string or null`

      The action taken when the limit is reached.

    - `limit_usd: optional number or null`

      The spend limit threshold in USD cents, not dollars (for example, 5000 is $50.00).

    - `organization_id: optional string or null`

      ID of the organization this activity is associated with.

    - `organization_uuid: optional string or null`

      Organization UUID where the activity occurred. Null when the activity is not tied to an organization (for example, login and logout events or calls to the Compliance API).

    - `workspace_id: optional string or null`

      Tagged ID of the workspace.
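
    Two of these fields are easy to misread: `limit_usd` holds cents, and a null `account_id` marks the workspace-wide default rather than a missing user. A minimal sketch of one way to render them follows. The `MemberLimitFields` type and `describeMemberLimit` helper are hypothetical, and treating an omitted `account_id` as an unknown scope is an assumption.

    ```typescript
    // Hypothetical subset of the fields documented above.
    interface MemberLimitFields {
      account_id?: string | null; // null means the workspace-wide default
      limit_usd?: number | null; // USD cents
    }

    // Hypothetical helper: builds a "scope: amount" label.
    function describeMemberLimit(activity: MemberLimitFields): string {
      let scope: string;
      if (activity.account_id === null) {
        scope = "workspace default";
      } else if (activity.account_id === undefined) {
        // Assumption: an omitted field says nothing about the scope.
        scope = "unknown scope";
      } else {
        scope = `member ${activity.account_id}`;
      }

      // Convert cents to dollars only for display.
      const amount =
        activity.limit_usd == null
          ? "no amount reported"
          : "$" + (activity.limit_usd / 100).toFixed(2);

      return `${scope}: ${amount}`;
    }
    ```

    For example, `{ account_id: null, limit_usd: 12500 }` renders as `workspace default: $125.00`.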

  - `WorkspaceMemberSpendLimitDeleted object`

    A per-member or workspace-default Claude Code spend limit was deleted.

    - `type: optional "workspace_member_spend_limit_deleted"`

      default: workspace_member_spend_limit_deleted

    - `actor: APIActor or UserActor or UnauthenticatedUserActor or 9 more`

      - `APIActor object`

        - `type: optional "api_actor"`

          default: api_actor

        - `api_key_id: string`

        - `ip_address: string`

        - `user_agent: string`

      - `UserActor object`

        - `type: optional "user_actor"`

          default: user_actor

        - `email_address: string`

          format: email

        - `ip_address: string`

        - `user_agent: string`

        - `user_id: string`

      - `UnauthenticatedUserActor object`

        - `type: optional "unauthenticated_user_actor"`

          default: unauthenticated_user_actor

        - `ip_address: string`

        - `user_agent: string`

        - `unauthenticated_email_address: optional string or null`

          format: email

      - `AnthropicActor object`

        - `type: optional "anthropic_actor"`

          default: anthropic_actor

        - `email_address: optional string or null`

          format: email

      - `SystemActor object`

        Automated background processing performed by Anthropic systems, acting
        without a user or customer credential.

        - `type: optional "system_actor"`

          default: system_actor

        - `service: optional string or null`

          Name of the automated process that performed the action, when known.

      - `AgentActor object`

        An agent acting under its own identity rather than a user's.

        - `type: optional "agent_actor"`

          default: agent_actor

        - `agent_id: string`

          The agent's ID, such as "cagt_01HX...".

      - `AdminAPIKeyActor object`

        - `type: optional "admin_api_key_actor"`

          default: admin_api_key_actor

        - `admin_api_key_id: string`

        - `ip_address: string`

        - `user_agent: string`

      - `ServiceAccountActor object`

        - `type: optional "service_account_actor"`

          default: service_account_actor

        - `ip_address: string`

        - `service_account_id: string`

        - `user_agent: string`

      - `ScimDirectorySyncActor object`

        - `type: optional "scim_directory_sync_actor"`

          default: scim_directory_sync_actor

        - `directory_id: string`

        - `workos_event_id: string`

        - `idp_connection_type: optional string or null`

      - `FederatedIdentityActor object`

        A federated external workload authenticated via a verified OIDC token.

        Carries the verified issuer, subject, and audience claims from the
        presented JWT.

        - `type: optional "federated_identity_actor"`

          default: federated_identity_actor

        - `issuer: string`

        - `subject: string`

        - `audience: optional array of string`

        - `ip_address: optional string or null`

        - `user_agent: optional string or null`

      - `FederatedActor object`

        An external identity asserted by a trusted provider — a cloud-provider
        gateway or a customer-registered federation issuer — acting without an
        Anthropic-provisioned account or service account.

        - `type: optional "federated_actor"`

          default: federated_actor

        - `provider: Aws or Azure or Gcp or Oidc`

          - `Aws object`

            Asserting party: the AWS account the organization is bound to.

            - `type: optional "aws"`

              default: aws

            - `account_id: string`

            - `signed_principal: string`

              The AWS-signed ARN of the IAM principal that requested the token.

          - `Azure object`

            Asserting party: the Azure subscription the organization is bound to.

            - `type: optional "azure"`

              default: azure

            - `subscription_id: string`

          - `Gcp object`

            Asserting party: the GCP project the organization is bound to.

            - `type: optional "gcp"`

              default: gcp

            - `project_number: string`

          - `Oidc object`

            Asserting party: a customer-registered OIDC federation issuer.

            - `type: optional "oidc"`

              default: oidc

            - `issuer: optional string or null`

              The federation issuer's URL. Null when the presented credential failed verification.

        - `ip_address: optional string or null`

        - `subject: optional string or null`

          The provider's verified identifier for the caller; its form depends on the provider.

        - `user_agent: optional string or null`

      - `AttestedDeviceActor object`

        An attested mobile device authenticated via Apple App Attest.

        - `type: optional "attested_device_actor"`

          default: attested_device_actor

        - `external_client_id: string`

        - `kid_hash: string`

        - `ip_address: optional string or null`

        - `user_agent: optional string or null`

    - `id: optional string`

      Unique identifier for the activity, e.g. `activity_abcd1234`.

    - `account_id: optional string or null`

      Tagged ID of the user. Null for the workspace-wide default limit.

    - `created_at: optional string`

      When this activity occurred.

      format: date-time

    - `organization_id: optional string or null`

      ID of the organization this activity is associated with.

    - `organization_uuid: optional string or null`

      Organization UUID where the activity occurred. Null when the activity is not tied to an organization (for example, login and logout events or calls to the Compliance API).

    - `spend_limit_id: optional string or null`

      UUID of the deleted spend limit.

    - `workspace_id: optional string or null`

      Tagged ID of the workspace.
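
    Each `actor` variant identifies the caller with a different field, so reporting who deleted a limit means branching on `actor.type`. The sketch below maps each type to one identifying field. The `actorLabel` helper is hypothetical, and the field chosen for each type is an assumption made for display purposes.

    ```typescript
    // Loose shape: `type` is optional and other fields vary by variant.
    type ActivityActor = { type?: string; [field: string]: unknown };

    // Assumption: these are reasonable display identifiers per variant.
    const ACTOR_ID_FIELD: Record<string, string | undefined> = {
      api_actor: "api_key_id",
      user_actor: "user_id",
      unauthenticated_user_actor: "unauthenticated_email_address",
      anthropic_actor: "email_address",
      system_actor: "service",
      agent_actor: "agent_id",
      admin_api_key_actor: "admin_api_key_id",
      service_account_actor: "service_account_id",
      scim_directory_sync_actor: "directory_id",
      federated_identity_actor: "subject",
      federated_actor: "subject",
      attested_device_actor: "external_client_id",
    };

    // Hypothetical helper: returns "type:id", or just the type when the
    // identifying field is null, omitted, or not in the map.
    function actorLabel(actor: ActivityActor): string {
      const kind = actor.type ?? "unknown_actor"; // hypothetical fallback
      const field = ACTOR_ID_FIELD[kind];
      const value = field === undefined ? undefined : actor[field];
      return typeof value === "string" ? `${kind}:${value}` : kind;
    }
    ```

    Falling back to the bare type covers the variants whose identifying field is nullable, such as `service` on `SystemActor`.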

  - `WorkspaceMemberSpendLimitUpdated object`

    A per-member Claude Code spend limit amount was updated.

    - `type: optional "workspace_member_spend_limit_updated"`

      default: workspace_member_spend_limit_updated

    - `actor: APIActor or UserActor or UnauthenticatedUserActor or 9 more`

      - `APIActor object`

        - `type: optional "api_actor"`

          default: api_actor

        - `api_key_id: string`

        - `ip_address: string`

        - `user_agent: string`

      - `UserActor object`

        - `type: optional "user_actor"`

          default: user_actor

        - `email_address: string`

          format: email

        - `ip_address: string`

        - `user_agent: string`

        - `user_id: string`

      - `UnauthenticatedUserActor object`

        - `type: optional "unauthenticated_user_actor"`

          default: unauthenticated_user_actor

        - `ip_address: string`

        - `user_agent: string`

        - `unauthenticated_email_address: optional string or null`

          format: email

      - `AnthropicActor object`

        - `type: optional "anthropic_actor"`

          default: anthropic_actor

        - `email_address: optional string or null`

          format: email

      - `SystemActor object`

        Automated background processing performed by Anthropic systems, acting
        without a user or customer credential.

        - `type: optional "system_actor"`

          default: system_actor

        - `service: optional string or null`

          Name of the automated process that performed the action, when known.

      - `AgentActor object`

        An agent acting under its own identity rather than a user's.

        - `type: optional "agent_actor"`

          default: agent_actor

        - `agent_id: string`

          The agent's ID, such as "cagt_01HX...".

      - `AdminAPIKeyActor object`

        - `type: optional "admin_api_key_actor"`

          default: admin_api_key_actor

        - `admin_api_key_id: string`

        - `ip_address: string`

        - `user_agent: string`

      - `ServiceAccountActor object`

        - `type: optional "service_account_actor"`

          default: service_account_actor

        - `ip_address: string`

        - `service_account_id: string`

        - `user_agent: string`

      - `ScimDirectorySyncActor object`

        - `type: optional "scim_directory_sync_actor"`

          default: scim_directory_sync_actor

        - `directory_id: string`

        - `workos_event_id: string`

        - `idp_connection_type: optional string or null`

      - `FederatedIdentityActor object`

        A federated external workload authenticated via a verified OIDC token.

        Carries the verified issuer, subject, and audience claims from the
        presented JWT.

        - `type: optional "federated_identity_actor"`

          default: federated_identity_actor

        - `issuer: string`

        - `subject: string`

        - `audience: optional array of string`

        - `ip_address: optional string or null`

        - `user_agent: optional string or null`

      - `FederatedActor object`

        An external identity asserted by a trusted provider — a cloud-provider
        gateway or a customer-registered federation issuer — acting without an
        Anthropic-provisioned account or service account.

        - `type: optional "federated_actor"`

          default: federated_actor

        - `provider: Aws or Azure or Gcp or Oidc`

          - `Aws object`

            Asserting party: the AWS account the organization is bound to.

            - `type: optional "aws"`

              default: aws

            - `account_id: string`

            - `signed_principal: string`

              The AWS-signed ARN of the IAM principal that requested the token.

          - `Azure object`

            Asserting party: the Azure subscription the organization is bound to.

            - `type: optional "azure"`

              default: azure

            - `subscription_id: string`

          - `Gcp object`

            Asserting party: the GCP project the organization is bound to.

            - `type: optional "gcp"`

              default: gcp

            - `project_number: string`

          - `Oidc object`

            Asserting party: a customer-registered OIDC federation issuer.

            - `type: optional "oidc"`

              default: oidc

            - `issuer: optional string or null`

              The federation issuer's URL. Null when the presented credential failed verification.

        - `ip_address: optional string or null`

        - `subject: optional string or null`

          The provider's verified identifier for the caller; its form depends on the provider.

        - `user_agent: optional string or null`

      - `AttestedDeviceActor object`

        An attested mobile device authenticated via Apple App Attest.

        - `type: optional "attested_device_actor"`

          default: attested_device_actor

        - `external_client_id: string`

        - `kid_hash: string`

        - `ip_address: optional string or null`

        - `user_agent: optional string or null`

    - `id: optional string`

      Unique identifier for the activity, e.g. `activity_abcd1234`.

    - `account_id: optional string or null`

      Tagged ID of the user. Null for the workspace-wide default limit.

    - `created_at: optional string`

      When this activity occurred.

      format: date-time

    - `new_limit_usd: optional number or null`

      The new spend limit threshold in USD cents (not dollars, despite the field name).

    - `organization_id: optional string or null`

      ID of the organization this activity is associated with.

    - `organization_uuid: optional string or null`

      Organization UUID where the activity occurred. Null when the activity is not tied to an organization (for example, login and logout events or calls to the Compliance API).

    - `spend_limit_id: optional string or null`

      UUID of the spend limit.

    - `workspace_id: optional string or null`

      Tagged ID of the workspace.
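
    This activity reports only the new amount. Because the member-limit update and delete activities both carry `spend_limit_id`, they can be replayed in time order to find the last known amount per limit. This is a sketch that assumes `type` and `created_at` are present and that both activity types use the same UUID for a given limit; `MemberLimitChange` and `latestMemberLimits` are hypothetical names.

    ```typescript
    // Hypothetical subset; assumes `type` and `created_at` are present.
    interface MemberLimitChange {
      type:
        | "workspace_member_spend_limit_updated"
        | "workspace_member_spend_limit_deleted";
      created_at: string;
      spend_limit_id?: string | null;
      new_limit_usd?: number | null; // USD cents
    }

    // Hypothetical helper: last known amount (cents) per spend_limit_id.
    function latestMemberLimits(
      changes: MemberLimitChange[]
    ): Record<string, number | null> {
      // Sort a copy oldest first instead of relying on the input order.
      const ordered = changes
        .slice()
        .sort((a, b) => Date.parse(a.created_at) - Date.parse(b.created_at));

      const latest: Record<string, number | null> = {};
      for (const change of ordered) {
        const id = change.spend_limit_id;
        if (id == null) continue; // cannot be correlated without an ID
        if (change.type === "workspace_member_spend_limit_deleted") {
          delete latest[id];
        } else {
          latest[id] = change.new_limit_usd ?? null;
        }
      }
      return latest;
    }
    ```

    Limits with no update activity in the input do not appear in the result.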

  - `WorkspaceSpendLimitAlertEmailsUpdated object`

    Spend limit alert email recipients were updated for a workspace.

    - `type: optional "workspace_spend_limit_alert_emails_updated"`

      default: workspace_spend_limit_alert_emails_updated

    - `actor: APIActor or UserActor or UnauthenticatedUserActor or 9 more`

      - `APIActor object`

        - `type: optional "api_actor"`

          default: api_actor

        - `api_key_id: string`

        - `ip_address: string`

        - `user_agent: string`

      - `UserActor object`

        - `type: optional "user_actor"`

          default: user_actor

        - `email_address: string`

          format: email

        - `ip_address: string`

        - `user_agent: string`

        - `user_id: string`

      - `UnauthenticatedUserActor object`

        - `type: optional "unauthenticated_user_actor"`

          default: unauthenticated_user_actor

        - `ip_address: string`

        - `user_agent: string`

        - `unauthenticated_email_address: optional string or null`

          format: email

      - `AnthropicActor object`

        - `type: optional "anthropic_actor"`

          default: anthropic_actor

        - `email_address: optional string or null`

          format: email

      - `SystemActor object`

        Automated background processing performed by Anthropic systems, acting
        without a user or customer credential.

        - `type: optional "system_actor"`

          default: system_actor

        - `service: optional string or null`

          Name of the automated process that performed the action, when known.

      - `AgentActor object`

        An agent acting under its own identity rather than a user's.

        - `type: optional "agent_actor"`

          default: agent_actor

        - `agent_id: string`

          The agent's ID, such as "cagt_01HX...".

      - `AdminAPIKeyActor object`

        - `type: optional "admin_api_key_actor"`

          default: admin_api_key_actor

        - `admin_api_key_id: string`

        - `ip_address: string`

        - `user_agent: string`

      - `ServiceAccountActor object`

        - `type: optional "service_account_actor"`

          default: service_account_actor

        - `ip_address: string`

        - `service_account_id: string`

        - `user_agent: string`

      - `ScimDirectorySyncActor object`

        - `type: optional "scim_directory_sync_actor"`

          default: scim_directory_sync_actor

        - `directory_id: string`

        - `workos_event_id: string`

        - `idp_connection_type: optional string or null`

      - `FederatedIdentityActor object`

        A federated external workload authenticated via a verified OIDC token.

        Carries the verified issuer, subject, and audience claims from the
        presented JWT.

        - `type: optional "federated_identity_actor"`

          default: federated_identity_actor

        - `issuer: string`

        - `subject: string`

        - `audience: optional array of string`

        - `ip_address: optional string or null`

        - `user_agent: optional string or null`

      - `FederatedActor object`

        An external identity asserted by a trusted provider — a cloud-provider
        gateway or a customer-registered federation issuer — acting without an
        Anthropic-provisioned account or service account.

        - `type: optional "federated_actor"`

          default: federated_actor

        - `provider: Aws or Azure or Gcp or Oidc`

          - `Aws object`

            Asserting party: the AWS account the organization is bound to.

            - `type: optional "aws"`

              default: aws

            - `account_id: string`

            - `signed_principal: string`

              The AWS-signed ARN of the IAM principal that requested the token.

          - `Azure object`

            Asserting party: the Azure subscription the organization is bound to.

            - `type: optional "azure"`

              default: azure

            - `subscription_id: string`

          - `Gcp object`

            Asserting party: the GCP project the organization is bound to.

            - `type: optional "gcp"`

              default: gcp

            - `project_number: string`

          - `Oidc object`

            Asserting party: a customer-registered OIDC federation issuer.

            - `type: optional "oidc"`

              default: oidc

            - `issuer: optional string or null`

              The federation issuer's URL. Null when the presented credential failed verification.

        - `ip_address: optional string or null`

        - `subject: optional string or null`

          The provider's verified identifier for the caller; its form depends on the provider.

        - `user_agent: optional string or null`

      - `AttestedDeviceActor object`

        An attested mobile device authenticated via Apple App Attest.

        - `type: optional "attested_device_actor"`

          default: attested_device_actor

        - `external_client_id: string`

        - `kid_hash: string`

        - `ip_address: optional string or null`

        - `user_agent: optional string or null`
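
      For a `FederatedActor`, the asserting party is named by a different field for each `provider` variant. A minimal sketch of narrowing on `provider.type`, assuming that field is present; the `assertingParty` helper and its label format are hypothetical.

      ```typescript
      // Mirrors the provider variants above; assumes `type` is present.
      type FederationProvider =
        | { type: "aws"; account_id: string; signed_principal: string }
        | { type: "azure"; subscription_id: string }
        | { type: "gcp"; project_number: string }
        | { type: "oidc"; issuer?: string | null };

      // Hypothetical helper: labels the party that asserted the identity.
      function assertingParty(provider: FederationProvider): string {
        switch (provider.type) {
          case "aws":
            return `aws:${provider.account_id}`;
          case "azure":
            return `azure:${provider.subscription_id}`;
          case "gcp":
            return `gcp:${provider.project_number}`;
          case "oidc":
            // A null issuer means the credential failed verification.
            if (provider.issuer === null) return "oidc:unverified";
            // Assumption: an omitted issuer is simply unknown.
            return `oidc:${provider.issuer ?? "unknown"}`;
        }
      }
      ```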

    - `id: optional string`

      Unique identifier for the activity, e.g. `activity_abcd1234`.

    - `alert_emails: optional array of string or null`

      Updated list of alert email addresses.

    - `created_at: optional string`

      When this activity occurred.

      format: date-time

    - `organization_id: optional string or null`

      ID of the organization this activity is associated with.

    - `organization_uuid: optional string or null`

      Organization UUID where the activity occurred. Null when the activity is not tied to an organization (for example, login and logout events or calls to the Compliance API).

    - `workspace_id: optional string or null`

      Tagged ID of the workspace.
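
    The activity carries the updated recipients but not the previous ones, so seeing who was added or removed requires a list you recorded earlier. The sketch below compares that list with `alert_emails`, the updated list of addresses, and returns `null` when the value is null or omitted; `diffAlertEmails` is a hypothetical helper.

    ```typescript
    // Hypothetical helper: compares a previously recorded recipient list
    // with `alert_emails`, using exact (case-sensitive) string matches.
    function diffAlertEmails(
      previous: string[],
      alertEmails?: string[] | null
    ): { added: string[]; removed: string[] } | null {
      // Nothing to compare when the field is null or omitted.
      if (alertEmails == null) return null;
      const current = alertEmails;
      return {
        added: current.filter((email) => previous.indexOf(email) === -1),
        removed: previous.filter((email) => current.indexOf(email) === -1),
      };
    }
    ```

    Keep one recorded list per `workspace_id`, since recipients are updated per workspace.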

  - `WorkspaceSpendLimitCreated object`

    A workspace-level API spend limit was created.

    - `type: optional "workspace_spend_limit_created"`

      default: workspace_spend_limit_created

    - `actor: APIActor or UserActor or UnauthenticatedUserActor or 9 more`

      - `APIActor object`

        - `type: optional "api_actor"`

          default: api_actor

        - `api_key_id: string`

        - `ip_address: string`

        - `user_agent: string`

      - `UserActor object`

        - `type: optional "user_actor"`

          default: user_actor

        - `email_address: string`

          format: email

        - `ip_address: string`

        - `user_agent: string`

        - `user_id: string`

      - `UnauthenticatedUserActor object`

        - `type: optional "unauthenticated_user_actor"`

          default: unauthenticated_user_actor

        - `ip_address: string`

        - `user_agent: string`

        - `unauthenticated_email_address: optional string or null`

          format: email

      - `AnthropicActor object`

        - `type: optional "anthropic_actor"`

          default: anthropic_actor

        - `email_address: optional string or null`

          format: email

      - `SystemActor object`

        Automated background processing performed by Anthropic systems, acting
        without a user or customer credential.

        - `type: optional "system_actor"`

          default: system_actor

        - `service: optional string or null`

          Name of the automated process that performed the action, when known.

      - `AgentActor object`

        An agent acting under its own identity rather than a user's.

        - `type: optional "agent_actor"`

          default: agent_actor

        - `agent_id: string`

          The agent's ID, such as "cagt_01HX...".

      - `AdminAPIKeyActor object`

        - `type: optional "admin_api_key_actor"`

          default: admin_api_key_actor

        - `admin_api_key_id: string`

        - `ip_address: string`

        - `user_agent: string`

      - `ServiceAccountActor object`

        - `type: optional "service_account_actor"`

          default: service_account_actor

        - `ip_address: string`

        - `service_account_id: string`

        - `user_agent: string`

      - `ScimDirectorySyncActor object`

        - `type: optional "scim_directory_sync_actor"`

          default: scim_directory_sync_actor

        - `directory_id: string`

        - `workos_event_id: string`

        - `idp_connection_type: optional string or null`

      - `FederatedIdentityActor object`

        A federated external workload authenticated via a verified OIDC token.

        Carries the verified issuer, subject, and audience claims from the
        presented JWT.

        - `type: optional "federated_identity_actor"`

          default: federated_identity_actor

        - `issuer: string`

        - `subject: string`

        - `audience: optional array of string`

        - `ip_address: optional string or null`

        - `user_agent: optional string or null`

      - `FederatedActor object`

        An external identity asserted by a trusted provider — a cloud-provider
        gateway or a customer-registered federation issuer — acting without an
        Anthropic-provisioned account or service account.

        - `type: optional "federated_actor"`

          default: federated_actor

        - `provider: Aws or Azure or Gcp or Oidc`

          - `Aws object`

            Asserting party: the AWS account the organization is bound to.

            - `type: optional "aws"`

              default: aws

            - `account_id: string`

            - `signed_principal: string`

              The AWS-signed ARN of the IAM principal that requested the token.

          - `Azure object`

            Asserting party: the Azure subscription the organization is bound to.

            - `type: optional "azure"`

              default: azure

            - `subscription_id: string`

          - `Gcp object`

            Asserting party: the GCP project the organization is bound to.

            - `type: optional "gcp"`

              default: gcp

            - `project_number: string`

          - `Oidc object`

            Asserting party: a customer-registered OIDC federation issuer.

            - `type: optional "oidc"`

              default: oidc

            - `issuer: optional string or null`

              The federation issuer's URL. Null when the presented credential failed verification.

        - `ip_address: optional string or null`

        - `subject: optional string or null`

          The provider's verified identifier for the caller; its form depends on the provider.

        - `user_agent: optional string or null`

      - `AttestedDeviceActor object`

        An attested mobile device authenticated via Apple App Attest.

        - `type: optional "attested_device_actor"`

          default: attested_device_actor

        - `external_client_id: string`

        - `kid_hash: string`

        - `ip_address: optional string or null`

        - `user_agent: optional string or null`

    - `id: optional string`

      Unique identifier for the activity, e.g. `activity_abcd1234`.

    - `created_at: optional string`

      When this activity occurred.

      format: date-time

    - `limit_action: optional string or null`

      The action taken when the limit is reached (`notify_only` or `notify_and_pause`).

    - `limit_usd: optional number or null`

      The spend limit threshold in USD cents (not dollars, despite the field name).

    - `organization_id: optional string or null`

      ID of the organization this activity is associated with.

    - `organization_uuid: optional string or null`

      Organization UUID where the activity occurred. Null when the activity is not tied to an organization (for example, login and logout events or calls to the Compliance API).

    - `request_source: optional "admin_api" or "console" or "unspecified" or null`

      Where the change was made: `console` (in the Claude Console) or `admin_api` (through the Admin API). The value can also be `unspecified` or null.

      - `"admin_api"`

      - `"console"`

      - `"unspecified"`

    - `tagged_spend_limit_id: optional string or null`

      Tagged ID of the spend limit (for example "spl_01..."), as the Admin API returns it.

    - `workspace_id: optional string or null`

      Tagged ID of the workspace.
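
    `limit_action` and `request_source` together show where limits of a given kind were created. As a minimal sketch, the hypothetical `pausingLimitsBySource` helper below counts `notify_and_pause` limits per source. Grouping a null or omitted `request_source` under `unspecified` is an assumption.

    ```typescript
    // Hypothetical subset of WorkspaceSpendLimitCreated.
    interface WorkspaceLimitCreated {
      limit_action?: string | null;
      request_source?: "admin_api" | "console" | "unspecified" | null;
    }

    // Hypothetical helper: counts notify_and_pause limits per source.
    function pausingLimitsBySource(
      activities: WorkspaceLimitCreated[]
    ): Record<string, number> {
      const counts: Record<string, number> = {};
      for (const activity of activities) {
        if (activity.limit_action !== "notify_and_pause") continue;
        // Assumption: null or omitted is grouped with "unspecified".
        const source = activity.request_source ?? "unspecified";
        counts[source] = (counts[source] || 0) + 1;
      }
      return counts;
    }
    ```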

  - `WorkspaceSpendLimitDeleted object`

    A workspace-level API spend limit was deleted.

    - `type: optional "workspace_spend_limit_deleted"`

      default: workspace_spend_limit_deleted

    - `actor: APIActor or UserActor or UnauthenticatedUserActor or 9 more`

      - `APIActor object`

        - `type: optional "api_actor"`

          default: api_actor

        - `api_key_id: string`

        - `ip_address: string`

        - `user_agent: string`

      - `UserActor object`

        - `type: optional "user_actor"`

          default: user_actor

        - `email_address: string`

          format: email

        - `ip_address: string`

        - `user_agent: string`

        - `user_id: string`

      - `UnauthenticatedUserActor object`

        - `type: optional "unauthenticated_user_actor"`

          default: unauthenticated_user_actor

        - `ip_address: string`

        - `user_agent: string`

        - `unauthenticated_email_address: optional string or null`

          format: email

      - `AnthropicActor object`

        - `type: optional "anthropic_actor"`

          default: anthropic_actor

        - `email_address: optional string or null`

          format: email

      - `SystemActor object`

        Automated background processing performed by Anthropic systems, acting
        without a user or customer credential.

        - `type: optional "system_actor"`

          default: system_actor

        - `service: optional string or null`

          Name of the automated process that performed the action, when known.

      - `AgentActor object`

        An agent acting under its own identity rather than a user's.

        - `type: optional "agent_actor"`

          default: agent_actor

        - `agent_id: string`

          The agent's ID, such as "cagt_01HX...".

      - `AdminAPIKeyActor object`

        - `type: optional "admin_api_key_actor"`

          default: admin_api_key_actor

        - `admin_api_key_id: string`

        - `ip_address: string`

        - `user_agent: string`

      - `ServiceAccountActor object`

        - `type: optional "service_account_actor"`

          default: service_account_actor

        - `ip_address: string`

        - `service_account_id: string`

        - `user_agent: string`

      - `ScimDirectorySyncActor object`

        - `type: optional "scim_directory_sync_actor"`

          default: scim_directory_sync_actor

        - `directory_id: string`

        - `workos_event_id: string`

        - `idp_connection_type: optional string or null`

      - `FederatedIdentityActor object`

        A federated external workload authenticated via a verified OIDC token.

        Carries the verified issuer, subject, and audience claims from the
        presented JWT.

        - `type: optional "federated_identity_actor"`

          default: federated_identity_actor

        - `issuer: string`

        - `subject: string`

        - `audience: optional array of string`

        - `ip_address: optional string or null`

        - `user_agent: optional string or null`

      - `FederatedActor object`

        An external identity asserted by a trusted provider — a cloud-provider
        gateway or a customer-registered federation issuer — acting without an
        Anthropic-provisioned account or service account.

        - `type: optional "federated_actor"`

          default: federated_actor

        - `provider: Aws or Azure or Gcp or Oidc`

          - `Aws object`

            Asserting party: the AWS account the organization is bound to.

            - `type: optional "aws"`

              default: aws

            - `account_id: string`

            - `signed_principal: string`

              The AWS-signed ARN of the IAM principal that requested the token.

          - `Azure object`

            Asserting party: the Azure subscription the organization is bound to.

            - `type: optional "azure"`

              default: azure

            - `subscription_id: string`

          - `Gcp object`

            Asserting party: the GCP project the organization is bound to.

            - `type: optional "gcp"`

              default: gcp

            - `project_number: string`

          - `Oidc object`

            Asserting party: a customer-registered OIDC federation issuer.

            - `type: optional "oidc"`

              default: oidc

            - `issuer: optional string or null`

              The federation issuer's URL. Null when the presented credential failed verification.

        - `ip_address: optional string or null`

        - `subject: optional string or null`

          The provider's verified identifier for the caller; its form depends on the provider.

        - `user_agent: optional string or null`

      - `AttestedDeviceActor object`

        An attested mobile device authenticated via Apple App Attest.

        - `type: optional "attested_device_actor"`

          default: attested_device_actor

        - `external_client_id: string`

        - `kid_hash: string`

        - `ip_address: optional string or null`

        - `user_agent: optional string or null`

    - `id: optional string`

      Unique identifier for the activity, e.g. `activity_abcd1234`.

    - `created_at: optional string`

      When this activity occurred.

      format: date-time

    - `organization_id: optional string or null`

      ID of the organization this activity is associated with.

    - `organization_uuid: optional string or null`

      Organization UUID where the activity occurred. Null when the activity is not tied to an organization (for example, login and logout events or calls to the Compliance API).

    - `request_source: optional "admin_api" or "console" or "unspecified" or null`

      Where the change was made: `console` (in the Claude Console) or `admin_api` (through the Admin API). The value can also be `unspecified` or null.

      - `"admin_api"`

      - `"console"`

      - `"unspecified"`

    - `spend_limit_id: optional string or null`

      UUID of the deleted spend limit.

    - `tagged_spend_limit_id: optional string or null`

      Tagged ID of the spend limit (for example "spl_01..."), as the Admin API returns it.

    - `workspace_id: optional string or null`

      Tagged ID of the workspace.
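
    `WorkspaceSpendLimitCreated` lists `tagged_spend_limit_id` but not `spend_limit_id`, so the tagged ID is the field to use when matching a deletion to its creation. The sketch below returns the limits that were created but not deleted within a set of activities. `WorkspaceLimitActivity` and `undeletedLimitIds` are hypothetical names.

    ```typescript
    // Hypothetical subset shared by the created and deleted activities.
    interface WorkspaceLimitActivity {
      type?: string;
      tagged_spend_limit_id?: string | null;
    }

    // Hypothetical helper: tagged IDs created with no matching deletion.
    function undeletedLimitIds(activities: WorkspaceLimitActivity[]): string[] {
      const created: string[] = [];
      const deleted: string[] = [];
      for (const activity of activities) {
        const id = activity.tagged_spend_limit_id;
        if (id == null) continue; // cannot be matched without an ID
        if (activity.type === "workspace_spend_limit_created") created.push(id);
        if (activity.type === "workspace_spend_limit_deleted") deleted.push(id);
      }
      return created.filter((id) => deleted.indexOf(id) === -1);
    }
    ```

    The result reflects only the activities passed in, so page until `has_more` is `false` before calling it.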

  - `WorkspaceSpendLimitUpdated object`

    The amount of a workspace-level API spend limit was changed.

    - `type: optional "workspace_spend_limit_updated"`

      default: workspace_spend_limit_updated

    - `actor: APIActor or UserActor or UnauthenticatedUserActor or 9 more`

      - `APIActor object`

        - `type: optional "api_actor"`

          default: api_actor

        - `api_key_id: string`

        - `ip_address: string`

        - `user_agent: string`

      - `UserActor object`

        - `type: optional "user_actor"`

          default: user_actor

        - `email_address: string`

          format: email

        - `ip_address: string`

        - `user_agent: string`

        - `user_id: string`

      - `UnauthenticatedUserActor object`

        - `type: optional "unauthenticated_user_actor"`

          default: unauthenticated_user_actor

        - `ip_address: string`

        - `user_agent: string`

        - `unauthenticated_email_address: optional string or null`

          format: email

      - `AnthropicActor object`

        - `type: optional "anthropic_actor"`

          default: anthropic_actor

        - `email_address: optional string or null`

          format: email

      - `SystemActor object`

        Automated background processing performed by Anthropic systems, acting
        without a user or customer credential.

        - `type: optional "system_actor"`

          default: system_actor

        - `service: optional string or null`

          Name of the automated process that performed the action, when known.

      - `AgentActor object`

        An agent acting under its own identity rather than a user's.

        - `type: optional "agent_actor"`

          default: agent_actor

        - `agent_id: string`

          The agent's ID, such as "cagt_01HX...".

      - `AdminAPIKeyActor object`

        - `type: optional "admin_api_key_actor"`

          default: admin_api_key_actor

        - `admin_api_key_id: string`

        - `ip_address: string`

        - `user_agent: string`

      - `ServiceAccountActor object`

        - `type: optional "service_account_actor"`

          default: service_account_actor

        - `ip_address: string`

        - `service_account_id: string`

        - `user_agent: string`

      - `ScimDirectorySyncActor object`

        - `type: optional "scim_directory_sync_actor"`

          default: scim_directory_sync_actor

        - `directory_id: string`

        - `workos_event_id: string`

        - `idp_connection_type: optional string or null`

      - `FederatedIdentityActor object`

        A federated external workload authenticated via a verified OIDC token.

        Carries the verified issuer, subject, and audience claims from the
        presented JWT.

        - `type: optional "federated_identity_actor"`

          default: federated_identity_actor

        - `issuer: string`

        - `subject: string`

        - `audience: optional array of string`

        - `ip_address: optional string or null`

        - `user_agent: optional string or null`

      - `FederatedActor object`

        An external identity asserted by a trusted provider (a cloud-provider
        gateway or a customer-registered federation issuer), acting without an
        Anthropic-provisioned account or service account.

        - `type: optional "federated_actor"`

          default: federated_actor

        - `provider: Aws or Azure or Gcp or Oidc`

          - `Aws object`

            Asserting party: the AWS account the organization is bound to.

            - `type: optional "aws"`

              default: aws

            - `account_id: string`

            - `signed_principal: string`

              The AWS-signed ARN of the IAM principal that requested the token.

          - `Azure object`

            Asserting party: the Azure subscription the organization is bound to.

            - `type: optional "azure"`

              default: azure

            - `subscription_id: string`

          - `Gcp object`

            Asserting party: the GCP project the organization is bound to.

            - `type: optional "gcp"`

              default: gcp

            - `project_number: string`

          - `Oidc object`

            Asserting party: a customer-registered OIDC federation issuer.

            - `type: optional "oidc"`

              default: oidc

            - `issuer: optional string or null`

              The federation issuer's URL. Null when the presented credential failed verification.

        - `ip_address: optional string or null`

        - `subject: optional string or null`

          The provider's verified identifier for the caller; its form depends on the provider.

        - `user_agent: optional string or null`

      - `AttestedDeviceActor object`

        An attested mobile device authenticated via Apple App Attest.

        - `type: optional "attested_device_actor"`

          default: attested_device_actor

        - `external_client_id: string`

        - `kid_hash: string`

        - `ip_address: optional string or null`

        - `user_agent: optional string or null`

    - `id: optional string`

      Unique identifier for the activity (for example, "activity_abcd1234").

    - `created_at: optional string`

      When this activity occurred.

      format: date-time

    - `limit_action: optional string or null`

      The action taken when the limit is reached: "notify_only" or "notify_and_pause".

    - `limit_usd: optional number or null`

      The spend limit threshold in USD cents after the change.

    - `organization_id: optional string or null`

      ID of the organization this activity is associated with.

    - `organization_uuid: optional string or null`

      Organization UUID where the activity occurred. Null when the activity is not tied to an organization (for example, login and logout events or calls to the Compliance API).

    - `previous_limit_usd: optional number or null`

      The spend limit threshold in USD cents before the change.

    - `request_source: optional "admin_api" or "console" or "unspecified" or null`

      Where the change was made: "console" (in the Claude Console) or "admin_api" (through the Admin API).

      - `"admin_api"`

      - `"console"`

      - `"unspecified"`

    - `tagged_spend_limit_id: optional string or null`

      Tagged ID of the spend limit (for example, "spl_01..."), as returned by the Admin API.

    - `workspace_id: optional string or null`

      Tagged ID of the workspace.

- `first_id: optional string or null`

- `has_more: optional boolean`

  default: false

- `last_id: optional string or null`
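
Two details of the `workspace_spend_limit_updated` schema are easy to miss: the fields present on `actor` depend on its `type`, and `limit_usd` and `previous_limit_usd` are in cents despite their names. The following is a minimal sketch of handling both. The helper names `actor_id_field` and `format_cents` are hypothetical, the field chosen for each actor type is one reasonable pick rather than a documented rule, and `format_cents` handles only non-negative whole numbers of cents.

```bash
# Hypothetical helper: print the name of a field that identifies an actor type.
# The choice of field per type is this helper's own; some of these fields can be null.
actor_id_field() {
  case "$1" in
    api_actor)                                echo api_key_id ;;
    user_actor)                               echo user_id ;;
    unauthenticated_user_actor)               echo unauthenticated_email_address ;;
    anthropic_actor)                          return 1 ;;  # email_address is always null
    system_actor)                             echo service ;;
    agent_actor)                              echo agent_id ;;
    admin_api_key_actor)                      echo admin_api_key_id ;;
    service_account_actor)                    echo service_account_id ;;
    scim_directory_sync_actor)                echo directory_id ;;
    federated_identity_actor|federated_actor) echo subject ;;
    attested_device_actor)                    echo external_client_id ;;
    *)                                        return 1 ;;  # unrecognized type
  esac
}

# Hypothetical helper: format a cent amount as dollars.
# Takes a non-negative whole number, or the literal "null".
format_cents() {
  if [ "$1" = null ]; then
    echo 'n/a'
  else
    printf '$%d.%02d\n' "$(($1 / 100))" "$(($1 % 100))"
  fi
}
```

For example, `format_cents 150050` prints `$1500.50`, and `actor_id_field agent_actor` prints `agent_id`.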

## Example

```bash
curl https://api.anthropic.com/v1/compliance/activities \
    -H 'anthropic-version: 2026-10-21' \
    -H "Authorization: Bearer $ANTHROPIC_COMPLIANCE_API_KEY"
```
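
The same request can be narrowed with the `activity_types[]` query parameter. This minimal sketch uses a hypothetical wrapper, `list_activities_by_type`, and assumes that several types are passed by repeating the parameter once per value.

```bash
# Hypothetical wrapper: request one page of activities of the given types.
list_activities_by_type() {
  # Replace each type argument with a curl query option.
  # Assumption: repeating activity_types[] is how multiple values are sent.
  for activity_type in "$@"; do
    set -- "$@" --data-urlencode "activity_types[]=$activity_type"
    shift
  done

  # --get appends the --data-urlencode values to the URL as a query string.
  curl --get https://api.anthropic.com/v1/compliance/activities \
      -H 'anthropic-version: 2026-10-21' \
      -H "Authorization: Bearer $ANTHROPIC_COMPLIANCE_API_KEY" \
      "$@"
}
```

For example, `list_activities_by_type workspace_spend_limit_updated account_deleted` asks for only those two types.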

### Response (200)

```json
{
  "data": [
    {
      "actor": {
        "api_key_id": "api_key_id",
        "ip_address": "ip_address",
        "user_agent": "user_agent",
        "type": "api_actor"
      },
      "decision": "blocked",
      "id": "id",
      "abuse_session_id": "abuse_session_id",
      "created_at": "2019-12-27T18:11:19.117Z",
      "organization_id": "organization_id",
      "organization_uuid": "organization_uuid",
      "type": "abuse_decision_received"
    }
  ],
  "first_id": "first_id",
  "has_more": true,
  "last_id": "last_id"
}
```
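
Because a page can be short while `has_more` is still `true`, a client should stop on `has_more` rather than on page size. The loop below is a minimal sketch of that, assuming `jq` is installed and that `last_id` is sent back in a cursor parameter named `after_id`; check the query parameters for the exact cursor name. The function name `list_all_activities` is hypothetical.

```bash
# Hypothetical helper: print every activity as one JSON object per line.
list_all_activities() {
  cursor=''
  while :; do
    # Assumption: the cursor query parameter is named after_id.
    if [ -n "$cursor" ]; then
      set -- --data-urlencode "after_id=$cursor"
    else
      set --  # first page: no cursor
    fi

    page=$(curl --silent --show-error --fail --get \
        https://api.anthropic.com/v1/compliance/activities \
        -H 'anthropic-version: 2026-10-21' \
        -H "Authorization: Bearer $ANTHROPIC_COMPLIANCE_API_KEY" \
        "$@") || return 1

    printf '%s\n' "$page" | jq -c '.data[]'

    # has_more is optional and defaults to false.
    has_more=$(printf '%s\n' "$page" | jq -r '.has_more // false')
    [ "$has_more" = true ] || return 0

    # last_id can be null; fail instead of requesting the first page again.
    cursor=$(printf '%s\n' "$page" | jq -r '.last_id // empty')
    if [ -z "$cursor" ]; then
      echo 'has_more is true but last_id is missing' >&2
      return 1
    fi
  done
}
```

Printing each page as it arrives keeps only one page in memory, so the output can be redirected to a file, as in `list_all_activities > activities.jsonl`.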