---
title: Remote
url: https://platform.claude.com/docs/en/api/compliance/apps/sessions/remote
---

# Remote

## List remote sessions

**GET** `/v1/compliance/apps/sessions/remote`

List remote sessions (Cowork sessions that run in Anthropic-managed
cloud environments) across the organizations the key may read.

Each entry carries session metadata only; retrieve a session's
transcript from the messages endpoint. By default the list spans every
organization the key may read; pass up to 500 `organization_ids[]` values
to narrow it. Pass 1 to 10 `user_ids[]` values to scope the list to
specific users. That filter matches the session's owning user, so
agent-owned sessions are excluded whenever it is set. Bound results
in time with the `created_at` range parameters (`created_at.gte`,
`created_at.gt`, `created_at.lt`, `created_at.lte`; RFC 3339). To list
the sessions with transcript activity since a given time, use
`order_by=updated_at` with `updated_at.gte` or `updated_at.gt`.
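
A minimal sketch of combining these filters, listing one user's sessions created in a half-open time window. The function name `list_user_sessions` is hypothetical, the headers are copied from this page's example request, and the sketch assumes the range parameters are sent under the dotted names shown here.

```bash
# Hypothetical helper: list one user's sessions created in [start, end).
list_user_sessions() {
  local user_id="$1" start="$2" end="$3"
  # -G moves the fields into the query string, --data-urlencode escapes each
  # value, and --globoff stops curl from treating [] as a URL pattern.
  # Assumption: range filters use the dotted names (created_at.gte, created_at.lt).
  curl -sS -G --globoff https://api.anthropic.com/v1/compliance/apps/sessions/remote \
    -H 'anthropic-version: 2026-10-21' \
    -H "Authorization: Bearer $ANTHROPIC_COMPLIANCE_API_KEY" \
    --data-urlencode "user_ids[]=$user_id" \
    --data-urlencode "created_at.gte=$start" \
    --data-urlencode "created_at.lt=$end"
}
```

Pairing `gte` with `lt` means adjacent windows share a boundary without both matching a session created exactly on it.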

By default, results are sorted newest first by `created_at`; with
`order_by=updated_at`, they are sorted least recently active first. Each
page holds at most `limit` sessions (default 100, maximum 500). Pagination is
forward-only: pass the response's `next_page` value back as `page` to
retrieve the next page, and stop when `next_page` is null.
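
One way to follow `next_page` to the end is sketched here, assuming `jq` is installed. The function name `list_all_sessions` is hypothetical, and the headers are copied from this page's example request.

```bash
# Hypothetical helper: print every session as one JSON object per line.
# Any arguments are passed to curl on every page, so filters stay applied.
list_all_sessions() {
  local page="" body
  while :; do
    # The ${page:+...} expansion adds the page parameter only once a token exists.
    body=$(curl -fsS -G --globoff https://api.anthropic.com/v1/compliance/apps/sessions/remote \
      -H 'anthropic-version: 2026-10-21' \
      -H "Authorization: Bearer $ANTHROPIC_COMPLIANCE_API_KEY" \
      --data-urlencode "limit=500" \
      "$@" ${page:+--data-urlencode "page=$page"}) || return 1
    printf '%s' "$body" | jq -c '.data[]'
    # A null next_page becomes an empty string, which ends the loop.
    page=$(printf '%s' "$body" | jq -r '.next_page // empty')
    [ -n "$page" ] || break
  done
}
```

Repeating the arguments on every request matters for `order_by=updated_at`, which needs its time filter on each page: for example, `list_all_sessions --data-urlencode order_by=updated_at --data-urlencode "updated_at.gte=$since"`, with `$since` inside the last 30 days.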

Returns 403, with `error_code` set to `organization_compliance_restricted`
in `error.details`, when the compliance settings of an organization the
request covers, or of the key's own organization, do not allow remote
sessions to be listed through the Compliance API. No sessions are
returned, and the error does not identify the organization.
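
Because the error does not name the organization, one possible way to narrow it down is to request each organization on its own. This sketch assumes `jq` is installed and that `error.details` is an object with an `error_code` key; the function name `find_restricted_orgs` is hypothetical.

```bash
# Hypothetical helper: print each organization ID whose list request is restricted.
find_restricted_orgs() {
  local org resp
  for org in "$@"; do
    # -w appends the HTTP status code on its own final line.
    resp=$(curl -sS -G --globoff -w '\n%{http_code}' \
      https://api.anthropic.com/v1/compliance/apps/sessions/remote \
      -H 'anthropic-version: 2026-10-21' \
      -H "Authorization: Bearer $ANTHROPIC_COMPLIANCE_API_KEY" \
      --data-urlencode "organization_ids[]=$org" \
      --data-urlencode "limit=1") || return 1
    [ "$(printf '%s\n' "$resp" | tail -n 1)" = 403 ] || continue
    # Drop the status line, then check the code.
    # Assumption: the code sits at .error.details.error_code.
    if printf '%s\n' "$resp" | sed '$d' |
      jq -e '.error.details.error_code == "organization_compliance_restricted"' >/dev/null; then
      printf '%s\n' "$org"
    fi
  done
}
```

If every organization is printed, the restriction may come from the key's own organization rather than from the ones being listed.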

### Query parameters

- `created_at: optional object`

  - `gt: optional string`

    Filter remote sessions created after this time (RFC 3339 format). See `created_at.gte` for polling advice.

    format: date-time

  - `gte: optional string`

    Filter remote sessions created at or after this time (RFC 3339 format). A session can join the list some time after its `created_at`, behind sessions already returned. When polling, start each window well before the previous poll began and deduplicate by `id`. An overlap does not catch every late-arriving session; omit the time filters to list those too.

    format: date-time

  - `lt: optional string`

    Filter remote sessions created before this time (RFC 3339 format)

    format: date-time

  - `lte: optional string`

    Filter remote sessions created at or before this time (RFC 3339 format)

    format: date-time

- `limit: optional number`

  Maximum results (default: 100, max: 500)

  default: 100, minimum: 1, maximum: 500

- `order_by: optional "created_at" or "updated_at"`

  Sort key. `created_at` (default) lists the newest sessions first. `updated_at` lists the least recently active sessions first; it requires `updated_at.gte` or `updated_at.gt` on every page (within the last 30 days on the first page) and allows no other filter except `organization_ids[]`.

  default: created_at

  - `"created_at"`

  - `"updated_at"`

- `"organization_ids[]": optional array of string`

  Filter to specific child organization identifiers. Omit to enumerate every child organization the key may read.

  maxItems: 500

- `page: optional string`

  Opaque pagination token from a previous response's `next_page` field. Pass this to retrieve the next page of results. Clients should treat this value as an opaque string and not attempt to parse or interpret its contents, as the format may change without notice.

- `"project_ids[]": optional array of string`

  Filter to the sessions of up to 10 projects. Accepts only IDs of projects whose `is_coordinated` is true; any other project's ID returns a 400 error. Also returns a 400 error when the projects together hold more than 5,000 sessions. Requires exactly one organization; cannot be combined with `user_ids[]`.

  maxItems: 10

- `updated_at: optional object`

  - `gt: optional string`

    Filter to sessions with transcript activity after this time (RFC 3339 format). Results can also include sessions whose activity fell shortly before it. Requires `order_by=updated_at`.

    format: date-time

  - `gte: optional string`

    Filter to sessions with transcript activity at or after this time (RFC 3339 format). Results can also include sessions whose activity fell shortly before it. Requires `order_by=updated_at`.

    format: date-time

- `"user_ids[]": optional array of string`

  Filter to sessions owned by specific users (max 10 per request). Agent-owned sessions are excluded when this filter is set.

  maxItems: 10
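
The polling advice under `created_at.gte` (overlap the windows, deduplicate by `id`) can be sketched with two small helpers. Both function names, the seen-IDs file, and the overlap length are assumptions for illustration, and `jq` is assumed to be installed.

```bash
# Hypothetical helper: RFC 3339 start of the next window, given the Unix time
# the previous poll began and an overlap in seconds (the length is your choice).
window_start() {
  jq -nr --argjson began "$1" --argjson overlap "$2" '($began - $overlap) | todate'
}

# Hypothetical helper: read one list response on stdin, print the IDs not yet
# in the seen file, and append them to it.
new_session_ids() {
  local seen="$1" id
  touch "$seen"
  jq -r '.data[].id' | while read -r id; do
    # -x matches the whole line and -F treats the ID as a literal string.
    grep -qxF -- "$id" "$seen" && continue
    printf '%s\n' "$id" | tee -a "$seen"
  done
}
```

Pass the output of `window_start` as `created_at.gte` and pipe each response page through `new_session_ids`. An occasional listing with no time filters, piped through the same helper, picks up sessions that arrived too late for the overlap.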

### Headers

- `"anthropic-version": string`

  The version of the Claude API to use. Send an available version on every request. A request that sends any other value, including an empty one, returns a 400 error. This endpoint treats a request that omits this header as version `2023-06-01`; some other Compliance API endpoints return a 400 error instead.

  See [API versions](https://platform.claude.com/docs/en/api/versioning?sdk=http) for the available versions.

- `"x-api-key": optional string`

### Returns

- `data: array of object`

  - `id: string`

    Remote session identifier

  - `agent_id: string or null`

    Identifier of the automated agent that owns the session. Null for user-owned sessions. At most one of `user` and `agent_id` is set.

  - `claude_project_id: string or null`

    ID of the project the session is bound to, as the projects endpoints return it. Null when the session has no project binding.

  - `created_at: string`

    When the session was created (RFC 3339, UTC)

    format: date-time

  - `organization_uuid: string`

    UUID of the organization the session belongs to

  - `product_surface: string or null`

    The Claude product the session was created from. Current values are `cowork_remote` (Cowork sessions started on claude.ai web or mobile), `claude_tag` (Claude Tag sessions started in Slack), `claude_in_slack_legacy` (sessions of the earlier Claude in Slack app), and `claude_projects` (sessions of a project whose `is_coordinated` is true). More values will appear as other surfaces launch, so treat any unrecognized value as an unclassified surface rather than an error. Null for sessions created before this field was recorded, for surfaces that do not stamp it, and for unrecognized tag values.

  - `scheduled_task_id: string or null`

    ID of the scheduled task whose run started the session, prefixed `trig_`. The task may no longer exist. Null when no task is recorded, even if a task started or ran in the session.

  - `scheduled_task_trigger: "api" or "github_event" or "on_demand" or "scheduled" or null`

    What started the scheduled task's run that created the session: its schedule (`scheduled`), a GitHub event (`github_event`), a call to the task's endpoint (`api`), or a request to run it now (`on_demand`). More values may be added. Set only on sessions returned as the user's chat. Null when not known, and always null on the list endpoint.

    - `"api"`

    - `"github_event"`

    - `"on_demand"`

    - `"scheduled"`

  - `slack: object or null`

    A Claude Tag session's Slack conversation. This is the thread, channel, or direct message that the session serves now (null while that is a thread with no first message yet); otherwise, the most recent thread that it served; otherwise, the whole channel that it was created for. A whole direct message is no longer named once its session stops serving it. Null for a session whose `product_surface` is not `claude_tag`, for every session while the list is not narrowed to the products that it serves, and when no conversation is recorded, so null does not prove that the session served no conversation. The value can change, or become null, while the session exists; such a change alone does not move `updated_at`. Always null on the messages endpoint.

    - `channel_id: string`

      Slack's identifier of the channel, e.g. `C0456EFGH`, or of the direct message, e.g. `D0789JKLM`.

    - `thread_id: string or null`

      Slack's identifier of the thread: the `ts` of its first message, e.g. `1700000000.000100`, which Slack and the Activity Feed name `thread_ts`. It is unique only within `channel_id`. Null when the conversation is a whole channel or direct message.

    - `workspace_id: string or null`

      Slack's identifier of the workspace, e.g. `T0123ABCD`, or of the Slack Enterprise Grid, e.g. `E0123ABCD`, where the conversation is recorded under the Grid and not one of its workspaces. Some older workspace identifiers also begin with `E`. Null when neither is recorded.

  - `started_by_user: object or null`

    The user who initiated an agent-owned session (for example, by mentioning Claude in Slack or via a scheduled trigger). Null for user-owned sessions (the session's `user` started them) and for agent sessions with no human initiator. If the initiator is no longer a member of an organization the key may read, the object is still populated, with `email_address` null.

    - `id: string`

      User identifier

    - `email_address: string or null`

      User's email address. Null when the user is no longer a member of an organization the key may read; `id` remains set so attribution is preserved. On the messages endpoint, `started_by_user` itself is always null, so read this field from the list endpoint.

  - `status: string`

    Session lifecycle state. One of `active`, `paused`, `archived`, or `failed` (the lifecycle states the owning product surface exposes), or `pending`, a brief transient state that resolves before any transcript content exists. The list endpoint includes `pending` sessions; the messages endpoint returns 404 for them. Deleted sessions are not returned on either endpoint. Treat unrecognized values as an unknown state rather than an error.

  - `tags: map[string]`

    The tags set on the session itself, as a map from each tag key's text to its value's text. Empty when the session has no tags, while it is in a project, or when its tags aren't served. It can also be empty for a session stored under a customer-managed key, or if the organization's data is kept for a limited time, so an empty map doesn't always mean that the session has no tags.

  - `updated_at: string`

    When the session was last modified (RFC 3339, UTC)

    format: date-time

  - `user: object or null`

    The user who owns the session. Null for sessions owned by an automated agent rather than a user. At most one of `user` and `agent_id` is set. For users no longer a member of an organization the key may read, the object is populated with `email_address` null.

    - `id: string`

      User identifier

    - `email_address: string or null`

      User's email address. Null when the user is no longer a member of an organization the key may read; `id` remains set so attribution is preserved. The messages endpoint does not resolve email addresses, so this field is always null there.

- `next_page: string or null`

  Opaque page token; pass as `page` to retrieve the next page. Null when no rows exist after this page. Treat this value as opaque; do not parse or store it long-term, as the format may change without notice.
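
Since at most one of `user` and `agent_id` is set, and several nested fields are nullable, attribution needs explicit fallbacks. A minimal sketch, assuming `jq` is installed; the function name `summarize_owners`, the column layout, and the `-` placeholder are illustrative.

```bash
# Hypothetical helper: read a list response on stdin and print tab-separated
# rows of session ID, owner, initiating user ID, and owner email.
summarize_owners() {
  jq -r '
    .data[]
    | [ .id,
        # At most one of user and agent_id is set.
        (if .user != null then "user:" + .user.id
         elif .agent_id != null then "agent:" + .agent_id
         else "unknown" end),
        # started_by_user is set only on agent-owned sessions with a human initiator.
        (.started_by_user.id // "-"),
        # email_address is null for departed users, so attribute by ID, not email.
        (.user.email_address // "-") ]
    | @tsv'
}
```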

### Example

```bash
curl https://api.anthropic.com/v1/compliance/apps/sessions/remote \
    -H 'anthropic-version: 2026-10-21' \
    -H "Authorization: Bearer $ANTHROPIC_COMPLIANCE_API_KEY"
```

#### Response (200)

```json
{
  "data": [
    {
      "id": "cse_01A0000000000000000000000",
      "organization_uuid": "00000000-0000-0000-0000-000000000000",
      "user": {
        "id": "user_01A0000000000000000000000",
        "email_address": "user@example.com"
      },
      "status": "active",
      "created_at": "2026-01-02T03:04:05.000000Z",
      "updated_at": "2026-01-02T03:04:05.000000Z",
      "product_surface": "cowork_remote",
      "claude_project_id": "claude_proj_01Nm7PqRsTuVwXyZaBcDeFgH",
      "scheduled_task_id": "trig_01A0000000000000000000000"
    }
  ],
  "next_page": "page_AAE..."
}
```

## Domain types

### Remote List Response

- `RemoteListResponse object`

  Metadata for one remote session, as returned in the list response
  and in the messages response's `session` field.

  Carries session attributes only, not transcript content. Use the
  messages endpoint to retrieve a session's transcript.

  - `id: string`

    Remote session identifier

  - `agent_id: string or null`

    Identifier of the automated agent that owns the session. Null for user-owned sessions. At most one of `user` and `agent_id` is set.

  - `claude_project_id: string or null`

    ID of the project the session is bound to, as the projects endpoints return it. Null when the session has no project binding.

  - `created_at: string`

    When the session was created (RFC 3339, UTC)

    format: date-time

  - `organization_uuid: string`

    UUID of the organization the session belongs to

  - `product_surface: string or null`

    The Claude product the session was created from. Current values are `cowork_remote` (Cowork sessions started on claude.ai web or mobile), `claude_tag` (Claude Tag sessions started in Slack), `claude_in_slack_legacy` (sessions of the earlier Claude in Slack app), and `claude_projects` (sessions of a project whose `is_coordinated` is true). More values will appear as other surfaces launch, so treat any unrecognized value as an unclassified surface rather than an error. Null for sessions created before this field was recorded, for surfaces that do not stamp it, and for unrecognized tag values.

  - `scheduled_task_id: string or null`

    ID of the scheduled task whose run started the session, prefixed `trig_`. The task may no longer exist. Null when no task is recorded, even if a task started or ran in the session.

  - `scheduled_task_trigger: "api" or "github_event" or "on_demand" or "scheduled" or null`

    What started the scheduled task's run that created the session: its schedule (`scheduled`), a GitHub event (`github_event`), a call to the task's endpoint (`api`), or a request to run it now (`on_demand`). More values may be added. Set only on sessions returned as the user's chat. Null when not known, and always null on the list endpoint.

    - `"api"`

    - `"github_event"`

    - `"on_demand"`

    - `"scheduled"`

  - `slack: object or null`

    A Claude Tag session's Slack conversation. This is the thread, channel, or direct message that the session serves now (null while that is a thread with no first message yet); otherwise, the most recent thread that it served; otherwise, the whole channel that it was created for. A whole direct message is no longer named once its session stops serving it. Null for a session whose `product_surface` is not `claude_tag`, for every session while the list is not narrowed to the products that it serves, and when no conversation is recorded, so null does not prove that the session served no conversation. The value can change, or become null, while the session exists; such a change alone does not move `updated_at`. Always null on the messages endpoint.

    - `channel_id: string`

      Slack's identifier of the channel, e.g. `C0456EFGH`, or of the direct message, e.g. `D0789JKLM`.

    - `thread_id: string or null`

      Slack's identifier of the thread: the `ts` of its first message, e.g. `1700000000.000100`, which Slack and the Activity Feed name `thread_ts`. It is unique only within `channel_id`. Null when the conversation is a whole channel or direct message.

    - `workspace_id: string or null`

      Slack's identifier of the workspace, e.g. `T0123ABCD`, or of the Slack Enterprise Grid, e.g. `E0123ABCD`, where the conversation is recorded under the Grid and not one of its workspaces. Some older workspace identifiers also begin with `E`. Null when neither is recorded.

  - `started_by_user: object or null`

    The user who initiated an agent-owned session (for example, by mentioning Claude in Slack or via a scheduled trigger). Null for user-owned sessions (the session's `user` started them) and for agent sessions with no human initiator. If the initiator is no longer a member of an organization the key may read, the object is still populated, with `email_address` null.

    - `id: string`

      User identifier

    - `email_address: string or null`

      User's email address. Null when the user is no longer a member of an organization the key may read; `id` remains set so attribution is preserved. On the messages endpoint, `started_by_user` itself is always null, so read this field from the list endpoint.

  - `status: string`

    Session lifecycle state. One of `active`, `paused`, `archived`, or `failed` (the lifecycle states the owning product surface exposes), or `pending`, a brief transient state that resolves before any transcript content exists. The list endpoint includes `pending` sessions; the messages endpoint returns 404 for them. Deleted sessions are not returned on either endpoint. Treat unrecognized values as an unknown state rather than an error.

  - `tags: map[string]`

    The tags set on the session itself, as a map from each tag key's text to its value's text. Empty when the session has no tags, while it is in a project, or when its tags aren't served. It can also be empty for a session stored under a customer-managed key, or if the organization's data is kept for a limited time, so an empty map doesn't always mean that the session has no tags.

  - `updated_at: string`

    When the session was last modified (RFC 3339, UTC)

    format: date-time

  - `user: object or null`

    The user who owns the session. Null for sessions owned by an automated agent rather than a user. At most one of `user` and `agent_id` is set. For users no longer a member of an organization the key may read, the object is populated with `email_address` null.

    - `id: string`

      User identifier

    - `email_address: string or null`

      User's email address. Null when the user is no longer a member of an organization the key may read; `id` remains set so attribution is preserved. The messages endpoint does not resolve email addresses, so this field is always null there.
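
Because `slack.thread_id` is unique only within `slack.channel_id`, matching sessions to Slack threads calls for a composite key. A minimal sketch, assuming `jq` is installed; the function name `slack_conversation_keys` and the `workspace/channel/thread` key format are illustrative, not part of the API.

```bash
# Hypothetical helper: read a list response on stdin and print each session ID
# with an illustrative workspace/channel/thread key.
slack_conversation_keys() {
  jq -r '
    .data[]
    # Skip sessions with no recorded conversation; null does not prove there was none.
    | select(.slack != null)
    | [ .id,
        ([ (.slack.workspace_id // "-"),
           .slack.channel_id,
           # thread_id is null for a whole channel or direct message.
           (.slack.thread_id // "-") ] | join("/")) ]
    | @tsv'
}
```

The key reflects the moment of the request: `slack` can change without moving `updated_at`, so a stored key can go stale.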

## Remote › Messages

### Retrieve remote session messages

**GET** `/v1/compliance/apps/sessions/remote/{claude_remote_session_id}/messages`

Retrieve one remote session's transcript: user prompts, assistant
responses, and tool calls and results. Thinking blocks and images are
not included. Claude's apps add some notes for the assistant to a user's
message without showing them to the user. Some of these notes are withheld:
such a `text` block is returned empty with `added_as_context: true`. Other
added text is returned in full.
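
When rendering a transcript, a withheld note is easy to mistake for an empty message. This sketch marks such blocks explicitly, assuming `jq` is installed and that each entry has a `role` field; the function name `print_text_blocks` and the placeholder wording are hypothetical.

```bash
# Hypothetical helper: read a messages response on stdin and print its text
# blocks, replacing withheld notes with a visible placeholder.
print_text_blocks() {
  jq -r '
    .data[]
    | .role as $role
    | .content[]
    | select(.type == "text")
    # added_as_context true means text was withheld and is empty.
    | if .added_as_context then "\($role): [context note withheld]"
      else "\($role): \(.text)" end'
}
```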

For some products, a session is instead returned as the messages of the user's
chat. Message text that the product did not show the user is left out (see
`truncated` and `content_unavailable`). An entry can also stand for input from
outside the chat, such as a task or a reaction. For a voice call, only what was
saved to the chat is returned. Such a session can gain messages without its
`updated_at` changing, so re-read it periodically.
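
Since such a session can gain messages without `updated_at` changing, one option is to compare message IDs between two reads. A minimal sketch, assuming `jq` is installed and that each file holds the saved response pages of one read; the function name `new_message_ids` is hypothetical.

```bash
# Hypothetical helper: print IDs present in the newer read but not the older one.
# Each file may contain several concatenated response pages.
new_message_ids() {
  jq -nr --slurpfile old "$1" --slurpfile new "$2" '
    # Array subtraction keeps the order of the newer read.
    ([$new[].data[].id] - [$old[].data[].id]) | .[]'
}
```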

Such a session can also hold the assistant's tool calls, whether or not the
user saw them. A call is an `assistant` entry with `tool_use` blocks, and it
holds the arguments that the assistant asked for, before any change by the
user. Its result is a `user` entry with `tool_result` blocks and
`sent_by_user_id` null; a result can include sensitive data and other people's
messages. A block whose arguments or result are withheld has `truncated` set to
true, and an `assistant` entry with `content_unavailable` set to true can stand
for withheld calls. Entries whose `role` is `control` hold permission requests
and answers. The record of calls and approvals can be incomplete, and neither
an `allow` nor a result proves that a call ran.
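
Calls, results, and permission answers arrive in separate entries linked by `tool_use_id`. The sketch below joins them for review, assuming `jq` is installed; the function name `pair_tool_calls`, the column layout, and the choice to keep the last answer are illustrative.

```bash
# Hypothetical helper: read one or more messages response pages on stdin and
# print tool-use ID, tool name, last permission decision, and result presence.
pair_tool_calls() {
  jq -rs '
    [.[].data[].content[]] as $blocks
    | $blocks[]
    | select(.type == "tool_use" and .id != null)
    | . as $call
    | ([$blocks[] | select(.type == "tool_result" and .tool_use_id == $call.id)]
        | length) as $results
    # Illustrative choice: keep the last answer when a call has several.
    | ([$blocks[]
        | select(.type == "control" and .subtype == "permission_response"
                 and .tool_use_id == $call.id)
        | .decision] | .[-1]) as $decision
    | [$call.id, $call.name, ($decision // "-"),
       (if $results > 0 then "result" else "no result" end)]
    | @tsv'
}
```

The output describes what was recorded, not what executed. Feed it every page at once, since a call and its result can land on different pages.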

Messages are returned oldest first by default; pass `order=desc` to
reverse. Pagination uses the same `page`/`next_page` scheme as the
list endpoint, with at most `limit` messages per page (default 100,
maximum 1000); keep paginating until `next_page` is null.
`tool_use_input_max_bytes` and `tool_result_max_bytes` cap how many
bytes of each tool-use input and each tool-result text item are
returned; a block shortened by either cap carries `truncated: true`.
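
A minimal sketch of reading a whole transcript with a chosen byte cap, assuming `jq` is installed and that this endpoint accepts the same headers as the list endpoint's example request. The function name `fetch_transcript` is hypothetical.

```bash
# Hypothetical helper: print every message as one JSON object per line.
# Usage: fetch_transcript SESSION_ID [MAX_BYTES]; 10000 is the documented default cap.
fetch_transcript() {
  local session_id="$1" max_bytes="${2:-10000}" page="" body
  while :; do
    # Assumption: same version and auth headers as the list endpoint example.
    body=$(curl -fsS -G \
      "https://api.anthropic.com/v1/compliance/apps/sessions/remote/$session_id/messages" \
      -H 'anthropic-version: 2026-10-21' \
      -H "Authorization: Bearer $ANTHROPIC_COMPLIANCE_API_KEY" \
      --data-urlencode "limit=1000" \
      --data-urlencode "tool_use_input_max_bytes=$max_bytes" \
      --data-urlencode "tool_result_max_bytes=$max_bytes" \
      ${page:+--data-urlencode "page=$page"}) || return 1
    # Emit messages in the order returned, without re-sorting by created_at.
    printf '%s' "$body" | jq -c '.data[]'
    page=$(printf '%s' "$body" | jq -r '.next_page // empty')
    [ -n "$page" ] || break
  done
}
```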

The response embeds the session's metadata under `session` alongside
the paginated `data` array. On this endpoint `session.user.email_address`
and `session.started_by_user` are always null; read them from the list
endpoint instead.
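
One way to restore those fields is to copy them from a saved list response, matching on the session `id`. This sketch assumes `jq` is installed and that the file holds one or more list response pages; the function name `with_list_attribution` is hypothetical.

```bash
# Hypothetical helper: read a messages response on stdin and fill in
# session.user and session.started_by_user from saved list pages ($1).
with_list_attribution() {
  jq --slurpfile list "$1" '
    .session.id as $id
    | ([$list[].data[] | select(.id == $id)] | .[0]) as $row
    # Leave the response unchanged when the session is not in the saved pages.
    | if $row == null then .
      else (.session.user = $row.user
            | .session.started_by_user = $row.started_by_user)
      end'
}
```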

Returns 404 while the session is still `pending`, for deleted sessions,
and for sessions outside the organizations the key may read. A
malformed session identifier returns 400.

Returns 403, with `error_code` set to `organization_compliance_restricted`
in `error.details`, when the compliance settings of the session's
organization, or of the key's own organization, do not allow remote
sessions to be read through the Compliance API. Retrying does not help
until those settings change.
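
These status codes call for different handling, and a 404 is ambiguous without the session's last known `status` from the list endpoint. A minimal sketch of one possible policy; the function name `next_action` and the action labels are hypothetical.

```bash
# Hypothetical helper: choose an action from the HTTP status, the session
# status last seen on the list endpoint, and the error_code (if any).
next_action() {
  local http_status="$1" list_status="${2:-}" error_code="${3:-}"
  case "$http_status" in
    200) echo process ;;
    # For example, a malformed session identifier: resending it will not help.
    400) echo fix_request ;;
    403)
      if [ "$error_code" = organization_compliance_restricted ]; then
        echo wait_for_settings_change
      else
        echo investigate
      fi ;;
    # pending is transient; otherwise the session is deleted or out of scope.
    404)
      if [ "$list_status" = pending ]; then echo retry_later; else echo skip; fi ;;
    *) echo investigate ;;
  esac
}
```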

#### Path parameters

- `claude_remote_session_id: string`

  The remote session identifier (`cse_...`) to retrieve

#### Query parameters

- `limit: optional number`

  Maximum results (default: 100, max: 1000)

  default: 100, minimum: 1, maximum: 1000

- `order: optional "asc" or "desc"`

  Sort direction. `asc` (oldest-first) or `desc`.

  default: asc

  - `"asc"`

  - `"desc"`

- `page: optional string`

  Opaque pagination token from a previous response's `next_page` field. Pass this to retrieve the next page of results. Clients should treat this value as an opaque string and not attempt to parse or interpret its contents, as the format may change without notice.

- `tool_result_max_bytes: optional number`

  Truncate each text item inside a tool result to at most this many bytes (cut on a code-point boundary). Pass `-1` to request the server maximum. `0` is not a valid value.

  default: 10000, minimum: -1, maximum: 2147483647

- `tool_use_input_max_bytes: optional number`

  Truncate each tool-use input to at most this many bytes (cut on a code-point boundary so the result is valid UTF-8). Pass `-1` to request the server maximum. `0` is not a valid value.

  default: 10000, minimum: -1, maximum: 2147483647
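
To keep most responses small, a client might fetch with the default caps and ask for the server maximum only when a tool block comes back truncated. This sketch covers the first page only and assumes `jq` is installed and the same headers as the list endpoint's example request; both function names are hypothetical.

```bash
# Hypothetical helper: GET with the shared headers; arguments go to curl.
messages_get() {
  curl -fsS -G "$@" \
    -H 'anthropic-version: 2026-10-21' \
    -H "Authorization: Bearer $ANTHROPIC_COMPLIANCE_API_KEY"
}

# Hypothetical helper: fetch the first page, then refetch once with -1 caps
# if any tool_use or tool_result block is truncated.
fetch_first_page_full() {
  local url="https://api.anthropic.com/v1/compliance/apps/sessions/remote/$1/messages" body
  body=$(messages_get "$url") || return 1
  if printf '%s' "$body" | jq -e '
      any(.data[].content[];
          (.type == "tool_use" or .type == "tool_result") and .truncated)' >/dev/null; then
    body=$(messages_get "$url" \
      --data-urlencode "tool_use_input_max_bytes=-1" \
      --data-urlencode "tool_result_max_bytes=-1") || return 1
  fi
  printf '%s\n' "$body"
}
```

The refetch runs only once because `truncated` can stay true afterward, when content exceeds the server maximum or is withheld.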

#### Headers

- `"anthropic-version": string`

  The version of the Claude API to use. Send an available version on every request. A request that sends any other value, including an empty one, returns a 400 error. This endpoint treats a request that omits this header as version `2023-06-01`; some other Compliance API endpoints return a 400 error instead.

  See [API versions](https://platform.claude.com/docs/en/api/versioning?sdk=http) for the available versions.

- `"x-api-key": optional string`

#### Returns

- `data: array of object`

  Transcript turns for this page, ordered by transcript position. `created_at` is a commit timestamp and may tie or invert under concurrent writes; do not re-sort by it.

  - `id: string`

    Unique identifier for the message, e.g. `csev_abc123`

  - `content: array of Text or ToolUse or ToolResult or Control`

    Content blocks within the message

    - `Text object`

      Text content block.

      - `type: "text"`

        default: text

      - `added_as_context: boolean`

        True when the server recognized this text block, by its exact wording, as a note that a Claude app adds to a user's message for the assistant, and withheld it: `text` is then empty. The match is on the text alone, so it does not prove that an app wrote the block. False does not mean that the user typed the text: other added text, including some of the apps' notes, is exported in full. Always false on assistant messages.

        default: false

      - `text: string`

        Text content from the user or the assistant. Empty when the text is withheld: see `added_as_context`.

      - `truncated: boolean`

        True when `text` exceeded the server-defined maximum (approximately 1 MiB) and was shortened, or when it is Claude Code's placeholder for content too large to store. On a session that is returned as the messages of the user's chat, also true when part of the message is left out: for example, its files, the words before an edit, or wording that an app added for the assistant. In such a `user` message, a paragraph that is exactly `[…]` can stand for words left out. Not every omission has this mark, and a user can type it, so rely on this field rather than the mark. False does not show that the text is all that the assistant received.

        default: false

    - `ToolUse object`

      Tool invocation requested by the assistant.

      - `type: "tool_use"`

        default: tool_use

      - `id: string or null`

        Tool-use ID, e.g. `toolu_01AbC...`

      - `input: string`

        Arguments passed to the tool, as a JSON-encoded string. May be shortened; see the `truncated` field.

      - `name: string`

        Name of the tool invoked

      - `truncated: boolean`

        True when `input` was shortened. Pass `tool_use_input_max_bytes=-1` to request full content, subject to the server-side maximum. Also true when the arguments are withheld, whatever limit the request sets.

        default: false

    - `ToolResult object`

      Result returned by a tool invocation.

      - `type: "tool_result"`

        default: tool_result

      - `content: array of object`

        Text content returned by the tool. Non-text item types are omitted.

        - `type: "text"`

          default: text

        - `text: string`

          Text returned by the tool

      - `is_error: boolean`

        True when the tool reported an error

      - `name: string`

        Name of the tool that produced this result

      - `tool_use_id: string or null`

        ID of the `tool_use` block this result responds to

      - `truncated: boolean`

        True when one or more text items in `content` were shortened, or `content` is Claude Code's placeholder for content too large to store. Pass `tool_result_max_bytes=-1` to request the full content of shortened items, subject to the server-side maximum. Also true when the result is withheld, whatever limit the request sets.

        default: false

    - `Control object`

      A control event in a remote session, such as a permission request for a tool
      call, an answer to one, or a request about a tool call on the user's own computer.
      Carries identifiers and decisions only, not the tool's input or output. More
      values may be added to `subtype`, `decided_by`, `scope`, `reason`,
      `approval_basis`, `caller_permission_mode` and `code`.

      - `type: "control"`

        default: control

      - `approval_basis: string or null`

        For `remote_tool_call`: how the request was allowed. `attested` (the server matched the call to an approval from the user's Claude app), `carried` (it was sent as allowed on another basis, which does not show whether a person approved the call) or `ask` (it was not sent as allowed, which includes a request to decline a call or to say what became of it). Null when the server sent the request as the session wrote it; `decision` and `caller_permission_mode` are then null too.

      - `caller_permission_mode: string or null`

        For `remote_tool_call`: the permission mode that the server sent with the request, e.g. `default`, `plan` or `acceptEdits`. It can differ from the session's own. A session that bypasses permissions shows `auto` or a stricter mode.

      - `code: string or null`

        For `remote_tool_result`: why the server refused the request. `no_approval` (it found no approval that matches), `policy_refused` (a policy, setting or limit does not allow it), `trusted_device_required` (it did not confirm that the session is on a trusted device), `unbound` (it did not confirm that the session has a linked computer), `tool_host_no_live_grant`, `bind_surface` or `not_served` (it could not send the request by this route, and the session can have another), `serving_disabled` (it was not sending requests at the time, or the request was canceled), or `invalid_request` or `unsupported_protocol` (it could not read the request).

      - `decided_by: "none" or "service" or "user" or null`

        For `permission_response`: who answered. `user` (sent from the session owner's signed-in Claude app, which does not show that a person was present), `service` (Anthropic decided) or `none` (nobody answered). Null when not known.

        - `"none"`

        - `"service"`

        - `"user"`

      - `decision: "allow" or "deny" or null`

        For `permission_response`: `allow` or `deny`, or null when the server cannot tell what the answer decided. For `remote_tool_call`: `allow` when the request was sent as allowed, `deny` when the session reported that the call was declined, and otherwise null. Null on other events.

        - `"allow"`

        - `"deny"`

      - `host: string or null`

        For `remote_tool_call` and `remote_tool_result`: the name of the computer that the call was for, as the session reported it, or `unknown` on a `remote_tool_result` whose request named none.

      - `input_sha256: string or null`

        For `remote_tool_call`: a SHA-256 hash of the arguments sent with the request, in hexadecimal. Equal arguments have equal hashes. A request to say what became of a call may not have that call's arguments.

      - `reason: "error" or "expired" or "no_user_present" or 3 more or null`

        For `permission_response`: why the call was denied. `expired` (nobody answered in time), `no_user_present` (nobody was there to ask), `error` (the request could not be shown or answered), `policy` (a rule or setting refused the call), `stopped` (the turn was stopped) or `other`. Null on an allow, and when not known.

        - `"error"`

        - `"expired"`

        - `"no_user_present"`

        - `"other"`

        - `"policy"`

        - `"stopped"`

      - `replay: boolean or null`

        True on a copy of an earlier event. Null otherwise, or when not known.

      - `request_id: string or null`

        Identifier shared by a request and its answers. Null when not known or withheld.

      - `scope: "always" or "once" or "other" or 2 more or null`

        For `permission_response`: how far an allow reaches. `once` (this call), `session` (later calls of the tool in this session), `site` (later calls for one website), `always` (the user's other sessions too) or `other` (more than this call, in another way). Null on a deny, and when not known.

        - `"always"`

        - `"once"`

        - `"other"`

        - `"session"`

        - `"site"`

      - `subtype: string`

        `permission_request` (a request for permission to call a tool), `permission_response` (an answer to one), `remote_tool_call` (the server sent the user's computer a request to make a tool call, to decline it, or to say what became of it) or `remote_tool_result` (the server refused such a request). A call can have several of the last two, and none shows whether the computer ran it. A block with another value can have further fields. Keep it rather than treating it as an error.

      - `tool_name: string or null`

        Name of the tool the event concerns. On a `remote_tool_call`, it is the name on the computer, which can differ from the `tool_use` block's `name`. Null when not known or withheld.

      - `tool_use_id: string or null`

        ID of the `tool_use` block this event concerns, e.g. `toolu_01AbC...`. That block may not be returned. Null when not known or withheld.

      - `truncated: boolean`

        Always false. Every content block has this field.

        default: false

  - `content_unavailable: boolean`

    True when the stored content could not be returned because it could not be decrypted or exceeded the server's per-event size bound. `content` is empty in that case; this field distinguishes "no content" from "content withheld". Also true on an entry that is not a message and stands in for stored records this endpoint does not return. On a session that is returned as the messages of the user's chat, it is also true on a message whose text is withheld and on an entry that stands for withheld tool calls.

    default: false

  - `created_at: string`

    When the message was recorded (RFC 3339, UTC)

    format: date-time

  - `delivery: PollEvent or SessionNotice or QueuedNotification or Unknown or null`

    Set on a message the session received outside its own turns, except as noted below; null on every other entry. This is the attribution for a delivered message: rely on these fields, not on the message's first text line, which is written for people reading the transcript. Every value was recorded by the server when it delivered the message and is never taken from the message text. An entry that holds several events has one text block per event, and `delivery` describes the first event that names a sender.

    A delivered message whose content is withheld for size keeps its `delivery`. If the content could not be read, a `poll_event` has `delivery` null. Other types then carry only `type`, with every other field null, or may have `delivery` null if they were stored before 2026-08-17 UTC.

    More types may be added; treat a `type` you do not recognize as `unknown`.

    - `PollEvent object`

      An event delivered to the session, with or without a Poll tool call: another
      person's Slack message, another bot's post, a wake-up, or an event from a
      source the session subscribed to.

      - `type: "poll_event"`

        default: poll_event

      - `authority: "human_other" or "human_principal" or "peer_agent" or "world_event" or null`

        How the session treats the event, as the server classed it. It does not say who sent the event: a Claude session's Slack post is `world_event`. The values are `human_principal` (a person the server trusts to direct the session on its user's behalf), `human_other` (a person not treated as directing the session for this event), `peer_agent` (treated as another agent) and `world_event` (treated as something the session observed rather than was sent). Null when the server recorded none, or a class this version of the API does not list.

        - `"human_other"`

        - `"human_principal"`

        - `"peer_agent"`

        - `"world_event"`

      - `event_kind: string or null`

        What kind of event was delivered, for example `slack_message`.

      - `sender: SlackUser or SlackBot or SubscribedSource or 2 more or null`

        Who sent the event. Null when the server recorded no single sender: for example a wake-up, reactions from several people, or some bot posts.

        - `SlackUser object`

          A Slack user account: usually a person, though an app's bot user has one too.
          On an edit or deletion, it is the message's author.

          - `type: "slack_user"`

            default: slack_user

          - `user_id: string`

            The account's Slack user ID.

        - `SlackBot object`

          A bot on Slack.

          - `type: "slack_bot"`

            default: slack_bot

          - `bot_id: string`

            The bot's Slack ID.

        - `SubscribedSource object`

          A source the session subscribed to.

          - `type: "subscribed_source"`

            default: subscribed_source

          - `name: string`

            The source's name.

        - `Server object`

          The server itself sent the event.

          - `type: "server"`

            default: server

        - `Unknown object`

          A sender this version of the API does not describe yet.

          - `type: "unknown"`

            default: unknown

      - `sent_at: string or null`

        When the event was sent (RFC 3339, as the server recorded it): when the Slack message was posted, or when an event from a subscribed source was delivered. Null when the server recorded no time.

    - `SessionNotice object`

      A notice from another remote session or from the server.

      - `type: "session_notice"`

        default: session_notice

      - `notice_class: string or null`

        What kind of notice it is, for example `session_message`.

      - `sender_session_id: string or null`

        The sending remote session's identifier, prefixed `cse_`. Null when the server recorded no sender or the recorded sender is not a session identifier.

    - `QueuedNotification object`

      A notification placed in the session's notification queue, such as a
      pull-request comment, whether or not the session has read it.

      - `type: "queued_notification"`

        default: queued_notification

      - `origin: string or null`

        Where the notification came from, for example `github_webhook`.

      - `queued_at: string or null`

        When the notification was queued (RFC 3339, as the server recorded it). Null when the server recorded no time.

    - `Unknown object`

      A message delivered in a way this version of the API does not describe yet.

      - `type: "unknown"`

        default: unknown

  - `role: "assistant" or "control" or "user"`

    Entry role: `user`, `assistant`, or `control` for a control event, such as a permission request, an answer to one, or a request about a tool call on the user's own computer. A `control` entry can hold other blocks too.

    - `"assistant"`

    - `"control"`

    - `"user"`

  - `sent_by_user_id: string or null`

    Identifier of the human account that sent this turn on an agent-owned session. Often null on user-owned sessions, where null does not mean that the session's `user` sent the turn. On an agent-owned session, where several people may take part, it can also be null when the turn cannot be attributed to one human account (for example, when no sender was recorded). On an entry for a permission request or answer, it is set only when `decided_by` is `user`.

- `next_page: string or null`

  Opaque page token; pass it as `page` to retrieve the next page. Null when no rows exist after this page. Do not parse it or store it long-term, as the format may change without notice.

- `session: object`

  Session metadata. `started_by_user`, `user.email_address`, `claude_project_id`, and `slack` are always null on this endpoint.

  - `id: string`

    Remote session identifier

  - `agent_id: string or null`

    Identifier of the automated agent that owns the session. Null for user-owned sessions. At most one of `user` and `agent_id` is set.

  - `claude_project_id: string or null`

    ID of the project the session is bound to, as the projects endpoints return it. Null when the session has no project binding.

  - `created_at: string`

    When the session was created (RFC 3339, UTC)

    format: date-time

  - `organization_uuid: string`

    UUID of the organization the session belongs to

  - `product_surface: string or null`

    The Claude product the session was created from. Current values are `cowork_remote` (Cowork sessions started on claude.ai web or mobile), `claude_tag` (Claude Tag sessions started in Slack), `claude_in_slack_legacy` (sessions of the earlier Claude in Slack app) and `claude_projects` (sessions of a project whose `is_coordinated` is true). More values will appear as other surfaces launch, so treat any unrecognized value as an unclassified surface rather than an error. Null for sessions created before this field was recorded, for surfaces that do not stamp it, and for unrecognized tag values.

  - `scheduled_task_id: string or null`

    ID of the scheduled task whose run started the session, prefixed `trig_`. The task may no longer exist. Null when no task is recorded, even if a task started or ran in the session.

  - `scheduled_task_trigger: "api" or "github_event" or "on_demand" or "scheduled" or null`

    What started the scheduled task's run that created the session: its schedule (`scheduled`), a GitHub event (`github_event`), a call to the task's endpoint (`api`) or a request to run it now (`on_demand`). More values may be added. Set only on sessions returned as the user's chat. Null when not known, and always null on the list endpoint.

    - `"api"`

    - `"github_event"`

    - `"on_demand"`

    - `"scheduled"`

  - `slack: object or null`

    A Claude Tag session's Slack conversation. This is the thread, channel or direct message that the session serves now (null while that is a thread with no first message yet). If the session serves none now, it is the most recent thread that the session served or, failing that, the whole channel that the session was created for. A whole direct message is not named once its session stops serving it.

    Null for a session whose `product_surface` is not `claude_tag`, for every session while the list is not narrowed to the products that it serves, and where no conversation is recorded; null therefore does not show that the session served no conversation. The value can change, or become null, while the session exists, and that alone does not move `updated_at`. Always null on the messages endpoint.

    - `channel_id: string`

      Slack's identifier of the channel, e.g. `C0456EFGH`, or of the direct message, e.g. `D0789JKLM`.

    - `thread_id: string or null`

      Slack's identifier of the thread: the `ts` of its first message, e.g. `1700000000.000100`, which Slack and the Activity Feed name `thread_ts`. It is unique only within `channel_id`. Null when the conversation is a whole channel or direct message.

    - `workspace_id: string or null`

      Slack's identifier of the workspace, e.g. `T0123ABCD`, or of the Slack Enterprise Grid, e.g. `E0123ABCD`, where the conversation is recorded under the Grid and not one of its workspaces. Some older workspace identifiers also begin with `E`. Null when neither is recorded.

  - `started_by_user: object or null`

    The user who initiated an agent-owned session (for example, by mentioning Claude in Slack or via a scheduled trigger). Null for user-owned sessions, which the session's `user` started, and for agent sessions with no human initiator. For an initiator who is no longer a member of an organization the key may read, the object is populated with `email_address` null.

    - `id: string`

      User identifier

    - `email_address: string or null`

      User's email address. Null when the user is no longer a member of an organization the key may read; `id` remains set so attribution is preserved. The messages endpoint does not resolve email addresses, so this field is always null there.

  - `status: string`

    Session lifecycle state. One of `active`, `paused`, `archived`, or `failed` (the lifecycle states the owning product surface exposes), or `pending`, a brief transient state that resolves before any transcript content exists. The list endpoint includes `pending` sessions; the messages endpoint returns 404 for them. Deleted sessions are not returned on either endpoint. Treat unrecognized values as an unknown state rather than an error.

  - `tags: map[string]`

    The tags set on the session itself, as a map from each tag key's text to its value's text. Empty when the session has no tags, while it is in a project, or when its tags aren't served. It can also be empty for a session stored under a customer-managed key, or if the organization's data is kept for a limited time. An empty map therefore doesn't always mean that the session has no tags.

  - `updated_at: string`

    When the session was last modified (RFC 3339, UTC)

    format: date-time

  - `user: object or null`

    The user who owns the session. Null for sessions owned by an automated agent rather than a user. At most one of `user` and `agent_id` is set. For a user who is no longer a member of an organization the key may read, the object is populated with `email_address` null.

    - `id: string`

      User identifier

    - `email_address: string or null`

      User's email address. Null when the user is no longer a member of an organization the key may read; `id` remains set so attribution is preserved. The messages endpoint does not resolve email addresses, so this field is always null there.
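
A minimal sketch of attributing a delivered message from its `delivery` fields rather than from its text. The field names and `type` values come from the schema above; the helpers `sender_label` and `attribute` and the label format they return are hypothetical.

```python
def sender_label(sender):
    """Hypothetical helper: label a poll_event sender, or return None if none was recorded."""
    if sender is None:
        return None
    # Each known sender type except `server` carries one identifying field.
    id_fields = {
        "slack_user": "user_id",
        "slack_bot": "bot_id",
        "subscribed_source": "name",
    }
    kind = sender["type"]
    if kind in id_fields:
        return f"{kind}:{sender[id_fields[kind]]}"
    # `server` has no ID; any other value is treated as unknown.
    return "server" if kind == "server" else "unknown"


def attribute(entry):
    """Hypothetical helper: return (delivery type, source), or None when `delivery` is null."""
    delivery = entry["delivery"]
    if delivery is None:
        return None
    kind = delivery["type"]
    if kind == "poll_event":
        return kind, sender_label(delivery["sender"])
    if kind == "session_notice":
        return kind, delivery["sender_session_id"]
    if kind == "queued_notification":
        return kind, delivery["origin"]
    # Types added later are folded into `unknown` instead of raising.
    return "unknown", None
```

A `None` result does not prove that the entry was one of the session's own turns, because a delivered message whose content could not be read can also have `delivery` null.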
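
One way to collect the control events that concern each tool call is to group them by `tool_use_id`, as in this sketch. The function name `control_events_by_call` is hypothetical, and it uses the block's `type` of `control` to tell an event block from the other blocks a `control` entry can hold.

```python
from collections import defaultdict


def control_events_by_call(entries):
    """Hypothetical helper: map each tool_use_id to its control event blocks, in input order."""
    events = defaultdict(list)
    for entry in entries:
        if entry["role"] != "control":
            continue
        for block in entry["content"]:
            # Control event blocks have `type` set to "control".
            if block["type"] != "control":
                continue
            # Unrecognized subtypes are kept. Events whose ID is unknown or
            # withheld are collected under the None key.
            events[block.get("tool_use_id")].append(block)
    return dict(events)
```

Each key maps to a list because one call can have several `remote_tool_call` and `remote_tool_result` events. The grouping does not show whether the user's computer ran the call.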

#### Example

```bash
curl "https://api.anthropic.com/v1/compliance/apps/sessions/remote/$CLAUDE_REMOTE_SESSION_ID/messages" \
    -H 'anthropic-version: 2026-10-21' \
    -H "Authorization: Bearer $ANTHROPIC_COMPLIANCE_API_KEY"
```
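
The request above returns a single page. A minimal sketch of reading the whole transcript passes `next_page` back as `page` until it is null. The URL, headers and environment variable match the curl example; `fetch_page` and `iter_messages` are hypothetical names, and retries and rate-limit handling are left out.

```python
import json
import os
import urllib.parse
import urllib.request

BASE_URL = "https://api.anthropic.com/v1/compliance/apps/sessions/remote"


def fetch_page(session_id, page=None):
    """Hypothetical helper: GET one page of a session's messages as parsed JSON."""
    url = f"{BASE_URL}/{urllib.parse.quote(session_id, safe='')}/messages"
    if page is not None:
        # The token is opaque, so it is only URL-encoded, never parsed.
        url += "?" + urllib.parse.urlencode({"page": page})
    request = urllib.request.Request(
        url,
        headers={
            "anthropic-version": "2026-10-21",
            "Authorization": f"Bearer {os.environ['ANTHROPIC_COMPLIANCE_API_KEY']}",
        },
    )
    with urllib.request.urlopen(request) as response:
        return json.load(response)


def iter_messages(session_id, fetch=fetch_page):
    """Hypothetical helper: yield every entry, following next_page until it is null."""
    page = None
    while True:
        body = fetch(session_id, page)
        yield from body["data"]
        page = body["next_page"]
        if page is None:
            return
```

For example, `list(iter_messages(os.environ["CLAUDE_REMOTE_SESSION_ID"]))` collects every entry. A session in the `pending` state returns 404, which `urlopen` raises as `urllib.error.HTTPError`.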

##### Response (200)

```json
{
  "data": [
    {
      "id": "id",
      "content": [
        {
          "added_as_context": true,
          "text": "text",
          "truncated": true,
          "type": "text"
        }
      ],
      "content_unavailable": true,
      "created_at": "2019-12-27T18:11:19.117Z",
      "delivery": {
        "authority": "human_other",
        "event_kind": "event_kind",
        "sender": {
          "type": "slack_user",
          "user_id": "user_id"
        },
        "sent_at": "sent_at",
        "type": "poll_event"
      },
      "role": "assistant",
      "sent_by_user_id": "sent_by_user_id"
    }
  ],
  "next_page": "next_page",
  "session": {
    "id": "id",
    "agent_id": "agent_id",
    "claude_project_id": "claude_project_id",
    "created_at": "2019-12-27T18:11:19.117Z",
    "organization_uuid": "organization_uuid",
    "product_surface": "product_surface",
    "scheduled_task_id": "scheduled_task_id",
    "scheduled_task_trigger": "api",
    "slack": {
      "channel_id": "channel_id",
      "thread_id": "thread_id",
      "workspace_id": "workspace_id"
    },
    "started_by_user": {
      "id": "id",
      "email_address": "email_address"
    },
    "status": "status",
    "tags": {
      "foo": "string"
    },
    "updated_at": "2019-12-27T18:11:19.117Z",
    "user": {
      "id": "id",
      "email_address": "email_address"
    }
  }
}
```
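
A response of this shape could be summarized as in the following sketch, which resolves the session's owner, tolerates `status` and `product_surface` values added later, and separates withheld entries from empty ones. The function `summarize`, its output keys and the fallback labels `unknown` and `unclassified` are illustrative assumptions, not part of the API.

```python
KNOWN_STATUSES = {"active", "paused", "archived", "failed", "pending"}
KNOWN_SURFACES = {
    "cowork_remote",
    "claude_tag",
    "claude_in_slack_legacy",
    "claude_projects",
}


def summarize(body):
    """Hypothetical helper: summarize one parsed page of the messages response."""
    session = body["session"]

    # At most one of `user` and `agent_id` is set, so both can be null.
    if session["user"] is not None:
        owner = ("user", session["user"]["id"])
    elif session["agent_id"] is not None:
        owner = ("agent", session["agent_id"])
    else:
        owner = None

    status = session["status"]
    surface = session["product_surface"]
    entries = body["data"]
    return {
        "owner": owner,
        # Illustrative fallback labels for unrecognized (or, for the surface, null) values.
        "status": status if status in KNOWN_STATUSES else "unknown",
        "surface": surface if surface in KNOWN_SURFACES else "unclassified",
        # `content_unavailable` separates withheld content from no content.
        "withheld": sum(1 for e in entries if e["content_unavailable"]),
        "empty": sum(
            1 for e in entries if not e["content"] and not e["content_unavailable"]
        ),
    }
```

The owner is identified by `id` because `user.email_address` is always null on this endpoint.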