---
title: Retrieve a local session
url: https://platform.claude.com/docs/en/api/compliance/apps/sessions/local/retrieve
---

# Retrieve a local session

**GET** `/v1/compliance/apps/sessions/local/{local_session_id}`

Retrieve one local session.

The response is the same session object the list endpoint returns,
with `user.email_address` resolved the same way. Retention is
enforced when the response is served: a request for a session whose
inference calls have all aged out returns 404.
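
The following minimal sketch models how retention at serve time shapes the response; it illustrates the documented behavior and is not the service's implementation. The `retained_window` helper and the sample timestamps are hypothetical, and the sketch assumes call timestamps arrive sorted oldest first in one fixed RFC 3339 UTC format, so string order matches time order.

```bash
# Hypothetical model of retention. Reads call timestamps (oldest first) on
# stdin and takes the retention boundary as its first argument.
# Assumption: all timestamps share one RFC 3339 UTC format.
retained_window() {
  awk -v boundary="$1" '
    # Keep only calls strictly after the boundary (compared as strings).
    ($0 "") > (boundary "") { if (first == "") first = $0; last = $0 }
    END {
      # No retained calls left: the endpoint responds with 404.
      if (first == "") print "404"
      else print "created_at=" first, "updated_at=" last
    }'
}

# Illustrative session with three calls; the boundary excludes the first one.
printf '%s\n' 2026-07-09T14:02:11Z 2026-07-09T15:00:00Z 2026-07-09T15:47:33Z |
  retained_window 2026-07-09T14:02:11Z
# created_at=2026-07-09T15:00:00Z updated_at=2026-07-09T15:47:33Z
```

As the boundary advances, `created_at` moves forward while `updated_at` stays fixed, until no call remains and the session returns 404.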

## Path parameters

- `local_session_id: string`

## Headers

- `"anthropic-version": string`

  The version of the Claude API to use. Send an available version on every request. A request that sends any other value, including an empty one, returns a 400 error. This endpoint treats a request that omits this header as version `2023-06-01`; some other Compliance API endpoints return a 400 error instead.

  See [API versions](https://platform.claude.com/docs/en/api/versioning?sdk=http) for the available versions.

- `"x-api-key": optional string`
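
When the version comes from a shell variable, one way to avoid sending a blank value is to check it before building the header. This is a minimal sketch; the `version_header` helper is hypothetical, and it checks only that the value is non-empty, not that it is an available version.

```bash
# Hypothetical helper: print the anthropic-version header line, or fail
# when the version argument is missing or empty.
version_header() {
  if [ -z "${1:-}" ]; then
    echo "anthropic-version must not be empty" >&2
    return 1
  fi
  printf 'anthropic-version: %s\n' "$1"
}

version_header 2026-10-21
# anthropic-version: 2026-10-21
```

The check matters with curl in particular: curl does not send a `-H` header whose value is blank, so an unset variable would make this endpoint fall back to `2023-06-01` rather than report an error.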

## Returns

- `type: "compliance_local_session"`

  default: compliance_local_session

- `id: string`

  Local session identifier, prefixed `clls_`. Unique within the parent organization. Treat as an opaque string; the format may change without notice.

- `created_at: string`

  Timestamp of the session's first retained inference call (RFC 3339, UTC). When a session's activity spans the child organization's retention boundary, calls older than the boundary are no longer reflected, so this value is the timestamp of the earliest retained call: always strictly after the boundary, never the boundary itself.

  format: date-time

- `organization_uuid: string`

  UUID of the child organization the session belongs to.

- `product_surface: string or null`

  The product the session ran in: `cowork` (Cowork in Claude Desktop on the user's machine); `claude_code` (Claude Code); `claude_science` (Claude Science); `claude_in_chrome` (the Claude in Chrome browser extension's built-in chat); `office_agents/excel`, `office_agents/powerpoint`, `office_agents/word` or `office_agents/outlook` (Claude for Microsoft 365, by app); `office_agents/google_docs`, `office_agents/google_sheets` or `office_agents/google_slides` (the Claude add-ins for Google Docs, Google Sheets, and Google Slides, by app); or `office_agents` alone (Claude for Microsoft 365 or one of the Google add-ins, app not identified). New values appear as coverage expands; treat unrecognized values as opaque. `null` when the surface was not recorded.

- `tags: map[string]`

  The tags sent with the session's latest retained inference call, as a map from each tag key's text to its value's text. A tag change appears after the session's next call. Empty when that call had no tags (for example, a call made in a project) or when the organization's tags aren't served.

- `truncated: boolean`

  True when the session has more inference calls than the service can return for one session (100,000). The messages endpoint then returns only the session's earliest calls, up to that limit, and ends before the session does. In that case `updated_at` is a lower bound on the timestamp of the latest call and can differ between the list and retrieve endpoints. False for every session within the limit.

  default: false

- `updated_at: string`

  Timestamp of the session's last retained inference call (RFC 3339, UTC). Always at or after `created_at`. When a session's activity spans the child organization's retention boundary, calls older than the boundary are no longer reflected. Because retention removes only the oldest calls, this value (unlike `created_at`) is unaffected until the entire session has aged out. On the list endpoint this value is a lower bound: for a session still active at a page boundary or at the upper end of a `created_at` window, it can momentarily lag the session's true last activity. Unless `truncated` is true, retrieving the session or its messages always reflects the exact latest retained call.

  format: date-time

- `user: object`

  The authenticated user at the time of the session. Always set; `user.id` is always populated. `user.email_address` is null when the user's account has been deleted or the user is no longer a member of an organization the key may read.

  - `id: string`

    User identifier (tagged ID, prefixed `user_`). Always set, so attribution survives after the user's account is deleted or the user leaves the organizations the key may read.

  - `email_address: string or null`

    User's email address. Null when the user's account has been deleted or the user is no longer a member of an organization the key may read. The messages endpoint does not resolve email addresses; this field is always null there.

- `workspace_id: string or null`

  Workspace identifier (tagged ID, prefixed `wrkspc_`). Null for sessions not attributed to a workspace.
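
A client that labels sessions by `product_surface` might map the documented values and pass anything else through unchanged. The sketch below is one possible approach; the `surface_label` helper and its label strings are hypothetical, and it assumes a JSON `null` reaches the shell as the text `null` or as an empty string.

```bash
# Hypothetical helper: print a display label for a product_surface value.
surface_label() {
  case "${1:-}" in
    # Assumption: JSON null arrives as "null" or as an empty string.
    null|"")          echo "not recorded" ;;
    cowork)           echo "Cowork" ;;
    claude_code)      echo "Claude Code" ;;
    claude_science)   echo "Claude Science" ;;
    claude_in_chrome) echo "Claude in Chrome" ;;
    office_agents/excel|office_agents/powerpoint|office_agents/word|office_agents/outlook)
      echo "Claude for Microsoft 365" ;;
    office_agents/google_docs|office_agents/google_sheets|office_agents/google_slides)
      echo "Claude add-in for Google" ;;
    office_agents)    echo "Microsoft 365 or Google add-in (app not identified)" ;;
    # Unrecognized values are opaque: print them as received.
    *)                printf '%s\n' "$1" ;;
  esac
}

surface_label office_agents/excel
# Claude for Microsoft 365
```

Matching exact values instead of the `office_agents/` prefix keeps a newly added surface from being assigned to the wrong product.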

## Example

```bash
curl "https://api.anthropic.com/v1/compliance/apps/sessions/local/$LOCAL_SESSION_ID" \
    -H 'anthropic-version: 2026-10-21' \
    -H "Authorization: Bearer $ANTHROPIC_COMPLIANCE_API_KEY"
```
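
Because a session can age out between being listed and being retrieved, a script may want to handle 404 separately from other failures. This minimal sketch wraps the same request; the `retrieve_local_session` helper and its exit codes are hypothetical, and it assumes a 404 can be skipped even though the status alone may not show whether the session aged out or was never found.

```bash
# Hypothetical helper: write the response body to the file named by the
# second argument. Returns 0 on 200, 2 on 404, and 1 on any other failure.
retrieve_local_session() {
  # -o stores the body; -w prints only the HTTP status code to stdout.
  http_code=$(curl -sS -o "$2" -w '%{http_code}' \
    "https://api.anthropic.com/v1/compliance/apps/sessions/local/$1" \
    -H 'anthropic-version: 2026-10-21' \
    -H "Authorization: Bearer $ANTHROPIC_COMPLIANCE_API_KEY") || return 1

  case "$http_code" in
    200) return 0 ;;
    # Assumption: the caller skips sessions that return 404.
    404) echo "session not available: $1" >&2; return 2 ;;
    *)   echo "unexpected status $http_code for $1" >&2; return 1 ;;
  esac
}
```

For example, `retrieve_local_session "$LOCAL_SESSION_ID" session.json` saves the session object to `session.json` on success.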

### Response (200)

```json
{
  "type": "compliance_local_session",
  "id": "clls_eyJ2IjoxLCJvIjoiOWEx…",
  "organization_uuid": "9a1e0000-0000-0000-0000-000000000000",
  "workspace_id": "wrkspc_01SvYKoWVRVHoEbwESNvzYdR",
  "user": {
    "id": "user_01GpKpLmNoPqRsTuVwXyZaBc",
    "email_address": "engineer@example.com"
  },
  "product_surface": "cowork",
  "created_at": "2026-07-09T14:02:11Z",
  "updated_at": "2026-07-09T15:47:33Z"
}
```
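
To turn a response like this one into an audit row, a script has to handle the nullable fields and the `truncated` flag. A minimal sketch, assuming `jq` is installed; the `summarize_session` helper, its column layout, and its placeholder strings are hypothetical.

```bash
# Hypothetical helper: read a session object on stdin and print one
# tab-separated row. Assumption: jq is available on PATH.
summarize_session() {
  jq -r '[
    .id,
    # Fall back to user.id, which is always set, when the email is null.
    (.user.email_address // .user.id),
    # Placeholder for sessions not attributed to a workspace.
    (.workspace_id // "-"),
    .updated_at,
    # A missing truncated field is treated as its default, false.
    (if .truncated == true then "lower-bound" else "exact" end)
  ] | @tsv'
}
```

The last column records whether `updated_at` is the exact latest retained call or only a lower bound.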