---
title: Retrieve local session messages
url: https://platform.claude.com/docs/en/api/compliance/apps/sessions/local/messages/list
---

# Retrieve local session messages

**GET** `/v1/compliance/apps/sessions/local/{local_session_id}/messages`

Read one local session's transcript, oldest-first by default.

Retention is enforced at read time: turns at or before the child
organization's retention boundary are never returned. A session that
straddles the boundary carries one leading `content_unavailable`
placeholder (`reason: "retention_elapsed"`) in place of those turns.
The boundary is pinned on the first page of a pagination walk and
honored for 24 hours. A cursor older than that is rejected with a 400;
restart the walk from the first page to read under the current boundary.
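
A minimal sketch of one complete walk, assuming `curl` and `jq` are installed. The function name `walk_messages` is hypothetical; the URL, headers, and environment variable come from the Example section of this page. It follows `next_page` until the cursor is null and stops on any HTTP error, including an expired cursor.

```bash
# Hypothetical helper: print every message of session $1, one JSON object per line.
# Assumes curl and jq are installed and ANTHROPIC_COMPLIANCE_API_KEY is set.
walk_messages() {
  local url="https://api.anthropic.com/v1/compliance/apps/sessions/local/$1/messages"
  local page="" body
  while :; do
    # Rebuild the curl arguments; the first request carries no cursor.
    set -- -H 'anthropic-version: 2026-10-21' \
      -H "Authorization: Bearer $ANTHROPIC_COMPLIANCE_API_KEY"
    if [ -n "$page" ]; then
      set -- "$@" --data-urlencode "page=$page"
    fi
    # --fail turns an HTTP error status into a nonzero exit code.
    body=$(curl -sS --fail -G "$url" "$@") || return 1
    printf '%s\n' "$body" | jq -c '.data[]'
    # A null next_page becomes an empty string, which ends the walk.
    page=$(printf '%s\n' "$body" | jq -r '.next_page // empty')
    [ -n "$page" ] || return 0
  done
}
```

Because each walk pins its own boundary, discard the partial output of a failed walk instead of appending a new walk to it, for example `walk_messages "$LOCAL_SESSION_ID" > part.jsonl && mv part.jsonl session.jsonl` (file names are illustrative).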

On a very large session, some pages are too large to read and return a
400; retrying does not help. If the request used `order=desc`, read the
session oldest first from its first page instead (omit `order` and
`page`, then follow `next_page`). Rarely, an oldest-first page returns
this 400 too; contact Anthropic support and quote the `request-id`
response header.
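
One way to handle this is sketched here, assuming `curl`, `awk`, and `mktemp` are available. The function `fetch_page` and its exit codes are hypothetical. The sketch looks only at the status code, so it cannot tell an oversized page from other causes of a 400, such as an expired cursor.

```bash
# Hypothetical helper: fetch_page SESSION_ID asc|desc [CURSOR]
# Exit codes (illustrative): 0 success, 1 other failure,
# 2 restart oldest first, 3 a 400 on an oldest-first page.
fetch_page() {
  local id="$1" order="$2" page="${3:-}" headers body code request_id rc
  headers=$(mktemp)
  body=$(mktemp)
  set -- -H 'anthropic-version: 2026-10-21' \
    -H "Authorization: Bearer $ANTHROPIC_COMPLIANCE_API_KEY"
  # asc is the default, so order is sent only for desc.
  if [ "$order" = desc ]; then set -- "$@" --data-urlencode "order=desc"; fi
  if [ -n "$page" ]; then set -- "$@" --data-urlencode "page=$page"; fi
  # Save headers and body to files and capture only the status code.
  code=$(curl -sS -G \
    "https://api.anthropic.com/v1/compliance/apps/sessions/local/$id/messages" \
    "$@" -D "$headers" -o "$body" -w '%{http_code}') || true
  # Match the header name case-insensitively and strip the trailing CR.
  request_id=$(awk 'tolower($1) == "request-id:" { print $2 }' "$headers" | tr -d '\r')
  case "$code:$order" in
    200:*) cat "$body"; rc=0 ;;
    400:desc) echo "400 with desc: restart oldest first from the first page" >&2; rc=2 ;;
    400:*) echo "400 oldest first (request-id: $request_id)" >&2; rc=3 ;;
    *) echo "request failed with status $code" >&2; rc=1 ;;
  esac
  rm -f "$headers" "$body"
  return "$rc"
}
```

On exit code 2, call `fetch_page "$LOCAL_SESSION_ID" asc` with no cursor. On exit code 3, rule out an expired cursor or an invalid request before sending the printed `request-id` to support.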

## Path parameters

- `local_session_id: string`

## Query parameters

- `limit: optional number`

  Maximum results (default: 100, max: 1000)

  default: 100, minimum: 1, maximum: 1000

- `order: optional "asc" or "desc"`

  Sort direction: `asc` (oldest first, the default) or `desc` (newest first). On very large sessions, some pages are too large to read and return a 400, far more often with `desc`; read those sessions with `asc`, starting again from the first page.

  default: asc

  - `"asc"`

  - `"desc"`

- `page: optional string`

  Opaque pagination token from a previous response's `next_page` field. Pass it to retrieve the next page of results. Do not parse or interpret its contents; the format may change without notice.

- `tool_result_max_bytes: optional number`

  Truncate each text item inside a tool result to at most this many bytes (cut on a code-point boundary). Pass `-1` to request the server maximum (approximately 1 MiB); values above that maximum are clamped to it. `0` is not a valid value.

  default: 10000, minimum: -1, maximum: 2147483647

- `tool_use_input_max_bytes: optional number`

  Truncate each tool-use input to at most this many bytes (cut on a code-point boundary so the result is valid UTF-8). Pass `-1` to request the server maximum (approximately 1 MiB); values above that maximum are clamped to it. `0` is not a valid value.

  default: 10000, minimum: -1, maximum: 2147483647
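
The ranges above can be checked on the client before a request is sent. This is a small sketch; `is_int_up_to` and `build_query` are hypothetical helpers, and the server's own validation remains authoritative.

```bash
# Hypothetical helper: succeed if $1 is a positive integer no greater than $2.
is_int_up_to() {
  # Reject empty values, zero, leading zeros, and non-digits.
  case "$1" in ''|0*|*[!0-9]*) return 1 ;; esac
  # The length check keeps the numeric comparison from overflowing.
  [ "${#1}" -le 10 ] && [ "$1" -le "$2" ]
}

# Hypothetical helper: build_query LIMIT ORDER RESULT_BYTES INPUT_BYTES
build_query() {
  local limit="$1" order="$2" result_bytes="$3" input_bytes="$4" n
  is_int_up_to "$limit" 1000 || return 1
  case "$order" in asc|desc) ;; *) return 1 ;; esac
  # Each byte limit is -1 (server maximum) or a positive integer; 0 is invalid.
  for n in "$result_bytes" "$input_bytes"; do
    [ "$n" = "-1" ] || is_int_up_to "$n" 2147483647 || return 1
  done
  printf 'limit=%s&order=%s&tool_result_max_bytes=%s&tool_use_input_max_bytes=%s\n' \
    "$limit" "$order" "$result_bytes" "$input_bytes"
}

build_query 1000 asc -1 -1
# prints limit=1000&order=asc&tool_result_max_bytes=-1&tool_use_input_max_bytes=-1
```

The sketch leaves out `page` because an opaque cursor should be URL-encoded separately, for example with curl's `--data-urlencode`.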

## Headers

- `"anthropic-version": string`

  The version of the Claude API to use. Send an available version on every request. A request that sends any other value, including an empty one, returns a 400 error. This endpoint treats a request that omits this header as version `2023-06-01`; some other Compliance API endpoints return a 400 error instead.

  See [API versions](https://platform.claude.com/docs/en/api/versioning?sdk=http) for the available versions.

- `"x-api-key": optional string`
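
When the version comes from a variable, note that curl drops a `-H` header whose value is blank, so an unset variable would make this endpoint fall back to `2023-06-01` without an error. A minimal guard, assuming a hypothetical `ANTHROPIC_VERSION` variable and `version_header` helper:

```bash
# Hypothetical helper: print the version header, or fail if no version is set.
# ANTHROPIC_VERSION is an assumed variable name, not part of the API.
version_header() {
  if [ -z "${ANTHROPIC_VERSION:-}" ]; then
    echo "ANTHROPIC_VERSION is not set" >&2
    return 1
  fi
  printf 'anthropic-version: %s\n' "$ANTHROPIC_VERSION"
}

ANTHROPIC_VERSION=2026-10-21
version_header
# prints anthropic-version: 2026-10-21
```

Capture the header first so a failure stops the request: `header=$(version_header) && curl -H "$header" "$url"`, where `$url` stands in for the endpoint URL.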

## Returns

- `data: array of object`

  Transcript turns for this page, in call order: oldest call first by default, newest call first with `order=desc`. The messages of one call carry the call's timestamp and follow each other in transcript order; a page boundary can fall between them.

  - `type: "compliance_local_session_message"`

    default: compliance_local_session_message

  - `id: string`

    Message identifier, prefixed `clsm_`. Stable for as long as the message's turn is retained: identifiers of retained turns do not change as older turns age out of the organization's retention period. The `retention_elapsed` placeholder's identifier is distinct from every retained turn's and changes only when further turns age out.

  - `content: array of Text or ToolUse or ToolResult`

    Content blocks within the message, discriminated on `type` (`text`, `tool_use`, or `tool_result`). These are the same discriminator values as the claude.ai chat-messages endpoint, except that the tool variants omit `integration_name` and `mcp_server_url`, and `text` carries `truncated`. Empty when `provenance.type` is `content_unavailable`.

    Extended-thinking content is never included. The request's `system` field is never included; a presence-only marker message is emitted when it was set. The request's `tools[]` definitions are never included as transcript messages. Project-level instructions (such as CLAUDE.md files) are included and appear in the message stream as a user-role context block.

    - `Text object`

      Text content block.

      - `type: "text"`

        default: text

      - `text: string`

        Text content from the user or the assistant

      - `truncated: boolean`

        True when any of the following holds: `text` was shortened by the server's fixed per-string bound (approximately 1 MiB); ancillary content the block carried (such as citations) was omitted; this block stands in for a non-text block whose content is not shown; or the block is an explanatory marker the server inserted (its text enclosed in square brackets, e.g. prefacing client-asserted history). No request parameter raises the per-string bound.

        default: false

    - `ToolUse object`

      Tool invocation requested by the assistant.

      - `type: "tool_use"`

        default: tool_use

      - `id: string or null`

        Tool-use ID, e.g. `toolu_01AbC...`

      - `input: string`

        Arguments passed to the tool, as a JSON-encoded string. May be shortened (see the `truncated` field); a truncated value is cut mid-document and is not valid JSON.

      - `name: string`

        Name of the tool invoked

      - `truncated: boolean`

        True when `input` was shortened. Pass `tool_use_input_max_bytes=-1` to request the server maximum.

        default: false

    - `ToolResult object`

      Result returned by a tool invocation.

      - `type: "tool_result"`

        default: tool_result

      - `content: array of object`

        Text content returned by the tool. Non-text item types are omitted and signalled via `truncated` with an in-band item-count marker.

        - `type: "text"`

          default: text

        - `text: string`

          Text returned by the tool

      - `is_error: boolean`

        True when the tool reported an error

      - `name: string`

        Name of the tool that produced this result

      - `tool_use_id: string or null`

        ID of the `tool_use` block this result responds to

      - `truncated: boolean`

        True when one or more text items in `content` were shortened or non-text items were omitted. Pass `tool_result_max_bytes=-1` to request the server maximum.

        default: false

  - `created_at: string`

    When the message was recorded (RFC 3339, UTC)

    format: date-time

  - `model: string or null`

    The model that served this assistant turn, as reported in the `model` field of the underlying Messages API response. Null on user messages and on any assistant message whose `provenance` is set: client-asserted history and synthetic markers were not produced by a model during this session, and for unavailable content the serving model is not known.

  - `provenance: ContentUnavailable or ClientAsserted or SyntheticMarker or null`

    Where this turn's content came from, discriminated on `type`. Null (the common case) means verified content: on an assistant message, content Claude produced during this session; on a user message, content the client sent in a user turn, not necessarily written by a person.

    `content_unavailable`: the turn's content cannot be returned and `content` is empty; `reason` says why.

    `client_asserted`: assistant content the client supplied as conversation history; `content` shows what the model received but its authorship is not verified; never on user-role messages.

    `synthetic_marker`: a transcript marker the endpoint generated rather than content either party sent during the session.

    Both `client_asserted` and `synthetic_marker` can result from normal request or client processing, not only client modification. Callers should tolerate unrecognized `type` values.

    - `ContentUnavailable object`

      The turn's content cannot be returned; `content` is empty.

      - `type: "content_unavailable"`

        default: content_unavailable

      - `reason: string`

        Why this turn's content cannot be returned. Callers should tolerate unrecognized values. Example values:

        - `not_captured`: the content was not captured for compliance retrieval.

        - `client_aborted`: the client closed the connection or cancelled the request before the response completed, so the response was not captured for this turn. Any partial output already streamed to the client is not included. Assistant-role turns only.

        - `cmek_key_revoked`: the content is encrypted under the organization's customer-managed key and that key is unavailable.

        - `retention_elapsed`: the content lies past the organization's retention boundary. Set on the placeholder that stands in for every pre-boundary turn.

        - `oversize`: the message exceeds the server's per-message size bound even after per-block truncation.

        - `not_yet_available`: the turn was recorded less than about four hours ago and storage did not return its content, for example because it has not arrived yet.

        The content of a `not_yet_available` turn is not guaranteed to arrive: a later read may return its content or a different reason, and a turn still missing after about four hours reads `not_captured`. To recheck, read the session again from its first page; a page cursor you already hold may not return this turn again. When the content arrives, its messages can have different `id`s from this placeholder.

        `not_captured` is not proof that no record was stored: content that the storage layer's access policies withhold also reads `not_captured`, or `not_yet_available` while the turn is recent.

    - `ClientAsserted object`

      Assistant content that the client supplied as conversation history,
      rather than content Claude produced during this session. `content`
      shows what the model received, but its authorship is not verified;
      this can result from normal request or client processing, not only
      client modification. Never on user-role messages.

      - `type: "client_asserted"`

        default: client_asserted

    - `SyntheticMarker object`

      A transcript marker generated by the endpoint rather than sent by
      either party during the session. A marker message indicates one of
      three things: the prompt history diverged from what was captured;
      the request's `system` field was present but is not shown; or
      earlier turns re-sent as history were withheld because they cannot
      be dated against the child organization's data-retention period.
      The last case applies only to organizations with a finite retention
      period and does not affect the request's new user input after its
      last assistant turn. The marker's text names the cause. Markers that
      report a mismatch with captured history can result from normal
      request or client processing, not only client modification.

      - `type: "synthetic_marker"`

        default: synthetic_marker

  - `role: "assistant" or "user"`

    Message role (`user` or `assistant`)

    - `"assistant"`

    - `"user"`

- `next_page: string or null`

  Opaque pagination cursor (prefixed `page_`) for the next page. Null when there is no further page. Treat as an opaque string; the format may change without notice.

- `session: object`

  The local session the messages belong to. `user.email_address` is always null on this endpoint; the messages endpoint does not resolve email addresses.

  - `type: "compliance_local_session"`

    default: compliance_local_session

  - `id: string`

    Local session identifier, prefixed `clls_`. Unique within the parent organization. Treat as an opaque string; the format may change without notice.

  - `created_at: string`

    Timestamp of the session's first retained inference call (RFC 3339, UTC). When a session's activity spans the child organization's retention boundary, calls older than the boundary are no longer reflected, so this value is the timestamp of the earliest retained call: always strictly after the boundary, never the boundary itself.

    format: date-time

  - `organization_uuid: string`

    UUID of the child organization the session belongs to

  - `product_surface: string or null`

    The product the session ran in:

    - `cowork`: Cowork in Claude Desktop on the user's machine

    - `claude_code`: Claude Code

    - `claude_science`: Claude Science

    - `claude_in_chrome`: the Claude in Chrome browser extension's built-in chat

    - `office_agents/excel`, `office_agents/powerpoint`, `office_agents/word` or `office_agents/outlook`: Claude for Microsoft 365, by app

    - `office_agents/google_docs`, `office_agents/google_sheets` or `office_agents/google_slides`: the Claude add-ins for Google Docs, Google Sheets, and Google Slides, by app

    - `office_agents` alone: Claude for Microsoft 365 or one of the Google add-ins, app not identified

    New values appear as coverage expands; treat unrecognized values as opaque. `null` when the surface was not recorded.

  - `tags: map[string]`

    The tags that the session's latest retained inference call was sent with, as each tag key's text mapped to its value's text. A tag change shows after the session's next call. Empty when that call had no tags, such as one made in a project, or when the organization's tags aren't served.

  - `truncated: boolean`

    True when the session has more inference calls than the service can return for one session (100,000). The messages endpoint then returns only the session's earliest calls, up to that many, and ends before the session does; `updated_at` is a lower bound on the latest call and can differ between the list and retrieve endpoints. False for every session within that bound.

    default: false

  - `updated_at: string`

    Timestamp of the session's last retained inference call (RFC 3339, UTC). Always at or after `created_at`. When a session's activity spans the child organization's retention boundary, calls older than the boundary are no longer reflected — but because retention removes only the oldest calls, this value (unlike `created_at`) is unaffected until the entire session has aged out. On the list endpoint this value is a lower bound: for a session still active at a page boundary or the upper end of a `created_at` window it can momentarily lag the session's true last activity. Retrieving the session, or its messages, always reflects the exact latest retained call.

    format: date-time

  - `user: object`

    The authenticated user at the time of the session. Always set; `user.id` is always populated. `user.email_address` is null when the user's account has been deleted or the user is no longer a member of an organization the key may read.

    - `id: string`

      User identifier (tagged ID, prefixed `user_`). Always set, so attribution survives after the user's account is deleted or the user leaves the organizations the key may read.

    - `email_address: string or null`

      User's email address. Null when the user's account has been deleted or the user is no longer a member of an organization the key may read. The messages endpoint does not resolve email addresses; this field is always null there.

  - `workspace_id: string or null`

    Workspace identifier (tagged ID, prefixed `wrkspc_`). Null for sessions not attributed to a workspace.
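
The `content` and `provenance` discriminators above can be combined to print a readable transcript. This is a sketch assuming `jq` is installed; the function `render_transcript`, the `verified` label for a null `provenance`, and the line format are illustrative choices, not part of the API.

```bash
# Hypothetical helper: read one response page on stdin, print one entry per block.
# Assumes jq is installed.
render_transcript() {
  jq -r '
    .data[]
    # A null provenance means verified content; "verified" is an assumed label.
    | (.provenance.type // "verified") as $origin
    | "\(.created_at) \(.role) [\($origin)]" as $prefix
    | if $origin == "content_unavailable" then
        # content is empty here, so report the reason instead.
        "\($prefix) unavailable: \(.provenance.reason)"
      else
        .content[]
        | (if .truncated then " (truncated)" else "" end) as $mark
        | if .type == "text" then
            "\($prefix) \(.text)\($mark)"
          elif .type == "tool_use" then
            # input stays a string: a truncated value is not valid JSON.
            "\($prefix) call \(.name) \(.input)\($mark)"
          elif .type == "tool_result" then
            "\($prefix) result \(.name): \([.content[].text] | join(" "))\($mark)"
          else
            "\($prefix) unrecognized block \(.type)"
          end
      end'
}
```

Unrecognized `provenance` types pass through as the bracketed label, so new values are shown rather than rejected. Run it as `render_transcript < page.json`, where `page.json` is an illustrative name for a saved response.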

## Example

```bash
# Fetch the first page, oldest first. Set both environment variables beforehand.
curl "https://api.anthropic.com/v1/compliance/apps/sessions/local/$LOCAL_SESSION_ID/messages" \
    -H 'anthropic-version: 2026-10-21' \
    -H "Authorization: Bearer $ANTHROPIC_COMPLIANCE_API_KEY"
```

### Response (200)

```json
{
  "data": [
    {
      "id": "clsm_eyJ2IjoxLCJsIjoi…",
      "content": [
        {
          "text": "text",
          "truncated": true,
          "type": "text"
        }
      ],
      "created_at": "2025-03-12T18:22:41.123456Z",
      "model": "claude-opus-5",
      "provenance": null,
      "role": "assistant",
      "type": "compliance_local_session_message"
    }
  ],
  "next_page": "page_eyJ2IjoxLCJmIjoibSIs…",
  "session": {
    "id": "clls_eyJ2IjoxLCJvIjoiOWEx…",
    "created_at": "2025-03-12T18:22:41.123456Z",
    "organization_uuid": "a1b2c3d4-e5f6-4789-a012-3456789abcde",
    "product_surface": "cowork",
    "tags": {
      "foo": "string"
    },
    "truncated": true,
    "type": "compliance_local_session",
    "updated_at": "2025-03-12T18:22:41.123456Z",
    "user": {
      "id": "user_01WxYzAbCdEfGhJkMnPqRsTu",
      "email_address": "jane.doe@example.com"
    },
    "workspace_id": "wrkspc_01SvYKoWVRVHoEbwESNvzYdR"
  }
}
```
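
A response like this one can be incomplete in several independent ways. The following sketch, assuming `jq` is installed, summarizes some of them for a single page; the function `page_gaps` and its output keys are hypothetical.

```bash
# Hypothetical helper: read one response page on stdin, summarize known gaps.
# Assumes jq is installed; the output keys are illustrative.
page_gaps() {
  jq -c '{
    # Another page exists while next_page is not null.
    more_pages: (.next_page != null),
    # The session exceeds the per-session limit on inference calls.
    session_truncated: .session.truncated,
    # Turns whose content may arrive on a later read.
    pending_turns: ([.data[] | select(.provenance.reason == "not_yet_available")] | length),
    # Content blocks the server flagged as truncated.
    truncated_blocks: ([.data[].content[] | select(.truncated)] | length)
  }'
}
```

For the sample response above, `page_gaps` prints `{"more_pages":true,"session_truncated":true,"pending_turns":0,"truncated_blocks":1}`. It counts pending turns rather than listing their `id`s because those identifiers can change once the content arrives.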