---
title: Retrieve remote session messages
url: https://platform.claude.com/docs/en/api/compliance/apps/sessions/remote/messages/list
---

# Retrieve remote session messages

**GET** `/v1/compliance/apps/sessions/remote/{claude_remote_session_id}/messages`

Retrieve one remote session's transcript: user prompts, assistant
responses, tool calls, and tool results. Thinking blocks and images are
not included. Claude's apps can add notes for the assistant to a user's
message without showing them to the user. Some of these notes are withheld:
the `text` block is returned empty with `added_as_context: true`. Other added
text is returned in full.
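
A withheld note and a genuinely empty message both have an empty `text`, so a
client has to read the flags to tell them apart. The following is a minimal
sketch of one way to do that. The helper name `render_text_block` and the
bracketed marker strings are illustrative assumptions, not part of the API.

```python
def render_text_block(block: dict) -> str:
    """Hypothetical helper: return display text for one `text` block."""
    if block.get("added_as_context", False):
        # The server withheld the note, so `text` is empty.
        # The marker string is an assumption chosen for this sketch.
        return "[withheld app note]"
    if block.get("truncated", False):
        # Part of the message was shortened or left out.
        return block["text"] + " [incomplete]"
    return block["text"]
```

A block that falls through to the last line is not proven to be text the user
typed, because other added text is returned in full.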

For some products, a session is instead returned as the messages of the user's
chat. In such a session, message text that the product did not show the user is
left out; see `truncated` and `content_unavailable`. An entry can also stand
for input from outside the chat, such as a task or a reaction. For a voice
call, only what was saved to the chat is returned. Such a session can gain
messages without its `updated_at` changing, so re-read it periodically.
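
Because `updated_at` is not a reliable change signal for these sessions, one
option is to re-read the transcript and keep only entries not seen before. This
sketch assumes that a message keeps the same `id` across reads; the helper name
`take_new_messages` is hypothetical.

```python
def take_new_messages(seen_ids: set, messages: list) -> list:
    """Hypothetical helper: return unseen messages and record their IDs."""
    fresh = []
    for message in messages:  # keep the order the API returned
        # Assumption: a message's `id` is stable across repeated reads.
        if message["id"] not in seen_ids:
            seen_ids.add(message["id"])
            fresh.append(message)
    return fresh
```

Matching on `id` finds added entries only. It does not detect an entry whose
content changed between two reads.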

Such a session can also hold the assistant's tool calls, whether or not the
user saw them. A call is an `assistant` entry with `tool_use` blocks; it shows
the arguments that the assistant requested, before any change by the user. Its
result is a `user` entry with `tool_result` blocks and a null
`sent_by_user_id`, and it can include sensitive data and other people's
messages. A block whose arguments or result are withheld has
`truncated: true`, and an `assistant` entry with `content_unavailable: true`
can stand for withheld calls. Entries whose `role` is `control` hold
permission requests and answers. The record of calls and approvals can be
incomplete, and neither an `allow` nor a result proves that a call ran.
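
A call and its result arrive in different entries, linked by the `tool_use`
block's `id` and the `tool_result` block's `tool_use_id`. Here is a minimal
sketch of joining them, assuming the whole transcript is already loaded and
that each call has at most one result. The name `pair_tool_calls` is
hypothetical.

```python
def pair_tool_calls(messages: list) -> list:
    """Hypothetical helper: return (tool_use, tool_result or None) pairs."""
    calls = []
    results = {}
    for message in messages:
        for block in message["content"]:
            if block["type"] == "tool_use":
                calls.append(block)
            elif block["type"] == "tool_result" and block["tool_use_id"] is not None:
                # Assumption: one result per call; a later one would overwrite it.
                results[block["tool_use_id"]] = block
    # A call with a null ID or with no returned result pairs with None.
    return [(call, results.get(call["id"])) for call in calls]
```

A pair with `None` means only that no matching result was returned, and a pair
with a result still does not prove that the call ran.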

Messages are returned oldest first by default; pass `order=desc` to
reverse. Pagination uses the same `page`/`next_page` scheme as the
list endpoint, with at most `limit` messages per page (default 100,
maximum 1000); keep paginating until `next_page` is null.
`tool_use_input_max_bytes` and `tool_result_max_bytes` cap how many
bytes of each tool-use input and each tool-result text item are
returned; a block shortened by either cap carries `truncated: true`.
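
The pagination loop can be sketched as a generator. It assumes a caller-supplied
`fetch_page` function (hypothetical) that sends the query parameters to this
endpoint for one session and returns the decoded JSON body; `iter_messages` is
also an illustrative name.

```python
from typing import Callable, Iterator


def iter_messages(fetch_page: Callable[[dict], dict], limit: int = 100) -> Iterator[dict]:
    """Hypothetical helper: yield every message, following `next_page`."""
    page = None
    while True:
        params = {"limit": limit}
        if page is not None:
            params["page"] = page  # opaque token, passed back unchanged
        # Assumption: `fetch_page` performs the HTTP GET and decodes the JSON.
        body = fetch_page(params)
        yield from body["data"]
        page = body["next_page"]
        if page is None:  # the only stop condition
            return
```

The loop stops on a null `next_page` rather than on a short page, which matches
the rule above, and it yields messages in the order received without re-sorting.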

The response embeds the session's metadata under `session` alongside
the paginated `data` array. On this endpoint, `session.user.email_address`,
`session.started_by_user`, `session.claude_project_id`, and `session.slack`
are always null; read them from the list endpoint instead.
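
One way to fill those gaps is to copy the always-null fields (the `session`
entry under Returns names all four) from the list endpoint's record of the same
session. This sketch assumes that the list endpoint uses the same field names;
`enrich_session` is a hypothetical name.

```python
# Top-level `session` fields that are always null on the messages endpoint.
NULL_ON_MESSAGES = ("started_by_user", "claude_project_id", "slack")


def enrich_session(embedded: dict, listed: dict) -> dict:
    """Hypothetical helper: merge list-endpoint values into `session`."""
    if embedded["id"] != listed["id"]:
        raise ValueError("the records describe different sessions")
    merged = dict(embedded)  # shallow copy; the input is left unchanged
    for field in NULL_ON_MESSAGES:
        # Assumption: the list endpoint names these fields the same way.
        merged[field] = listed.get(field)
    if merged.get("user") and listed.get("user"):
        email = listed["user"].get("email_address")
        merged["user"] = {**merged["user"], "email_address": email}
    return merged
```

The merged values can still be null, for example when the user is no longer a
member of an organization the key may read.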

Returns 404 while the session is still `pending`, for deleted sessions,
and for sessions outside the organizations the key may read. A
malformed session identifier returns 400.

Returns 403 with the `error_code` `organization_compliance_restricted` in
`error.details` when the session's organization, or the key's own
organization, has compliance settings that do not allow its remote
sessions to be read through the Compliance API. A retry does not help
until those settings change.
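
The failure cases above call for different handling. This sketch maps them to
actions, assuming that `error.details` is a JSON object with an `error_code`
key and that the caller knows the session's `status` from the list endpoint.
The function name and the returned labels are hypothetical.

```python
from typing import Optional


def classify_failure(status: int, body: dict, listed_status: Optional[str] = None) -> str:
    """Hypothetical helper: turn an error response into an action label."""
    if status == 400:
        return "fix_request"  # e.g. a malformed session identifier
    if status == 404:
        # Only the `pending` case is expected to resolve on its own.
        return "retry_later" if listed_status == "pending" else "unavailable"
    if status == 403:
        # Assumption: `error.details` is an object holding `error_code`.
        details = (body.get("error") or {}).get("details") or {}
        if details.get("error_code") == "organization_compliance_restricted":
            return "blocked_by_settings"  # retrying does not help
    return "unhandled"
```

The sketch uses the list endpoint's `status` because a 404 covers pending,
deleted, and out-of-scope sessions alike.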

## Path parameters

- `claude_remote_session_id: string`

  The remote session identifier (`cse_...`) to retrieve

## Query parameters

- `limit: optional number`

  Maximum results (default: 100, max: 1000)

  default: 100, minimum: 1, maximum: 1000

- `order: optional "asc" or "desc"`

  Sort direction: `asc` (oldest first) or `desc` (newest first).

  default: asc

  - `"asc"`

  - `"desc"`

- `page: optional string`

  Opaque pagination token from a previous response's `next_page` field. Pass it to retrieve the next page of results. Do not parse or interpret its contents, as the format may change without notice.

- `tool_result_max_bytes: optional number`

  Truncate each text item inside a tool result to at most this many bytes (cut on a code-point boundary). Pass `-1` to request the server maximum. `0` is not a valid value.

  default: 10000, minimum: -1, maximum: 2147483647

- `tool_use_input_max_bytes: optional number`

  Truncate each tool-use input to at most this many bytes (cut on a code-point boundary so the result is valid UTF-8). Pass `-1` to request the server maximum. `0` is not a valid value.

  default: 10000, minimum: -1, maximum: 2147483647
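
A cut on a code-point boundary keeps the text valid UTF-8, but it does not keep a JSON-encoded `input` valid JSON. The sketch below imitates such a cut to show the effect, then parses `input` only when it is complete. Both helpers are hypothetical, and `truncate_utf8` is a local approximation rather than the server's implementation.

```python
import json
from typing import Any, Optional


def truncate_utf8(text: str, max_bytes: int) -> str:
    """Hypothetical imitation of the cap, for a positive `max_bytes`."""
    head = text.encode("utf-8")[:max_bytes]
    # "ignore" drops a trailing code point that the slice cut in half.
    return head.decode("utf-8", errors="ignore")


def parse_tool_input(block: dict) -> Optional[Any]:
    """Hypothetical helper: decode `input`, or return None if it is partial."""
    if block.get("truncated", False):
        return None  # shortened or withheld, so it may not be valid JSON
    return json.loads(block["input"])


# The two-byte "é" does not fit in 11 bytes, so the cut lands before it.
partial = truncate_utf8('{"q": "café"}', 11)  # '{"q": "caf'
```

Requesting the page again with `tool_use_input_max_bytes=-1` can recover a shortened input up to the server maximum, but not a withheld one.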

## Headers

- `"anthropic-version": string`

  The version of the Claude API to use. Send an available version on every request. A request that sends any other value, including an empty one, returns a 400 error. This endpoint treats a request that omits this header as version `2023-06-01`; some other Compliance API endpoints return a 400 error instead.

  See [API versions](https://platform.claude.com/docs/en/api/versioning?sdk=http) for the available versions.

- `"x-api-key": optional string`
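
Putting the path, query parameters, and headers together, a request can be built with the standard library alone. This sketch assumes bearer authentication as in the curl example on this page and leaves the version value to the caller; `build_request` is a hypothetical name.

```python
import urllib.parse
import urllib.request

BASE_URL = "https://api.anthropic.com/v1/compliance/apps/sessions/remote"


def build_request(session_id: str, api_key: str, version: str, params: dict) -> urllib.request.Request:
    """Hypothetical helper: build, but do not send, the GET request."""
    if not version:
        raise ValueError("an empty anthropic-version returns a 400 error")
    url = f"{BASE_URL}/{urllib.parse.quote(session_id, safe='')}/messages"
    if params:
        url += "?" + urllib.parse.urlencode(params)
    headers = {
        "anthropic-version": version,
        # Assumption: bearer auth, mirroring this page's curl example.
        "Authorization": f"Bearer {api_key}",
    }
    return urllib.request.Request(url, headers=headers, method="GET")
```

Passing the result to `urllib.request.urlopen` sends it. Setting the version explicitly avoids relying on the default that this endpoint, unlike some others, applies when the header is omitted.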

## Returns

- `data: array of object`

  Transcript turns for this page, ordered by transcript position. `created_at` is a commit timestamp and may tie or invert under concurrent writes; do not re-sort by it.

  - `id: string`

    Unique identifier for the message, e.g. `csev_abc123`

  - `content: array of Text or ToolUse or ToolResult or Control`

    Content blocks within the message

    - `Text object`

      Text content block.

      - `type: "text"`

        default: text

      - `added_as_context: boolean`

        True when the server recognized this text block, by its exact wording, as a note that a Claude app adds to a user's message for the assistant, and withheld it: `text` is then empty. The match is on the text alone, so it does not prove that an app wrote the block. False does not mean that the user typed the text: other added text, including some of the apps' notes, is exported in full. Always false on assistant messages.

        default: false

      - `text: string`

        Text content from the user or the assistant. Empty when the text is withheld: see `added_as_context`.

      - `truncated: boolean`

        True when `text` exceeded the server-defined maximum (approximately 1 MiB) and was shortened, or is Claude Code's placeholder for content too large to store. On a session that is returned as the messages of the user's chat, also true when part of the message is left out: for example its files, the words before an edit, or wording that an app added for the assistant. In such a `user` message, a paragraph that is exactly `[…]` can stand for words left out. Not every omission has this marker, and a user can type it, so rely on this field rather than on the marker. False does not prove that the text is all that the assistant received.

        default: false

    - `ToolUse object`

      Tool invocation requested by the assistant.

      - `type: "tool_use"`

        default: tool_use

      - `id: string or null`

        Tool-use ID, e.g. `toolu_01AbC...`

      - `input: string`

        Arguments passed to the tool, as a JSON-encoded string. May be shortened; see the `truncated` field.

      - `name: string`

        Name of the tool invoked

      - `truncated: boolean`

        True when `input` was shortened. Pass `tool_use_input_max_bytes=-1` to request full content, subject to the server-side maximum. Also true when the arguments are withheld, whatever limit the request sets.

        default: false

    - `ToolResult object`

      Result returned by a tool invocation.

      - `type: "tool_result"`

        default: tool_result

      - `content: array of object`

        Text content returned by the tool. Non-text item types are omitted.

        - `type: "text"`

          default: text

        - `text: string`

          Text returned by the tool

      - `is_error: boolean`

        True when the tool reported an error

      - `name: string`

        Name of the tool that produced this result

      - `tool_use_id: string or null`

        ID of the `tool_use` block this result responds to

      - `truncated: boolean`

        True when one or more text items in `content` were shortened, or `content` is Claude Code's placeholder for content too large to store. Pass `tool_result_max_bytes=-1` to request the full content of shortened items, subject to the server-side maximum. Also true when the result is withheld, whatever limit the request sets.

        default: false

    - `Control object`

      A control event in a remote session, such as a permission request for a tool
      call, an answer to one, or a request about a tool call on the user's own computer.
      Carries identifiers and decisions only, not the tool's input or output. More
      values may be added to `subtype`, `decided_by`, `scope`, `reason`,
      `approval_basis`, `caller_permission_mode` and `code`.

      - `type: "control"`

        default: control

      - `approval_basis: string or null`

        For `remote_tool_call`: how the request was allowed. `attested` (the server matched the call to an approval from the user's Claude app), `carried` (it was sent as allowed on another basis, which does not show whether a person approved the call) or `ask` (it was not sent as allowed; this includes a request to decline a call or to report what became of it). Null when the server sent the request as the session wrote it; `decision` and `caller_permission_mode` are then null too.

      - `caller_permission_mode: string or null`

        For `remote_tool_call`: the permission mode that the server sent with the request, e.g. `default`, `plan` or `acceptEdits`. It can differ from the session's own. A session that bypasses permissions shows `auto` or a stricter mode.

      - `code: string or null`

        For `remote_tool_result`: why the server refused the request. `no_approval` (it found no matching approval); `policy_refused` (a policy, setting or limit does not allow it); `trusted_device_required` (it did not confirm that the session is on a trusted device); `unbound` (it did not confirm that the session has a linked computer); `tool_host_no_live_grant`, `bind_surface` or `not_served` (it could not send the request by this route, and the session can have another route); `serving_disabled` (it was not sending requests at the time, or the request was canceled); or `invalid_request` or `unsupported_protocol` (it could not read the request).

      - `decided_by: "none" or "service" or "user" or null`

        For `permission_response`: who answered. `user` (sent from the session owner's signed-in Claude app, which does not show that a person was present), `service` (Anthropic decided) or `none` (nobody answered). Null when not known.

        - `"none"`

        - `"service"`

        - `"user"`

      - `decision: "allow" or "deny" or null`

        For `permission_response`: `allow` or `deny`, or null when the server cannot tell what the answer decided. For `remote_tool_call`: `allow` when the request was sent as allowed, `deny` when the session reported that the call was declined, and otherwise null. Null on other events.

        - `"allow"`

        - `"deny"`

      - `host: string or null`

        For `remote_tool_call` and `remote_tool_result`: the name of the computer that the call was for, as the session reported it, or `unknown` on a `remote_tool_result` whose request named none.

      - `input_sha256: string or null`

        For `remote_tool_call`: a SHA-256 hash of the arguments sent with the request, in hexadecimal. Equal arguments have equal hashes. A request to report what became of a call might not carry that call's arguments.

      - `reason: "error" or "expired" or "no_user_present" or 3 more or null`

        For `permission_response`: why the call was denied. `expired` (nobody answered in time), `no_user_present` (nobody was there to ask), `error` (the request could not be shown or answered), `policy` (a rule or setting refused the call), `stopped` (the turn was stopped) or `other`. Null on an allow, and when not known.

        - `"error"`

        - `"expired"`

        - `"no_user_present"`

        - `"other"`

        - `"policy"`

        - `"stopped"`

      - `replay: boolean or null`

        True on a copy of an earlier event. Null otherwise, or when not known.

      - `request_id: string or null`

        Identifier shared by a request and its answers. Null when not known or withheld.

      - `scope: "always" or "once" or "other" or 2 more or null`

        For `permission_response`: how far an allow reaches. `once` (this call), `session` (later calls of the tool in this session), `site` (later calls for one website), `always` (the user's other sessions too) or `other` (more than this call, in another way). Null on a deny, and when not known.

        - `"always"`

        - `"once"`

        - `"other"`

        - `"session"`

        - `"site"`

      - `subtype: string`

        `permission_request` (a request for permission to call a tool), `permission_response` (an answer to one), `remote_tool_call` (the server sent the user's computer a request to make a tool call, to decline it, or to report what became of it) or `remote_tool_result` (the server refused such a request). A call can have several events of the last two subtypes, and none of them shows whether the computer ran it. A block with another value can have further fields; keep it rather than treating it as an error.

      - `tool_name: string or null`

        Name of the tool the event concerns. On a `remote_tool_call`, it is the name on the computer, which can differ from the `tool_use` block's `name`. Null when not known or withheld.

      - `tool_use_id: string or null`

        ID of the `tool_use` block this event concerns, e.g. `toolu_01AbC...`. That block is not always returned. Null when not known or withheld.

      - `truncated: boolean`

        Always false. Every content block has this field.

        default: false

  - `content_unavailable: boolean`

    True when the stored content could not be returned because it could not be decrypted or it exceeded the server's per-event size bound. `content` is empty in that case; this field distinguishes "no content" from "content withheld". Also true on an entry that is not a message and stands in for stored records this endpoint does not return. On a session that is returned as the messages of the user's chat, also true on a message whose text is withheld and on an entry that stands for withheld tool calls.

    default: false

  - `created_at: string`

    When the message was recorded (RFC 3339, UTC)

    format: date-time

  - `delivery: PollEvent or SessionNotice or QueuedNotification or Unknown or null`

    Set on a message the session received outside its own turns, except as noted below; null on every other entry. This is the attribution for a delivered message: rely on these fields, not on the message's first text line, which is written for people reading the transcript. An entry that holds several events has one text block per event; `delivery` describes the first event that names a sender. A delivered message whose content is withheld for size keeps its `delivery`. If the content could not be read, a `poll_event` has a null `delivery`. Other types then carry only `type`, with every other field null, and may have a null `delivery` if stored before 2026-08-17 UTC. Every value was recorded by the server when it delivered the message and is never taken from the message text. More types may be added; treat a `type` you do not recognize as `unknown`.

    - `PollEvent object`

      An event delivered to the session, with or without a Poll tool call: another
      person's Slack message, another bot's post, a wake-up, or an event from a
      source the session subscribed to.

      - `type: "poll_event"`

        default: poll_event

      - `authority: "human_other" or "human_principal" or "peer_agent" or "world_event" or null`

        How the session treats the event, as the server classed it. It does not say who sent the event: a Claude session's Slack post is `world_event`. The values are `human_principal` (a person the server trusts to direct the session on its user's behalf), `human_other` (a person not treated as directing the session for this event), `peer_agent` (treated as another agent) and `world_event` (treated as something the session observed rather than was sent). Null when the server recorded none, or a class this version of the API does not list.

        - `"human_other"`

        - `"human_principal"`

        - `"peer_agent"`

        - `"world_event"`

      - `event_kind: string or null`

        What kind of event was delivered, for example `slack_message`.

      - `sender: SlackUser or SlackBot or SubscribedSource or 2 more or null`

        Who sent the event. Null when the server recorded no single sender: for example a wake-up, reactions from several people, or some bot posts.

        - `SlackUser object`

          A Slack user account: usually a person, though an app's bot user has one too.
          On an edit or deletion, it is the message's author.

          - `type: "slack_user"`

            default: slack_user

          - `user_id: string`

            The account's Slack user ID.

        - `SlackBot object`

          A bot on Slack.

          - `type: "slack_bot"`

            default: slack_bot

          - `bot_id: string`

            The bot's Slack ID.

        - `SubscribedSource object`

          A source the session subscribed to.

          - `type: "subscribed_source"`

            default: subscribed_source

          - `name: string`

            The source's name.

        - `Server object`

          The server itself sent the event.

          - `type: "server"`

            default: server

        - `Unknown object`

          A sender this version of the API does not describe yet.

          - `type: "unknown"`

            default: unknown

      - `sent_at: string or null`

        When the event was sent (RFC 3339, as the server recorded it): when the Slack message was posted, or when an event from a subscribed source was delivered. Null when the server recorded no time.

    - `SessionNotice object`

      A notice from another remote session or from the server.

      - `type: "session_notice"`

        default: session_notice

      - `notice_class: string or null`

        What kind of notice it is, for example `session_message`.

      - `sender_session_id: string or null`

        The sending remote session's identifier, prefixed `cse_`. Null when the server recorded no sender or the recorded sender is not a session identifier.

    - `QueuedNotification object`

      A notification placed in the session's notification queue, such as a
      pull-request comment, whether or not the session has read it.

      - `type: "queued_notification"`

        default: queued_notification

      - `origin: string or null`

        Where the notification came from, for example `github_webhook`.

      - `queued_at: string or null`

        When the notification was queued (RFC 3339, as the server recorded it). Null when the server recorded no time.

    - `Unknown object`

      A message delivered in a way this version of the API does not describe yet.

      - `type: "unknown"`

        default: unknown

  - `role: "assistant" or "control" or "user"`

    Entry role: `user`, `assistant`, or `control` for a control event, such as a permission request, an answer to one, or a request about a tool call on the user's own computer. A `control` entry can hold other blocks too.

    - `"assistant"`

    - `"control"`

    - `"user"`

  - `sent_by_user_id: string or null`

    Identifier of the human account that sent this turn on an agent-owned session. Often null on user-owned sessions, and null there does not mean that the session's `user` sent the turn. Can also be null on an agent-owned session, where several people may take part, when the turn cannot be attributed to one human account (for example, no sender was recorded). On an entry for a permission request or answer, set only where `decided_by` is `user`.

- `next_page: string or null`

  Opaque page token; pass as `page` to retrieve the next page. Null when no rows exist after this page. Treat this value as opaque; do not parse or store it long-term, as the format may change without notice.

- `session: object`

  Session metadata. `started_by_user`, `user.email_address`, `claude_project_id`, and `slack` are always null on this endpoint.

  - `id: string`

    Remote session identifier

  - `agent_id: string or null`

    Identifier of the automated agent that owns the session. Null for user-owned sessions. At most one of `user` and `agent_id` is set.

  - `claude_project_id: string or null`

    ID of the project the session is bound to, as the projects endpoints return it. Null when the session has no project binding.

  - `created_at: string`

    When the session was created (RFC 3339, UTC)

    format: date-time

  - `organization_uuid: string`

    UUID of the organization the session belongs to

  - `product_surface: string or null`

    The Claude product the session was created from. Current values are `cowork_remote` (Cowork sessions started on claude.ai web or mobile), `claude_tag` (Claude Tag sessions started in Slack), `claude_in_slack_legacy` (sessions of the earlier Claude in Slack app), and `claude_projects` (sessions of a project whose `is_coordinated` is true). More values will appear as other surfaces launch, so treat any unrecognized value as an unclassified surface rather than an error. Null for sessions created before this field was recorded, for surfaces that do not stamp it, and for unrecognized tag values.

  - `scheduled_task_id: string or null`

    ID of the scheduled task whose run started the session, prefixed `trig_`. The task may no longer exist. Null when no task is recorded, even if a task started or ran in the session.

  - `scheduled_task_trigger: "api" or "github_event" or "on_demand" or "scheduled" or null`

    What started the scheduled task's run that created the session: its schedule (`scheduled`), a GitHub event (`github_event`), a call to the task's endpoint (`api`) or a request to run it now (`on_demand`). More values may be added. Set only on sessions returned as the messages of the user's chat. Null when not known, and always null on the list endpoint.

    - `"api"`

    - `"github_event"`

    - `"on_demand"`

    - `"scheduled"`

  - `slack: object or null`

    A Claude Tag session's Slack conversation, chosen in this order: the thread, channel or direct message that the session serves now (null while that is a thread with no first message yet); otherwise the most recent thread that it served; otherwise the whole channel that it was created for. A whole direct message is no longer named once its session stops serving it. Null for a session whose `product_surface` is not `claude_tag`, for every session while the list is not narrowed to the products that it serves, and where no conversation is recorded, so null does not show that the session served no conversation. The value can change, or become null, while the session exists, and that alone does not move `updated_at`. Always null on the messages endpoint.

    - `channel_id: string`

      Slack's identifier of the channel, e.g. `C0456EFGH`, or of the direct message, e.g. `D0789JKLM`.

    - `thread_id: string or null`

      Slack's identifier of the thread: the `ts` of its first message, e.g. `1700000000.000100`, which Slack and the Activity Feed name `thread_ts`. It is unique only within `channel_id`. Null when the conversation is a whole channel or direct message.

    - `workspace_id: string or null`

      Slack's identifier of the workspace, e.g. `T0123ABCD`, or of the Slack Enterprise Grid, e.g. `E0123ABCD`, where the conversation is recorded under the Grid and not one of its workspaces. Some older workspace identifiers also begin with `E`. Null when neither is recorded.

  - `started_by_user: object or null`

    The user who initiated an agent-owned session (for example, by mentioning Claude in Slack or via a scheduled trigger). Null for user-owned sessions, where the session's `user` started it, and for agent sessions with no human initiator. For an initiator who is no longer a member of an organization the key may read, the object is populated with `email_address` null.

    - `id: string`

      User identifier

    - `email_address: string or null`

      User's email address. Null when the user is no longer a member of an organization the key may read; `id` remains set so attribution is preserved. The messages endpoint does not resolve email addresses, so this field is always null there.

  - `status: string`

    Session lifecycle state. One of `active`, `paused`, `archived`, or `failed` (the lifecycle states the owning product surface exposes), or `pending`, a brief transient state that resolves before any transcript content exists. The list endpoint includes `pending` sessions; the messages endpoint returns 404 for them. Deleted sessions are not returned on either endpoint. Treat unrecognized values as an unknown state rather than an error.

  - `tags: map[string]`

    The tags set on the session itself, as a map from each tag's key to its value. Empty when the session has no tags, while it is in a project, or when its tags are not served. It can also be empty for a session stored under a customer-managed key, or if the organization's data is kept for a limited time, so an empty map does not always mean that the session has no tags.

  - `updated_at: string`

    When the session was last modified (RFC 3339, UTC)

    format: date-time

  - `user: object or null`

    The user who owns the session. Null for sessions owned by an automated agent rather than a user. At most one of `user` and `agent_id` is set. For a user who is no longer a member of an organization the key may read, the object is populated with `email_address` null.

    - `id: string`

      User identifier

    - `email_address: string or null`

      User's email address. Null when the user is no longer a member of an organization the key may read; `id` remains set so attribution is preserved. The messages endpoint does not resolve email addresses, so this field is always null there.
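
Among the fields above, the `Control` block's `request_id` is what ties a permission request to its answers. The sketch below groups them by that identifier and keeps every other control block aside instead of discarding it. The name `group_permissions` and the output shape are hypothetical, and setting `replay` copies aside is a choice made for this sketch.

```python
def group_permissions(messages: list) -> tuple:
    """Hypothetical helper: return (groups by request_id, other control blocks)."""
    groups = {}
    other = []
    for message in messages:
        for block in message["content"]:
            # Check the block type: a `control` entry can hold other blocks too.
            if block["type"] != "control":
                continue
            request_id = block.get("request_id")
            subtype = block["subtype"]
            is_permission = subtype in ("permission_request", "permission_response")
            # Assumption: copies of earlier events should not be counted twice.
            if not is_permission or request_id is None or block.get("replay"):
                other.append(block)  # includes subtypes added in the future
                continue
            group = groups.setdefault(request_id, {"request": None, "responses": []})
            if subtype == "permission_request":
                group["request"] = block
            else:
                group["responses"].append(block)
    return groups, other
```

A group keeps a list of responses because a request can have more than one answer, and `request` stays `None` when only an answer was returned.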

## Example

```bash
curl "https://api.anthropic.com/v1/compliance/apps/sessions/remote/${CLAUDE_REMOTE_SESSION_ID}/messages" \
    -H 'anthropic-version: 2026-10-21' \
    -H "Authorization: Bearer $ANTHROPIC_COMPLIANCE_API_KEY"
```

### Response (200)

```json
{
  "data": [
    {
      "id": "id",
      "content": [
        {
          "added_as_context": true,
          "text": "text",
          "truncated": true,
          "type": "text"
        }
      ],
      "content_unavailable": true,
      "created_at": "2019-12-27T18:11:19.117Z",
      "delivery": {
        "authority": "human_other",
        "event_kind": "event_kind",
        "sender": {
          "type": "slack_user",
          "user_id": "user_id"
        },
        "sent_at": "sent_at",
        "type": "poll_event"
      },
      "role": "assistant",
      "sent_by_user_id": "sent_by_user_id"
    }
  ],
  "next_page": "next_page",
  "session": {
    "id": "id",
    "agent_id": "agent_id",
    "claude_project_id": "claude_project_id",
    "created_at": "2019-12-27T18:11:19.117Z",
    "organization_uuid": "organization_uuid",
    "product_surface": "product_surface",
    "scheduled_task_id": "scheduled_task_id",
    "scheduled_task_trigger": "api",
    "slack": {
      "channel_id": "channel_id",
      "thread_id": "thread_id",
      "workspace_id": "workspace_id"
    },
    "started_by_user": {
      "id": "id",
      "email_address": "email_address"
    },
    "status": "status",
    "tags": {
      "foo": "string"
    },
    "updated_at": "2019-12-27T18:11:19.117Z",
    "user": {
      "id": "id",
      "email_address": "email_address"
    }
  }
}
```
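
The `delivery` object in a response like this one is the attribution for a delivered message. A minimal sketch of reading it follows, falling back to `unknown` for unrecognized types. The name `describe_source` and the label format are hypothetical.

```python
from typing import Optional

# The field that identifies the sender, for sender types that carry one.
SENDER_ID_FIELD = {
    "slack_user": "user_id",
    "slack_bot": "bot_id",
    "subscribed_source": "name",
}


def describe_source(message: dict) -> Optional[str]:
    """Hypothetical helper: label where a delivered message came from."""
    delivery = message.get("delivery")
    if delivery is None:
        return None  # not a delivered message, or no attribution survived
    kind = delivery["type"]
    if kind == "poll_event":
        sender = delivery.get("sender")
        if sender is None:
            return "poll_event"  # the server recorded no single sender
        field = SENDER_ID_FIELD.get(sender["type"])
        if field is not None:
            # Assumption: "type:id" is just a convenient label format.
            return f"{sender['type']}:{sender[field]}"
        return "server" if sender["type"] == "server" else "unknown"
    if kind == "session_notice":
        return delivery.get("sender_session_id") or kind
    if kind == "queued_notification":
        return delivery.get("origin") or kind
    return "unknown"  # covers types added in later API versions
```

The sketch reads `sender` rather than `authority`, since `authority` describes how the session treats an event and not who sent it.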