---
title: Roles
url: https://platform.claude.com/docs/en/api/compliance/organizations/roles
---

# Roles

## List Compliance Roles

**GET** `/v1/compliance/organizations/{org_uuid}/roles`

Returns a paginated list of the roles in an organization.

### Path parameters

- `org_uuid: string`

  The organization UUID

### Query parameters

- `limit: optional number`

  Maximum results (default: 500, max: 1000)

  default: 500, minimum: 1, maximum: 1000

- `page: optional string`

  Opaque pagination token from a previous response's `next_page` field. Pass it to retrieve the next page of results. Do not parse or interpret its contents, because the format may change without notice.
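
A minimal sketch of sending both query parameters with curl. The helper name `list_roles_page` is hypothetical, and it assumes that `limit` is a whole number and that `ORG_UUID` and `ANTHROPIC_COMPLIANCE_API_KEY` are set in the environment.

```bash
# Hypothetical helper: fetch one page of roles.
# Usage: list_roles_page LIMIT [PAGE_TOKEN]
list_roles_page() {
  local limit="${1:-}" page="${2:-}"

  # Assumption: limit is a whole number. Reject anything else locally.
  case "$limit" in
    '' | *[!0-9]*)
      echo "limit must be a whole number" >&2
      return 2
      ;;
  esac
  # Enforce the documented range before sending the request.
  if [ "$limit" -lt 1 ] || [ "$limit" -gt 1000 ]; then
    echo "limit must be between 1 and 1000" >&2
    return 2
  fi

  # Reuse the positional parameters as the list of query arguments.
  set -- --data-urlencode "limit=$limit"
  if [ -n "$page" ]; then
    set -- "$@" --data-urlencode "page=$page"
  fi

  # -G sends the encoded data as a GET query string.
  curl -sS -G "https://api.anthropic.com/v1/compliance/organizations/$ORG_UUID/roles" \
      -H 'anthropic-version: 2026-10-21' \
      -H "Authorization: Bearer $ANTHROPIC_COMPLIANCE_API_KEY" \
      "$@"
}
```

Call `list_roles_page 100` for the first page and `list_roles_page 100 "$token"` for later pages. `--data-urlencode` escapes reserved characters such as `=`, so the token passes through unchanged without being parsed.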

### Headers

- `"anthropic-version": string`

  The version of the Claude API to use. Send an available version on every request. A request that sends any other value, including an empty one, returns a 400 error. This endpoint treats a request that omits this header as version `2023-06-01`; some other Compliance API endpoints return a 400 error instead.

  See [API versions](https://platform.claude.com/docs/en/api/versioning?sdk=http) for the available versions.

- `"x-api-key": optional string`
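
One way to check a version value before relying on it is to send a one-record request and inspect the status code. This sketch uses a hypothetical helper, `check_api_version`, and assumes `ORG_UUID` and `ANTHROPIC_COMPLIANCE_API_KEY` are set. A 400 may have causes other than the version, so treat the result as a hint.

```bash
# Hypothetical helper: report whether a version value appears to be accepted.
# Usage: check_api_version VERSION
check_api_version() {
  local version="${1:-}" code

  # curl omits a header whose value is empty, which this endpoint would
  # treat as version 2023-06-01. Refuse an empty value instead.
  if [ -z "$version" ]; then
    echo "version must not be empty" >&2
    return 2
  fi

  # Discard the body and capture only the HTTP status code.
  code=$(curl -sS -o /dev/null -w '%{http_code}' -G \
      "https://api.anthropic.com/v1/compliance/organizations/$ORG_UUID/roles" \
      --data-urlencode 'limit=1' \
      -H "anthropic-version: $version" \
      -H "Authorization: Bearer $ANTHROPIC_COMPLIANCE_API_KEY") || return 1

  case "$code" in
    200) echo "accepted" ;;
    # Assumption: with an otherwise valid request, 400 points at the version.
    400) echo "rejected"; return 1 ;;
    *) echo "unexpected status $code" >&2; return 1 ;;
  esac
}
```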

### Returns

- `data: array of object`

  List of roles

  - `id: string`

    Role identifier (tagged ID)

  - `created_at: string or null`

    Role creation timestamp (RFC 3339)

    format: date-time

  - `description: string`

    Role description

  - `name: string`

    Role name

  - `updated_at: string or null`

    Role last-updated timestamp (RFC 3339)

    format: date-time

- `has_more: boolean`

  Whether more records exist beyond the current result set

- `next_page: string or null`

  Token to retrieve the next page. Pass it as the `page` query parameter in your next request
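
The `has_more` and `next_page` fields can drive a loop that collects every role. The sketch below uses a hypothetical helper, `list_all_roles`, and assumes `jq` is installed and that `ORG_UUID` and `ANTHROPIC_COMPLIANCE_API_KEY` are set.

```bash
# Hypothetical helper: print every role as one compact JSON object per line.
# Assumption: jq is available for JSON parsing.
list_all_roles() {
  local page="" body
  while :; do
    # Request the largest page size; add the token after the first request.
    set -- --data-urlencode "limit=1000"
    if [ -n "$page" ]; then
      set -- "$@" --data-urlencode "page=$page"
    fi

    # --fail makes curl exit non-zero on HTTP status 400 and above.
    body=$(curl -sS --fail -G \
        "https://api.anthropic.com/v1/compliance/organizations/$ORG_UUID/roles" \
        -H 'anthropic-version: 2026-10-21' \
        -H "Authorization: Bearer $ANTHROPIC_COMPLIANCE_API_KEY" \
        "$@") || return 1

    printf '%s\n' "$body" | jq -c '.data[]' || return 1

    # Continue only when has_more is true and next_page is not null.
    page=$(printf '%s\n' "$body" |
      jq -r 'if .has_more then (.next_page // empty) else empty end') || return 1
    [ -n "$page" ] || break
  done
}
```

For example, `list_all_roles | jq -r '.name'` prints the name of each role. Checking both fields keeps the loop from repeating the first page if `next_page` is null.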

### Example

```bash
curl "https://api.anthropic.com/v1/compliance/organizations/$ORG_UUID/roles" \
    -H 'anthropic-version: 2026-10-21' \
    -H "Authorization: Bearer $ANTHROPIC_COMPLIANCE_API_KEY"
```

#### Response (200)

```json
{
  "data": [
    {
      "id": "rbac_role_01SGBg3kEnZrdsVR2QmyJbvD",
      "created_at": "2025-03-12T18:22:41.123456Z",
      "description": "Full administrative access to organization settings and members",
      "name": "Organization Admin",
      "updated_at": "2025-03-14T09:05:17.456789Z"
    }
  ],
  "has_more": true,
  "next_page": "cGFnZV90b2tlbl9leGFtcGxlXzE3MzQ1Njc4OTA="
}
```

## Get Compliance Role

**GET** `/v1/compliance/organizations/{org_uuid}/roles/{role_id}`

Returns a single role in an organization by its ID.

### Path parameters

- `org_uuid: string`

  The organization UUID

- `role_id: string`

  The role ID (tagged ID, e.g., `rbac_role_abc123`)

### Headers

- `"anthropic-version": string`

  The version of the Claude API to use. Send an available version on every request. A request that sends any other value, including an empty one, returns a 400 error. This endpoint treats a request that omits this header as version `2023-06-01`; some other Compliance API endpoints return a 400 error instead.

  See [API versions](https://platform.claude.com/docs/en/api/versioning?sdk=http) for the available versions.

- `"x-api-key": optional string`

### Returns

- `id: string`

  Role identifier (tagged ID)

- `created_at: string or null`

  Role creation timestamp (RFC 3339)

  format: date-time

- `description: string`

  Role description

- `name: string`

  Role name

- `updated_at: string or null`

  Role last-updated timestamp (RFC 3339)

  format: date-time
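
Because `created_at` and `updated_at` can be null, callers may want a fallback when displaying them. This sketch uses a hypothetical helper, `describe_role`, substitutes the arbitrary placeholder `unknown`, and assumes `jq` is installed and that `ORG_UUID` and `ANTHROPIC_COMPLIANCE_API_KEY` are set.

```bash
# Hypothetical helper: print one role as a tab-separated line.
# Columns: id, name, created_at, updated_at
# Usage: describe_role ROLE_ID
describe_role() {
  local role_id="$1" body

  # Capture the body first so an HTTP error is not hidden by the pipe.
  body=$(curl -sS --fail \
      "https://api.anthropic.com/v1/compliance/organizations/$ORG_UUID/roles/$role_id" \
      -H 'anthropic-version: 2026-10-21' \
      -H "Authorization: Bearer $ANTHROPIC_COMPLIANCE_API_KEY") || return 1

  # jq's // operator replaces a null timestamp with the placeholder
  # "unknown" (an arbitrary choice, not an API value).
  printf '%s\n' "$body" | jq -r '
    [.id, .name, (.created_at // "unknown"), (.updated_at // "unknown")] | @tsv'
}
```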

### Example

```bash
curl "https://api.anthropic.com/v1/compliance/organizations/$ORG_UUID/roles/$ROLE_ID" \
    -H 'anthropic-version: 2026-10-21' \
    -H "Authorization: Bearer $ANTHROPIC_COMPLIANCE_API_KEY"
```

#### Response (200)

```json
{
  "id": "rbac_role_01SGBg3kEnZrdsVR2QmyJbvD",
  "created_at": "2025-03-12T18:22:41.123456Z",
  "description": "Full administrative access to organization settings and members",
  "name": "Organization Admin",
  "updated_at": "2025-03-14T09:05:17.456789Z"
}
```

## Domain types

### Role Retrieve Response

- `RoleRetrieveResponse object`

  Role information returned by Get Compliance Role.

  - `id: string`

    Role identifier (tagged ID)

  - `created_at: string or null`

    Role creation timestamp (RFC 3339)

    format: date-time

  - `description: string`

    Role description

  - `name: string`

    Role name

  - `updated_at: string or null`

    Role last-updated timestamp (RFC 3339)

    format: date-time

### Role List Response

- `RoleListResponse object`

  Role information for one entry in the `data` array returned by List Compliance Roles.

  - `id: string`

    Role identifier (tagged ID)

  - `created_at: string or null`

    Role creation timestamp (RFC 3339)

    format: date-time

  - `description: string`

    Role description

  - `name: string`

    Role name

  - `updated_at: string or null`

    Role last-updated timestamp (RFC 3339)

    format: date-time

## Roles › Permissions

### List Compliance Role Permissions

**GET** `/v1/compliance/organizations/{org_uuid}/roles/{role_id}/permissions`

Returns a paginated list of the permissions granted by a role.

#### Path parameters

- `org_uuid: string`

  The organization UUID

- `role_id: string`

  The role ID (tagged ID, e.g., `rbac_role_abc123`)

#### Query parameters

- `limit: optional number`

  Maximum results (default: 500, max: 1000)

  default: 500, minimum: 1, maximum: 1000

- `page: optional string`

  Opaque pagination token from a previous response's `next_page` field. Pass it to retrieve the next page of results. Do not parse or interpret its contents, because the format may change without notice.

#### Headers

- `"anthropic-version": string`

  The version of the Claude API to use. Send an available version on every request. A request that sends any other value, including an empty one, returns a 400 error. This endpoint treats a request that omits this header as version `2023-06-01`; some other Compliance API endpoints return a 400 error instead.

  See [API versions](https://platform.claude.com/docs/en/api/versioning?sdk=http) for the available versions.

- `"x-api-key": optional string`

#### Returns

- `data: array of object`

  List of permissions

  - `action: string`

    Action permitted on the resource

  - `resource_id: string`

    Identifier of the resource the permission applies to

  - `resource_type: string`

    Type of resource the permission applies to

- `has_more: boolean`

  Whether more records exist beyond the current result set

- `next_page: string or null`

  Token to retrieve the next page. Pass it as the `page` query parameter in your next request
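
Each entry in `data` pairs one action with one resource, so it can help to group entries by resource when reviewing a role. A minimal sketch, assuming `jq` is installed and that a resource is identified by the pair of `resource_type` and `resource_id`; the helper name `group_permissions` is hypothetical.

```bash
# Hypothetical helper: read one or more response bodies on stdin and print
# one compact JSON object per resource with its sorted, distinct actions.
group_permissions() {
  # -s slurps all input pages into one array so groups can span pages.
  # Assumption: (resource_type, resource_id) identifies a resource.
  jq -sc '
    [.[].data[]]
    | group_by([.resource_type, .resource_id])
    | .[]
    | {
        resource_type: .[0].resource_type,
        resource_id: .[0].resource_id,
        actions: (map(.action) | unique)
      }'
}
```

If pages were saved to hypothetical files, `cat page1.json page2.json | group_permissions` would merge them into one summary.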

#### Example

```bash
curl "https://api.anthropic.com/v1/compliance/organizations/$ORG_UUID/roles/$ROLE_ID/permissions" \
    -H 'anthropic-version: 2026-10-21' \
    -H "Authorization: Bearer $ANTHROPIC_COMPLIANCE_API_KEY"
```

##### Response (200)

```json
{
  "data": [
    {
      "action": "claude_code",
      "resource_id": "a1b2c3d4-e5f6-4789-a012-3456789abcde",
      "resource_type": "organization"
    }
  ],
  "has_more": true,
  "next_page": "cGFnZV90b2tlbl9leGFtcGxlXzE3MzQ1Njc4OTA="
}
```
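
The role list and permission list endpoints share the same pagination fields, so one helper can serve both when exporting every permission in an organization. In this sketch, `fetch_all` and `export_role_permissions` are hypothetical names; it assumes `jq` is installed, role IDs contain no whitespace, and `ORG_UUID` and `ANTHROPIC_COMPLIANCE_API_KEY` are set.

```bash
# Hypothetical helper: print every `data` entry of a paginated endpoint,
# one compact JSON object per line.
fetch_all() {
  local url="$1" page="" body
  while :; do
    set -- --data-urlencode "limit=1000"
    if [ -n "$page" ]; then
      set -- "$@" --data-urlencode "page=$page"
    fi
    body=$(curl -sS --fail -G "$url" \
        -H 'anthropic-version: 2026-10-21' \
        -H "Authorization: Bearer $ANTHROPIC_COMPLIANCE_API_KEY" \
        "$@") || return 1
    printf '%s\n' "$body" | jq -c '.data[]' || return 1
    # Stop when has_more is false or next_page is null.
    page=$(printf '%s\n' "$body" |
      jq -r 'if .has_more then (.next_page // empty) else empty end') || return 1
    [ -n "$page" ] || break
  done
}

# Hypothetical helper: print role id, resource_type, resource_id, and action
# as tab-separated rows for every role in the organization.
export_role_permissions() {
  local base="https://api.anthropic.com/v1/compliance/organizations/$ORG_UUID/roles"
  local roles ids id perms

  roles=$(fetch_all "$base") || return 1
  ids=$(printf '%s\n' "$roles" | jq -r '.id') || return 1

  # Assumption: role IDs contain no whitespace, so word splitting is safe.
  for id in $ids; do
    perms=$(fetch_all "$base/$id/permissions") || return 1
    printf '%s\n' "$perms" |
      jq -r --arg id "$id" '[$id, .resource_type, .resource_id, .action] | @tsv' || return 1
  done
}
```

Running `export_role_permissions > permissions.tsv` writes the rows to a file. It makes at least one request per role, and a role with no permissions produces no rows.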