---
title: Security Posture
url: https://platform.claude.com/docs/en/api/compliance/organizations/security_posture
---

# Security Posture

## Get an organization's security posture

**GET** `/v1/compliance/organizations/{organization_id}/security_posture`

Get an organization's security controls and their current results.

Returns the organization's security controls, evaluated at the time of the
request. Each control includes its attestation when this endpoint returns one. All
controls come in a single `controls` list, which is not paginated. A control can be
absent from the list, for example when it covers a feature that the organization
cannot have, so a missing control is not a pass.
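
A minimal sketch of a lookup that follows this rule, assuming the response body has
already been parsed into a dictionary. The helper names `find_control` and
`has_passed` are hypothetical and are not part of the API.

```python
from typing import Optional


def find_control(posture: dict, control_id: str) -> Optional[dict]:
    """Hypothetical helper: return the control's entry, or None if it has none."""
    # The list is not paginated, so one response holds every entry.
    for control in posture["controls"]:
        if control["id"] == control_id:
            return control
    return None


def has_passed(posture: dict, control_id: str) -> bool:
    """Hypothetical helper: True only for a present control rated "passed"."""
    control = find_control(posture, control_id)
    # A missing control is not a pass.
    return control is not None and control["rating"] == "passed"
```

Returning `None` from `find_control` lets a caller report a missing control
separately from a failed one.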

The `anthropic-version` header is required. The endpoint takes no query parameters,
so the results cannot be filtered. A request returns:

- 400 when the `anthropic-version` header is missing or is not an available version,
  when the request has any query parameter, or when the Compliance API is not enabled
  for the API key's parent organization.
- 404 when `organization_id` names no organization, names one that the API key cannot
  read, or names one whose security controls are not available.
- 429 when the request is over a rate limit.
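
Because 400 and 404 each have several causes, a client may want to show all of them
when a request fails. One possible sketch, in which `POSSIBLE_CAUSES`,
`describe_error` and the message wording are hypothetical:

```python
# Hypothetical table: the documented causes of each status, paraphrased.
POSSIBLE_CAUSES = {
    400: [
        "the anthropic-version header is missing or is not an available version",
        "the request has a query parameter",
        "the Compliance API is not enabled for the key's parent organization",
    ],
    404: [
        "organization_id names no organization",
        "the API key cannot read the organization",
        "the organization's security controls are not available",
    ],
    429: ["the request is over a rate limit"],
}


def describe_error(status: int) -> str:
    """Hypothetical helper: list the possible causes of an error status."""
    causes = POSSIBLE_CAUSES.get(status)
    if causes is None:
        # Any status outside the table is reported by number only.
        return f"HTTP {status}"
    return f"HTTP {status}: " + "; or ".join(causes)
```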

One error carries an `error_code` in `error.details`: a 503 with
`posture_evaluation_failed` means that the evaluation could not be completed.
Wait for the time given in the `Retry-After` header before trying again. A 504 means
that the evaluation did not finish in time, and the request can be retried.
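
The retry rules for these two errors can be sketched as a function that returns how
long to wait. The function names and the five-second fallback are assumptions. This
page does not say which form `Retry-After` takes, so the sketch accepts both forms
that HTTP allows: a number of seconds or a date.

```python
from datetime import datetime, timezone
from email.utils import parsedate_to_datetime
from typing import Optional

# Assumption: a fallback delay for responses that give no wait time.
FALLBACK_DELAY_SECONDS = 5.0


def parse_retry_after(value: str) -> float:
    """Hypothetical helper: convert a Retry-After value to seconds from now."""
    value = value.strip()
    if value.isdigit():
        return float(value)
    # Otherwise treat the value as an HTTP date, and never return a negative wait.
    when = parsedate_to_datetime(value)
    return max(0.0, (when - datetime.now(timezone.utc)).total_seconds())


def retry_delay(status: int, retry_after: Optional[str], body: dict) -> Optional[float]:
    """Hypothetical helper: seconds to wait, or None if neither rule applies."""
    if status == 503:
        details = (body.get("error") or {}).get("details") or {}
        if details.get("error_code") == "posture_evaluation_failed":
            if retry_after:
                return parse_retry_after(retry_after)
            return FALLBACK_DELAY_SECONDS
    if status == 504:
        return FALLBACK_DELAY_SECONDS
    return None
```

A caller would typically also cap the number of attempts, so that a persistent
failure is reported instead of retried forever.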

### Path parameters

- `organization_id: string`

  The organization's UUID.

### Headers

- `"anthropic-version": string`

  The version of the Claude API to use. A request that omits this header, or sends a value that is not an available version, returns a 400 error.

  See [API versions](https://platform.claude.com/docs/en/api/versioning?sdk=http) for the available versions.

- `"x-api-key": optional string`

### Returns

- `type: "security_posture"`

  Always `security_posture`.

- `comments_status: "available" or "not_enabled" or "not_permitted" or 2 more`

  Whether attestation comments were read. More values can be added; treat an unknown value as `unavailable`.

  - `"available"`

    Comments were read, so a null `comment` means that there is none, or that the attestation was saved moments ago.

  - `"not_enabled"`

    This endpoint does not return comments for the organization, so every `comment` is null.

  - `"not_permitted"`

    The API key holds neither `read:compliance_user_data` nor `read:org_audit`, so every `comment` and every `attested_by` is null.

  - `"requires_organization_key"`

    The API key was not created in the organization, for example because it was created for the parent organization, so no comment is read and every `comment` is null. `attested_by` is returned just as it would be to a key created in the organization. This value does not indicate whether this endpoint returns comments for the organization. Retrying does not help: only a key created in the organization can read its comments.

  - `"unavailable"`

    Comments could not be read for this response. A later request may succeed, but some causes persist, for example when the organization's customer-managed encryption key cannot be used.

- `controls: array of object`

  The organization's controls. The list is never empty. A control can be absent from the list, for example when it covers a feature that the organization cannot have, so a missing control is not a pass.

  - `id: string`

    The control's identifier, which is the same for every organization and never changes.

  - `attestation: object or null`

    The attestation of this control. It is still returned after it stops being in effect; see its `state`. Null when nobody has attested, when attestations of this kind are not enabled for the organization, or when the status is `descriptive`, `not_applicable` or `not_evaluated`. It is also null when the attestation stored for the control is of a kind that this endpoint does not return, so null does not prove that nobody has attested.

    - `attested_at: string`

      When the attestation was made.

      format: date-time

    - `attested_by: object or null`

      Who made the attestation. Null when the response's `comments_status` is `not_permitted`, when showing who attested is not enabled for the organization, when the person's account has been deleted, or while Anthropic withholds who attested for all organizations.

      - `type: "user_actor"`

        Always `user_actor`.

      - `user_id: string`

        User identifier (tagged ID, prefixed `user_`).

    - `comment: string or null`

      The comment saved with the attestation, at most 2,000 characters long. It is the text as last saved, which can include words that an earlier administrator wrote. Null if there is no comment, or if the response's `comments_status` is not `available`.

    - `state: "check_passing" or "in_force" or "review_due" or "setting_changed" or null`

      Whether the attestation is still in effect. The type allows null, but the API does not send it. More values can be added; treat an unknown value as not in effect.

      - `"check_passing"`

        Not in effect: the automatic check passes.

      - `"in_force"`

        The attestation is in effect.

      - `"review_due"`

        Not in effect: the attestation has reached its end date, also called its review date, so it is due for review.

      - `"setting_changed"`

        Not in effect: the automatic check fails, either on a different value from the one whose risk was accepted, or after the accepted risk was recorded as ended.

  - `current_value: string or null`

    The value read for the control, as display text whose wording can change. It is in English, apart from values taken from the organization's settings, such as its allowed email domains. A list names only the entries that this endpoint recognizes, followed by the number of other entries, if any. Null for a manual control, when the status is `not_evaluated`, or when the status is `not_applicable` because the control applies only when another setting has a certain value.

  - `desired_state: string or null`

    The recommended value, as display text whose wording can change. It is in English, apart from values such as the organization's ID. Null when there is none for this organization.

  - `display_name: string`

    The control's display name, in English.

  - `rating: "descriptive" or "failed" or "not_attested" or "passed"`

    The control's overall result, which follows from `status`. More values can be added; treat an unknown value as not passed.

    - `"descriptive"`

      Descriptive: not rated, which includes controls that do not apply or could not be read.

    - `"failed"`

      Failed. A control can have this rating while the Security posture page shows it as Passed, because of an attestation that this endpoint does not return.

    - `"not_attested"`

      Not attested: a manual control with no attestation in effect.

    - `"passed"`

      Passed. This includes a control with an accepted risk in effect, whether automatic or manual.

  - `section: "capabilities" or "chats_desktop_mdm" or "claude_code_admin_console" or 7 more`

    The section that this control belongs to. More values can be added; treat an unknown one as a section of its own.

    - `"capabilities"`

      Capabilities

    - `"chats_desktop_mdm"`

      Chats: desktop device management

    - `"claude_code_admin_console"`

      Claude Code: admin console

    - `"claude_code_managed_settings"`

      Claude Code: managed settings

    - `"connectors_integrations"`

      Connectors and integrations

    - `"cowork_admin_console"`

      Cowork: admin console

    - `"cowork_desktop_mdm"`

      Cowork: desktop device management

    - `"data_privacy"`

      Data and privacy

    - `"healthy_adoption"`

      Healthy adoption

    - `"identity_access"`

      Identity and access

  - `setting_name: string or null`

    The `name` of the entry in the organization's effective settings that this control reads. Null when it reads no such entry.

  - `status: "attestation_not_enabled" or "attested_accepted_risk" or "attested_completed" or 10 more`

    Why the control has its rating. A manual control is one that only a person can check. An automatic control reads a value from the organization, usually one of its settings; some automatic controls are checked against a recommended value. The recommended values are those of the standard profile, under which every organization is rated. More values can be added; count a control with an unknown status by its `rating`.

    - `"attestation_not_enabled"`

      A manual control that nobody in the organization can attest to.

    - `"attested_accepted_risk"`

      A manual control attested as Accepted risk, with the attestation in effect.

    - `"attested_completed"`

      A manual control attested as Completed, with the attestation in effect.

    - `"descriptive"`

      The control is reported for information only.

    - `"exceeds_baseline"`

      The current value is stricter than the recommended value.

    - `"failed"`

      The current value does not meet the recommended value. An attestation that this endpoint does not return can also give a control this status.

    - `"failed_check_accepted_risk"`

      The automatic check fails, and an accepted risk is in effect.

    - `"matches_profile"`

      The current value equals the recommended value.

    - `"not_applicable"`

      The control does not apply to the organization.

    - `"not_attested"`

      A manual control that can be attested to, with no attestation in effect.

    - `"not_evaluated"`

      The setting behind the control, or another setting that decides whether the control applies, could not be read.

    - `"passed"`

      The current value meets the recommended value.

    - `"review"`

      The current value is looser than the recommended value.

- `evaluated_at: string`

  The time at which every control was evaluated.

  format: date-time

- `organization_id: string`

  The organization's UUID.
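
Several of the fields above can gain new values, and each one states how to read an unknown value. A minimal sketch of the fallbacks for `comments_status`, `state` and `rating`, assuming a parsed response; the helper names are hypothetical.

```python
from typing import Optional

# The comments_status values listed on this page.
KNOWN_COMMENTS_STATUSES = {
    "available",
    "not_enabled",
    "not_permitted",
    "requires_organization_key",
    "unavailable",
}


def effective_comments_status(value: str) -> str:
    """Hypothetical helper: an unknown value is read as "unavailable"."""
    return value if value in KNOWN_COMMENTS_STATUSES else "unavailable"


def attestation_in_effect(attestation: Optional[dict]) -> bool:
    """Hypothetical helper: only "in_force" counts as in effect."""
    # False for a null attestation does not prove that nobody has attested.
    return attestation is not None and attestation["state"] == "in_force"


def is_passed(control: dict) -> bool:
    """Hypothetical helper: any rating other than "passed" is not a pass."""
    return control["rating"] == "passed"
```

Testing for the one positive value (`in_force`, `passed`) rather than listing the negative ones means that a newly added value falls on the cautious side without a code change.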

### Example

```bash
curl https://api.anthropic.com/v1/compliance/organizations/$ORGANIZATION_ID/security_posture \
    -H 'anthropic-version: 2026-10-21' \
    -H "Authorization: Bearer $ANTHROPIC_COMPLIANCE_API_KEY"
```
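
The same request can be sketched with the Python standard library. The URL and headers are taken from the curl command above; the function names, the UUID check and the 60-second timeout are assumptions.

```python
import json
import urllib.request
import uuid

BASE_URL = "https://api.anthropic.com"


def build_request(organization_id: str, api_key: str) -> urllib.request.Request:
    """Hypothetical helper: build the GET request without sending it."""
    # Assumption: reject a malformed UUID locally; uuid.UUID raises ValueError.
    uuid.UUID(organization_id)
    # No query string is added, because any query parameter returns 400.
    url = f"{BASE_URL}/v1/compliance/organizations/{organization_id}/security_posture"
    headers = {
        "anthropic-version": "2026-10-21",
        "Authorization": f"Bearer {api_key}",
    }
    return urllib.request.Request(url, headers=headers, method="GET")


def get_security_posture(organization_id: str, api_key: str) -> dict:
    """Hypothetical helper: send the request and parse the JSON body."""
    request = build_request(organization_id, api_key)
    # urlopen raises urllib.error.HTTPError for error statuses such as 404 or 503.
    with urllib.request.urlopen(request, timeout=60) as response:  # Assumed timeout.
        return json.load(response)
```

With the environment variables from the curl command, a call could look like `get_security_posture(os.environ["ORGANIZATION_ID"], os.environ["ANTHROPIC_COMPLIANCE_API_KEY"])` after `import os`.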

#### Response (200)

```json
{
  "comments_status": "not_enabled",
  "controls": [
    {
      "id": "sso_enabled",
      "attestation": {
        "attested_at": "2025-03-12T18:22:41.123456Z",
        "attested_by": {
          "type": "user_actor",
          "user_id": "user_01WxYzAbCdEfGhJkMnPqRsTu"
        },
        "comment": null,
        "state": "in_force"
      },
      "current_value": "On",
      "desired_state": "On",
      "display_name": "Single sign-on (SSO)",
      "rating": "passed",
      "section": "identity_access",
      "setting_name": "sso_enabled",
      "status": "passed"
    }
  ],
  "evaluated_at": "2025-03-12T18:22:41.123456Z",
  "organization_id": "a1b2c3d4-e5f6-4789-a012-3456789abcde",
  "type": "security_posture"
}
```
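
One way to consume a response like this is to count ratings per section. Because a `passed` rating also covers accepted risks, this sketch lists those controls separately. The `summarize` function and its output shape are hypothetical, and the sample is trimmed from the response above.

```python
from collections import Counter, defaultdict

# Statuses under which an accepted risk is in effect.
ACCEPTED_RISK_STATUSES = {"attested_accepted_risk", "failed_check_accepted_risk"}


def summarize(posture: dict) -> dict:
    """Hypothetical helper: rating counts per section, plus accepted risks."""
    by_section = defaultdict(Counter)
    accepted_risk = []
    for control in posture["controls"]:
        # An unknown section becomes its own key, and an unknown status is
        # still counted, because the count uses the rating.
        by_section[control["section"]][control["rating"]] += 1
        if control["status"] in ACCEPTED_RISK_STATUSES:
            accepted_risk.append(control["id"])
    return {
        "by_section": {name: dict(counts) for name, counts in by_section.items()},
        "accepted_risk": accepted_risk,
    }


# Only the fields that summarize() reads, taken from the sample response.
sample = {
    "controls": [
        {
            "id": "sso_enabled",
            "rating": "passed",
            "section": "identity_access",
            "status": "passed",
        }
    ]
}
print(summarize(sample))
# {'by_section': {'identity_access': {'passed': 1}}, 'accepted_risk': []}
```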

## Domain types

### Security Posture Retrieve Response

- `SecurityPostureRetrieveResponse object`

  An organization's security controls and their results at one moment.

  - `type: "security_posture"`

    Always `security_posture`.

  - `comments_status: "available" or "not_enabled" or "not_permitted" or 2 more`

    Whether attestation comments were read. More values can be added; treat an unknown value as `unavailable`.

    - `"available"`

      Comments were read, so a null `comment` means that there is none, or that the attestation was saved moments ago.

    - `"not_enabled"`

      This endpoint does not return comments for the organization, so every `comment` is null.

    - `"not_permitted"`

      The API key holds neither `read:compliance_user_data` nor `read:org_audit`, so every `comment` and every `attested_by` is null.

    - `"requires_organization_key"`

      The API key was not created in the organization, for example because it was created for the parent organization, so no comment is read and every `comment` is null. `attested_by` is returned just as it would be to a key created in the organization. This value does not indicate whether this endpoint returns comments for the organization. Retrying does not help: only a key created in the organization can read its comments.

    - `"unavailable"`

      Comments could not be read for this response. A later request may succeed, but some causes persist, for example when the organization's customer-managed encryption key cannot be used.

  - `controls: array of object`

    The organization's controls. The list is never empty. A control can be absent from the list, for example when it covers a feature that the organization cannot have, so a missing control is not a pass.

    - `id: string`

      The control's identifier, which is the same for every organization and never changes.

    - `attestation: object or null`

      The attestation of this control. It is still returned after it stops being in effect; see its `state`. Null when nobody has attested, when attestations of this kind are not enabled for the organization, or when the status is `descriptive`, `not_applicable` or `not_evaluated`. It is also null when the attestation stored for the control is of a kind that this endpoint does not return, so null does not prove that nobody has attested.

      - `attested_at: string`

        When the attestation was made.

        format: date-time

      - `attested_by: object or null`

        Who made the attestation. Null when the response's `comments_status` is `not_permitted`, when showing who attested is not enabled for the organization, when the person's account has been deleted, or while Anthropic withholds who attested for all organizations.

        - `type: "user_actor"`

          Always `user_actor`.

        - `user_id: string`

          User identifier (tagged ID, prefixed `user_`).

      - `comment: string or null`

        The comment saved with the attestation, at most 2,000 characters long. It is the text as last saved, which can include words that an earlier administrator wrote. Null if there is no comment, or if the response's `comments_status` is not `available`.

      - `state: "check_passing" or "in_force" or "review_due" or "setting_changed" or null`

        Whether the attestation is still in effect. The type allows null, but the API does not send it. More values can be added; treat an unknown value as not in effect.

        - `"check_passing"`

          Not in effect: the automatic check passes.

        - `"in_force"`

          The attestation is in effect.

        - `"review_due"`

          Not in effect: the attestation has reached its end date, also called its review date, so it is due for review.

        - `"setting_changed"`

          Not in effect: the automatic check fails, either on a different value from the one whose risk was accepted, or after the accepted risk was recorded as ended.

    - `current_value: string or null`

      The value read for the control, as display text whose wording can change. It is in English, apart from values taken from the organization's settings, such as its allowed email domains. A list names only the entries that this endpoint recognizes, followed by the number of other entries, if any. Null for a manual control, when the status is `not_evaluated`, or when the status is `not_applicable` because the control applies only when another setting has a certain value.

    - `desired_state: string or null`

      The recommended value, as display text whose wording can change. It is in English, apart from values such as the organization's ID. Null when there is none for this organization.

    - `display_name: string`

      The control's display name, in English.

    - `rating: "descriptive" or "failed" or "not_attested" or "passed"`

      The control's overall result, which follows from `status`. More values can be added; treat an unknown value as not passed.

      - `"descriptive"`

        Descriptive: not rated, which includes controls that do not apply or could not be read.

      - `"failed"`

        Failed. A control can have this rating while the Security posture page shows it as Passed, because of an attestation that this endpoint does not return.

      - `"not_attested"`

        Not attested: a manual control with no attestation in effect.

      - `"passed"`

        Passed. This includes a control with an accepted risk in effect, whether automatic or manual.

    - `section: "capabilities" or "chats_desktop_mdm" or "claude_code_admin_console" or 7 more`

      The section that this control belongs to. More values can be added; treat an unknown one as a section of its own.

      - `"capabilities"`

        Capabilities

      - `"chats_desktop_mdm"`

        Chats: desktop device management

      - `"claude_code_admin_console"`

        Claude Code: admin console

      - `"claude_code_managed_settings"`

        Claude Code: managed settings

      - `"connectors_integrations"`

        Connectors and integrations

      - `"cowork_admin_console"`

        Cowork: admin console

      - `"cowork_desktop_mdm"`

        Cowork: desktop device management

      - `"data_privacy"`

        Data and privacy

      - `"healthy_adoption"`

        Healthy adoption

      - `"identity_access"`

        Identity and access

    - `setting_name: string or null`

      The `name` of the entry in the organization's effective settings that this control reads. Null when it reads no such entry.

    - `status: "attestation_not_enabled" or "attested_accepted_risk" or "attested_completed" or 10 more`

      Why the control has its rating. A manual control is one that only a person can check. An automatic control reads a value from the organization, usually one of its settings; some automatic controls are checked against a recommended value. The recommended values are those of the standard profile, under which every organization is rated. More values can be added; count a control with an unknown status by its `rating`.

      - `"attestation_not_enabled"`

        A manual control that nobody in the organization can attest to.

      - `"attested_accepted_risk"`

        A manual control attested as Accepted risk, with the attestation in effect.

      - `"attested_completed"`

        A manual control attested as Completed, with the attestation in effect.

      - `"descriptive"`

        The control is reported for information only.

      - `"exceeds_baseline"`

        The current value is stricter than the recommended value.

      - `"failed"`

        The current value does not meet the recommended value. An attestation that this endpoint does not return can also give a control this status.

      - `"failed_check_accepted_risk"`

        The automatic check fails, and an accepted risk is in effect.

      - `"matches_profile"`

        The current value equals the recommended value.

      - `"not_applicable"`

        The control does not apply to the organization.

      - `"not_attested"`

        A manual control that can be attested to, with no attestation in effect.

      - `"not_evaluated"`

        The setting behind the control, or another setting that decides whether the control applies, could not be read.

      - `"passed"`

        The current value meets the recommended value.

      - `"review"`

        The current value is looser than the recommended value.

  - `evaluated_at: string`

    The time at which every control was evaluated.

    format: date-time

  - `organization_id: string`

    The organization's UUID.
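
A client could model part of this type as follows. This is a sketch, not an official SDK type: the class and function names are hypothetical, and only a subset of the fields is kept. Fields that can gain new values stay plain strings, so that an unknown value does not break parsing.

```python
from dataclasses import dataclass
from datetime import datetime
from typing import Optional


def parse_time(value: str) -> datetime:
    """Hypothetical helper: parse a date-time like the one in the sample response."""
    # fromisoformat() accepts a trailing "Z" only from Python 3.11.
    return datetime.fromisoformat(value.replace("Z", "+00:00"))


@dataclass
class Attestation:  # Hypothetical client-side type.
    attested_at: datetime
    attested_by_user_id: Optional[str]  # None when attested_by is null.
    comment: Optional[str]
    state: Optional[str]


@dataclass
class Control:  # Hypothetical client-side type.
    id: str
    rating: str
    status: str
    section: str
    attestation: Optional[Attestation]


def parse_control(raw: dict) -> Control:
    """Hypothetical helper: convert one entry of `controls` to a Control."""
    attestation = None
    raw_attestation = raw["attestation"]
    if raw_attestation is not None:
        actor = raw_attestation["attested_by"]
        attestation = Attestation(
            attested_at=parse_time(raw_attestation["attested_at"]),
            attested_by_user_id=actor["user_id"] if actor is not None else None,
            comment=raw_attestation["comment"],
            state=raw_attestation["state"],
        )
    return Control(
        id=raw["id"],
        rating=raw["rating"],
        status=raw["status"],
        section=raw["section"],
        attestation=attestation,
    )
```

`current_value` and `desired_state` are left out on purpose: their wording can change, so logic is better based on `id`, `rating` and `status`.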