---
title: Sessions
url: https://platform.claude.com/docs/en/api/compliance/apps/sessions
---

# Sessions

## Sessions › Local

### List local sessions

**GET** `/v1/compliance/apps/sessions/local`

List local sessions across the organizations the key may read.

Results are ordered by `created_at` descending. Pagination is
forward-only via `next_page`; there is no reverse cursor.
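
A minimal sketch of a forward-only walk over every page, assuming `curl` and `jq` are installed and the key is in `ANTHROPIC_COMPLIANCE_API_KEY`. The function name `list_local_sessions` is hypothetical.

```bash
# Hypothetical helper: print every local session as one compact JSON line.
# Assumes curl and jq are installed.
list_local_sessions() {
  local page="" body
  while :; do
    # Send `page` only after the first request, passing the cursor back unmodified.
    body=$(curl -fsS -G "https://api.anthropic.com/v1/compliance/apps/sessions/local" \
      -H 'anthropic-version: 2026-10-21' \
      -H "Authorization: Bearer $ANTHROPIC_COMPLIANCE_API_KEY" \
      --data-urlencode "limit=500" \
      ${page:+--data-urlencode "page=$page"}) || return 1
    printf '%s\n' "$body" | jq -c '.data[]'
    # A null next_page becomes an empty string and ends the walk.
    page=$(printf '%s\n' "$body" | jq -r '.next_page // empty')
    [ -n "$page" ] || break
  done
}
```

Because there is no reverse cursor, revisiting an earlier page means starting the walk again.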

#### Query parameters

- `created_at: optional object`

  - `gt: optional string`

    Only return sessions whose first inference call is strictly after this time (RFC 3339; a UTC offset is required).

    format: date-time

  - `gte: optional string`

    Only return sessions whose first inference call is at or after this time (RFC 3339; a UTC offset is required).

    format: date-time

  - `lt: optional string`

    Only return sessions whose first inference call is strictly before this time (RFC 3339; a UTC offset is required).

    format: date-time

  - `lte: optional string`

    Only return sessions whose first inference call is at or before this time (RFC 3339; a UTC offset is required).

    format: date-time

- `limit: optional number`

  Maximum results (default: 100, max: 500)

  default: 100, minimum: 1, maximum: 500

- `page: optional string`

  Opaque pagination token from a previous response's `next_page` field. Pass it to retrieve the next page of results. Do not parse or interpret its contents; the format may change without notice.

- `updated_at: optional object`

  - `gte: optional string`

    Only return sessions whose last inference call is at or after this time (RFC 3339; a UTC offset is required). Combines with the `created_at` filters and does not change the ordering or pagination. Use it to poll for sessions that have been active since a previous pass: later activity can only add a session to the result, never remove it.

    format: date-time
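
The time filters above can be combined in one request. This is a minimal sketch that fetches the first page only; the function name `local_sessions_active_since` and its arguments are hypothetical. It URL-encodes the timestamps because a raw `+` in a UTC offset is commonly decoded as a space in query strings.

```bash
# Hypothetical helper: first page of sessions active at or after $1,
# optionally limited to sessions whose first call is at or after $2.
local_sessions_active_since() {
  local since="$1" created_from="${2:-}"
  # --data-urlencode escapes the value, so offsets such as +02:00 survive.
  curl -fsS -G "https://api.anthropic.com/v1/compliance/apps/sessions/local" \
    -H 'anthropic-version: 2026-10-21' \
    -H "Authorization: Bearer $ANTHROPIC_COMPLIANCE_API_KEY" \
    --data-urlencode "updated_at.gte=$since" \
    ${created_from:+--data-urlencode "created_at.gte=$created_from"}
}
```

For example, `local_sessions_active_since 2026-07-09T00:00:00+02:00` requests sessions active since that time, still ordered by `created_at` descending.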

#### Headers

- `"anthropic-version": string`

  The version of the Claude API to use. Send an available version on every request. A request that sends any other value, including an empty one, returns a 400 error. This endpoint treats a request that omits this header as version `2023-06-01`; some other Compliance API endpoints return a 400 error instead.

  See [API versions](https://platform.claude.com/docs/en/api/versioning?sdk=http) for the available versions.

- `"x-api-key": optional string`

#### Returns

- `data: array of object`

  Page of local sessions, ordered by `created_at` descending; ties are broken by a fixed server-side order. `updated_at` never participates in the ordering; the `updated_at.gte` query parameter filters on it without changing the order or the pagination cursor.

  - `type: "compliance_local_session"`

    default: compliance_local_session

  - `id: string`

    Local session identifier, prefixed `clls_`. Unique within the parent organization. Treat as an opaque string; the format may change without notice.

  - `created_at: string`

    Timestamp of the session's first retained inference call (RFC 3339, UTC). When a session's activity spans the child organization's retention boundary, calls older than the boundary are no longer reflected, so this value is the timestamp of the earliest retained call: always strictly after the boundary, never the boundary itself.

    format: date-time

  - `organization_uuid: string`

    UUID of the child organization the session belongs to

  - `product_surface: string or null`

    The product the session ran in: `cowork` (Cowork in Claude Desktop on the user's machine); `claude_code` (Claude Code); `claude_science` (Claude Science); `claude_in_chrome` (the Claude in Chrome browser extension's built-in chat); `office_agents/excel`, `office_agents/powerpoint`, `office_agents/word` or `office_agents/outlook` (Claude for Microsoft 365, by app); `office_agents/google_docs`, `office_agents/google_sheets` or `office_agents/google_slides` (the Claude add-ins for Google Docs, Google Sheets, and Google Slides, by app); or `office_agents` alone (Claude for Microsoft 365 or one of the Google add-ins, app not identified). New values appear as coverage expands; treat unrecognized values as opaque. `null` when the surface was not recorded.

  - `tags: map[string]`

    The tags sent with the session's latest retained inference call, as a map from tag key to tag value. A tag change appears after the session's next call. Empty when that call had no tags (such as a call made in a project) or when the organization's tags aren't served.

  - `truncated: boolean`

    True when the session has more inference calls than the service can return for one session (100,000). The messages endpoint then returns only the session's earliest calls, up to that many, and ends before the session does; `updated_at` is a lower bound on the latest call and can differ between the list and retrieve endpoints. False for every session within that bound.

    default: false

  - `updated_at: string`

    Timestamp of the session's last retained inference call (RFC 3339, UTC). Always at or after `created_at`. When a session's activity spans the child organization's retention boundary, calls older than the boundary are no longer reflected, but because retention removes only the oldest calls, this value (unlike `created_at`) is unaffected until the entire session has aged out. On the list endpoint this value is a lower bound: for a session still active at a page boundary or at the upper end of a `created_at` window, it can momentarily lag the session's true last activity. Unless the session is `truncated`, retrieving the session or its messages reflects the exact latest retained call.

    format: date-time

  - `user: object`

    The authenticated user at the time of the session. Always set; `user.id` is always populated. `user.email_address` is null when the user's account has been deleted or the user is no longer a member of an organization the key may read.

    - `id: string`

      User identifier (tagged ID, prefixed `user_`). Always set, so attribution survives after the user's account is deleted or the user leaves the organizations the key may read.

    - `email_address: string or null`

      User's email address. Null when the user's account has been deleted or the user is no longer a member of an organization the key may read. The messages endpoint does not resolve email addresses; this field is always null there.

  - `workspace_id: string or null`

    Workspace identifier (tagged ID, prefixed `wrkspc_`). Null for sessions not attributed to a workspace.

- `next_page: string or null`

  Opaque pagination cursor (prefixed `page_`) for the next page. Null when there is no further page. Treat as an opaque string; the format may change without notice.
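
Several of these fields can be null, so a consumer needs fallbacks. One possible sketch with `jq` follows; the function name `summarize_sessions` and the labels `unrecorded`, `truncated`, and `complete` are illustrative choices, not API values.

```bash
# Hypothetical helper: read one list response on stdin and print
# tab-separated rows of session id, user, surface, and completeness.
summarize_sessions() {
  jq -r '.data[] | [
      .id,
      # email_address can be null, but user.id is always populated
      (.user.email_address // .user.id),
      # unrecognized surfaces pass through unchanged; null gets a label
      (.product_surface // "unrecorded"),
      (if .truncated then "truncated" else "complete" end)
    ] | @tsv'
}
```

Falling back to `user.id` keeps attribution intact after an account is deleted.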

#### Example

```bash
curl https://api.anthropic.com/v1/compliance/apps/sessions/local \
    -H 'anthropic-version: 2026-10-21' \
    -H "Authorization: Bearer $ANTHROPIC_COMPLIANCE_API_KEY"
```

##### Response (200)

```json
{
  "data": [
    {
      "type": "compliance_local_session",
      "id": "clls_eyJ2IjoxLCJvIjoiOWEx…",
      "organization_uuid": "9a1e0000-0000-0000-0000-000000000000",
      "workspace_id": "wrkspc_01SvYKoWVRVHoEbwESNvzYdR",
      "user": {
        "id": "user_01GpKpLmNoPqRsTuVwXyZaBc",
        "email_address": "engineer@example.com"
      },
      "product_surface": "cowork",
      "tags": {},
      "truncated": false,
      "created_at": "2026-07-09T14:02:11Z",
      "updated_at": "2026-07-09T15:47:33Z"
    }
  ],
  "next_page": null
}
```

### Retrieve a local session

**GET** `/v1/compliance/apps/sessions/local/{local_session_id}`

Retrieve one local session.

The response is the same session object the list endpoint returns,
with `user.email_address` resolved the same way. Retention is
enforced when the response is served: a session whose every
inference call has aged out returns 404.
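
Because a session that was listed earlier can age out before it is retrieved, a caller may want to treat 404 separately from other failures. A minimal sketch, where the function name `get_local_session` and the return code `2` are hypothetical:

```bash
# Hypothetical helper: print the session on 200, return 2 on 404, 1 otherwise.
get_local_session() {
  local response code
  # -w appends the HTTP status code on its own final line.
  response=$(curl -sS -w '\n%{http_code}' \
    "https://api.anthropic.com/v1/compliance/apps/sessions/local/$1" \
    -H 'anthropic-version: 2026-10-21' \
    -H "Authorization: Bearer $ANTHROPIC_COMPLIANCE_API_KEY") || return 1
  code=$(printf '%s\n' "$response" | tail -n 1)
  case "$code" in
    200) printf '%s\n' "$response" | sed '$d' ;;  # drop the status line
    404) echo "session $1 returned 404; it may have aged out" >&2; return 2 ;;
    *)   echo "unexpected status $code" >&2; return 1 ;;
  esac
}
```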

#### Path parameters

- `local_session_id: string`

#### Headers

- `"anthropic-version": string`

  The version of the Claude API to use. Send an available version on every request. A request that sends any other value, including an empty one, returns a 400 error. This endpoint treats a request that omits this header as version `2023-06-01`; some other Compliance API endpoints return a 400 error instead.

  See [API versions](https://platform.claude.com/docs/en/api/versioning?sdk=http) for the available versions.

- `"x-api-key": optional string`

#### Returns

- `type: "compliance_local_session"`

  default: compliance_local_session

- `id: string`

  Local session identifier, prefixed `clls_`. Unique within the parent organization. Treat as an opaque string; the format may change without notice.

- `created_at: string`

  Timestamp of the session's first retained inference call (RFC 3339, UTC). When a session's activity spans the child organization's retention boundary, calls older than the boundary are no longer reflected, so this value is the timestamp of the earliest retained call: always strictly after the boundary, never the boundary itself.

  format: date-time

- `organization_uuid: string`

  UUID of the child organization the session belongs to

- `product_surface: string or null`

  The product the session ran in: `cowork` (Cowork in Claude Desktop on the user's machine); `claude_code` (Claude Code); `claude_science` (Claude Science); `claude_in_chrome` (the Claude in Chrome browser extension's built-in chat); `office_agents/excel`, `office_agents/powerpoint`, `office_agents/word` or `office_agents/outlook` (Claude for Microsoft 365, by app); `office_agents/google_docs`, `office_agents/google_sheets` or `office_agents/google_slides` (the Claude add-ins for Google Docs, Google Sheets, and Google Slides, by app); or `office_agents` alone (Claude for Microsoft 365 or one of the Google add-ins, app not identified). New values appear as coverage expands; treat unrecognized values as opaque. `null` when the surface was not recorded.

- `tags: map[string]`

  The tags sent with the session's latest retained inference call, as a map from tag key to tag value. A tag change appears after the session's next call. Empty when that call had no tags (such as a call made in a project) or when the organization's tags aren't served.

- `truncated: boolean`

  True when the session has more inference calls than the service can return for one session (100,000). The messages endpoint then returns only the session's earliest calls, up to that many, and ends before the session does; `updated_at` is a lower bound on the latest call and can differ between the list and retrieve endpoints. False for every session within that bound.

  default: false

- `updated_at: string`

  Timestamp of the session's last retained inference call (RFC 3339, UTC). Always at or after `created_at`. When a session's activity spans the child organization's retention boundary, calls older than the boundary are no longer reflected, but because retention removes only the oldest calls, this value (unlike `created_at`) is unaffected until the entire session has aged out. On the list endpoint this value is a lower bound: for a session still active at a page boundary or at the upper end of a `created_at` window, it can momentarily lag the session's true last activity. Unless the session is `truncated`, retrieving the session or its messages reflects the exact latest retained call.

  format: date-time

- `user: object`

  The authenticated user at the time of the session. Always set; `user.id` is always populated. `user.email_address` is null when the user's account has been deleted or the user is no longer a member of an organization the key may read.

  - `id: string`

    User identifier (tagged ID, prefixed `user_`). Always set, so attribution survives after the user's account is deleted or the user leaves the organizations the key may read.

  - `email_address: string or null`

    User's email address. Null when the user's account has been deleted or the user is no longer a member of an organization the key may read. The messages endpoint does not resolve email addresses; this field is always null there.

- `workspace_id: string or null`

  Workspace identifier (tagged ID, prefixed `wrkspc_`). Null for sessions not attributed to a workspace.

#### Example

```bash
curl "https://api.anthropic.com/v1/compliance/apps/sessions/local/$LOCAL_SESSION_ID" \
    -H 'anthropic-version: 2026-10-21' \
    -H "Authorization: Bearer $ANTHROPIC_COMPLIANCE_API_KEY"
```

##### Response (200)

```json
{
  "type": "compliance_local_session",
  "id": "clls_eyJ2IjoxLCJvIjoiOWEx…",
  "organization_uuid": "9a1e0000-0000-0000-0000-000000000000",
  "workspace_id": "wrkspc_01SvYKoWVRVHoEbwESNvzYdR",
  "user": {
    "id": "user_01GpKpLmNoPqRsTuVwXyZaBc",
    "email_address": "engineer@example.com"
  },
  "product_surface": "cowork",
  "tags": {},
  "truncated": false,
  "created_at": "2026-07-09T14:02:11Z",
  "updated_at": "2026-07-09T15:47:33Z"
}
```

## Sessions › Local › Messages

### Retrieve local session messages

**GET** `/v1/compliance/apps/sessions/local/{local_session_id}/messages`

Read one local session's transcript, oldest-first by default.

Retention is enforced at read time: turns at or before the child
organization's retention boundary are never returned. A session
that straddles the boundary carries one leading
`content_unavailable` placeholder (`reason: "retention_elapsed"`)
in their place. The boundary is pinned on the first page of a paginated
walk and honored for 24 hours. A cursor older than that is rejected with
an explicit 400; restart the walk to read under the current boundary.
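
A job that saves its cursor between runs can check the cursor's age before reusing it. This sketch assumes the 24 hours are counted from when the first page was fetched, and adds an arbitrary 10-minute safety margin; `resume_cursor` and its arguments are hypothetical.

```bash
# Hypothetical helper: print the saved cursor ($1) if it is probably still valid.
# $2 is the Unix time the first page was fetched; $3 optionally overrides "now".
resume_cursor() {
  local cursor="$1" walk_started="$2" now="${3:-$(date +%s)}"
  # Assumption: 24 hours from the first page, minus a 10-minute margin.
  local max_age=$((24 * 60 * 60 - 600))
  if [ $((now - walk_started)) -lt "$max_age" ]; then
    printf '%s\n' "$cursor"
  else
    return 1  # too old: restart the walk without `page`
  fi
}
```

The check only avoids a wasted request; the server's 400 remains the authoritative signal.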

On a very large session, some pages are too large to read and return a
400; retrying does not help. If the request used `order=desc`, read the
session oldest first from its first page instead (omit `order` and
`page`, then follow `next_page`). Rarely, an oldest-first page returns
this 400 too; contact Anthropic support and quote the `request-id`
response header.
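
The fallback can be sketched as follows, assuming `curl` and `jq`. The helpers `fetch_messages` and `read_transcript` and the return code `4` are hypothetical, and the sketch treats every 400 alike rather than inspecting the error body.

```bash
# Hypothetical helper: print all messages of session $1; $2 is "desc" or empty.
# Returns 4 on any 400 (assumption: the cause is not inspected).
fetch_messages() {
  local id="$1" order="$2" page="" response code body
  while :; do
    response=$(curl -sS -G -w '\n%{http_code}' \
      "https://api.anthropic.com/v1/compliance/apps/sessions/local/$id/messages" \
      -H 'anthropic-version: 2026-10-21' \
      -H "Authorization: Bearer $ANTHROPIC_COMPLIANCE_API_KEY" \
      ${order:+--data-urlencode "order=$order"} \
      ${page:+--data-urlencode "page=$page"}) || return 1
    code=$(printf '%s\n' "$response" | tail -n 1)
    body=$(printf '%s\n' "$response" | sed '$d')
    if [ "$code" = 400 ]; then return 4; fi
    [ "$code" = 200 ] || return 1
    printf '%s\n' "$body" | jq -c '.data[]'
    page=$(printf '%s\n' "$body" | jq -r '.next_page // empty')
    [ -n "$page" ] || return 0
  done
}

# Hypothetical helper: try newest-first, then restart oldest-first on a 400.
read_transcript() {
  local out rc=0
  out=$(fetch_messages "$1" desc) || rc=$?
  if [ "$rc" -eq 4 ]; then
    rc=0
    # Discard the partial output and omit both `order` and `page`.
    out=$(fetch_messages "$1" "") || rc=$?
  fi
  [ "$rc" -eq 0 ] || return "$rc"
  printf '%s\n' "$out"
}
```

Output is buffered so that a failed `desc` walk never mixes with the restarted one. After a fallback, the messages arrive oldest first.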

#### Path parameters

- `local_session_id: string`

#### Query parameters

- `limit: optional number`

  Maximum results (default: 100, max: 1000)

  default: 100, minimum: 1, maximum: 1000

- `order: optional "asc" or "desc"`

  Sort direction. `asc` (oldest-first, default) or `desc`. On very large sessions some pages are too large to read and return a 400, far more often with `desc`; read those sessions with `asc`, starting again from the first page.

  default: asc

  - `"asc"`

  - `"desc"`

- `page: optional string`

  Opaque pagination token from a previous response's `next_page` field. Pass it to retrieve the next page of results. Do not parse or interpret its contents; the format may change without notice.

- `tool_result_max_bytes: optional number`

  Truncate each text item inside a tool result to at most this many bytes (cut on a code-point boundary). Pass `-1` to request the server maximum (approximately 1 MiB); larger values are clamped to it. `0` is not a valid value.

  default: 10000, minimum: -1, maximum: 2147483647

- `tool_use_input_max_bytes: optional number`

  Truncate each tool-use input to at most this many bytes (cut on a code-point boundary so the result is valid UTF-8). Pass `-1` to request the server maximum (approximately 1 MiB); larger values are clamped to it. `0` is not a valid value.

  default: 10000, minimum: -1, maximum: 2147483647
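
A minimal sketch of setting both truncation limits at once, rejecting the values the parameters above rule out. The function name `fetch_messages_page` is hypothetical, and using one limit for both parameters is a simplification.

```bash
# Hypothetical helper: first page of messages for session $1, with both
# tool truncation limits set to $2 (default 10000; -1 requests the server maximum).
fetch_messages_page() {
  local id="$1" max_bytes="${2:-10000}"
  # 0 is invalid and the minimum is -1, so fail before sending the request.
  if [ "$max_bytes" -eq 0 ] || [ "$max_bytes" -lt -1 ]; then
    echo "max_bytes must be -1 or a positive integer" >&2
    return 2
  fi
  curl -fsS -G \
    "https://api.anthropic.com/v1/compliance/apps/sessions/local/$id/messages" \
    -H 'anthropic-version: 2026-10-21' \
    -H "Authorization: Bearer $ANTHROPIC_COMPLIANCE_API_KEY" \
    --data-urlencode "tool_result_max_bytes=$max_bytes" \
    --data-urlencode "tool_use_input_max_bytes=$max_bytes"
}
```

Even with `-1`, content above the server maximum is still shortened, so check each block's `truncated` flag.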

#### Headers

- `"anthropic-version": string`

  The version of the Claude API to use. Send an available version on every request. A request that sends any other value, including an empty one, returns a 400 error. This endpoint treats a request that omits this header as version `2023-06-01`; some other Compliance API endpoints return a 400 error instead.

  See [API versions](https://platform.claude.com/docs/en/api/versioning?sdk=http) for the available versions.

- `"x-api-key": optional string`

#### Returns

- `data: array of object`

  Transcript turns for this page, in call order: oldest call first by default, newest call first with `order=desc`. The messages of one call carry the call's timestamp and follow each other in transcript order; a page boundary can fall between them.

  - `type: "compliance_local_session_message"`

    default: compliance_local_session_message

  - `id: string`

    Message identifier, prefixed `clsm_`. Stable for as long as the message's turn is retained: identifiers of retained turns do not change as older turns age out of the organization's retention period. The `retention_elapsed` placeholder's identifier is distinct from every retained turn's and changes only when further turns age out.

  - `content: array of Text or ToolUse or ToolResult`

    Content blocks within the message, discriminated on `type` (`text`, `tool_use`, or `tool_result`). These are the same discriminator values as the claude.ai chat-messages endpoint, but the tool variants omit `integration_name` and `mcp_server_url`, and `text` carries `truncated`. Empty when `provenance.type` is `content_unavailable`.

    Extended-thinking content is never included. The request's `system` field is never included; a presence-only marker message is emitted when it was set. The request's `tools[]` definitions are never included as transcript messages. Project-level instructions (such as CLAUDE.md files) are included and appear in the message stream as a user-role context block.

    - `Text object`

      Text content block.

      - `type: "text"`

        default: text

      - `text: string`

        Text content from the user or the assistant

      - `truncated: boolean`

        True in any of these cases: `text` was shortened by the server's fixed per-string bound (approximately 1 MiB); ancillary content the block carried (such as citations) was omitted; the block stands in for a non-text block whose content is not shown; or the block is an explanatory marker the server inserted (its text enclosed in square brackets, e.g. prefacing client-asserted history). No request parameter raises the per-string bound.

        default: false

    - `ToolUse object`

      Tool invocation requested by the assistant.

      - `type: "tool_use"`

        default: tool_use

      - `id: string or null`

        Tool-use ID, e.g. `toolu_01AbC...`

      - `input: string`

        Arguments passed to the tool, as a JSON-encoded string. May be shortened (see the `truncated` field); a truncated value is cut mid-document and is not valid JSON.

      - `name: string`

        Name of the tool invoked

      - `truncated: boolean`

        True when `input` was shortened. Pass `tool_use_input_max_bytes=-1` to request the server maximum.

        default: false

    - `ToolResult object`

      Result returned by a tool invocation.

      - `type: "tool_result"`

        default: tool_result

      - `content: array of object`

        Text content returned by the tool. Non-text item types are omitted; the omission is signaled by `truncated` and by an in-band item-count marker.

        - `type: "text"`

          default: text

        - `text: string`

          Text returned by the tool

      - `is_error: boolean`

        True when the tool reported an error

      - `name: string`

        Name of the tool that produced this result

      - `tool_use_id: string or null`

        ID of the `tool_use` block this result responds to

      - `truncated: boolean`

        True when one or more text items in `content` were shortened or non-text items were omitted. Pass `tool_result_max_bytes=-1` to request the server maximum.

        default: false

  - `created_at: string`

    When the message was recorded (RFC 3339, UTC)

    format: date-time

  - `model: string or null`

    The model that served this assistant turn, as reported in the `model` field of the underlying Messages API response. Null on user messages and on any assistant message whose `provenance` is set: client-asserted history and synthetic markers were not produced by a model during this session, and for unavailable content the serving model is not known.

  - `provenance: ContentUnavailable or ClientAsserted or SyntheticMarker or null`

    Where this turn's content came from, discriminated on `type`. Null (the common case) means verified content: on an assistant message, content Claude produced during this session; on a user message, content the client sent in a user turn, not necessarily written by a person. `content_unavailable`: the turn's content cannot be returned and `content` is empty; `reason` says why. `client_asserted`: assistant content the client supplied as conversation history; `content` shows what the model received but its authorship is not verified; never on user-role messages. `synthetic_marker`: a transcript marker the endpoint generated rather than content either party sent during the session. Both `client_asserted` and `synthetic_marker` can result from normal request or client processing, not only client modification. Callers should tolerate unrecognized `type` values.

    - `ContentUnavailable object`

      The turn's content cannot be returned; `content` is empty.

      - `type: "content_unavailable"`

        default: content_unavailable

      - `reason: string`

        Why this turn's content cannot be returned. Callers should tolerate unrecognized values. Values include:

        - `not_captured`: the content was not captured for compliance retrieval.

        - `client_aborted`: the client closed the connection or canceled the request before the response completed, so the response was not captured for this turn. Any partial output already streamed to the client is not included. Assistant-role turns only.

        - `cmek_key_revoked`: the content is encrypted under the organization's customer-managed key and that key is unavailable.

        - `retention_elapsed`: the content lies past the organization's retention boundary. Set on the placeholder standing in for every pre-boundary turn.

        - `oversize`: the message exceeds the server's per-message size bound even after per-block truncation.

        - `not_yet_available`: the turn was recorded less than about four hours ago and storage did not return its content, for example because it has not arrived yet.

        The content of a `not_yet_available` turn is not guaranteed to arrive: a later read may return its content or a different reason, and a turn still missing after about four hours reads `not_captured`. To check again, read the session from its first page; a page cursor you already hold may not return this turn again. When the content arrives, its messages can have different `id`s from this placeholder.

        `not_captured` is not proof that no record was stored: content that the storage layer's access policies withhold also reads `not_captured`, or `not_yet_available` while the turn is recent.

    - `ClientAsserted object`

      Assistant content that the client supplied as conversation history
      rather than content Claude produced during this session. `content` shows
      what the model received, but its authorship is not verified; this can
      result from normal request or client processing, not only client
      modification. Never set on user-role messages.

      - `type: "client_asserted"`

        default: client_asserted

    - `SyntheticMarker object`

      A transcript marker generated by the endpoint rather than sent by
      either party during the session. Marker messages indicate that the
      prompt history diverged from what was captured, that the request's
      `system` field was present but is not shown, or that earlier turns
      that a request re-sent as history were withheld because they cannot
      be dated against the child organization's data-retention period
      (only for organizations with a finite retention period; the request's
      new user input after its last assistant turn is not affected). The
      marker's text names the cause. Markers that report a mismatch with
      captured history can result from normal request or client processing,
      not only client modification.

      - `type: "synthetic_marker"`

        default: synthetic_marker

  - `role: "assistant" or "user"`

    Message role (`user` or `assistant`)

    - `"assistant"`

    - `"user"`

- `next_page: string or null`

  Opaque pagination cursor (prefixed `page_`) for the next page. Null when there is no further page. Treat as an opaque string; the format may change without notice.

- `session: object`

  The local session the messages belong to. `user.email_address` is always null here because this endpoint does not resolve email addresses.

  - `type: "compliance_local_session"`

    default: compliance_local_session

  - `id: string`

    Local session identifier, prefixed `clls_`. Unique within the parent organization. Treat as an opaque string; the format may change without notice.

  - `created_at: string`

    Timestamp of the session's first retained inference call (RFC 3339, UTC). When a session's activity spans the child organization's retention boundary, calls older than the boundary are no longer reflected, so this value is the timestamp of the earliest retained call: always strictly after the boundary, never the boundary itself.

    format: date-time

  - `organization_uuid: string`

    UUID of the child organization the session belongs to

  - `product_surface: string or null`

    The product the session ran in: `cowork` (Cowork in Claude Desktop on the user's machine); `claude_code` (Claude Code); `claude_science` (Claude Science); `claude_in_chrome` (the Claude in Chrome browser extension's built-in chat); `office_agents/excel`, `office_agents/powerpoint`, `office_agents/word` or `office_agents/outlook` (Claude for Microsoft 365, by app); `office_agents/google_docs`, `office_agents/google_sheets` or `office_agents/google_slides` (the Claude add-ins for Google Docs, Google Sheets, and Google Slides, by app); or `office_agents` alone (Claude for Microsoft 365 or one of the Google add-ins, app not identified). New values appear as coverage expands; treat unrecognized values as opaque. `null` when the surface was not recorded.

  - `tags: map[string]`

    The tags sent with the session's latest retained inference call, as a map from tag key to tag value. A tag change appears after the session's next call. Empty when that call had no tags (such as a call made in a project) or when the organization's tags aren't served.

  - `truncated: boolean`

    True when the session has more inference calls than the service can return for one session (100,000). The messages endpoint then returns only the session's earliest calls, up to that many, and ends before the session does; `updated_at` is a lower bound on the latest call and can differ between the list and retrieve endpoints. False for every session within that bound.

    default: false

  - `updated_at: string`

    Timestamp of the session's last retained inference call (RFC 3339, UTC). Always at or after `created_at`. When a session's activity spans the child organization's retention boundary, calls older than the boundary are no longer reflected — but because retention removes only the oldest calls, this value (unlike `created_at`) is unaffected until the entire session has aged out. On the list endpoint this value is a lower bound: for a session still active at a page boundary or the upper end of a `created_at` window it can momentarily lag the session's true last activity. Retrieving the session, or its messages, always reflects the exact latest retained call.

    format: date-time

  - `user: object`

    The authenticated user at the time of the session. Always set; `user.id` is always populated. `user.email_address` is null when the user's account has been deleted or the user is no longer a member of an organization the key may read.

    - `id: string`

      User identifier (tagged ID, prefixed `user_`). Always set, so attribution survives after the user's account is deleted or the user leaves the organizations the key may read.

    - `email_address: string or null`

      User's email address. Null when the user's account has been deleted or the user is no longer a member of an organization the key may read. The messages endpoint does not resolve email addresses; this field is always null there.

  - `workspace_id: string or null`

    Workspace identifier (tagged ID, prefixed `wrkspc_`). Null for sessions not attributed to a workspace.
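
The `content` and `provenance` discriminators above can be handled together. This is one possible sketch with `jq`; the function name `render_transcript`, the line format, and the label `verified` (used for a null `provenance`) are illustrative choices.

```bash
# Hypothetical helper: read one messages response on stdin and print
# one entry per content block, prefixed with role and provenance.
render_transcript() {
  jq -r '
    .data[]
    # null provenance means verified content; unknown types pass through
    | (.provenance.type // "verified") as $origin
    | "[\(.role)/\($origin)]" as $prefix
    | if $origin == "content_unavailable" then
        "\($prefix) (no content: \(.provenance.reason))"
      else
        .content[]
        | (if .truncated then " [truncated]" else "" end) as $mark
        | if .type == "text" then
            "\($prefix) \(.text)\($mark)"
          elif .type == "tool_use" then
            # input stays a string: a truncated value is not valid JSON
            "\($prefix) call \(.name) \(.input)\($mark)"
          elif .type == "tool_result" then
            "\($prefix) result \(.name): \([.content[].text] | join(" "))\($mark)"
          else
            "\($prefix) (unrecognized block: \(.type))"
          end
      end'
}
```

Printing a line for `content_unavailable` turns keeps gaps visible, since their `content` array is empty.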

#### Example

```bash
curl "https://api.anthropic.com/v1/compliance/apps/sessions/local/$LOCAL_SESSION_ID/messages" \
    -H 'anthropic-version: 2026-10-21' \
    -H "Authorization: Bearer $ANTHROPIC_COMPLIANCE_API_KEY"
```

##### Response (200)

```json
{
  "data": [
    {
      "id": "clsm_eyJ2IjoxLCJsIjoi…",
      "content": [
        {
          "text": "text",
          "truncated": true,
          "type": "text"
        }
      ],
      "created_at": "2025-03-12T18:22:41.123456Z",
      "model": "claude-opus-5",
      "provenance": null,
      "role": "assistant",
      "type": "compliance_local_session_message"
    }
  ],
  "next_page": "page_eyJ2IjoxLCJmIjoibSIs…",
  "session": {
    "id": "clls_eyJ2IjoxLCJvIjoiOWEx…",
    "created_at": "2025-03-12T18:22:41.123456Z",
    "organization_uuid": "a1b2c3d4-e5f6-4789-a012-3456789abcde",
    "product_surface": "cowork",
    "tags": {
      "foo": "string"
    },
    "truncated": true,
    "type": "compliance_local_session",
    "updated_at": "2025-03-12T18:22:41.123456Z",
    "user": {
      "id": "user_01WxYzAbCdEfGhJkMnPqRsTu",
      "email_address": "jane.doe@example.com"
    },
    "workspace_id": "wrkspc_01SvYKoWVRVHoEbwESNvzYdR"
  }
}
```
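
Turns whose `reason` is `not_yet_available` may resolve on a later read. A minimal sketch for finding the sessions worth reading again, given responses shaped like the one above; the function name `sessions_to_reread` is hypothetical.

```bash
# Hypothetical helper: read one or more messages responses on stdin and print
# the unique ids of sessions that contain a not_yet_available turn.
sessions_to_reread() {
  jq -r 'select(any(.data[]; .provenance.reason == "not_yet_available"))
         | .session.id' | sort -u
}
```

Re-read each such session from its first page. Since the arriving messages can have different `id`s from the placeholder, replacing the stored copy is likely safer than merging by message `id`.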

## Sessions › Remote

### List remote sessions

**GET** `/v1/compliance/apps/sessions/remote`

List remote sessions (Cowork sessions that run in Anthropic-managed
cloud environments) across the organizations the key may read.

Each entry carries session metadata only; retrieve a session's
transcript from the messages endpoint. By default the list spans every
organization the key may read; pass up to 500 `organization_ids[]`
values to narrow it. Pass 1 to 10 `user_ids[]` values to scope the list
to specific users. That filter matches the session's owning user, so
agent-owned sessions are excluded whenever it is set. Bound results
in time with the `created_at` range parameters (`created_at.gte`,
`created_at.gt`, `created_at.lt`, `created_at.lte`; RFC 3339). To list
the sessions with transcript activity since a time, use
`order_by=updated_at` with `updated_at.gte` or `updated_at.gt`.
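
A minimal sketch of scoping the list to specific users and a start time (first page only). It assumes array filters are sent by repeating the bracketed parameter once per value; the function name `list_remote_for_users` is hypothetical.

```bash
# Hypothetical helper: sessions created at or after $1, owned by the
# user ids given as the remaining 1 to 10 arguments.
list_remote_for_users() {
  local since="$1" uid
  shift
  if [ "$#" -lt 1 ] || [ "$#" -gt 10 ]; then
    echo "pass 1 to 10 user ids" >&2
    return 2
  fi
  # Replace each positional id with a curl option pair.
  # Assumption: the parameter is repeated once per value.
  for uid in "$@"; do
    shift
    set -- "$@" --data-urlencode "user_ids[]=$uid"
  done
  # -g turns off curl URL globbing so the brackets are taken literally.
  curl -fsS -g -G "https://api.anthropic.com/v1/compliance/apps/sessions/remote" \
    -H 'anthropic-version: 2026-10-21' \
    -H "Authorization: Bearer $ANTHROPIC_COMPLIANCE_API_KEY" \
    --data-urlencode "created_at.gte=$since" \
    "$@"
}
```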

Results are sorted newest first by `created_at` or, with
`order_by=updated_at`, least recently active first. Each page holds at
most `limit` sessions (default 100, maximum 500). Pagination is
forward-only: pass the response's `next_page` value back as `page` to
retrieve the next page, and stop when `next_page` is null.
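
With `order_by=updated_at`, the `updated_at` filter is required on every page, not just the first. A minimal sketch of that walk, assuming `curl` and `jq`; the function name `remote_ids_active_since` is hypothetical.

```bash
# Hypothetical helper: print ids of remote sessions with transcript activity
# since $1, which must be within the last 30 days on the first page.
remote_ids_active_since() {
  local since="$1" page="" body
  while :; do
    # order_by and updated_at.gte are repeated alongside each cursor.
    body=$(curl -fsS -G "https://api.anthropic.com/v1/compliance/apps/sessions/remote" \
      -H 'anthropic-version: 2026-10-21' \
      -H "Authorization: Bearer $ANTHROPIC_COMPLIANCE_API_KEY" \
      --data-urlencode "order_by=updated_at" \
      --data-urlencode "updated_at.gte=$since" \
      ${page:+--data-urlencode "page=$page"}) || return 1
    # Assumption: remote list entries are under .data and carry an id.
    printf '%s\n' "$body" | jq -r '.data[].id'
    page=$(printf '%s\n' "$body" | jq -r '.next_page // empty')
    [ -n "$page" ] || break
  done
}
```

The sketch assumes remote entries are returned under `data`, as on the local list. The filter can also match activity shortly before the given time, so successive polls may return the same session.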

Returns 403 with the `error_code` `organization_compliance_restricted` in
`error.details` when an organization the request covers, or the key's own
organization, has compliance settings that do not allow its remote
sessions to be listed through the Compliance API. No sessions are
returned, and the error does not say which organization it is.
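
Since the error does not name the organization, one possible workaround is to probe organizations one at a time. This sketch assumes `error.details` is an object with an `error_code` field; the function name `probe_remote_orgs` and its output format are hypothetical.

```bash
# Hypothetical helper: request one session per organization id and report
# whether the request was refused as organization_compliance_restricted.
probe_remote_orgs() {
  local org response code
  for org in "$@"; do
    response=$(curl -sS -g -G -w '\n%{http_code}' \
      "https://api.anthropic.com/v1/compliance/apps/sessions/remote" \
      -H 'anthropic-version: 2026-10-21' \
      -H "Authorization: Bearer $ANTHROPIC_COMPLIANCE_API_KEY" \
      --data-urlencode "organization_ids[]=$org" \
      --data-urlencode "limit=1") || return 1
    code=$(printf '%s\n' "$response" | tail -n 1)
    # Assumption: the code is at .error.details.error_code.
    if [ "$code" = 403 ] && printf '%s\n' "$response" | sed '$d' |
      jq -e '.error.details.error_code == "organization_compliance_restricted"' >/dev/null
    then
      printf '%s restricted\n' "$org"
    else
      printf '%s http_%s\n' "$org" "$code"
    fi
  done
}
```

If every organization reports `restricted`, the restriction may be on the key's own organization.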

#### Query parameters

- `created_at: optional object`

  - `gt: optional string`

    Filter to remote sessions created after this time (RFC 3339 format). See `created_at.gte` for polling advice.

    format: date-time

  - `gte: optional string`

    Filter to remote sessions created at or after this time (RFC 3339 format). A session can join the list some time after its `created_at`, behind sessions already returned. When polling, start each window well before the previous poll began and deduplicate by `id`. An overlap does not catch every late-joining session; omit the time filters to list those too.

    format: date-time

  - `lt: optional string`

    Filter to remote sessions created before this time (RFC 3339 format)

    format: date-time

  - `lte: optional string`

    Filter to remote sessions created at or before this time (RFC 3339 format)

    format: date-time

- `limit: optional number`

  Maximum results (default: 100, max: 500)

  default: 100, minimum: 1, maximum: 500

- `order_by: optional "created_at" or "updated_at"`

  Sort key. `created_at` (default) lists the newest sessions first. `updated_at` lists the least recently active sessions first. Sorting by `updated_at` requires `updated_at.gte` or `updated_at.gt` on every page (within the last 30 days on the first page) and allows no other filter except `organization_ids[]`.

  default: created_at

  - `"created_at"`

  - `"updated_at"`

- `"organization_ids[]": optional array of string`

  Filter to specific child organization identifiers. Omit to enumerate every child organization the key may read.

  maxItems: 500

- `page: optional string`

  Opaque pagination token from a previous response's `next_page` field. Pass this to retrieve the next page of results. Clients should treat this value as an opaque string and not attempt to parse or interpret its contents, as the format may change without notice.

- `"project_ids[]": optional array of string`

  Filter to the sessions of up to 10 projects. Accepts only the IDs of projects whose `is_coordinated` is true; any other project's ID returns a 400 error. The request also returns a 400 error when the projects hold more than 5,000 sessions in total. Requires exactly one organization; cannot be combined with `user_ids[]`.

  maxItems: 10

- `updated_at: optional object`

  - `gt: optional string`

    Filter to sessions with transcript activity after this time, or shortly before it (RFC 3339 format). Requires `order_by=updated_at`.

    format: date-time

  - `gte: optional string`

    Filter to sessions with transcript activity at or after this time, or shortly before it (RFC 3339 format). Requires `order_by=updated_at`.

    format: date-time

- `"user_ids[]": optional array of string`

  Filter to sessions owned by specific users (max 10 per request). Agent-owned sessions are excluded when this filter is set.

  maxItems: 10
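
The parameters above carry combination rules and polling advice that a client can apply itself. This sketch checks the rules that need no server data, then runs one overlapping, deduplicated poll. `check_params`, `poll_new`, the `list_sessions` callback, and the six-hour overlap are hypothetical.

```python
from datetime import timedelta

# `limit` and `page` control pagination, so they stay allowed.
ALLOWED_WITH_UPDATED_AT = {
    "order_by", "updated_at.gt", "updated_at.gte",
    "organization_ids[]", "limit", "page",
}


def check_params(params):
    """Hypothetical helper: raise ValueError on a disallowed combination."""
    has_updated_bound = "updated_at.gt" in params or "updated_at.gte" in params
    if params.get("order_by") == "updated_at":
        if not has_updated_bound:
            raise ValueError("order_by=updated_at needs updated_at.gt or updated_at.gte")
        extra = set(params) - ALLOWED_WITH_UPDATED_AT
        if extra:
            raise ValueError(f"not allowed with order_by=updated_at: {sorted(extra)}")
    elif has_updated_bound:
        raise ValueError("updated_at filters need order_by=updated_at")

    if "project_ids[]" in params:
        if "user_ids[]" in params:
            raise ValueError("project_ids[] cannot be combined with user_ids[]")
        # Reject a request that names more than one organization.
        if len(params.get("organization_ids[]", [])) > 1:
            raise ValueError("project_ids[] needs exactly one organization")


def poll_new(previous_start, seen_ids, list_sessions, overlap=timedelta(hours=6)):
    """Hypothetical helper: return sessions that earlier polls did not see.

    `previous_start` is the timezone-aware time the previous poll began, and
    `list_sessions` yields every session that matches the given parameters.
    The six-hour default overlap is an illustrative value.
    """
    params = {"created_at.gte": (previous_start - overlap).isoformat()}
    check_params(params)
    fresh = []
    for session in list_sessions(params):
        if session["id"] not in seen_ids:  # The overlap repeats earlier results.
            seen_ids.add(session["id"])
            fresh.append(session)
    return fresh
```

An overlap does not catch every late arrival, so an occasional pass with no time filters, deduplicated against the same `seen_ids`, can pick up the rest.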

#### Headers

- `"anthropic-version": string`

  The version of the Claude API to use. Send an available version on every request. A request that sends any other value, including an empty one, returns a 400 error. This endpoint treats a request that omits this header as version `2023-06-01`; some other Compliance API endpoints return a 400 error instead.

  See [API versions](https://platform.claude.com/docs/en/api/versioning?sdk=http) for the available versions.

- `"x-api-key": optional string`

#### Returns

- `data: array of object`

  - `id: string`

    Remote session identifier

  - `agent_id: string or null`

    Identifier of the automated agent that owns the session. Null for user-owned sessions. At most one of `user` and `agent_id` is set.

  - `claude_project_id: string or null`

    ID of the project the session is bound to, as the projects endpoints return it. Null when the session has no project binding.

  - `created_at: string`

    When the session was created (RFC 3339, UTC)

    format: date-time

  - `organization_uuid: string`

    UUID of the organization the session belongs to

  - `product_surface: string or null`

    The Claude product the session was created from. Current values are `cowork_remote` (Cowork sessions started on claude.ai web or mobile), `claude_tag` (Claude Tag sessions started in Slack), `claude_in_slack_legacy` (sessions of the earlier Claude in Slack app), and `claude_projects` (sessions of a project whose `is_coordinated` is true). More values will appear as other surfaces launch, so treat any unrecognized value as an unclassified surface rather than an error. Null for sessions created before this field was recorded, for surfaces that do not stamp it, and for unrecognized tag values.

  - `scheduled_task_id: string or null`

    ID of the scheduled task whose run started the session, prefixed `trig_`. The task may no longer exist. Null when no task is recorded, even if a task started or ran in the session.

  - `scheduled_task_trigger: "api" or "github_event" or "on_demand" or "scheduled" or null`

    What started the scheduled task's run that created the session: its schedule (`scheduled`), a GitHub event (`github_event`), a call to the task's endpoint (`api`) or a request to run it now (`on_demand`). More values may be added. Set only on sessions returned as the user's chat. Null when not known, and always null on the list endpoint.

    - `"api"`

    - `"github_event"`

    - `"on_demand"`

    - `"scheduled"`

  - `slack: object or null`

    A Claude Tag session's Slack conversation: the thread, channel or direct message that the session serves now (null while that is a thread with no first message yet). If the session serves none now, this is the most recent thread that it served or, failing that, the whole channel that it was created for. A whole direct message is not named once its session stops serving it. Null for a session whose `product_surface` is not `claude_tag`, for every session while the list is not narrowed to the products that it serves, and where no conversation is recorded. Null therefore does not show that the session served no conversation. The value can change, or become null, while the session exists, and that alone does not move `updated_at`. Always null on the messages endpoint.

    - `channel_id: string`

      Slack's identifier of the channel, e.g. `C0456EFGH`, or of the direct message, e.g. `D0789JKLM`.

    - `thread_id: string or null`

      Slack's identifier of the thread: the `ts` of its first message, e.g. `1700000000.000100`, which Slack and the Activity Feed name `thread_ts`. It is unique only within `channel_id`. Null when the conversation is a whole channel or direct message.

    - `workspace_id: string or null`

      Slack's identifier of the workspace, e.g. `T0123ABCD`, or of the Slack Enterprise Grid, e.g. `E0123ABCD`, where the conversation is recorded under the Grid and not one of its workspaces. Some older workspace identifiers also begin with `E`. Null when neither is recorded.

  - `started_by_user: object or null`

    The user who initiated an agent-owned session (for example, by mentioning Claude in Slack or via a scheduled trigger). Null for user-owned sessions, where the session's `user` started it, and for agent sessions with no human initiator. When the initiator is no longer a member of an organization the key may read, the object is populated with `email_address` null.

    - `id: string`

      User identifier

    - `email_address: string or null`

      User's email address. Null when the user is no longer a member of an organization the key may read; `id` remains set so attribution is preserved. The messages endpoint does not resolve email addresses, so this field is always null there.

  - `status: string`

    Session lifecycle state. One of the lifecycle states the owning product surface exposes (`active`, `paused`, `archived`, or `failed`), or `pending`, a brief transient state that resolves before any transcript content exists. The list endpoint includes `pending` sessions; the messages endpoint returns 404 for them. Deleted sessions are not returned on either endpoint. Treat unrecognized values as an unknown state rather than an error.

  - `tags: map[string]`

    The tags set on the session itself, as a map from each tag key's text to its value's text. Empty when the session has no tags, while it is in a project, or when its tags are not served. It can also be empty for a session stored under a customer-managed key, or if the organization's data is kept for a limited time, so an empty map does not always mean that the session has no tags.

  - `updated_at: string`

    When the session was last modified (RFC 3339, UTC)

    format: date-time

  - `user: object or null`

    The user who owns the session. Null for sessions owned by an automated agent rather than a user. At most one of `user` and `agent_id` is set. When the user is no longer a member of an organization the key may read, the object is populated with `email_address` null.

    - `id: string`

      User identifier

    - `email_address: string or null`

      User's email address. Null when the user is no longer a member of an organization the key may read; `id` remains set so attribution is preserved. The messages endpoint does not resolve email addresses, so this field is always null there.

- `next_page: string or null`

  Opaque page token; pass as `page` to retrieve the next page. Null when no rows exist after this page. Treat this value as opaque; do not parse or store it long-term, as the format may change without notice.
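
The ownership and open-ended value rules above can be applied as in this sketch, which reduces one `data` item to an attribution record. The `summarize` helper, its output keys, and the `unknown` and `unclassified` labels are hypothetical.

```python
KNOWN_STATUSES = {"active", "paused", "archived", "failed", "pending"}
KNOWN_SURFACES = {
    "cowork_remote", "claude_tag", "claude_in_slack_legacy", "claude_projects",
}


def summarize(session):
    """Hypothetical helper: attribute one session from the list response."""
    user = session.get("user")
    agent_id = session.get("agent_id")

    # At most one of `user` and `agent_id` is set, so both can be null.
    if user is not None:
        owner = ("user", user["id"])
    elif agent_id is not None:
        owner = ("agent", agent_id)
    else:
        owner = ("unknown", None)

    # The owning user started a user-owned session; an agent-owned session
    # may name a human in `started_by_user`. Key on `id`: emails can be null.
    initiator = user or session.get("started_by_user")

    status = session["status"]
    surface = session.get("product_surface")
    return {
        "id": session["id"],
        "owner": owner,
        "initiator_id": initiator["id"] if initiator else None,
        # Unrecognized values get a fallback label instead of raising.
        "status": status if status in KNOWN_STATUSES else "unknown",
        "surface": surface if surface in KNOWN_SURFACES else "unclassified",
    }
```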

#### Example

```bash
curl https://api.anthropic.com/v1/compliance/apps/sessions/remote \
    -H 'anthropic-version: 2026-10-21' \
    -H "Authorization: Bearer $ANTHROPIC_COMPLIANCE_API_KEY"
```

##### Response (200)

```json
{
  "data": [
    {
      "id": "cse_01A0000000000000000000000",
      "organization_uuid": "00000000-0000-0000-0000-000000000000",
      "user": {
        "id": "user_01A0000000000000000000000",
        "email_address": "user@example.com"
      },
      "status": "active",
      "created_at": "2026-01-02T03:04:05.000000Z",
      "updated_at": "2026-01-02T03:04:05.000000Z",
      "product_surface": "cowork_remote",
      "claude_project_id": "claude_proj_01Nm7PqRsTuVwXyZaBcDeFgH",
      "scheduled_task_id": "trig_01A0000000000000000000000"
    }
  ],
  "next_page": "page_AAE..."
}
```

## Sessions › Remote › Messages

### Retrieve remote session messages

**GET** `/v1/compliance/apps/sessions/remote/{claude_remote_session_id}/messages`

Retrieve one remote session's transcript: user prompts, assistant
responses, and tool calls and results. Thinking blocks and images are
not included. Some notes for the assistant that Claude's apps add to a user's
message, without showing them to the user, are withheld: such a `text` block
is returned empty with `added_as_context: true`. Other added text is returned
in full.
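
An empty `text` value can mean that content was withheld, so an export that prints only the text loses that signal. A minimal sketch that keeps it visible, using the flags documented under Returns; the `render_entry` helper and the bracketed markers are hypothetical.

```python
def render_entry(entry):
    """Hypothetical helper: return display lines for an entry's text blocks."""
    if entry.get("content_unavailable"):
        return ["[content unavailable]"]  # Illustrative marker.

    lines = []
    for block in entry["content"]:
        if block["type"] != "text":
            continue  # Tool and control blocks are out of scope here.
        if block.get("added_as_context"):
            lines.append("[app note withheld]")  # `text` is empty in this case.
        elif block.get("truncated"):
            lines.append(block["text"] + " [truncated]")
        else:
            lines.append(block["text"])
    return lines
```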

For some products, a session is returned as the messages of the user's chat
instead. Message text that the product did not show the user is left out. See
`truncated` and `content_unavailable`. An entry can also stand for input
outside the chat, such as a task or a reaction. For a voice call, only what was
saved to the chat is returned. Such a session can gain messages without its
`updated_at` changing, so read it again periodically.
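
One way to handle this is to schedule re-reads by elapsed time instead of by `updated_at`. In this sketch, `due_for_reread` and the 24-hour interval are hypothetical.

```python
from datetime import timedelta


def due_for_reread(last_read, now, interval=timedelta(hours=24)):
    """Hypothetical helper: ignore `updated_at` and re-read on a timer.

    The 24-hour default is an illustrative value.
    """
    return last_read is None or now - last_read >= interval
```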

Such a session can also hold the assistant's tool calls, whether or not the
user saw them. A call is an `assistant` entry with `tool_use` blocks, and has
the arguments that the assistant asked for, before any change by the user. Its
result is a `user` entry with `tool_result` blocks and `sent_by_user_id` null,
and can include sensitive data and other people's messages. A block whose
arguments or result are withheld has `truncated` true, and an `assistant`
entry with `content_unavailable` true can stand for withheld calls. Entries
with `role` `control` hold permission requests and answers. Calls and
approvals can be incomplete, and neither an `allow` nor a result proves that a
call ran.
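
Calls, results, and control events sit in separate entries, linked by the tool-use ID. A sketch of grouping them, which tolerates missing pieces and null IDs; `index_tool_calls`, `parse_input`, and the record keys are hypothetical.

```python
import json


def index_tool_calls(entries):
    """Hypothetical helper: group tool-related blocks by tool-use ID.

    Returns (calls, unmatched), where `unmatched` holds blocks with a null ID.
    """
    calls, unmatched = {}, []
    for entry in entries:
        for block in entry["content"]:
            kind = block["type"]
            if kind not in ("tool_use", "tool_result", "control"):
                continue
            key = block["id"] if kind == "tool_use" else block["tool_use_id"]
            if key is None:
                unmatched.append(block)
                continue
            # Any part can be absent, so each record starts empty.
            record = calls.setdefault(key, {"use": None, "results": [], "control": []})
            if kind == "tool_use":
                record["use"] = block
            elif kind == "tool_result":
                record["results"].append(block)
            else:
                record["control"].append(block)
    return calls, unmatched


def parse_input(tool_use):
    """Hypothetical helper: decode `input`, or None if cut or withheld."""
    # A shortened JSON string is unlikely to parse, so skip it.
    return None if tool_use["truncated"] else json.loads(tool_use["input"])
```

The records deliberately have no "executed" flag, since neither an `allow` nor a result proves that a call ran.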

Messages are returned oldest first by default; pass `order=desc` to
reverse. Pagination uses the same `page`/`next_page` scheme as the
list endpoint, with at most `limit` messages per page (default 100,
maximum 1000); keep paginating until `next_page` is null.
`tool_use_input_max_bytes` and `tool_result_max_bytes` cap how many
bytes of each tool-use input and each tool-result text item are
returned; a block shortened by either cap carries `truncated: true`.

The response embeds the session's metadata under `session` alongside
the paginated `data` array. On this endpoint `session.user.email_address`,
`session.started_by_user`, `session.claude_project_id`, and `session.slack`
are always null; read them from the list
endpoint instead.
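
A sketch of combining the two views of one session: start from the embedded `session` object and copy in the fields that this endpoint always returns as null. The `merge_session` helper is hypothetical.

```python
# Always null on the messages endpoint, so taken from the list item.
LIST_ONLY_FIELDS = ("started_by_user", "claude_project_id", "slack")


def merge_session(listed, embedded):
    """Hypothetical helper: merge a list item into the embedded `session`."""
    if listed["id"] != embedded["id"]:
        raise ValueError("the two records describe different sessions")

    merged = dict(embedded)
    for field in LIST_ONLY_FIELDS:
        merged[field] = listed.get(field)

    # Copy the email into a new dict so the input is left unchanged.
    if merged.get("user") and listed.get("user"):
        merged["user"] = {
            **merged["user"],
            "email_address": listed["user"].get("email_address"),
        }
    return merged
```

Starting from the embedded object keeps `scheduled_task_trigger`, which is always null on the list endpoint.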

Returns 404 while the session is still `pending`, for deleted sessions,
and for sessions outside the organizations the key may read. A
malformed session identifier returns 400.

Returns 403 with the `error_code` `organization_compliance_restricted` in
`error.details` when the session's organization, or the key's own
organization, has compliance settings that do not allow its remote
sessions to be read through the Compliance API. A retry does not help
until those settings change.
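
These statuses call for different handling, which a client might map as follows. The sketch assumes that `error.details` is an object with an `error_code` key and that the caller knows the session's last `status` from the list endpoint; `next_action` and its return labels are hypothetical.

```python
def next_action(http_status, body, listed_status=None):
    """Hypothetical helper: choose what to do after a messages request."""
    if http_status == 200:
        return "process"
    if http_status == 400:
        return "fix_request"  # For example, a malformed session identifier.
    if http_status == 404:
        # `pending` is transient; deleted or out-of-scope sessions are skipped.
        return "retry_later" if listed_status == "pending" else "skip"
    if http_status == 403:
        # Assumption: the code is at error.details.error_code.
        details = (body.get("error") or {}).get("details") or {}
        if details.get("error_code") == "organization_compliance_restricted":
            return "wait_for_settings_change"  # A retry does not help yet.
    return "unhandled"
```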

#### Path parameters

- `claude_remote_session_id: string`

  The remote session identifier (`cse_...`) to retrieve

#### Query parameters

- `limit: optional number`

  Maximum results (default: 100, max: 1000)

  default: 100, minimum: 1, maximum: 1000

- `order: optional "asc" or "desc"`

  Sort direction: `asc` (oldest first) or `desc` (newest first).

  default: asc

  - `"asc"`

  - `"desc"`

- `page: optional string`

  Opaque pagination token from a previous response's `next_page` field. Pass this to retrieve the next page of results. Clients should treat this value as an opaque string and not attempt to parse or interpret its contents, as the format may change without notice.

- `tool_result_max_bytes: optional number`

  Truncate each text item inside a tool result to at most this many bytes (cut on a code-point boundary). Pass `-1` to request the server maximum. `0` is not a valid value.

  default: 10000, minimum: -1, maximum: 2147483647

- `tool_use_input_max_bytes: optional number`

  Truncate each tool-use input to at most this many bytes (cut on a code-point boundary so the result is valid UTF-8). Pass `-1` to request the server maximum. `0` is not a valid value.

  default: 10000, minimum: -1, maximum: 2147483647
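
Both caps count bytes, not characters, and cut on a code-point boundary, so a shortened value can be a few bytes under the cap. This sketch models that behavior for UTF-8 text; it illustrates the rule and is not the server's code, and `truncate_utf8` is a hypothetical name.

```python
def truncate_utf8(text, max_bytes):
    """Hypothetical model: cut to at most `max_bytes` on a code-point boundary."""
    if max_bytes <= 0:
        raise ValueError("this model handles positive caps only")
    # Slice the encoded bytes, then drop any partial trailing code point.
    return text.encode("utf-8")[:max_bytes].decode("utf-8", errors="ignore")


# "caf\u00e9" is 5 bytes in UTF-8: a 4-byte cap splits the last character,
# so that character is dropped whole.
print(truncate_utf8("caf\u00e9", 4))  # caf
```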

#### Headers

- `"anthropic-version": string`

  The version of the Claude API to use. Send an available version on every request. A request that sends any other value, including an empty one, returns a 400 error. This endpoint treats a request that omits this header as version `2023-06-01`; some other Compliance API endpoints return a 400 error instead.

  See [API versions](https://platform.claude.com/docs/en/api/versioning?sdk=http) for the available versions.

- `"x-api-key": optional string`

#### Returns

- `data: array of object`

  Transcript turns for this page, ordered by transcript position. `created_at` is a commit timestamp and may tie or invert under concurrent writes; do not re-sort by it.

  - `id: string`

    Unique identifier for the message, e.g. `csev_abc123`

  - `content: array of Text or ToolUse or ToolResult or Control`

    Content blocks within the message

    - `Text object`

      Text content block.

      - `type: "text"`

        default: text

      - `added_as_context: boolean`

        True when the server recognized this text block, by its exact wording, as a note that a Claude app adds to a user's message for the assistant, and withheld it: `text` is then empty. The match is on the text alone, so it does not prove that an app wrote the block. False does not mean that the user typed the text: other added text, including some of the apps' notes, is exported in full. Always false on assistant messages.

        default: false

      - `text: string`

        Text content from the user or the assistant. Empty when the text is withheld: see `added_as_context`.

      - `truncated: boolean`

        True when `text` exceeded the server-defined maximum (approximately 1 MiB) and was shortened, or is Claude Code's placeholder for content too large to store. On a session that is returned as the messages of the user's chat, also true when part of the message is left out: for example its files, the words before an edit, or wording that an app added for the assistant. In such a `user` message, a paragraph that is exactly `[…]` can stand for words left out. Not every omission has one, and a user can type one, so read this field, not the mark. False does not show that the text is all that the assistant received.

        default: false

    - `ToolUse object`

      Tool invocation requested by the assistant.

      - `type: "tool_use"`

        default: tool_use

      - `id: string or null`

        Tool-use ID, e.g. `toolu_01AbC...`

      - `input: string`

        Arguments passed to the tool, as a JSON-encoded string. May be shortened; see the `truncated` field.

      - `name: string`

        Name of the tool invoked

      - `truncated: boolean`

        True when `input` was shortened. Pass `tool_use_input_max_bytes=-1` to request full content, subject to the server-side maximum. Also true when the arguments are withheld, whatever limit the request sets.

        default: false

    - `ToolResult object`

      Result returned by a tool invocation.

      - `type: "tool_result"`

        default: tool_result

      - `content: array of object`

        Text content returned by the tool. Non-text item types are omitted.

        - `type: "text"`

          default: text

        - `text: string`

          Text returned by the tool

      - `is_error: boolean`

        True when the tool reported an error

      - `name: string`

        Name of the tool that produced this result

      - `tool_use_id: string or null`

        ID of the `tool_use` block this result responds to

      - `truncated: boolean`

        True when one or more text items in `content` were shortened, or `content` is Claude Code's placeholder for content too large to store. Pass `tool_result_max_bytes=-1` to request the full content of shortened items, subject to the server-side maximum. Also true when the result is withheld, whatever limit the request sets.

        default: false

    - `Control object`

      A control event in a remote session, such as a permission request for a tool
      call, an answer to one, or a request about a tool call on the user's own computer.
      Carries identifiers and decisions only, not the tool's input or output. More
      values may be added to `subtype`, `decided_by`, `scope`, `reason`,
      `approval_basis`, `caller_permission_mode` and `code`.

      - `type: "control"`

        default: control

      - `approval_basis: string or null`

        For `remote_tool_call`: how the request was allowed. `attested` (the server matched the call to an approval from the user's Claude app), `carried` (it was sent as allowed on another basis, which does not show whether a person approved the call) or `ask` (it was not sent as allowed, which includes a request to decline a call or to say what became of it). Null when the server sent the request as the session wrote it; `decision` and `caller_permission_mode` are then null too.

      - `caller_permission_mode: string or null`

        For `remote_tool_call`: the permission mode that the server sent with the request, e.g. `default`, `plan` or `acceptEdits`. It can differ from the session's own. A session that bypasses permissions shows `auto` or a stricter mode.

      - `code: string or null`

        For `remote_tool_result`: why the server refused the request. `no_approval` (it found no approval that matches), `policy_refused` (a policy, setting or limit does not allow it), `trusted_device_required` (it did not confirm that the session is on a trusted device), `unbound` (it did not confirm that the session has a linked computer), `tool_host_no_live_grant`, `bind_surface` or `not_served` (it could not send the request by this route, and the session can have another), `serving_disabled` (it was not sending requests at the time, or the request was canceled), or `invalid_request` or `unsupported_protocol` (it could not read the request).

      - `decided_by: "none" or "service" or "user" or null`

        For `permission_response`: who answered. `user` (sent from the session owner's signed-in Claude app, which does not show that a person was present), `service` (Anthropic decided) or `none` (nobody answered). Null when not known.

        - `"none"`

        - `"service"`

        - `"user"`

      - `decision: "allow" or "deny" or null`

        For `permission_response`: `allow` or `deny`, or null when the server cannot tell what the answer decided. For `remote_tool_call`: `allow` when the request was sent as allowed, `deny` when the session reported that the call was declined, and otherwise null. Null on other events.

        - `"allow"`

        - `"deny"`

      - `host: string or null`

        For `remote_tool_call` and `remote_tool_result`: the name of the computer that the call was for, as the session reported it, or `unknown` on a `remote_tool_result` whose request named none.

      - `input_sha256: string or null`

        For `remote_tool_call`: a SHA-256 hash of the arguments sent with the request, in hexadecimal. Equal arguments have equal hashes. A request to say what became of a call might not carry that call's arguments.

      - `reason: "error" or "expired" or "no_user_present" or 3 more or null`

        For `permission_response`: why the call was denied. `expired` (nobody answered in time), `no_user_present` (nobody was there to ask), `error` (the request could not be shown or answered), `policy` (a rule or setting refused the call), `stopped` (the turn was stopped) or `other`. Null on an allow, and when not known.

        - `"error"`

        - `"expired"`

        - `"no_user_present"`

        - `"other"`

        - `"policy"`

        - `"stopped"`

      - `replay: boolean or null`

        True on a copy of an earlier event. Null otherwise, or when not known.

      - `request_id: string or null`

        Identifier shared by a request and its answers. Null when not known or withheld.

      - `scope: "always" or "once" or "other" or 2 more or null`

        For `permission_response`: how far an allow reaches. `once` (this call), `session` (later calls of the tool in this session), `site` (later calls for one website), `always` (the user's other sessions too) or `other` (more than this call, in another way). Null on a deny, and when not known.

        - `"always"`

        - `"once"`

        - `"other"`

        - `"session"`

        - `"site"`

      - `subtype: string`

        `permission_request` (a request for permission to call a tool), `permission_response` (an answer to one), `remote_tool_call` (the server sent the user's computer a request to make a tool call, to decline it, or to say what became of it) or `remote_tool_result` (the server refused such a request). A call can have several of the last two, and none shows whether the computer ran it. A block with another value can have further fields. Keep it rather than treating it as an error.

      - `tool_name: string or null`

        Name of the tool the event concerns. On a `remote_tool_call`, it is the name on the computer, which can differ from the `tool_use` block's `name`. Null when not known or withheld.

      - `tool_use_id: string or null`

        ID of the `tool_use` block this event concerns, e.g. `toolu_01AbC...`. That block might not be returned. Null when not known or withheld.

      - `truncated: boolean`

        Always false. Every content block has this field.

        default: false

  - `content_unavailable: boolean`

    True when the stored content could not be returned because it could not be decrypted or it exceeded the server's per-event size bound. `content` is empty in that case; this field distinguishes "no content" from "content withheld". Also true on an entry that is not a message and stands in for stored records this endpoint does not return. On a session that is returned as the messages of the user's chat, it is also true on a message whose text is withheld and on an entry that stands for withheld tool calls.

    default: false

  - `created_at: string`

    When the message was recorded (RFC 3339, UTC)

    format: date-time

  - `delivery: PollEvent or SessionNotice or QueuedNotification or Unknown or null`

    Set on a message the session received outside its own turns, except as noted below; null on every other entry. This is the attribution for a delivered message: key on these fields, not on the message's first text line, which is written for people reading the transcript. An entry that holds several events has one text block per event; `delivery` describes the first event that names a sender. A delivered message whose content is withheld for size keeps its `delivery`. If its content could not be read, a `poll_event` has `delivery` null; other types carry only `type`, with every other field null, or, if stored before 2026-08-17 UTC, may have `delivery` null. Every value was recorded by the server when it delivered the message, never taken from the message text. More types may be added; treat a `type` you do not recognize as `unknown`.

    - `PollEvent object`

      An event delivered to the session, with or without a Poll tool call: another
      person's Slack message, another bot's post, a wake-up, or an event from a
      source the session subscribed to.

      - `type: "poll_event"`

        default: poll_event

      - `authority: "human_other" or "human_principal" or "peer_agent" or "world_event" or null`

        How the session treats the event, as the server classed it. It does not say who sent the event: a Claude session's Slack post is `world_event`. The values are `human_principal` (a person the server trusts to direct the session on its user's behalf), `human_other` (a person not treated as directing the session for this event), `peer_agent` (treated as another agent) and `world_event` (treated as something the session observed rather than was sent). Null when the server recorded none, or a class this version of the API does not list.

        - `"human_other"`

        - `"human_principal"`

        - `"peer_agent"`

        - `"world_event"`

      - `event_kind: string or null`

        What kind of event was delivered, for example `slack_message`.

      - `sender: SlackUser or SlackBot or SubscribedSource or 2 more or null`

        Who sent the event. Null when the server recorded no single sender: for example a wake-up, reactions from several people, or some bot posts.

        - `SlackUser object`

          A Slack user account: usually a person, though an app's bot user has one too.
          On an edit or deletion, it is the message's author.

          - `type: "slack_user"`

            default: slack_user

          - `user_id: string`

            The account's Slack user ID.

        - `SlackBot object`

          A bot on Slack.

          - `type: "slack_bot"`

            default: slack_bot

          - `bot_id: string`

            Its Slack ID.

        - `SubscribedSource object`

          A source the session subscribed to.

          - `type: "subscribed_source"`

            default: subscribed_source

          - `name: string`

            The source's name.

        - `Server object`

          The server itself sent the event.

          - `type: "server"`

            default: server

        - `Unknown object`

          A sender this version of the API does not describe yet.

          - `type: "unknown"`

            default: unknown

      - `sent_at: string or null`

        When the event was sent (RFC 3339, as the server recorded it): when the Slack message was posted, or when an event from a subscribed source was delivered. Null when the server recorded no time.

    - `SessionNotice object`

      A notice from another remote session or from the server.

      - `type: "session_notice"`

        default: session_notice

      - `notice_class: string or null`

        What kind of notice it is, for example `session_message`.

      - `sender_session_id: string or null`

        The sending remote session's identifier, prefixed `cse_`. Null when the server recorded no sender or the recorded sender is not a session identifier.

    - `QueuedNotification object`

      A notification placed in the session's notification queue, such as a
      pull-request comment, whether or not the session has read it.

      - `type: "queued_notification"`

        default: queued_notification

      - `origin: string or null`

        Where the notification came from, for example `github_webhook`.

      - `queued_at: string or null`

        When the notification was queued (RFC 3339, as the server recorded it). Null when the server recorded no time.

    - `Unknown object`

      A message delivered in a way this version of the API does not describe yet.

      - `type: "unknown"`

        default: unknown

  - `role: "assistant" or "control" or "user"`

    Entry role: `user`, `assistant`, or `control` for a control event, such as a permission request, an answer to one, or a request about a tool call on the user's own computer. A `control` entry can hold other blocks too.

    - `"assistant"`

    - `"control"`

    - `"user"`

  - `sent_by_user_id: string or null`

    Identifier of the human account that sent this turn on an agent-owned session. Often null on user-owned sessions, and null there does not mean that the session's `user` sent the turn. Can also be null on an agent-owned session, where several people may take part, when the turn cannot be attributed to one human account (for example, no sender was recorded). On an entry for a permission request or answer, set only where `decided_by` is `user`.

- `next_page: string or null`

  Opaque page token; pass as `page` to retrieve the next page. Null when no rows exist after this page. Treat this value as opaque; do not parse or store it long-term, as the format may change without notice.

- `session: object`

  Session metadata. `started_by_user`, `user.email_address`, `claude_project_id`, and `slack` are always null on this endpoint.

  - `id: string`

    Remote session identifier

  - `agent_id: string or null`

    Identifier of the automated agent that owns the session. Null for user-owned sessions. At most one of `user` and `agent_id` is set.

  - `claude_project_id: string or null`

    ID of the project the session is bound to, as the projects endpoints return it. Null when the session has no project binding.

  - `created_at: string`

    When the session was created (RFC 3339, UTC)

    format: date-time

  - `organization_uuid: string`

    UUID of the organization the session belongs to

  - `product_surface: string or null`

    The Claude product the session was created from. Current values are `cowork_remote` (Cowork sessions started on claude.ai web or mobile), `claude_tag` (Claude Tag sessions started in Slack), `claude_in_slack_legacy` (sessions of the earlier Claude in Slack app), and `claude_projects` (sessions of a project whose `is_coordinated` is true). More values will appear as other surfaces launch, so treat any unrecognized value as an unclassified surface rather than an error. Null for sessions created before this field was recorded, for surfaces that do not stamp it, and for unrecognized tag values.

  - `scheduled_task_id: string or null`

    ID of the scheduled task whose run started the session, prefixed `trig_`. The task may no longer exist. Null when no task is recorded, even if a task started or ran in the session.

  - `scheduled_task_trigger: "api" or "github_event" or "on_demand" or "scheduled" or null`

    What started the scheduled task's run that created the session: its schedule (`scheduled`), a GitHub event (`github_event`), a call to the task's endpoint (`api`) or a request to run it now (`on_demand`). More values may be added. Set only on sessions returned as the user's chat. Null when not known, and always null on the list endpoint.

    - `"api"`

    - `"github_event"`

    - `"on_demand"`

    - `"scheduled"`

  - `slack: object or null`

    A Claude Tag session's Slack conversation: the thread, channel or direct message that the session serves now (null while that is a thread with no first message yet). If the session serves none now, this is the most recent thread that it served or, failing that, the whole channel that it was created for. A whole direct message is not named once its session stops serving it. Null for a session whose `product_surface` is not `claude_tag`, for every session while the list is not narrowed to the products that it serves, and where no conversation is recorded. Null therefore does not show that the session served no conversation. The value can change, or become null, while the session exists, and that alone does not move `updated_at`. Always null on the messages endpoint.

    - `channel_id: string`

      Slack's identifier of the channel, e.g. `C0456EFGH`, or of the direct message, e.g. `D0789JKLM`.

    - `thread_id: string or null`

      Slack's identifier of the thread: the `ts` of its first message, e.g. `1700000000.000100`, which Slack and the Activity Feed call `thread_ts`. It is unique only within `channel_id`. Null when the conversation is a whole channel or direct message.

    - `workspace_id: string or null`

      Slack's identifier of the workspace, e.g. `T0123ABCD`, or of the Slack Enterprise Grid, e.g. `E0123ABCD`, when the conversation is recorded under the Grid rather than under one of its workspaces. Some older workspace identifiers also begin with `E`, so the prefix alone does not identify a Grid. Null when neither is recorded.

  - `started_by_user: object or null`

    The user who initiated an agent-owned session (for example, by mentioning Claude in Slack or via a scheduled trigger). Null for user-owned sessions, which the session's `user` started, and for agent sessions with no human initiator. For an initiator who is no longer a member of an organization the key may read, the object is populated with `email_address` set to null.

    - `id: string`

      User identifier

    - `email_address: string or null`

      User's email address. Null when the user is no longer a member of an organization the key may read; `id` remains set so attribution is preserved. The messages endpoint does not resolve email addresses, so this field is always null there.

  - `status: string`

    Session lifecycle state. One of `active`, `paused`, `archived`, or `failed` (the lifecycle states the owning product surface exposes), or `pending`, a brief transient state that resolves before any transcript content exists. The list endpoint includes `pending` sessions; the messages endpoint returns 404 for them. Deleted sessions are not returned on either endpoint. Treat unrecognized values as an unknown state rather than an error.

  - `tags: map[string]`

    The tags set on the session itself, as a map from each tag key's text to its value's text. Empty when the session has no tags, while it is in a project, or when its tags aren't served. It can also be empty if the session is stored under a customer-managed key or if the organization's data is kept for a limited time, so an empty map doesn't always mean that the session has no tags.

  - `updated_at: string`

    When the session was last modified (RFC 3339, UTC)

    format: date-time

  - `user: object or null`

    The user who owns the session. Null for sessions owned by an automated agent rather than a user. At most one of `user` and `agent_id` is set. For a user who is no longer a member of an organization the key may read, the object is populated with `email_address` set to null.

    - `id: string`

      User identifier

    - `email_address: string or null`

      User's email address. Null when the user is no longer a member of an organization the key may read; `id` remains set so attribution is preserved. The messages endpoint does not resolve email addresses, so this field is always null there.
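
The session fields above call for tolerant handling of unknown values and nulls. The following is a minimal sketch of one way to apply those rules, assuming each field has already been extracted as plain text with null passed as an empty string. The function names, output labels, and key format are hypothetical, not part of the API.

```bash
# Hypothetical helpers. Assumption: a null field is passed as an empty string.

# Known product_surface values pass through; anything else (or null) is unclassified.
classify_surface() {
  case "${1:-}" in
    cowork_remote|claude_tag|claude_in_slack_legacy|claude_projects) echo "$1" ;;
    *) echo "unclassified" ;;
  esac
}

# Known status values pass through; anything else is an unknown state, not an error.
classify_status() {
  case "${1:-}" in
    active|paused|archived|failed|pending) echo "$1" ;;
    *) echo "unknown" ;;
  esac
}

# Arguments: user.id, agent_id, started_by_user.id.
# At most one of user and agent_id is set, so both may be empty.
session_actor() {
  if [ -n "${1:-}" ]; then
    echo "user:$1"
  elif [ -n "${2:-}" ] && [ -n "${3:-}" ]; then
    echo "agent:$2 started_by:$3"
  elif [ -n "${2:-}" ]; then
    echo "agent:$2"
  else
    echo "unattributed"
  fi
}

# Arguments: channel_id, thread_id. A thread_id is unique only within its
# channel, so the key (hypothetical format) combines both; a null thread_id
# means the whole channel or direct message.
slack_conversation_key() {
  printf '%s/%s\n' "$1" "${2:-whole}"
}
```

Attribution here relies on `id` rather than `email_address`, since `id` remains set when the address is null. The Slack key only applies to list results, because `slack` is always null on the messages endpoint.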

#### Example

```bash
curl "https://api.anthropic.com/v1/compliance/apps/sessions/remote/$CLAUDE_REMOTE_SESSION_ID/messages" \
    -H 'anthropic-version: 2026-10-21' \
    -H "Authorization: Bearer $ANTHROPIC_COMPLIANCE_API_KEY"
```
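
The request above returns a single page. The following is a minimal sketch of a loop that reads every page, assuming `jq` is installed, that this endpoint accepts the previous `next_page` token in a `page` query parameter (as the local sessions list does), and that `next_page` is null or absent on the last page. The function name `fetch_all_messages` is hypothetical.

```bash
# Hypothetical helper: print every message of a remote session, one JSON object per line.
fetch_all_messages() {
  url="https://api.anthropic.com/v1/compliance/apps/sessions/remote/$1/messages"
  page=""
  while :; do
    # Assumption: the token is sent as the `page` query parameter.
    # It is opaque, so it is URL-encoded and passed back unchanged.
    if [ -n "$page" ]; then
      set -- --data-urlencode "page=$page"
    else
      set --
    fi

    # --fail makes curl exit non-zero on HTTP errors, such as the 404 for a pending session.
    body=$(curl --silent --show-error --fail --get "$url" "$@" \
      -H 'anthropic-version: 2026-10-21' \
      -H "Authorization: Bearer $ANTHROPIC_COMPLIANCE_API_KEY") || return 1

    printf '%s\n' "$body" | jq -c '.data[]'

    # Assumption: next_page is null or absent on the last page.
    page=$(printf '%s\n' "$body" | jq -r '.next_page // empty')
    [ -n "$page" ] || return 0
  done
}
```

For example, `fetch_all_messages "$CLAUDE_REMOTE_SESSION_ID" > messages.jsonl` would write the transcript to a file and return non-zero if any request fails.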

##### Response (200)

```json
{
  "data": [
    {
      "id": "id",
      "content": [
        {
          "added_as_context": true,
          "text": "text",
          "truncated": true,
          "type": "text"
        }
      ],
      "content_unavailable": true,
      "created_at": "2019-12-27T18:11:19.117Z",
      "delivery": {
        "authority": "human_other",
        "event_kind": "event_kind",
        "sender": {
          "type": "slack_user",
          "user_id": "user_id"
        },
        "sent_at": "sent_at",
        "type": "poll_event"
      },
      "role": "assistant",
      "sent_by_user_id": "sent_by_user_id"
    }
  ],
  "next_page": "next_page",
  "session": {
    "id": "id",
    "agent_id": "agent_id",
    "claude_project_id": "claude_project_id",
    "created_at": "2019-12-27T18:11:19.117Z",
    "organization_uuid": "organization_uuid",
    "product_surface": "product_surface",
    "scheduled_task_id": "scheduled_task_id",
    "scheduled_task_trigger": "api",
    "slack": {
      "channel_id": "channel_id",
      "thread_id": "thread_id",
      "workspace_id": "workspace_id"
    },
    "started_by_user": {
      "id": "id",
      "email_address": "email_address"
    },
    "status": "status",
    "tags": {
      "foo": "string"
    },
    "updated_at": "2019-12-27T18:11:19.117Z",
    "user": {
      "id": "id",
      "email_address": "email_address"
    }
  }
}
```
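
A response of this shape can be flattened into a readable transcript. The following is a minimal sketch, assuming `jq` is installed and that `content_unavailable` and `truncated` mark missing and shortened content respectively; blocks whose `type` is not `text` are skipped. The function name `render_transcript` and the bracketed markers are hypothetical.

```bash
# Hypothetical helper: read one response page on stdin and print
# created_at, role, and text for each message, separated by tabs.
# Assumption: content_unavailable marks missing content and truncated marks shortened text.
render_transcript() {
  jq -r '
    .data[]
    | . as $m
    | if $m.content_unavailable then
        "[content unavailable]"
      else
        [ $m.content[]
          | select(.type == "text")
          | .text + (if .truncated then " [truncated]" else "" end)
        ] | join(" ")
      end
    | "\($m.created_at)\t\($m.role)\t\(.)"
  '
}
```

The sample response fills every field with a placeholder. In a real response from this endpoint, `slack` and `email_address` are always null, and at most one of `user` and `agent_id` is set.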