---
title: Settings
url: https://platform.claude.com/docs/en/api/compliance/organizations/settings
---

# Settings

## Get effective organization settings

**GET** `/v1/compliance/organizations/{organization_id}/settings`

Retrieve the effective settings for an organization.

Returns the settings currently in force for the given organization: the
enforced state after all policies are applied, which may differ from what
is configured in the admin console. Limits that come from a member's role
are not reflected.

Settings that an organization's administrators cannot change (for example,
ones controlled by Anthropic policy or not available to the organization)
are omitted from the list. The exception is settings that report a
compliance arrangement with Anthropic:

- The HIPAA compliance and Access Transparency settings are always included.
- The API zero data retention setting is reported for Claude Console
  organizations.
- The Claude Code zero data retention, customer-managed encryption keys
  (CMEK), and US-only inference settings are reported for Claude Enterprise
  organizations, as are the HIPAA configuration for Claude Code and Cowork
  and the unified HIPAA configuration (`hipaa_full_configuration_enabled`).

Each of these settings reports whether the arrangement is in place at the
organization level; a retention setting on an individual workspace is not
reflected.
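
A minimal sketch of collecting these compliance-arrangement settings from a parsed response. The mapping from each arrangement to a setting name is inferred from the descriptions under Returns, and the `compliance_summary` helper, the `"console"` and `"enterprise"` labels, and the sample response are hypothetical.

```python
# Assumption: names are matched to arrangements from their descriptions.
ALWAYS_REPORTED = ("hipaa_compliance_enabled", "access_transparency_enabled")

# Hypothetical labels for the two kinds of organization.
REPORTED_BY_ORG_KIND = {
    "console": ("api_zero_data_retention_enabled",),
    "enterprise": (
        "claude_enterprise_claude_code_zero_data_retention_enabled",
        "cmek_enabled",
        "us_only_inference_enabled",
        "hipaa_claude_code_cowork_restrictions_enabled",
        "hipaa_full_configuration_enabled",
    ),
}


def compliance_summary(response: dict, org_kind: str) -> dict:
    """Hypothetical helper: map each expected setting to its value, or None if absent."""
    values = {s.get("name"): s.get("value") for s in response["settings"]}
    names = ALWAYS_REPORTED + REPORTED_BY_ORG_KIND[org_kind]
    return {name: values.get(name) for name in names}


# Hypothetical, trimmed response for a Claude Console organization.
sample = {
    "settings": [
        {"type": "boolean", "name": "hipaa_compliance_enabled", "value": False},
        {"type": "boolean", "name": "access_transparency_enabled", "value": True},
        {"type": "boolean", "name": "api_zero_data_retention_enabled", "value": True},
    ]
}
summary = compliance_summary(sample, "console")
print(summary)
```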

The organization must belong to the API key's organization hierarchy;
unknown organizations and organizations outside the hierarchy return 404.

Some settings have their own rules for when they appear or what they report:

- The `verified_domains`, `identity_providers`, `organization_creation_blocked`,
  `connector_domain_guard_enabled`, and `centralized_management_enabled`
  settings describe the whole parent organization and are returned only to
  API keys that are not restricted to a single organization.
- The `organization_creation_blocked` and `connector_domain_guard_enabled`
  settings are true only while the parent organization has a verified domain.
- The `compliance_api_logging_enabled` setting reports whether compliance
  logging is on for this organization, and is omitted on plans without the
  Compliance API.
- The `smart_reports_attribution_enabled` setting can be omitted when the API
  key was not created in the requested organization; its absence does not
  mean it is off.
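
Because a setting can be left out of the response without being off, a client may want to treat a boolean setting as having three states. The sketch below shows one way to do that; the `State` enum, the `boolean_state` helper, and the sample response are hypothetical.

```python
from enum import Enum


class State(Enum):
    """Hypothetical three-state view of a boolean setting."""

    ON = "on"
    OFF = "off"
    NOT_REPORTED = "not reported"


def boolean_state(response: dict, name: str) -> State:
    """Hypothetical helper: keep an omitted setting distinct from a false one."""
    for setting in response["settings"]:
        if setting.get("name") == name:
            return State.ON if setting["value"] else State.OFF
    # The setting was omitted, so nothing can be concluded about its value.
    return State.NOT_REPORTED


# Hypothetical, trimmed response.
sample = {
    "settings": [
        {"type": "boolean", "name": "compliance_api_logging_enabled", "value": True},
        {"type": "boolean", "name": "web_search_enabled", "value": False},
    ]
}

print(boolean_state(sample, "web_search_enabled").value)  # off
print(boolean_state(sample, "smart_reports_attribution_enabled").value)  # not reported
```

Defaulting a missing name to `False` would report an omitted setting as off, which this version avoids.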

### Path parameters

- `organization_id: string`

  The organization's UUID.

### Headers

- `"anthropic-version": string`

  The version of the Claude API to use. Send an available version on every request. A request that sends a value that is not an available version, including an empty value, returns a 400 error. This endpoint treats a request that omits this header as version `2023-06-01`; some other Compliance API endpoints return a 400 error instead.

  See [API versions](https://platform.claude.com/docs/en/api/versioning?sdk=http) for the available versions.

- `"x-api-key": optional string`
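
A minimal sketch of calling this endpoint with the Python standard library, sending both headers and handling the 404 case. The helper names, the example UUID, and the placeholder key are hypothetical.

```python
import json
import urllib.error
import urllib.request
import uuid
from typing import Optional

BASE_URL = "https://api.anthropic.com"


def build_request(organization_id: str, api_key: str) -> urllib.request.Request:
    """Hypothetical helper: build the GET request without sending it."""
    org = uuid.UUID(organization_id)  # Raises ValueError for a malformed UUID.
    url = f"{BASE_URL}/v1/compliance/organizations/{org}/settings"
    headers = {"anthropic-version": "2026-10-21", "x-api-key": api_key}
    return urllib.request.Request(url, headers=headers, method="GET")


def fetch_settings(organization_id: str, api_key: str) -> Optional[dict]:
    """Hypothetical helper: return the parsed body, or None on a 404."""
    try:
        with urllib.request.urlopen(build_request(organization_id, api_key)) as resp:
            return json.load(resp)
    except urllib.error.HTTPError as err:
        if err.code == 404:
            # Unknown organization, or one outside the key's hierarchy.
            return None
        raise  # Includes the 400 returned for an unavailable version.


# Hypothetical UUID and placeholder key; nothing is sent here.
request = build_request("123e4567-e89b-12d3-a456-426614174000", "YOUR_API_KEY")
print(request.get_method(), request.full_url)
```

Sending `anthropic-version` explicitly keeps the same code usable with Compliance API endpoints that reject a request without it.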

### Returns
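
A rough sketch of how some of the returned fields might be combined: `is_active` and `expires_at` for an API key. The helper name and sample data are hypothetical.

```python
from datetime import datetime, timezone
from typing import Optional


def key_can_authenticate(key: dict, now: datetime) -> Optional[bool]:
    """Hypothetical helper: True if the key is active and has not expired, or None if `expires_at` is omitted."""
    if not key["is_active"]:
        return False  # Deactivated keys are listed but cannot authenticate.
    if "expires_at" not in key:
        return None
    expires_at = key["expires_at"]
    if expires_at is None:
        return True  # Null means no expiry.
    return datetime.fromisoformat(expires_at.replace("Z", "+00:00")) > now


# Hypothetical, trimmed response.
sample = {
    "api_keys": [
        {"id": "key_a", "is_active": True, "expires_at": None},
        {"id": "key_b", "is_active": True, "expires_at": "2025-01-01T00:00:00Z"},
        {"id": "key_c", "is_active": False, "expires_at": None},
    ],
}

now = datetime(2025, 6, 1, tzinfo=timezone.utc)
usable = [k["id"] for k in sample["api_keys"] if key_can_authenticate(k, now)]
print(usable)  # ['key_a']
```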

- `type: optional "effective_organization_settings"`

  default: effective_organization_settings

- `api_keys: array of object`

  Compliance API keys configured for the organization hierarchy, ordered by creation time ascending. Key secret values are never included.

  - `type: optional "compliance_api_key"`

    default: compliance_api_key

  - `id: string`

    Unique identifier for the API key.

  - `created_at: string`

    When the key was created.

    format: date-time

  - `created_by_id: string or null`

    Identifier of the user who created the key, or null when the key was created by automation or its creator's account no longer exists.

  - `is_active: boolean`

    Whether the key is currently active. A deactivated key is listed for audit visibility but cannot authenticate requests.

  - `name: string`

    The name given to the API key when it was created.

  - `scopes: array of string`

    The permission scopes granted to the key.

  - `expires_at: optional string or null`

    When the key will stop authenticating, or null when the key does not expire.

    format: date-time

- `organization_id: string`

- `settings: array of Boolean or Integer or String or 11 more`

  - `Boolean object`

    A setting whose enforced value is a single true/false flag.

    The words in quotes after "Admin setting" are the setting's label in organization
    settings. Labels can change, and can differ between organizations.

    - `type: optional "boolean"`

      default: boolean

    - `name: "access_transparency_enabled" or "ai_powered_artifacts_enabled" or "analytics_api_enabled" or 134 more`

      - `"access_transparency_enabled"`

        Whether Access Transparency is on for the whole organization. When false, it can still be on for individual workspaces.

      - `"ai_powered_artifacts_enabled"`

        Whether artifacts can use Claude. Admin setting: "AI-powered artifacts".

      - `"analytics_api_enabled"`

        Whether the Analytics API is on. Admin setting: "Analytics API".

      - `"api_workbench_feedback_collection_enabled"`

        Whether members of a Claude Console organization can rate responses in the Workbench and share that feedback with Anthropic.

      - `"api_zero_data_retention_enabled"`

        Whether Anthropic has turned on zero data retention for the Claude Console organization. This value might not apply to workspaces that have their own retention setting.

      - `"artifact_app_full_access_enabled"`

        Whether artifacts installed as apps can ask members for full access to their computer.

      - `"artifact_app_permissions_enabled"`

        Whether artifacts installed as apps can ask members for permission to use desktop features, such as notifications and keyboard shortcuts.

      - `"artifact_connectors_enabled"`

        Whether artifacts can use connectors. Admin setting: "Enable artifact connectors".

      - `"artifact_external_sharing_enabled"`

        Whether members can share artifacts by public link. When false, an admin can still allow a public link for a single artifact. Admin setting: "External sharing".

      - `"artifact_install_as_app_enabled"`

        Whether members can install artifacts as apps in Claude Desktop.

      - `"artifact_motion_record_enabled"`

        Whether members can record their screen, camera, and microphone and add the recording to a Motion artifact. Admin setting: "Record in Motion".

      - `"artifact_organization_wide_sharing_enabled"`

        Whether members can share artifacts with the whole organization. Admin setting: "Organization-wide sharing".

      - `"artifact_outside_organization_invites_enabled"`

        Whether members can invite people outside the organization to an artifact by email. A separate setting controls invitations within the parent organization. Admin setting: "Email invitations outside your organization".

      - `"artifact_presence_enabled"`

        Whether people can see who is viewing an artifact. Admin setting: "Viewer activity".

      - `"artifact_publishing_enabled"`

        Whether members can create, edit, and share artifacts. When false, some existing artifacts and links still work. Admin setting: "Artifacts".

      - `"artifact_type_dashboards_enabled"`

        Whether members can create artifacts of Anthropic's built-in Data type, such as dashboards. Admin setting: "Data", under "Artifact types".

      - `"artifact_type_design_enabled"`

        Whether members can create artifacts of Anthropic's built-in Design type. For standalone Claude Design, see `claude_design_enabled`. Admin setting: "Design", under "Artifact types".

      - `"artifact_type_docs_enabled"`

        Whether members can create artifacts of Anthropic's built-in Docs type. Admin setting: "Docs", under "Artifact types".

      - `"artifact_type_motion_enabled"`

        Whether members can create artifacts of Anthropic's built-in Motion type. Admin setting: "Motion", under "Artifact types".

      - `"artifact_type_sheets_enabled"`

        Whether members can create artifacts of Anthropic's built-in Sheets type. Admin setting: "Sheets", under "Artifact types".

      - `"artifact_type_slides_enabled"`

        Whether members can create artifacts of Anthropic's built-in Slides type. Admin setting: "Slides", under "Artifact types".

      - `"artifact_type_whiteboard_enabled"`

        Whether members can create artifacts of Anthropic's built-in Whiteboard type. Admin setting: "Whiteboard", under "Artifact types".

      - `"ask_your_org_enabled"`

        Whether members can search across the organization's connected sources. Admin setting: "Ask your org", or the organization's own name for it.

      - `"browser_captcha_attempts_enabled"`

        Whether members can have Claude try to solve CAPTCHAs and other human verification challenges when it works in a browser.

      - `"browser_sign_in_code_lookup_enabled"`

        Whether members can have Claude find and use one-time sign-in codes when it works in a browser.

      - `"built_in_browser_data_import_enabled"`

        Whether members can import cookies and site data from other browsers into the built-in browser. Admin setting: "Import cookies from other browsers".

      - `"built_in_browser_enabled"`

        Whether Claude can use the built-in browser of the Claude desktop app to open websites. Admin setting: "Built-in browser".

      - `"centralized_management_enabled"`

        Whether the parent organization is enrolled in Centralized Management.

      - `"chat_cowork_unified_enabled"`

        Whether unified Chat and Cowork is on. Admin setting: "Chat and Cowork unified".

      - `"chat_enabled"`

        Whether members can use chat. This setting also controls whether they can use projects outside Cowork. Admin setting: "Chat".

      - `"claude_academy_inference_enabled"`

        Whether members can use Claude in Claude Academy. Admin setting: "Claude in Academy".

      - `"claude_ai_ccr_support_sharing_enabled"`

        Whether the Anthropic support access setting for Claude Code sessions is on.

      - `"claude_ai_chat_external_sharing_enabled"`

        Whether members can share chats with people outside the organization.

      - `"claude_ai_chat_org_sharing_enabled"`

        Whether members can share a chat with everyone in the organization, unless another restriction prevents it. Admin setting: "Share chats with everyone in your organization".

      - `"claude_ai_chat_sharing_enabled"`

        Whether members can share chats. Admin setting: "Share chats".

      - `"claude_ai_feedback_collection_enabled"`

        Whether members can rate Claude's responses and share that feedback with Anthropic. Admin setting: "Rate chats".

      - `"claude_ai_integration_sharing_enabled"`

        Whether members can share chats that use connectors. Admin setting: "Share chats that use connectors".

      - `"claude_ai_skill_plugins_scanning_enabled"`

        Whether skills and plugins are scanned for security concerns when they are uploaded. A member's own uploads are not scanned if their custom role does not include scanning.

      - `"claude_code_desktop_bypass_permissions_enabled"`

        A former admin setting for Claude Code's bypass permissions mode. False does not mean that the mode is blocked. To block it, set `permissions.disableBypassPermissionsMode` to `disable` in Claude Code's managed settings.

      - `"claude_code_desktop_enabled"`

        Whether members can use Claude Code in the Claude desktop app. Admin setting: "Desktop", for Claude Code.

      - `"claude_code_fast_mode_enabled"`

        Whether members can use fast mode in Claude Code. Admin setting: "Fast mode".

      - `"claude_code_managed_settings_group_based"`

        Whether groups of members have their own Claude Code managed settings, in place of one configuration for the organization.

      - `"claude_code_metrics_logging_enabled"`

        Whether Claude Code sends usage metrics for the organization's analytics. Admin setting: "Claude Code analytics".

      - `"claude_code_personal_environments_disabled"`

        Whether members are blocked from creating personal Anthropic-hosted environments for Claude Code and from starting cloud sessions or scheduled tasks in them. Admin setting: "Allow members to create personal environments". The value is true when that setting is off.

      - `"claude_code_remote_control_enabled"`

        Whether members can use claude.ai or the Claude mobile app to continue Claude Code sessions that run on their computer. Admin setting: "Remote Control".

      - `"claude_code_review_enabled"`

        Whether Claude can review the organization's pull requests through Code Review. When false, members can still start reviews from Claude Code. Admin setting: "Allow code review".

      - `"claude_code_review_tips_enabled"`

        Whether Claude adds tips about Code Review to pull requests. Admin setting: "Show tips on pull requests".

      - `"claude_code_routines_enabled"`

        Whether members can create scheduled and webhook-triggered tasks that run Claude Code in the cloud. Turning this setting off also turns off Cowork's scheduled tasks in the cloud. Claude Tag's scheduled tasks can still run. Admin setting: "Scheduled tasks".

      - `"claude_code_security_enabled"`

        Whether Claude Security is on. Admin setting: "Turn on for your organization", for Claude Security.

      - `"claude_code_trusted_devices_required"`

        Whether members must verify each new device before it can connect remotely to Claude on their computer. Admin setting: "Require trusted devices".

      - `"claude_code_web_enabled"`

        Whether members can use Claude Code in cloud sessions. Admin setting: "Cloud sessions".

      - `"claude_code_workflows_enabled"`

        Whether members can run dynamic workflows in Claude Code. Admin setting: "Dynamic workflows".

      - `"claude_data_certified_queries_enabled"`

        Whether the organization can certify Claude Data queries and artifacts as trusted. Before queries can be certified, an admin must also choose a plugin to store them. Claude can read the stored queries wherever that plugin is installed, even when this setting is false. Admin setting: "Certified queries", under "Data".

      - `"claude_data_live_sharing_enabled"`

        Whether an editor can let viewers in the organization run a Data artifact's queries with the editor's connector access. Those viewers can see the results without their own access to the data source. Access Transparency or organization-wide zero data retention might block this feature even when the setting is true. Admin setting: "Live sharing", under "Data".

      - `"claude_design_enabled"`

        Whether members can access their projects in standalone Claude Design. For designs that are artifacts, see `artifact_type_design_enabled`. Admin setting: "Enable for your organization", for Claude Design.

      - `"claude_desktop_organization_required"`

        Whether members who also belong to another organization must switch to this one when they sign in to Claude Desktop. Device management or another organization's settings can prevent the switch. This setting does not stop people from signing in with another account. Admin setting: "Require this organization in Claude Desktop".

      - `"claude_enterprise_claude_code_zero_data_retention_enabled"`

        Whether zero data retention applies to Claude Code.

      - `"claude_for_apple_watch_enabled"`

        Whether members can use Claude for Apple Watch. Admin setting: "Claude for Apple Watch".

      - `"claude_in_chrome_enabled"`

        Whether members can use Claude in Chrome. Admin setting: "Claude in Chrome".

      - `"claude_in_slack_direct_messages_enabled"`

        Whether members can send direct messages to Claude Tag. Admin setting: "Allow direct messages", for Claude Tag.

      - `"claude_in_slack_enabled"`

        Whether members can use Claude Tag. Admin setting: "Claude Tag".

      - `"claude_in_slack_verified_domain_required"`

        Whether a member's Slack email address must be on a verified domain before they can connect Slack to their Claude account in this organization. Admin setting: "Restrict to your verified domains", for Claude Tag.

      - `"claude_science_auto_mode_enabled"`

        Whether members can use auto mode in the standalone Claude Science desktop app. In auto mode, Claude approves its own actions.

      - `"claude_science_custom_connectors_enabled"`

        Whether members can add custom connectors in the standalone Claude Science desktop app.

      - `"claude_science_custom_skills_enabled"`

        Whether members can add custom skills in the standalone Claude Science desktop app.

      - `"claude_science_enabled"`

        Whether the standalone Claude Science desktop app is on. Even when false, members might be able to use Claude Science in Claude.

      - `"claude_science_local_work_import_enabled"`

        Whether members can import Claude Science work into their account in the organization. This setting applies to work saved on their computer under another sign-in.

      - `"claude_science_managed_network_allowlist_enabled"`

        Whether the organization manages the network allowlist for the standalone Claude Science desktop app. When false, each member manages their own allowlist.

      - `"claude_science_memory_enabled"`

        Whether memory is on in the standalone Claude Science desktop app.

      - `"claude_science_modal_enabled"`

        Whether members can connect Modal cloud compute in the standalone Claude Science desktop app.

      - `"claude_science_scientific_model_endpoints_enabled"`

        Whether members can use scientific model endpoints in the standalone Claude Science desktop app.

      - `"claude_science_ssh_hosts_enabled"`

        Whether members can use SSH hosts with Claude Science.

      - `"cmek_enabled"`

        Whether the organization uses a customer-managed encryption key (CMEK). Admin setting: "Encryption keys".

      - `"code_execution_enabled"`

        Whether Claude can run code in the cloud and create files in chats. Cowork and Claude Code have their own settings. Admin setting: "Cloud code execution and file creation".

      - `"code_execution_network_egress_enabled"`

        Whether code that Claude runs in chats has network access. The value is false when code execution is off for chats, even if Cowork has network access. Admin setting: "Network access".

      - `"compliance_api_logging_enabled"`

        Whether the organization's activities are recorded for the Compliance API. Admin setting: "Compliance API".

      - `"computer_access_enabled"`

        Whether members can let Claude access their computer's files, apps, and browser from scheduled tasks, Claude on the web, or the Claude mobile apps. For Claude Code Remote Control, see `claude_code_remote_control_enabled`. Admin setting: "Computer access".

      - `"connector_domain_guard_enabled"`

        Whether connecting a service by signing in to it with an email address on a verified domain is limited to the enterprise's Claude accounts. This restriction applies to supported connectors. Admin setting: "Restrict verified-domain connectors to your enterprise".

      - `"connector_file_downloads_enabled"`

        Whether members can get files from connectors.

      - `"connector_file_uploads_enabled"`

        Whether members can send files to connectors.

      - `"connector_requests_enabled"`

        Whether members can ask for connectors that the organization does not have. Admin setting: "Let members request connectors".

      - `"connector_tools_default_always_allow"`

        Whether members can choose "Always allow" for a connector tool. Even when false, connector tools can run without approval in some places, such as scheduled tasks. Some organizations do not have an admin switch for this setting. For Cowork and cloud sessions, see also `cowork_mcp_always_allow_enabled`.

      - `"content_redaction_enabled"`

        Whether content redaction applies to the organization. This does not mean that Claude removes sensitive data from conversations. Admins cannot change this setting directly. It depends on arrangements with Anthropic, such as the HIPAA configuration or organization-wide zero data retention.

      - `"cowork_act_without_asking_mode_enabled"`

        Whether members can let Claude act without asking for approval in Cowork. In unified Chat and Cowork, this setting applies to scheduled tasks and the built-in browser. Admin setting: "Allow 'Skip all approvals' mode".

      - `"cowork_auto_mode_enabled"`

        Whether members can let Claude approve its own actions after a safety check. This setting applies to Cowork and to unified Chat and Cowork. Admin setting: "Allow Auto mode".

      - `"cowork_enabled"`

        Whether members can use Cowork as a separate product. For unified Chat and Cowork, see `chat_cowork_unified_enabled`. Admin setting: "Enable for your organization", for Cowork.

      - `"cowork_live_artifacts_enabled"`

        Whether members can use and share Live Artifacts, which are pages that Cowork saves on a member's computer. Admin setting: "Live Artifacts in Cowork".

      - `"cowork_mcp_always_allow_enabled"`

        Whether members can choose "Always allow" for connector tools that can make changes. This setting applies to Cowork, cloud sessions, and unified Chat and Cowork. Even when false, scheduled tasks can run these tools without approval. Admin setting: "Allow 'Always allow' for connector tools".

      - `"cowork_otlp_export_configured"`

        Whether an OpenTelemetry endpoint is set for Cowork monitoring.

      - `"desktop_extension_allowlist_enabled"`

        Whether members can install only the desktop extensions on the organization's allowlist. Admin setting: "Desktop extension allowlist".

      - `"directory_sync_enabled"`

        Whether directory sync (SCIM) is on.

      - `"discoverability_enabled"`

        Whether people can find the organization by their email domain and either join or ask to join. `discoverable_domains` lists the eligible domains. Admin setting: "Discoverable", in the list of domains.

      - `"efficient_mode_enabled"`

        Whether efficient mode is on for unified Chat and Cowork.

      - `"email_updates_from_anthropic_enabled"`

        Whether the organization allows Anthropic to email its members about new features, tips, and offers. This setting does not apply to Owners and Primary Owners, or to other email, such as account notices and event invitations. The value does not reflect a member's own choice to unsubscribe. Admin setting: "Email updates from Anthropic".

      - `"frontier_data_use_enabled"`

        Whether the frontier services data use setting is on.

      - `"group_skill_sharing_enabled"`

        Whether members can share skills and plugins with groups.

      - `"hipaa_claude_code_cowork_restrictions_enabled"`

        Whether the HIPAA configuration also applies to Claude Code and Cowork in local mode.

      - `"hipaa_compliance_enabled"`

        Whether the organization has the HIPAA configuration. Admin setting: "HIPAA configuration".

      - `"hipaa_full_configuration_enabled"`

        Whether the HIPAA configuration also applies to unified Claude, Claude Code cloud sessions, and other cloud features. The value is false while zero data retention applies to Claude Code. Admin setting: "Unified HIPAA configuration".

      - `"inference_hooks_enabled"`

        Whether Inference hooks are allowed for the organization. To see whether prompts are inspected, check `inference_hooks_configuration`. Admin setting: "Allow for your organization", under "Inference hooks".

      - `"inline_visualizations_enabled"`

        Whether Claude can show interactive charts and diagrams in a conversation. Admin setting: "Inline visualizations".

      - `"invite_link_enabled"`

        Whether people can join with an invite link. Admin setting: "Invite link".

      - `"ip_allowlist_enabled"`

        Whether access is limited to the addresses in `ip_allowlist_ip_ranges`. Admin setting: "IP allowlist".

      - `"join_request_auto_approval_enabled"`

        Whether people can join without an admin's approval when a member invites them or when they find the organization. Admin setting: "New member approval".

      - `"location_metadata_enabled"`

        Whether Claude can use members' approximate location (city or region). Admin setting: "Location metadata".

      - `"managed_mobile_apps_enabled"`

        Whether the organization allows Claude for Intune. True does not mean that the app is set up. Admin setting: "Mobile app restriction".

      - `"member_invites_enabled"`

        Whether members can invite people by email. Admin setting: "Member invites".

      - `"member_usage_dashboard_visible"`

        Whether members can see their own spend by product, model, and skill. Admin setting: "Member analytics".

      - `"member_usage_ring_enabled"`

        Whether members see a ring in the chat and Cowork message box when they are close to their own usage or spend limit. The ring shows how much of that limit they have used. This setting does not apply to the mobile apps. Admin setting: "Usage ring in the message box".

      - `"memory_enabled"`

        Whether Claude remembers context from each member's own past chats. This setting does not apply to searching past chats. Admin setting: "Enable memory for your team".

      - `"office_agents_otlp_export_configured"`

        Whether an OpenTelemetry endpoint is set for Office agents monitoring.

      - `"org_wide_skill_sharing_enabled"`

        Whether members can share skills with the whole organization. If the response has `claude_ai_skill_publish_policy`, use that setting instead.

      - `"organization_creation_blocked"`

        Whether people with an email address on a verified domain are blocked from creating organizations, including personal accounts. Admin setting: "Restrict organization creation".

      - `"organization_instructions_configured"`

        Whether the organization has saved instructions for Claude that apply to every member. The response does not include the instructions. Admin setting: "Organization instructions".

      - `"product_feedback_enabled"`

        Whether the organization allows members to share product feedback with Anthropic and receive user research invitations. Even when true, feedback can be blocked for other reasons, such as a customer-managed encryption key. Admin setting: "Product feedback and research" in Claude Team and Enterprise, and "Product feedback" in the Claude Console. To see whether members can rate Claude's responses, check `claude_ai_feedback_collection_enabled`.

      - `"project_sharing_enabled"`

        Whether members can share projects. Admin setting: "Share projects".

      - `"public_mobile_apps_enabled"`

        Whether the organization allows Claude's mobile apps, such as Claude for iOS and Claude for Android. This value does not apply to Claude for Intune. Admin setting: "Mobile app restriction".

      - `"public_projects_enabled"`

        Whether members can share projects with everyone in the organization. Admin setting: "Public projects".

      - `"scim_welcome_email_enabled"`

        Whether members get a welcome email when directory sync adds them. Admin setting: "Send a welcome email to new members".

      - `"security_posture_page_enabled"`

        Whether the Security Center page in organization settings is on.

      - `"skill_sharing_enabled"`

        Whether members can share skills and plugins with specific people.

      - `"skills_enabled"`

        Whether members can use skills in Claude, and whether Claude Code can sync skills and plugins from Claude. When false, Claude Code can still use skills and plugins on a member's computer, and plugins can still work in some organizations.

      - `"skills_over_mcp_enabled"`

        Whether members can use the skills that connectors serve.

      - `"smart_reports_attribution_enabled"`

        Whether Smart Reports can show which member ran a session. Even when false, a name can appear in a report. The value can be true while Smart Reports are off, because it also applies to earlier reports. Admin setting: "Allow attribution to individual org members".

      - `"smart_reports_enabled"`

        Whether Smart Reports are on. These reports show how the organization uses Claude.

      - `"sso_claude_ai_enforced"`

        Whether single sign-on is required for Claude on every verified domain. Admin setting: "Require SSO for Claude".

      - `"sso_console_enforced"`

        Whether single sign-on is required for the Claude Console on every verified domain. Admin setting: "Require SSO for Console".

      - `"sso_enabled"`

        Whether single sign-on (SSO) is on. Admin setting: "Single sign-on (SSO)".

      - `"sso_seat_tier_assignment_enabled"`

        Whether members get their seat tier from their identity provider groups. Admin setting: "Assign seat tiers to IdP groups".

      - `"support_contact_always_include_admins_owners"`

        Whether admins and owners are automatically included among the members who can contact Anthropic's support team. Admin setting: "Always include admins and owners".

      - `"support_contacts_enabled"`

        Whether designated members can contact Anthropic's support team when the AI support agent cannot help. Admin setting: "Message the Anthropic team".

      - `"third_party_interactive_content_enabled"`

        Whether Claude can show maps, images, and other visual content from third-party services. Admin setting: "Interactive content".

      - `"us_only_inference_enabled"`

        Whether inference runs only in the United States. Admin setting: "US-only inference".

      - `"user_skill_creation_enabled"`

        Whether members can upload or create their own skills and plugins in Claude. This setting does not apply to Claude Code skills and plugins stored on a member's computer. Admin setting: "User-created skills".

      - `"voice_mode_enabled"`

        Whether the organization's setting for voice mode is on.

      - `"web_search_enabled"`

        Whether Claude can search the web in chat and Cowork. This setting does not apply to Claude Code. Admin setting: "Web search".

      - `"work_across_apps_enabled"`

        Whether Claude can share context between apps such as Excel and PowerPoint. Admin setting: "Let Claude work across apps".

    - `value: boolean`

  - `Integer object`

    A setting whose enforced value is a whole number; null means no limit
    or value is in force.

    - `type: optional "integer"`

      default: integer

    - `name: "account_session_duration_seconds" or "claude_code_managed_settings_version" or "claude_in_slack_session_retention_days" or "security_posture_comparison_window_days"`

      - `"account_session_duration_seconds"`

        The number of seconds after which members must sign in again. Admin setting: "Shortened session length".

      - `"claude_code_managed_settings_version"`

        The version number of the organization's Claude Code managed settings. The response does not include the managed settings themselves. Admin setting: "Managed settings".

      - `"claude_in_slack_session_retention_days"`

        The number of days without activity after which Claude Tag sessions can be deleted, even while Claude Tag is off. Some sessions are kept longer. The value is null while this setting is off. Admin setting: "Retention policy", for Claude Tag.

      - `"security_posture_comparison_window_days"`

        How many days of changes Security Center is set to show (7 or 30).

    - `value: number or null`

  - `String object`

    A setting whose enforced value is a single string; null means no value
    is configured.

    - `type: optional "string"`

      default: string

    - `name: "claude_code_default_worker_environment_id" or "claude_code_default_worker_pool_id" or "claude_code_review_level" or 4 more`

      - `"claude_code_default_worker_environment_id"`

        The ID of the default environment for Claude Code cloud sessions. Admin setting: "Default environment".

      - `"claude_code_default_worker_pool_id"`

        The ID of the default pool of self-hosted runners for Claude Code cloud sessions. Admin setting: "Default environment".

      - `"claude_code_review_level"`

        The default level for Claude's code reviews (`low`, `medium`, or `high`). It applies to repositories that do not have their own review level.

      - `"claude_data_certified_queries_plugin_id"`

        The ID of the plugin chosen to store the organization's Claude Data certified queries. The ID is returned even when certified queries are turned off or the plugin has been deleted. The value is null if no plugin is chosen or its ID was not recorded.

      - `"claude_in_chrome_default_site_policy"`

        Whether sites are allowed or blocked by default when Claude uses a browser. With `allow`, Claude can use all sites except those in `claude_in_chrome_blocked_sites`. With `block`, Claude can use only the sites in `claude_in_chrome_allowed_sites`. Admin setting: "Default for all sites".

      - `"claude_in_slack_access_mode"`

        Who can use Claude Tag: anyone in a connected workspace, such as a Slack workspace (`open`), members who linked their Claude account (`require_linked`), or members whose role allows it (`require_permission`).

      - `"code_execution_domain_allowlist_template"`

        Which domains code execution can reach in chats and Cowork. `custom` allows the domains in `code_execution_domain_allowlist`. `package_managers` allows those domains and package managers. `full_egress` allows all domains. The value is null while network access is off. Admin setting: "Domain allowlist".

    - `value: string or null`

  - `StringList object`

    A setting whose enforced value is a list of strings.

    - `type: optional "string_list"`

      default: string_list

    - `name: "allowed_invite_domains" or "claude_in_chrome_allowed_sites" or "claude_in_chrome_blocked_sites" or 5 more`

      - `"allowed_invite_domains"`

        The email domains allowed for invitations. Some Claude Console organizations can also invite people from other domains. Admin setting in Claude Team and Enterprise: "Allowed email domains".

      - `"claude_in_chrome_allowed_sites"`

        The sites that Claude's browsers can use while `claude_in_chrome_default_site_policy` is `block`. Admin setting: "Allowed sites".

      - `"claude_in_chrome_blocked_sites"`

        The sites that Claude's browsers cannot use. While `claude_in_chrome_default_site_policy` is `block`, sites that are not in `claude_in_chrome_allowed_sites` are blocked too. Admin setting: "Blocked sites".

      - `"code_execution_domain_allowlist"`

        The domains that admins added to the allowlist for code execution in chats and Cowork. This list is empty while network access is off. Admin setting: "Additional allowed domains".

      - `"disabled_admin_request_types"`

        The kinds of request that members cannot send to their admins, such as `enable_connector`.

      - `"discoverable_domains"`

        The email domains whose users can find the organization and then join or ask to join it. Admin setting: "Discoverable", in the list of domains.

      - `"ip_allowlist_ip_ranges"`

        The IP addresses and ranges that can access the organization. This list is empty while the allowlist is off. Admin setting: "IP allowlist".

      - `"support_contact_designated_groups"`

        The IDs of the groups whose members can contact Anthropic's support team. Admin setting: "Message the Anthropic team".

    - `value: array of string`

  - `ProvisioningMode object`

    How organization members are provisioned, resolved to the enforced mode.

    A configured mode is reported only while the mechanism that enforces it is
    active: just-in-time modes require single sign-on to be enabled, and SCIM
    modes require directory sync to be enabled. Otherwise `login_only` is
    reported, regardless of any stored configuration.

    - `type: optional "provisioning_mode"`

      default: provisioning_mode

    - `value: "jit_advanced" or "jit_permissive" or "login_only" or 2 more`

      How organization members are provisioned under SSO.

      - `"jit_advanced"`

      - `"jit_permissive"`

      - `"login_only"`

      - `"scim_advanced"`

      - `"scim_permissive"`

    - `name: optional "sso_provisioning_mode"`

      default: sso_provisioning_mode

  - `SkillPublishPolicy object`

    What happens when a member publishes a skill or plugin to the organization:
    `open` publishes it without review, `review` holds it for an administrator's
    approval, and `off` refuses it. A member's role can limit this further. Admin
    setting: "Publishing".

    - `type: optional "skill_publish_policy"`

      default: skill_publish_policy

    - `value: "off" or "open" or "review"`

      - `"off"`

      - `"open"`

      - `"review"`

    - `name: optional "claude_ai_skill_publish_policy"`

      default: claude_ai_skill_publish_policy

  - `CoworkOtlpContentCapture object`

    The kinds of content that Cowork's OpenTelemetry export may include. An empty
    list means none. Null means the organization has not saved a list, so each device
    uses its own configuration, or Cowork's default if it has none.
    `assistantResponses` is always listed when `userPrompts` is.

    - `type: optional "cowork_otlp_content_capture"`

      default: cowork_otlp_content_capture

    - `value: array of "assistantResponses" or "rawApiBodies" or "toolContent" or 2 more or null`

      - `"assistantResponses"`

      - `"rawApiBodies"`

      - `"toolContent"`

      - `"toolDetails"`

      - `"userPrompts"`

    - `name: optional "cowork_otlp_content_capture"`

      default: cowork_otlp_content_capture

  - `DataRetention object`

    The data retention periods in force, keyed by the type of data they
    apply to.

    A key of `all` covers every data type and is exclusive: when present, it
    is the only key. A missing key means that no administrator-configured
    retention period is in force for that data type at the organization level;
    Anthropic's service defaults may still apply.

    - `type: optional "data_retention"`

      default: data_retention

    - `value: map[Fixed or Indefinite]`

      - `Fixed object`

        A fixed retention window measured from each item's last activity.

        - `type: optional "fixed"`

          default: fixed

        - `duration: number`

        - `timescale: "day" or "month"`

          - `"day"`

          - `"month"`

      - `Indefinite object`

        An indefinite retention period: data is kept with no time limit.

        - `type: optional "indefinite"`

          default: indefinite

    - `name: optional "data_retention_periods"`

      default: data_retention_periods

  - `InferenceHooksConfiguration object`

    The organization's Inference hooks configuration. This setting is present only
    while `inference_hooks_enabled` is true and an endpoint has been saved. When it
    is absent, no prompt is inspected.

    - `type: optional "inference_hooks_configuration"`

      default: inference_hooks_configuration

    - `value: object`

      How Inference hooks inspect the organization's prompts. Roles excluded from
      inspection are not reflected here. The endpoint address, request headers,
      signing secret and blocked prompt message are never included.

      - `circuit_breaker_tripped: boolean`

        Whether repeated endpoint failures have paused calls to the endpoint. While true, each prompt that would be inspected is treated as having no verdict (see `fail_mode`).

      - `deny_message_enabled: boolean`

        Whether the blocked prompt message is turned on. When on, the administrator's message, or a default when none is configured, is added to the error shown for a denied request.

      - `enabled: boolean`

        Whether the organization's endpoint is asked for verdicts. Prompts are inspected only while `validate_prompts` is also true. The value is false while the circuit breaker is tripped.

      - `fail_mode: "fail_closed" or "fail_open"`

        Whether a request that gets no verdict is allowed (`fail_open`) or blocked (`fail_closed`).

        - `"fail_closed"`

        - `"fail_open"`

      - `prompt_verdict_timeout_ms: number`

        The longest wait for a verdict on a prompt, in milliseconds.

      - `rbac_inclusion_enabled: boolean`

        Whether only members of selected custom roles are inspected. While true, requests not tied to a member, such as those made with an API key, are not inspected.

      - `rollout_percentage: number`

        The percentage of requests that are inspected, from 0 to 100.

      - `shadow_mode: boolean`

        Whether verdicts are only recorded. While true, requests are never blocked, regardless of `fail_mode`.

      - `validate_prompts: boolean`

        Whether prompts are inspected while `enabled` is true.

      - `validate_tool_calls: boolean`

        Whether the tool calls of an inspected request also wait for a verdict before they run. The value is false while `validate_prompts` is false.

    - `name: optional "inference_hooks_configuration"`

      default: inference_hooks_configuration

  - `PurviewBlockedSensitivityLabels object`

    The organization's own list of blocked Microsoft Purview sensitivity labels.
    Labels blocked for the same tenant in another way, such as by another organization,
    are not included. Where label blocking is not available, listed labels might not be
    blocked.

    - `type: optional "purview_blocked_sensitivity_labels"`

      default: purview_blocked_sensitivity_labels

    - `value: array of object`

      - `entra_tenant_id: string`

        The ID of the Microsoft Entra tenant that the label belongs to.

      - `label_id: string`

        The label's ID in Microsoft Purview.

    - `name: optional "purview_blocked_sensitivity_labels"`

      default: purview_blocked_sensitivity_labels

  - `VerifiedDomains object`

    The domains verified for the organization's parent organization. The list
    is the same for every organization under that parent and is returned only
    to API keys that are not restricted to a single organization.

    - `type: optional "verified_domains"`

      default: verified_domains

    - `value: array of object`

      - `domain: string`

        The verified domain name.

      - `idp_connection_ids: array of string`

        IDs of the IdP connections this domain routes single sign-on to, in the order they were added to the domain. Each ID matches an `id` in the `identity_providers` setting, and a connection can be used only while its single sign-on is enabled. The list is empty if the domain routes to no connection.

      - `sso_claude_ai_enforced: boolean`

        Whether single sign-on is required to sign in to Claude.ai with an email address on this domain.

      - `sso_console_enforced: boolean`

        Whether single sign-on is required to sign in to the Claude Console with an email address on this domain.

    - `name: optional "verified_domains"`

      default: verified_domains

  - `IdentityProviders object`

    The IdP connections of the organization's parent organization, oldest
    first. The list is the same for every organization under that parent and is
    returned only to API keys that are not restricted to a single organization.

    - `type: optional "identity_providers"`

      default: identity_providers

    - `value: array of object`

      - `id: string`

        Unique identifier for the IdP connection.

      - `directory_sync_enabled: boolean`

        Whether directory sync through this IdP connection is enabled.

      - `shown_at_sign_in: boolean`

        Whether the sign-in page lists this IdP connection while its single sign-on is enabled. When false, people can still sign in by starting from the identity provider.

      - `sso_enabled: boolean`

        Whether single sign-on through this IdP connection is enabled.

      - `sso_restricted_to_scim_directory_members: boolean`

        Whether sign-in with this IdP connection is limited to the people its SCIM directory lists as active. Primary owners and parent organization owners are exempt from this limit.

    - `name: optional "identity_providers"`

      default: identity_providers

  - `DefaultModel object`

    The organization-wide default model. A custom role's own default replaces it for
    that role's members, and efficient mode or the model router replaces it in unified
    Chat and Cowork. Even when the default is enforced, the model and effort level that
    a member starts with can also depend on the product and on other settings. This
    setting is omitted when there is no single organization-wide default or when the
    default is not a publicly available model.

    - `type: optional "default_model"`

      default: default_model

    - `value: object`

      The model and effort level that new conversations start with.

      - `api_name: string or null`

        The API name of the default model, or null when the organization uses the model Anthropic recommends.

      - `effort_level: "high" or "low" or "max" or 2 more or null`

        The effort level set for the default model, or null when the model's own default applies.

        - `"high"`

        - `"low"`

        - `"max"`

        - `"medium"`

        - `"xhigh"`

      - `effort_level_enforced: boolean`

        Whether `effort_level` applies to new conversations that use the default model, even if the member previously chose a different level.

      - `enforced: boolean`

        Whether the default model applies to new conversations even for members who chose another model before.

    - `name: optional "default_model"`

      default: default_model

  - `ModelAccess object`

    The organization-wide access setting for each model that is publicly available
    without separate approval. What a member can use also depends on their custom
    roles, on offers the organization redeemed, and on efficient mode and the model
    router in unified Chat and Cowork. Members who have the model router turned on can
    use some models in Chat and Cowork at any effort level, even if this setting turns
    those models off or limits their effort. Other products and features can have
    similar exceptions.

    - `type: optional "model_access"`

      default: model_access

    - `value: array of object`

      - `api_name: string`

        The API name of the model.

      - `enabled: boolean`

        Whether the model is turned on for the organization.

      - `max_effort_level: "high" or "low" or "max" or 2 more or null`

        The organization-wide limit on the effort level for the model, or null when none is set.

        - `"high"`

        - `"low"`

        - `"max"`

        - `"medium"`

        - `"xhigh"`

    - `name: optional "model_access"`

      default: model_access
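
The `data_retention_periods` value has three cases to tell apart: the exclusive `all` key, a per-type key, and a missing key. A minimal sketch of a lookup follows. The `retention_for` helper, its return strings, and the `chat` and `project` keys are hypothetical, since this reference names no data-type key other than `all`.

```python
def retention_for(periods: dict, data_type: str) -> str:
    """Hypothetical helper: describe the retention period for one data type."""
    # `all` is exclusive, so it takes effect for every data type when present.
    period = periods.get("all", periods.get(data_type))
    if period is None:
        # Not the same as indefinite: service defaults may still apply.
        return "no organization-level period"
    # `type` is optional, so detect a Fixed object by its required `duration` field.
    if "duration" in period:
        return f"{period['duration']} {period['timescale']}(s) after last activity"
    return "indefinite"


# "chat" and "project" are hypothetical data-type keys.
periods = {"chat": {"type": "fixed", "duration": 30, "timescale": "day"}}
print(retention_for(periods, "chat"))  # 30 day(s) after last activity
print(retention_for(periods, "project"))  # no organization-level period
```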
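
The `inference_hooks_configuration` flags interact, so no single field says whether a prompt can be blocked. A minimal sketch of one reading of the field descriptions follows; it is not the service's logic. The `prompt_outcome` helper, the `"allow"` and `"deny"` verdict strings, and the `in_scope` argument (which stands in for role selection and `rollout_percentage` sampling) are hypothetical.

```python
from typing import Optional


def prompt_outcome(hooks: Optional[dict], in_scope: bool, verdict: Optional[str]) -> str:
    """Hypothetical helper. `verdict` is "allow", "deny", or None (assumed values)."""
    # An absent setting, disabled validation, or an out-of-scope request skips inspection.
    if hooks is None or not hooks["validate_prompts"] or not in_scope:
        return "not_inspected"
    # Check the breaker before `enabled`, which reads false while the breaker is tripped.
    if hooks["circuit_breaker_tripped"]:
        verdict = None
    elif not hooks["enabled"]:
        return "not_inspected"
    if hooks["shadow_mode"]:
        return "allowed"  # shadow mode never blocks, regardless of fail_mode
    if verdict is None:
        return "blocked" if hooks["fail_mode"] == "fail_closed" else "allowed"
    return "blocked" if verdict == "deny" else "allowed"


# Hypothetical configuration with the circuit breaker tripped.
tripped = {
    "circuit_breaker_tripped": True,
    "enabled": False,
    "fail_mode": "fail_closed",
    "shadow_mode": False,
    "validate_prompts": True,
}
print(prompt_outcome(tripped, in_scope=True, verdict=None))  # blocked
```

Under this reading, `enabled: false` alone does not mean that prompts pass through: a tripped breaker combined with `fail_closed` still blocks them.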
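
The `verified_domains` and `identity_providers` values join on the connection `id`. A minimal sketch that lists the usable connections for each domain follows, assuming the API key receives both settings. The `usable_connections` helper, the domain, and the connection IDs are hypothetical, and the sample objects keep only the fields the join reads.

```python
from typing import Dict, List


def usable_connections(domains: List[dict], providers: List[dict]) -> Dict[str, List[str]]:
    """Hypothetical helper: map each domain to its connections with SSO enabled."""
    enabled = {provider["id"] for provider in providers if provider["sso_enabled"]}
    # Filtering the list keeps the order in which connections were added to the domain.
    return {
        entry["domain"]: [cid for cid in entry["idp_connection_ids"] if cid in enabled]
        for entry in domains
    }


# Hypothetical, trimmed values of the two settings.
domains = [{"domain": "example.com", "idp_connection_ids": ["idp_a", "idp_b"]}]
providers = [
    {"id": "idp_a", "sso_enabled": False},
    {"id": "idp_b", "sso_enabled": True},
]
print(usable_connections(domains, providers))  # {'example.com': ['idp_b']}
```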

### Example

```bash
curl "https://api.anthropic.com/v1/compliance/organizations/$ORGANIZATION_ID/settings" \
    -H 'anthropic-version: 2026-10-21' \
    -H "Authorization: Bearer $ANTHROPIC_COMPLIANCE_API_KEY"
```
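
A minimal sketch of the same request with Python's standard library follows, using the URL and headers from the curl command. The `get_effective_settings` name, the 30-second timeout, and the choice to return `None` on a 404 are assumptions for illustration.

```python
import json
import urllib.error
import urllib.request
from typing import Optional


def get_effective_settings(organization_id: str, api_key: str) -> Optional[dict]:
    """Hypothetical helper: fetch the effective settings for one organization."""
    request = urllib.request.Request(
        f"https://api.anthropic.com/v1/compliance/organizations/{organization_id}/settings",
        headers={
            "anthropic-version": "2026-10-21",
            "Authorization": f"Bearer {api_key}",
        },
    )
    try:
        # The 30-second timeout is an arbitrary choice for this sketch.
        with urllib.request.urlopen(request, timeout=30) as response:
            return json.load(response)
    except urllib.error.HTTPError as error:
        if error.code == 404:
            return None  # unknown organization, or outside the key's hierarchy
        raise
```

A 404 covers both an unknown organization and one outside the key's hierarchy, so the status code alone does not tell the caller which case applies.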

#### Response (200)

```json
{
  "api_keys": [
    {
      "id": "id",
      "created_at": "2019-12-27T18:11:19.117Z",
      "created_by_id": "created_by_id",
      "is_active": true,
      "name": "name",
      "scopes": [
        "string"
      ],
      "expires_at": "2019-12-27T18:11:19.117Z",
      "type": "compliance_api_key"
    }
  ],
  "organization_id": "organization_id",
  "settings": [
    {
      "name": "access_transparency_enabled",
      "value": true,
      "type": "boolean"
    }
  ],
  "type": "effective_organization_settings"
}
```
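
Because a setting can be omitted from `settings`, a missing entry should not be read as `false`. A minimal sketch that keeps the three states apart follows, run against a trimmed copy of this response. The `index_settings` and `flag_state` helpers are hypothetical, and the sketch skips entries without `name`, which the schema marks optional for some setting types.

```python
import json


def index_settings(body: dict) -> dict:
    """Hypothetical helper: map setting name to value."""
    # Each setting appears at most once. Entries without `name` are skipped.
    return {
        setting["name"]: setting["value"]
        for setting in body["settings"]
        if "name" in setting
    }


def flag_state(settings: dict, name: str) -> str:
    """Hypothetical helper: report a boolean setting without treating absence as false."""
    if name not in settings:
        return "not reported"
    return "true" if settings[name] else "false"


body = json.loads(
    '{"settings": [{"name": "access_transparency_enabled", "value": true, "type": "boolean"}]}'
)
settings = index_settings(body)
print(flag_state(settings, "access_transparency_enabled"))  # true
print(flag_state(settings, "smart_reports_attribution_enabled"))  # not reported
```

The helper returns the raw value rather than "on" or "off" because some flags are inverted: `claude_code_personal_environments_disabled` is true when its admin setting is off.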

## Domain types

### Setting Retrieve Response

- `SettingRetrieveResponse object`

  The resolved settings in force for one organization at read time.

  Settings appear at most once each, in a fixed relative order, and values
  reflect the enforced state. Limits from a member's role are not reflected.
  A setting the organization's administrators cannot change (for example, one
  controlled by Anthropic policy or not available to the organization) is
  omitted from the list.

  Settings that report a compliance arrangement with Anthropic are the
  exception. The HIPAA compliance and Access Transparency settings are always
  included. The API zero data retention setting is reported for Claude Console
  organizations. The Claude Code zero data retention, customer-managed
  encryption keys (CMEK) and US-only inference settings are reported for Claude
  Enterprise organizations, as are the HIPAA configuration for Claude Code and
  Cowork and the unified HIPAA configuration (`hipaa_full_configuration_enabled`).
  Each reports whether the arrangement is in place at the organization level;
  a retention setting on an individual workspace is not reflected.

  The `smart_reports_attribution_enabled` setting can also be omitted when the API key
  was not created in the requested organization; its absence does not mean it is off.

  - `type: optional "effective_organization_settings"`

    default: effective_organization_settings

  - `api_keys: array of object`

    Compliance API keys configured for the organization hierarchy, ordered by creation time ascending. Key secret values are never included.

    - `type: optional "compliance_api_key"`

      default: compliance_api_key

    - `id: string`

      Unique identifier for the API key.

    - `created_at: string`

      When the key was created.

      format: date-time

    - `created_by_id: string or null`

      Identifier of the user who created the key, or null when the key was created by automation or its creator's account no longer exists.

    - `is_active: boolean`

      Whether the key is currently active. A deactivated key is listed for audit visibility but cannot authenticate requests.

    - `name: string`

      The name given to the API key when it was created.

    - `scopes: array of string`

      The permission scopes granted to the key.

    - `expires_at: optional string or null`

      When the key will stop authenticating, or null when the key does not expire.

      format: date-time

  - `organization_id: string`

  - `settings: array of Boolean or Integer or String or 11 more`

    - `Boolean object`

      A setting whose enforced value is a single true/false flag.

      The words in quotes after "Admin setting" are the setting's label in organization
      settings. Labels can change, and can differ between organizations.

      - `type: optional "boolean"`

        default: boolean

      - `name: "access_transparency_enabled" or "ai_powered_artifacts_enabled" or "analytics_api_enabled" or 134 more`

        - `"access_transparency_enabled"`

          Whether Access Transparency is on for the whole organization. When false, it can still be on for individual workspaces.

        - `"ai_powered_artifacts_enabled"`

          Whether artifacts can use Claude. Admin setting: "AI-powered artifacts".

        - `"analytics_api_enabled"`

          Whether the Analytics API is on. Admin setting: "Analytics API".

        - `"api_workbench_feedback_collection_enabled"`

          Whether members of a Claude Console organization can rate responses in the Workbench and share that feedback with Anthropic.

        - `"api_zero_data_retention_enabled"`

          Whether Anthropic has turned on zero data retention for the Claude Console organization. This value might not apply to workspaces that have their own retention setting.

        - `"artifact_app_full_access_enabled"`

          Whether artifacts installed as apps can ask members for full access to their computer.

        - `"artifact_app_permissions_enabled"`

          Whether artifacts installed as apps can ask members for permission to use desktop features, such as notifications and keyboard shortcuts.

        - `"artifact_connectors_enabled"`

          Whether artifacts can use connectors. Admin setting: "Enable artifact connectors".

        - `"artifact_external_sharing_enabled"`

          Whether members can share artifacts by public link. When false, an admin can still allow a public link for a single artifact. Admin setting: "External sharing".

        - `"artifact_install_as_app_enabled"`

          Whether members can install artifacts as apps in Claude Desktop.

        - `"artifact_motion_record_enabled"`

          Whether members can record their screen, camera, and microphone and add the recording to a Motion artifact. Admin setting: "Record in Motion".

        - `"artifact_organization_wide_sharing_enabled"`

          Whether members can share artifacts with the whole organization. Admin setting: "Organization-wide sharing".

        - `"artifact_outside_organization_invites_enabled"`

          Whether members can invite people outside the organization to an artifact by email. A separate setting controls invitations within the parent organization. Admin setting: "Email invitations outside your organization".

        - `"artifact_presence_enabled"`

          Whether people can see who is viewing an artifact. Admin setting: "Viewer activity".

        - `"artifact_publishing_enabled"`

          Whether members can create, edit, and share artifacts. When false, some existing artifacts and links still work. Admin setting: "Artifacts".

        - `"artifact_type_dashboards_enabled"`

          Whether members can create artifacts of Anthropic's built-in Data type, such as dashboards. Admin setting: "Data", under "Artifact types".

        - `"artifact_type_design_enabled"`

          Whether members can create artifacts of Anthropic's built-in Design type. For standalone Claude Design, see `claude_design_enabled`. Admin setting: "Design", under "Artifact types".

        - `"artifact_type_docs_enabled"`

          Whether members can create artifacts of Anthropic's built-in Docs type. Admin setting: "Docs", under "Artifact types".

        - `"artifact_type_motion_enabled"`

          Whether members can create artifacts of Anthropic's built-in Motion type. Admin setting: "Motion", under "Artifact types".

        - `"artifact_type_sheets_enabled"`

          Whether members can create artifacts of Anthropic's built-in Sheets type. Admin setting: "Sheets", under "Artifact types".

        - `"artifact_type_slides_enabled"`

          Whether members can create artifacts of Anthropic's built-in Slides type. Admin setting: "Slides", under "Artifact types".

        - `"artifact_type_whiteboard_enabled"`

          Whether members can create artifacts of Anthropic's built-in Whiteboard type. Admin setting: "Whiteboard", under "Artifact types".

        - `"ask_your_org_enabled"`

          Whether members can search across the organization's connected sources. Admin setting: "Ask your org", or the organization's own name for it.

        - `"browser_captcha_attempts_enabled"`

          Whether members can have Claude try to solve CAPTCHAs and other human verification challenges when it works in a browser.

        - `"browser_sign_in_code_lookup_enabled"`

          Whether members can have Claude find and use one-time sign-in codes when it works in a browser.

        - `"built_in_browser_data_import_enabled"`

          Whether members can import cookies and site data from other browsers into the built-in browser. Admin setting: "Import cookies from other browsers".

        - `"built_in_browser_enabled"`

          Whether Claude can use the built-in browser of the Claude desktop app to open websites. Admin setting: "Built-in browser".

        - `"centralized_management_enabled"`

          Whether the parent organization is enrolled in Centralized Management.

        - `"chat_cowork_unified_enabled"`

          Whether unified Chat and Cowork is on. Admin setting: "Chat and Cowork unified".

        - `"chat_enabled"`

          Whether members can use chat. This setting also controls whether they can use projects outside Cowork. Admin setting: "Chat".

        - `"claude_academy_inference_enabled"`

          Whether members can use Claude in Claude Academy. Admin setting: "Claude in Academy".

        - `"claude_ai_ccr_support_sharing_enabled"`

          Whether the Anthropic support access setting for Claude Code sessions is on.

        - `"claude_ai_chat_external_sharing_enabled"`

          Whether members can share chats with people outside the organization.

        - `"claude_ai_chat_org_sharing_enabled"`

          Whether members can share a chat with everyone in the organization, unless another restriction prevents it. Admin setting: "Share chats with everyone in your organization".

        - `"claude_ai_chat_sharing_enabled"`

          Whether members can share chats. Admin setting: "Share chats".

        - `"claude_ai_feedback_collection_enabled"`

          Whether members can rate Claude's responses and share that feedback with Anthropic. Admin setting: "Rate chats".

        - `"claude_ai_integration_sharing_enabled"`

          Whether members can share chats that use connectors. Admin setting: "Share chats that use connectors".

        - `"claude_ai_skill_plugins_scanning_enabled"`

          Whether skills and plugins are scanned for security concerns when they are uploaded. A member's own uploads are not scanned if their custom role does not include scanning.

        - `"claude_code_desktop_bypass_permissions_enabled"`

          A former admin setting for Claude Code's bypass permissions mode. False does not mean that the mode is blocked. To block it, set `permissions.disableBypassPermissionsMode` to `disable` in Claude Code's managed settings.

        - `"claude_code_desktop_enabled"`

          Whether members can use Claude Code in the Claude desktop app. Admin setting: "Desktop", for Claude Code.

        - `"claude_code_fast_mode_enabled"`

          Whether members can use fast mode in Claude Code. Admin setting: "Fast mode".

        - `"claude_code_managed_settings_group_based"`

          Whether groups of members have their own Claude Code managed settings, in place of one configuration for the organization.

        - `"claude_code_metrics_logging_enabled"`

          Whether Claude Code sends usage metrics for the organization's analytics. Admin setting: "Claude Code analytics".

        - `"claude_code_personal_environments_disabled"`

          Whether members are blocked from creating personal Anthropic-hosted environments for Claude Code and from starting cloud sessions or scheduled tasks in them. Admin setting: "Allow members to create personal environments". The value is true when that setting is off.

        - `"claude_code_remote_control_enabled"`

          Whether members can use claude.ai or the Claude mobile app to continue Claude Code sessions that run on their computer. Admin setting: "Remote Control".

        - `"claude_code_review_enabled"`

          Whether Claude can review the organization's pull requests through Code Review. When false, members can still start reviews from Claude Code. Admin setting: "Allow code review".

        - `"claude_code_review_tips_enabled"`

          Whether Claude adds tips about Code Review to pull requests. Admin setting: "Show tips on pull requests".

        - `"claude_code_routines_enabled"`

          Whether members can create scheduled and webhook-triggered tasks that run Claude Code in the cloud. Turning this setting off also turns off Cowork's scheduled tasks in the cloud. Claude Tag's scheduled tasks can still run. Admin setting: "Scheduled tasks".

        - `"claude_code_security_enabled"`

          Whether Claude Security is on. Admin setting: "Turn on for your organization", for Claude Security.

        - `"claude_code_trusted_devices_required"`

          Whether members must verify each new device before it can connect remotely to Claude on their computer. Admin setting: "Require trusted devices".

        - `"claude_code_web_enabled"`

          Whether members can use Claude Code in cloud sessions. Admin setting: "Cloud sessions".

        - `"claude_code_workflows_enabled"`

          Whether members can run dynamic workflows in Claude Code. Admin setting: "Dynamic workflows".

        - `"claude_data_certified_queries_enabled"`

          Whether the organization can certify Claude Data queries and artifacts as trusted. Before queries can be certified, an admin must also choose a plugin to store them. Claude can read the stored queries wherever that plugin is installed, even when this setting is false. Admin setting: "Certified queries", under "Data".

        - `"claude_data_live_sharing_enabled"`

          Whether an editor can let viewers in the organization run a Data artifact's queries with the editor's connector access. Those viewers can see the results without their own access to the data source. Access Transparency or organization-wide zero data retention might block this feature even when the setting is true. Admin setting: "Live sharing", under "Data".

        - `"claude_design_enabled"`

          Whether members can access their projects in standalone Claude Design. For designs that are artifacts, see `artifact_type_design_enabled`. Admin setting: "Enable for your organization", for Claude Design.

        - `"claude_desktop_organization_required"`

          Whether members who also belong to another organization must switch to this one when they sign in to Claude Desktop. Device management or another organization's settings can prevent the switch. This setting does not stop people from signing in with another account. Admin setting: "Require this organization in Claude Desktop".

        - `"claude_enterprise_claude_code_zero_data_retention_enabled"`

          Whether zero data retention applies to Claude Code.

        - `"claude_for_apple_watch_enabled"`

          Whether members can use Claude for Apple Watch. Admin setting: "Claude for Apple Watch".

        - `"claude_in_chrome_enabled"`

          Whether members can use Claude in Chrome. Admin setting: "Claude in Chrome".

        - `"claude_in_slack_direct_messages_enabled"`

          Whether members can send direct messages to Claude Tag. Admin setting: "Allow direct messages", for Claude Tag.

        - `"claude_in_slack_enabled"`

          Whether members can use Claude Tag. Admin setting: "Claude Tag".

        - `"claude_in_slack_verified_domain_required"`

          Whether a member's Slack email address must be on a verified domain before they can connect Slack to their Claude account in this organization. Admin setting: "Restrict to your verified domains", for Claude Tag.

        - `"claude_science_auto_mode_enabled"`

          Whether members can use auto mode in the standalone Claude Science desktop app. In auto mode, Claude approves its own actions.

        - `"claude_science_custom_connectors_enabled"`

          Whether members can add custom connectors in the standalone Claude Science desktop app.

        - `"claude_science_custom_skills_enabled"`

          Whether members can add custom skills in the standalone Claude Science desktop app.

        - `"claude_science_enabled"`

          Whether the standalone Claude Science desktop app is on. When false, members might still be able to use Claude Science in Claude.

        - `"claude_science_local_work_import_enabled"`

          Whether members can import Claude Science work that is saved on their computer under another sign-in into their account in the organization.

        - `"claude_science_managed_network_allowlist_enabled"`

          Whether the organization manages the network allowlist for the standalone Claude Science desktop app. If false, each member manages their own allowlist.

        - `"claude_science_memory_enabled"`

          Whether memory is on in the standalone Claude Science desktop app.

        - `"claude_science_modal_enabled"`

          Whether members can connect Modal cloud compute in the standalone Claude Science desktop app.

        - `"claude_science_scientific_model_endpoints_enabled"`

          Whether members can use scientific model endpoints in the standalone Claude Science desktop app.

        - `"claude_science_ssh_hosts_enabled"`

          Whether members can use SSH hosts with Claude Science.

        - `"cmek_enabled"`

          Whether the organization uses a customer-managed encryption key (CMEK). Admin setting: "Encryption keys".

        - `"code_execution_enabled"`

          Whether Claude can run code in the cloud and create files in chats. Cowork and Claude Code have their own settings. Admin setting: "Cloud code execution and file creation".

        - `"code_execution_network_egress_enabled"`

          Whether code that Claude runs in chats has network access. The value is false when code execution is off for chats, even if Cowork has network access. Admin setting: "Network access".

        - `"compliance_api_logging_enabled"`

          Whether the organization's activities are recorded for the Compliance API. This setting is omitted on plans without the Compliance API. Admin setting: "Compliance API".

        - `"computer_access_enabled"`

          Whether members can let Claude access their computer's files, apps, and browser from scheduled tasks, Claude on the web, or the Claude mobile apps. For Claude Code Remote Control, see `claude_code_remote_control_enabled`. Admin setting: "Computer access".

        - `"connector_domain_guard_enabled"`

          Whether connecting a service by signing in to it with an email address on a verified domain is limited to the enterprise's Claude accounts. This restriction applies to supported connectors. The value is true only while the parent organization has a verified domain. Admin setting: "Restrict verified-domain connectors to your enterprise".

        - `"connector_file_downloads_enabled"`

          Whether members can get files from connectors.

        - `"connector_file_uploads_enabled"`

          Whether members can send files to connectors.

        - `"connector_requests_enabled"`

          Whether members can ask for connectors that the organization does not have. Admin setting: "Let members request connectors".

        - `"connector_tools_default_always_allow"`

          Whether members can choose "Always allow" for a connector tool. Even when false, connector tools can run without approval in some places, such as scheduled tasks. Some organizations do not have an admin switch for this setting. For Cowork and cloud sessions, see also `cowork_mcp_always_allow_enabled`.

        - `"content_redaction_enabled"`

          Whether content redaction applies to the organization. This does not mean that Claude removes sensitive data from conversations. Admins cannot change this setting directly. It depends on arrangements with Anthropic, such as the HIPAA configuration or organization-wide zero data retention.

        - `"cowork_act_without_asking_mode_enabled"`

          Whether members can let Claude act without asking for approval in Cowork. In unified Chat and Cowork, this setting applies to scheduled tasks and the built-in browser. Admin setting: "Allow 'Skip all approvals' mode".

        - `"cowork_auto_mode_enabled"`

          Whether members can let Claude approve its own actions after a safety check. This setting applies to Cowork and to unified Chat and Cowork. Admin setting: "Allow Auto mode".

        - `"cowork_enabled"`

          Whether members can use Cowork as a separate product. For unified Chat and Cowork, see `chat_cowork_unified_enabled`. Admin setting: "Enable for your organization", for Cowork.

        - `"cowork_live_artifacts_enabled"`

          Whether members can use and share Live Artifacts, which are pages that Cowork saves on a member's computer. Admin setting: "Live Artifacts in Cowork".

        - `"cowork_mcp_always_allow_enabled"`

          Whether members can choose "Always allow" for connector tools that can make changes. This setting applies to Cowork, cloud sessions, and unified Chat and Cowork. Even when false, scheduled tasks can run these tools without approval. Admin setting: "Allow 'Always allow' for connector tools".

        - `"cowork_otlp_export_configured"`

          Whether an OpenTelemetry endpoint is set for Cowork monitoring.

        - `"desktop_extension_allowlist_enabled"`

          Whether members can install only the desktop extensions on the organization's allowlist. Admin setting: "Desktop extension allowlist".

        - `"directory_sync_enabled"`

          Whether directory sync (SCIM) is on.

        - `"discoverability_enabled"`

          Whether people can find the organization by their email domain and either join or ask to join. `discoverable_domains` lists the eligible domains. Admin setting: "Discoverable", in the list of domains.

        - `"efficient_mode_enabled"`

          Whether efficient mode is on for unified Chat and Cowork.

        - `"email_updates_from_anthropic_enabled"`

          Whether the organization allows Anthropic to email its members about new features, tips, and offers. This setting does not apply to Owners and Primary Owners, or to other email, such as account notices and event invitations. The value does not reflect a member's own choice to unsubscribe. Admin setting: "Email updates from Anthropic".

        - `"frontier_data_use_enabled"`

          Whether the frontier services data use setting is on.

        - `"group_skill_sharing_enabled"`

          Whether members can share skills and plugins with groups.

        - `"hipaa_claude_code_cowork_restrictions_enabled"`

          Whether the HIPAA configuration also applies to Claude Code and Cowork in local mode.

        - `"hipaa_compliance_enabled"`

          Whether the organization has the HIPAA configuration. Admin setting: "HIPAA configuration".

        - `"hipaa_full_configuration_enabled"`

          Whether the HIPAA configuration also applies to unified Claude, Claude Code cloud sessions, and other cloud features. The value is false while zero data retention applies to Claude Code. Admin setting: "Unified HIPAA configuration".

        - `"inference_hooks_enabled"`

          Whether Inference hooks are allowed for the organization. To see whether prompts are inspected, check `inference_hooks_configuration`. Admin setting: "Allow for your organization", under "Inference hooks".

        - `"inline_visualizations_enabled"`

          Whether Claude can show interactive charts and diagrams in a conversation. Admin setting: "Inline visualizations".

        - `"invite_link_enabled"`

          Whether people can join with an invite link. Admin setting: "Invite link".

        - `"ip_allowlist_enabled"`

          Whether access is limited to the addresses in `ip_allowlist_ip_ranges`. Admin setting: "IP allowlist".

        - `"join_request_auto_approval_enabled"`

          Whether people can join without an admin's approval when a member invites them or when they find the organization. Admin setting: "New member approval".

        - `"location_metadata_enabled"`

          Whether Claude can use members' approximate location (city or region). Admin setting: "Location metadata".

        - `"managed_mobile_apps_enabled"`

          Whether the organization allows Claude for Intune. A value of true does not mean that the app is set up. Admin setting: "Mobile app restriction".

        - `"member_invites_enabled"`

          Whether members can invite people by email. Admin setting: "Member invites".

        - `"member_usage_dashboard_visible"`

          Whether members can see their own spend by product, model, and skill. Admin setting: "Member analytics".

        - `"member_usage_ring_enabled"`

          Whether members see a ring in the chat and Cowork message box when they are close to their own usage or spend limit. The ring shows how much of that limit they have used. This setting does not apply to the mobile apps. Admin setting: "Usage ring in the message box".

        - `"memory_enabled"`

          Whether Claude remembers context from each member's own past chats. This setting does not apply to searching past chats. Admin setting: "Enable memory for your team".

        - `"office_agents_otlp_export_configured"`

          Whether an OpenTelemetry endpoint is set for Office agents monitoring.

        - `"org_wide_skill_sharing_enabled"`

          Whether members can share skills with the whole organization. If the response has `claude_ai_skill_publish_policy`, use that setting instead.

        - `"organization_creation_blocked"`

          Whether people with an email address on a verified domain are blocked from creating organizations, including personal accounts. The value is true only while the parent organization has a verified domain. Admin setting: "Restrict organization creation".

        - `"organization_instructions_configured"`

          Whether the organization has saved instructions for Claude that apply to every member. The response does not include the instructions. Admin setting: "Organization instructions".

        - `"product_feedback_enabled"`

          Whether the organization allows members to share product feedback with Anthropic and receive user research invitations. Even when true, feedback can be blocked for other reasons, such as a customer-managed encryption key. Admin setting: "Product feedback and research" in Claude Team and Enterprise, and "Product feedback" in the Claude Console. To see whether members can rate Claude's responses, check `claude_ai_feedback_collection_enabled`.

        - `"project_sharing_enabled"`

          Whether members can share projects. Admin setting: "Share projects".

        - `"public_mobile_apps_enabled"`

          Whether the organization allows Claude's mobile apps, such as Claude for iOS and Claude for Android. This value does not apply to Claude for Intune. Admin setting: "Mobile app restriction".

        - `"public_projects_enabled"`

          Whether members can share projects with everyone in the organization. Admin setting: "Public projects".

        - `"scim_welcome_email_enabled"`

          Whether members get a welcome email when directory sync adds them. Admin setting: "Send a welcome email to new members".

        - `"security_posture_page_enabled"`

          Whether the Security Center page in organization settings is on.

        - `"skill_sharing_enabled"`

          Whether members can share skills and plugins with specific people.

        - `"skills_enabled"`

          Whether members can use skills in Claude, and whether Claude Code can sync skills and plugins from Claude. When false, Claude Code can still use skills and plugins on a member's computer, and plugins can still work in some organizations.

        - `"skills_over_mcp_enabled"`

          Whether members can use the skills that connectors serve.

        - `"smart_reports_attribution_enabled"`

          Whether Smart Reports can show which member ran a session. Even when false, a name can appear in a report. The value can be true while Smart Reports are off, because it also applies to earlier reports. Admin setting: "Allow attribution to individual org members".

        - `"smart_reports_enabled"`

          Whether Smart Reports are on. These reports show how the organization uses Claude.

        - `"sso_claude_ai_enforced"`

          Whether single sign-on is required for Claude on every verified domain. Admin setting: "Require SSO for Claude".

        - `"sso_console_enforced"`

          Whether single sign-on is required for the Claude Console on every verified domain. Admin setting: "Require SSO for Console".

        - `"sso_enabled"`

          Whether single sign-on (SSO) is on. Admin setting: "Single sign-on (SSO)".

        - `"sso_seat_tier_assignment_enabled"`

          Whether members get their seat tier from their identity provider groups. Admin setting: "Assign seat tiers to IdP groups".

        - `"support_contact_always_include_admins_owners"`

          Whether admins and owners are automatically included among the members who can contact Anthropic's support team. Admin setting: "Always include admins and owners".

        - `"support_contacts_enabled"`

          Whether designated members can contact Anthropic's support team when the AI support agent cannot help. Admin setting: "Message the Anthropic team".

        - `"third_party_interactive_content_enabled"`

          Whether Claude can show maps, images, and other visual content from third-party services. Admin setting: "Interactive content".

        - `"us_only_inference_enabled"`

          Whether inference runs only in the United States. Admin setting: "US-only inference".

        - `"user_skill_creation_enabled"`

          Whether members can upload or create their own skills and plugins in Claude. This setting does not apply to Claude Code skills and plugins stored on a member's computer. Admin setting: "User-created skills".

        - `"voice_mode_enabled"`

          Whether the organization's setting for voice mode is on.

        - `"web_search_enabled"`

          Whether Claude can search the web in chat and Cowork. This setting does not apply to Claude Code. Admin setting: "Web search".

        - `"work_across_apps_enabled"`

          Whether Claude can share context between apps such as Excel and PowerPoint. Admin setting: "Let Claude work across apps".

      - `value: boolean`
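
      Because settings can be omitted from the list, a missing entry is not the same
      as `false`. A minimal sketch of a lookup that keeps the two cases apart, assuming
      the Boolean entries have already been read from the response. The helper
      `booleanState` and the sample values are hypothetical.

      ```typescript
      // Only the fields this sketch needs from a Boolean entry.
      interface BooleanSetting {
        name: string;
        value: boolean;
      }

      type SettingState = "on" | "off" | "not_reported";

      // Hypothetical helper: an omitted setting is "not_reported", never "off".
      function booleanState(settings: BooleanSetting[], settingName: string): SettingState {
        for (const setting of settings) {
          if (setting.name === settingName) {
            return setting.value ? "on" : "off";
          }
        }
        return "not_reported";
      }

      // Hypothetical sample values.
      const sampleBooleans: BooleanSetting[] = [
        { name: "sso_enabled", value: true },
        { name: "web_search_enabled", value: false },
      ];

      console.log(booleanState(sampleBooleans, "web_search_enabled")); // off
      console.log(booleanState(sampleBooleans, "cmek_enabled")); // not_reported
      ```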

    - `Integer object`

      A setting whose enforced value is a whole number; null means no limit
      or value is in force.

      - `type: optional "integer"`

        default: integer

      - `name: "account_session_duration_seconds" or "claude_code_managed_settings_version" or "claude_in_slack_session_retention_days" or "security_posture_comparison_window_days"`

        - `"account_session_duration_seconds"`

          The number of seconds after which members must sign in again. Admin setting: "Shortened session length".

        - `"claude_code_managed_settings_version"`

          The version number of the organization's Claude Code managed settings. The response does not include the managed settings themselves. Admin setting: "Managed settings".

        - `"claude_in_slack_session_retention_days"`

          The number of days without activity after which Claude Tag sessions can be deleted, even while Claude Tag is off. Some sessions are kept longer. The value is null while this setting is off. Admin setting: "Retention policy", for Claude Tag.

        - `"security_posture_comparison_window_days"`

          The number of days of changes that Security Center is set to show (7 or 30).

      - `value: number or null`
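
      A minimal sketch of reading `account_session_duration_seconds` for a report. It
      compares against null explicitly so that "no limit" is handled as its own case.
      The helper `describeSessionLimit` and the sample value are hypothetical.

      ```typescript
      const SECONDS_PER_HOUR = 3600;

      // Hypothetical helper: formats the value of account_session_duration_seconds.
      function describeSessionLimit(seconds: number | null): string {
        if (seconds === null) {
          // Null means no limit is in force.
          return "no limit in force";
        }
        return `sign in again after ${seconds / SECONDS_PER_HOUR} hours`;
      }

      // Hypothetical sample value: 28800 seconds.
      console.log(describeSessionLimit(28800)); // sign in again after 8 hours
      console.log(describeSessionLimit(null)); // no limit in force
      ```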

    - `String object`

      A setting whose enforced value is a single string; null means no value
      is configured.

      - `type: optional "string"`

        default: string

      - `name: "claude_code_default_worker_environment_id" or "claude_code_default_worker_pool_id" or "claude_code_review_level" or 4 more`

        - `"claude_code_default_worker_environment_id"`

          The ID of the default environment for Claude Code cloud sessions. Admin setting: "Default environment".

        - `"claude_code_default_worker_pool_id"`

          The ID of the default pool of self-hosted runners for Claude Code cloud sessions. Admin setting: "Default environment".

        - `"claude_code_review_level"`

          The default level for Claude's code reviews (`low`, `medium`, or `high`). It applies to repositories that do not have their own review level.

        - `"claude_data_certified_queries_plugin_id"`

          The ID of the plugin chosen to store the organization's Claude Data certified queries. The ID is returned even when certified queries are turned off or the plugin has been deleted. The value is null if no plugin is chosen or its ID was not recorded.

        - `"claude_in_chrome_default_site_policy"`

          Whether sites are allowed or blocked by default when Claude uses a browser. With `allow`, Claude can use all sites except those in `claude_in_chrome_blocked_sites`. With `block`, Claude can use only the sites in `claude_in_chrome_allowed_sites`. Admin setting: "Default for all sites".

        - `"claude_in_slack_access_mode"`

          Who can use Claude Tag. `open` allows anyone in a connected workspace, such as a Slack workspace. `require_linked` allows members who linked their Claude account. `require_permission` allows members whose role grants access.

        - `"code_execution_domain_allowlist_template"`

          Which domains code execution can reach in chats and Cowork. `custom` allows the domains in `code_execution_domain_allowlist`. `package_managers` allows those domains and package managers. `full_egress` allows all domains. The value is null while network access is off. Admin setting: "Domain allowlist".

      - `value: string or null`
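
      A minimal sketch of how `code_execution_domain_allowlist_template` combines with
      `code_execution_domain_allowlist`. The helper `canReach` is hypothetical.

      ```typescript
      type EgressTemplate = "custom" | "package_managers" | "full_egress";

      // Hypothetical helper.
      function canReach(
        template: EgressTemplate | null,
        onAllowlist: boolean, // The domain is in code_execution_domain_allowlist.
        isPackageManager: boolean, // The domain belongs to a package manager.
      ): boolean {
        if (template === null) {
          return false; // Network access is off.
        }
        if (template === "full_egress") {
          return true; // All domains are allowed.
        }
        // Both remaining templates allow the domains that admins added.
        if (onAllowlist) {
          return true;
        }
        return template === "package_managers" && isPackageManager;
      }

      console.log(canReach("custom", false, true)); // false
      console.log(canReach("package_managers", false, true)); // true
      ```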

    - `StringList object`

      A setting whose enforced value is a list of strings.

      - `type: optional "string_list"`

        default: string_list

      - `name: "allowed_invite_domains" or "claude_in_chrome_allowed_sites" or "claude_in_chrome_blocked_sites" or 5 more`

        - `"allowed_invite_domains"`

          The email domains allowed for invitations. Some Claude Console organizations can also invite people from other domains. Admin setting in Claude Team and Enterprise: "Allowed email domains".

        - `"claude_in_chrome_allowed_sites"`

          The sites that Claude's browsers can use while `claude_in_chrome_default_site_policy` is `block`. Admin setting: "Allowed sites".

        - `"claude_in_chrome_blocked_sites"`

          The sites that Claude's browsers cannot use. `claude_in_chrome_default_site_policy` can block other sites too. Admin setting: "Blocked sites".

        - `"code_execution_domain_allowlist"`

          The domains that admins added to the allowlist for code execution in chats and Cowork. This list is empty while network access is off. Admin setting: "Additional allowed domains".

        - `"disabled_admin_request_types"`

          The kinds of request that members cannot send to their admins, such as `enable_connector`.

        - `"discoverable_domains"`

          The email domains whose users can find the organization. These users can join or ask to join. Admin setting: "Discoverable", in the list of domains.

        - `"ip_allowlist_ip_ranges"`

          The IP addresses and ranges that can access the organization. This list is empty while the allowlist is off. Admin setting: "IP allowlist".

        - `"support_contact_designated_groups"`

          The IDs of the groups whose members can contact Anthropic's support team. Admin setting: "Message the Anthropic team".

      - `value: array of string`
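
      A minimal sketch of how the two site lists combine with
      `claude_in_chrome_default_site_policy`. The helper `canUseSite` is hypothetical.

      ```typescript
      type SitePolicy = "allow" | "block";

      // Hypothetical helper.
      function canUseSite(
        defaultPolicy: SitePolicy,
        onAllowedList: boolean, // The site is in claude_in_chrome_allowed_sites.
        onBlockedList: boolean, // The site is in claude_in_chrome_blocked_sites.
      ): boolean {
        // Sites on the blocked list cannot be used.
        if (onBlockedList) {
          return false;
        }
        // With "allow", any site that is not blocked is usable.
        // With "block", only sites on the allowed list are usable.
        return defaultPolicy === "allow" || onAllowedList;
      }

      console.log(canUseSite("allow", false, false)); // true
      console.log(canUseSite("block", false, false)); // false
      ```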

    - `ProvisioningMode object`

      How organization members are provisioned, resolved to the enforced mode.

      A configured mode is reported only while the mechanism that enforces it is
      active: just-in-time modes (`jit_advanced`, `jit_permissive`) require single
      sign-on to be enabled, and SCIM modes (`scim_advanced`, `scim_permissive`)
      require directory sync to be enabled. Otherwise `login_only` is reported,
      regardless of any stored configuration.

      - `type: optional "provisioning_mode"`

        default: provisioning_mode

      - `value: "jit_advanced" or "jit_permissive" or "login_only" or 2 more`

        How organization members are provisioned under SSO.

        - `"jit_advanced"`

        - `"jit_permissive"`

        - `"login_only"`

        - `"scim_advanced"`

        - `"scim_permissive"`

      - `name: optional "sso_provisioning_mode"`

        default: sso_provisioning_mode
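
      The resolution rule can be sketched as follows, which may help explain why the
      reported value differs from the admin console. The response already contains the
      resolved mode, so the helper `enforcedMode` and its parameters are hypothetical.

      ```typescript
      type ProvisioningModeValue =
        | "jit_advanced"
        | "jit_permissive"
        | "login_only"
        | "scim_advanced"
        | "scim_permissive";

      // Hypothetical helper: models the documented rule for the reported mode.
      function enforcedMode(
        configured: ProvisioningModeValue,
        ssoEnabled: boolean,
        directorySyncEnabled: boolean,
      ): ProvisioningModeValue {
        switch (configured) {
          case "jit_advanced":
          case "jit_permissive":
            // Just-in-time modes require single sign-on.
            return ssoEnabled ? configured : "login_only";
          case "scim_advanced":
          case "scim_permissive":
            // SCIM modes require directory sync.
            return directorySyncEnabled ? configured : "login_only";
          default:
            return "login_only";
        }
      }

      console.log(enforcedMode("scim_advanced", true, false)); // login_only
      ```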

    - `SkillPublishPolicy object`

      What happens when a member publishes a skill or plugin to the organization:
      `open` publishes it without review, `review` holds it for an administrator's
      approval, and `off` refuses it. A member's role can limit this further. Admin
      setting: "Publishing".

      - `type: optional "skill_publish_policy"`

        default: skill_publish_policy

      - `value: "off" or "open" or "review"`

        - `"off"`

        - `"open"`

        - `"review"`

      - `name: optional "claude_ai_skill_publish_policy"`

        default: claude_ai_skill_publish_policy
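
      A minimal sketch of reading this policy in preference to
      `org_wide_skill_sharing_enabled`, falling back to the Boolean setting only when
      the policy is absent. Role limits are not modeled. The helper `publishOutcome`
      and its result labels are hypothetical.

      ```typescript
      type PublishPolicy = "off" | "open" | "review";
      type PublishOutcome = "published" | "held_for_review" | "refused" | "allowed" | "unknown";

      // Hypothetical helper. undefined means the setting was omitted from the response.
      function publishOutcome(
        policy: PublishPolicy | undefined,
        orgWideSharingEnabled: boolean | undefined,
      ): PublishOutcome {
        if (policy === "open") return "published";
        if (policy === "review") return "held_for_review";
        if (policy === "off") return "refused";

        // No policy was reported, so fall back to org_wide_skill_sharing_enabled.
        if (orgWideSharingEnabled === undefined) return "unknown";
        // The Boolean setting says nothing about review, so it gets its own label.
        return orgWideSharingEnabled ? "allowed" : "refused";
      }

      console.log(publishOutcome("review", true)); // held_for_review
      console.log(publishOutcome(undefined, true)); // allowed
      ```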

    - `CoworkOtlpContentCapture object`

      The kinds of content that Cowork's OpenTelemetry export may include. An empty
      list means none. Null means the organization has not saved a list, so each device's
      own configuration decides; a device with no configuration uses Cowork's default.
      `assistantResponses` is always listed when `userPrompts` is.

      - `type: optional "cowork_otlp_content_capture"`

        default: cowork_otlp_content_capture

      - `value: array of "assistantResponses" or "rawApiBodies" or "toolContent" or 2 more or null`

        - `"assistantResponses"`

        - `"rawApiBodies"`

        - `"toolContent"`

        - `"toolDetails"`

        - `"userPrompts"`

      - `name: optional "cowork_otlp_content_capture"`

        default: cowork_otlp_content_capture
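
      A minimal sketch that keeps the empty list and null apart, since they mean
      different things here. The helper `captureStatus` and its result labels are
      hypothetical.

      ```typescript
      type CaptureKind =
        | "assistantResponses"
        | "rawApiBodies"
        | "toolContent"
        | "toolDetails"
        | "userPrompts";

      type CaptureStatus = "may_export" | "excluded" | "device_decides";

      // Hypothetical helper: interprets the value for one kind of content.
      function captureStatus(value: CaptureKind[] | null, kind: CaptureKind): CaptureStatus {
        if (value === null) {
          // No saved list: device configuration, or Cowork's default, applies.
          return "device_decides";
        }
        // An empty list excludes every kind.
        return value.indexOf(kind) !== -1 ? "may_export" : "excluded";
      }

      console.log(captureStatus([], "userPrompts")); // excluded
      console.log(captureStatus(null, "userPrompts")); // device_decides
      ```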

    - `DataRetention object`

      The data retention periods in force, keyed by the type of data they
      apply to.

      A key of `all` covers every data type and is exclusive: when present it
      is the only key. A missing key means no organization-level
      administrator-configured retention period is in force for that data type;
      Anthropic's service defaults may still apply.

      - `type: optional "data_retention"`

        default: data_retention

      - `value: map[Fixed or Indefinite]`

        - `Fixed object`

          A fixed retention window measured from each item's last activity.

          - `type: optional "fixed"`

            default: fixed

          - `duration: number`

          - `timescale: "day" or "month"`

            - `"day"`

            - `"month"`

        - `Indefinite object`

          An indefinite retention period: data is kept with no time limit.

          - `type: optional "indefinite"`

            default: indefinite

      - `name: optional "data_retention_periods"`

        default: data_retention_periods
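
      A minimal sketch of looking up the period for one data type, assuming `duration`
      is counted in units of `timescale`. The helper `describeRetention` and the key
      `example_type` are hypothetical; only the key `all` comes from this reference.

      ```typescript
      type RetentionPeriod =
        | { type?: "fixed"; duration: number; timescale: "day" | "month" }
        | { type?: "indefinite" };

      type RetentionMap = { [dataType: string]: RetentionPeriod | undefined };

      // Hypothetical helper: describes the period in force for one data type.
      function describeRetention(periods: RetentionMap, dataType: string): string {
        // When "all" is present it is the only key and covers every data type.
        const period = periods["all"] ?? periods[dataType];
        if (period === undefined) {
          return "no admin-configured period";
        }
        // Assumption: duration is counted in units of timescale.
        if ("duration" in period) {
          return `${period.duration} ${period.timescale}(s) after last activity`;
        }
        return "indefinite";
      }

      // "example_type" is a hypothetical key.
      const sampleRetention: RetentionMap = {
        all: { type: "fixed", duration: 90, timescale: "day" },
      };
      console.log(describeRetention(sampleRetention, "example_type")); // 90 day(s) after last activity
      ```

      The sketch tests for `duration` rather than `type` because `type` is optional.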

    - `InferenceHooksConfiguration object`

      The organization's Inference hooks configuration. Present only while
      `inference_hooks_enabled` is true and an endpoint has been saved. When it is
      absent, no prompt is inspected.

      - `type: optional "inference_hooks_configuration"`

        default: inference_hooks_configuration

      - `value: object`

        How Inference hooks inspect the organization's prompts. Roles excluded from
        inspection are not reflected here. The endpoint address, request headers,
        signing secret, and blocked prompt message are never included.

        - `circuit_breaker_tripped: boolean`

          Whether repeated endpoint failures have paused calls to the endpoint. While true, each prompt that would be inspected is handled as one that got no verdict, so `fail_mode` applies to it.

        - `deny_message_enabled: boolean`

          Whether the blocked prompt message is turned on. When on, the administrator's message, or a default when none is configured, is added to the error shown for a denied request.

        - `enabled: boolean`

          Whether the organization's endpoint is asked for verdicts. Prompts are inspected only while `validate_prompts` is also true. The value is false while the circuit breaker is tripped.

        - `fail_mode: "fail_closed" or "fail_open"`

          Whether a request that gets no verdict is allowed (`fail_open`) or blocked (`fail_closed`).

          - `"fail_closed"`

          - `"fail_open"`

        - `prompt_verdict_timeout_ms: number`

          The longest wait for a verdict on a prompt, in milliseconds.

        - `rbac_inclusion_enabled: boolean`

          Whether only members of selected custom roles are inspected. While true, requests not tied to a member, such as those made with an API key, are not inspected.

        - `rollout_percentage: number`

          The percentage of requests that are inspected, from 0 to 100.

        - `shadow_mode: boolean`

          Whether verdicts are only recorded. While true, requests are never blocked, regardless of `fail_mode`.

        - `validate_prompts: boolean`

          Whether prompts are inspected while `enabled` is true.

        - `validate_tool_calls: boolean`

          Whether the tool calls of an inspected request also wait for a verdict before they run. The value is false while `validate_prompts` is false.

      - `name: optional "inference_hooks_configuration"`

        default: inference_hooks_configuration
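
      A minimal sketch of how these fields appear to combine for a single prompt. The
      helper `isBlocked`, the `PromptContext` fields, and the verdict
      labels are hypothetical, and excluded roles are not modeled.

      ```typescript
      // Only the fields this sketch needs from the configuration value.
      interface HooksConfig {
        circuit_breaker_tripped: boolean;
        enabled: boolean;
        fail_mode: "fail_closed" | "fail_open";
        rbac_inclusion_enabled: boolean;
        shadow_mode: boolean;
        validate_prompts: boolean;
      }

      // Hypothetical description of one request.
      interface PromptContext {
        inRollout: boolean; // Falls within rollout_percentage.
        inSelectedRole: boolean; // False for requests not tied to a member.
        verdict: "allow" | "deny" | "none"; // "none" covers a timeout or failure.
      }

      // Hypothetical helper: returns true when the prompt would be blocked.
      function isBlocked(config: HooksConfig | undefined, prompt: PromptContext): boolean {
        if (config === undefined) return false; // Absent: no prompt is inspected.

        // enabled is false while the breaker is tripped, so that case is checked too.
        const active = config.enabled || config.circuit_breaker_tripped;
        if (!active || !config.validate_prompts) return false;

        if (!prompt.inRollout) return false;
        if (config.rbac_inclusion_enabled && !prompt.inSelectedRole) return false;
        if (config.shadow_mode) return false; // Verdicts are only recorded.

        const verdict = config.circuit_breaker_tripped ? "none" : prompt.verdict;
        if (verdict === "none") return config.fail_mode === "fail_closed";
        return verdict === "deny";
      }

      // Hypothetical sample: the breaker is tripped and the mode is fail_closed.
      const trippedConfig: HooksConfig = {
        circuit_breaker_tripped: true,
        enabled: false,
        fail_mode: "fail_closed",
        rbac_inclusion_enabled: false,
        shadow_mode: false,
        validate_prompts: true,
      };
      const samplePrompt: PromptContext = { inRollout: true, inSelectedRole: false, verdict: "allow" };
      console.log(isBlocked(trippedConfig, samplePrompt)); // true
      ```

      `enabled: false` alone does not show that prompts pass
      through, so a compliance check should read `circuit_breaker_tripped` as well.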

    - `PurviewBlockedSensitivityLabels object`

      The organization's own list of blocked Microsoft Purview sensitivity labels.
      Labels blocked for the same tenant in another way, such as by another organization,
      are not included. Where label blocking is not available, listed labels may not be
      blocked.

      - `type: optional "purview_blocked_sensitivity_labels"`

        default: purview_blocked_sensitivity_labels

      - `value: array of object`

        - `entra_tenant_id: string`

          The ID of the Microsoft Entra tenant that the label belongs to.

        - `label_id: string`

          The label's ID in Microsoft Purview.

      - `name: optional "purview_blocked_sensitivity_labels"`

        default: purview_blocked_sensitivity_labels
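
      A minimal sketch of checking whether a label is on the organization's own list,
      matching on both the tenant and the label. The helper `isListed` and the sample
      IDs are hypothetical.

      ```typescript
      interface BlockedLabel {
        entra_tenant_id: string;
        label_id: string;
      }

      // Hypothetical helper.
      function isListed(labels: BlockedLabel[], tenantId: string, labelId: string): boolean {
        return labels.some(
          (label) => label.entra_tenant_id === tenantId && label.label_id === labelId,
        );
      }

      // Hypothetical placeholder IDs.
      const sampleLabels: BlockedLabel[] = [{ entra_tenant_id: "tenant-a", label_id: "label-1" }];
      console.log(isListed(sampleLabels, "tenant-b", "label-1")); // false
      ```

      The result shows only membership in this list, not whether the label is blocked
      in practice.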

    - `VerifiedDomains object`

      The domains verified for the organization's parent organization. This setting
      is the same for every organization under that parent and is returned only to
      API keys that are not restricted to a single organization.

      - `type: optional "verified_domains"`

        default: verified_domains

      - `value: array of object`

        - `domain: string`

          The verified domain name.

        - `idp_connection_ids: array of string`

          The IDs of the identity provider (IdP) connections this domain routes single sign-on to, in the order they were added to the domain. Each ID matches an `id` in the `identity_providers` setting, and a connection can be used only while its `sso_enabled` is true. The list is empty if the domain routes to no connection.

        - `sso_claude_ai_enforced: boolean`

          Whether single sign-on is required to sign in to Claude.ai with an email address on this domain.

        - `sso_console_enforced: boolean`

          Whether single sign-on is required to sign in to the Claude Console with an email address on this domain.

      - `name: optional "verified_domains"`

        default: verified_domains

    - `IdentityProviders object`

      The IdP connections of the organization's parent organization, oldest
      first. This setting is the same for every organization under that parent and
      is returned only to API keys that are not restricted to a single organization.

      - `type: optional "identity_providers"`

        default: identity_providers

      - `value: array of object`

        - `id: string`

          Unique identifier for the IdP connection.

        - `directory_sync_enabled: boolean`

          Whether directory sync through this IdP connection is enabled.

        - `shown_at_sign_in: boolean`

          Whether the sign-in page lists this IdP connection while its single sign-on is enabled. When false, people can still sign in by starting from the identity provider.

        - `sso_enabled: boolean`

          Whether single sign-on through this IdP connection is enabled.

        - `sso_restricted_to_scim_directory_members: boolean`

          Whether sign-in with this IdP connection is limited to the people its SCIM directory lists as active. Primary owners and parent organization owners are exempt from this limit.

      - `name: optional "identity_providers"`

        default: identity_providers
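
      A minimal sketch of joining `verified_domains` to `identity_providers` to find the
      connections a domain can currently use for single sign-on. The helper
      `usableConnectionIds`, the domain, and the IDs are hypothetical.

      ```typescript
      // Only the fields this sketch needs from each setting.
      interface VerifiedDomain {
        domain: string;
        idp_connection_ids: string[];
      }

      interface IdpConnection {
        id: string;
        sso_enabled: boolean;
      }

      // Hypothetical helper: keeps the domain's order and drops connections
      // whose single sign-on is not enabled.
      function usableConnectionIds(domain: VerifiedDomain, providers: IdpConnection[]): string[] {
        return domain.idp_connection_ids.filter((id) =>
          providers.some((provider) => provider.id === id && provider.sso_enabled),
        );
      }

      // Hypothetical sample values.
      const sampleDomain: VerifiedDomain = {
        domain: "example.com",
        idp_connection_ids: ["idp-b", "idp-a"],
      };
      const sampleProviders: IdpConnection[] = [
        { id: "idp-a", sso_enabled: true },
        { id: "idp-b", sso_enabled: false },
      ];
      console.log(usableConnectionIds(sampleDomain, sampleProviders).join(", ")); // idp-a
      ```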

    - `DefaultModel object`

      The organization-wide default model. A custom role's own default replaces it for
      that role's members, and efficient mode or the model router replaces it in unified
      Chat and Cowork. Even when the default is enforced, the model and effort level that
      a member starts with can also depend on the product and on other settings. This
      setting is omitted when there is no single organization-wide default or when the
      default is not a publicly available model.

      - `type: optional "default_model"`

        default: default_model

      - `value: object`

        The model and effort level that new conversations start with.

        - `api_name: string or null`

          The API name of the default model, or null when the organization uses the model Anthropic recommends.

        - `effort_level: "high" or "low" or "max" or 2 more or null`

          The effort level set for the default model, or null when the model's own default applies.

          - `"high"`

          - `"low"`

          - `"max"`

          - `"medium"`

          - `"xhigh"`

        - `effort_level_enforced: boolean`

          Whether `effort_level` applies to new conversations that use the default model, even if the member previously chose a different level.

        - `enforced: boolean`

          Whether the default model applies to new conversations even for members who chose another model before.

      - `name: optional "default_model"`

        default: default_model
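
      A minimal sketch of how `enforced` and `effort_level_enforced` might interact with
      a member's earlier choices. It assumes that an earlier choice is kept when the
      matching flag is false, and it ignores custom roles, efficient mode, the model
      router, and product differences. The helper `startingSelection` and the model
      names are hypothetical.

      ```typescript
      type EffortLevel = "high" | "low" | "max" | "medium" | "xhigh";

      interface DefaultModelValue {
        api_name: string | null; // Null: the model Anthropic recommends.
        effort_level: EffortLevel | null; // Null: the model's own default.
        effort_level_enforced: boolean;
        enforced: boolean;
      }

      // Hypothetical pair used for both the member's earlier choice and the result.
      interface ModelSelection {
        model: string | null;
        effort: EffortLevel | null;
      }

      // Hypothetical helper. In `earlier`, null means the member made no choice.
      function startingSelection(org: DefaultModelValue, earlier: ModelSelection): ModelSelection {
        // Assumption: an earlier model choice is kept unless the default is enforced.
        const usesDefault =
          org.enforced || earlier.model === null || earlier.model === org.api_name;
        if (!usesDefault) {
          return earlier;
        }
        // Assumption: an earlier effort choice is kept unless the level is enforced.
        const useOrgEffort = org.effort_level_enforced || earlier.effort === null;
        return { model: org.api_name, effort: useOrgEffort ? org.effort_level : earlier.effort };
      }

      // Hypothetical sample values.
      const sampleDefault: DefaultModelValue = {
        api_name: "model-a",
        effort_level: "medium",
        effort_level_enforced: false,
        enforced: true,
      };
      const picked = startingSelection(sampleDefault, { model: "model-b", effort: "high" });
      console.log(picked.model, picked.effort); // model-a high
      ```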

    - `ModelAccess object`

      The organization-wide access setting for each model that is publicly available
      without separate approval. What a member can use also depends on their custom
      roles, on offers the organization redeemed, and on efficient mode and the model
      router in unified Chat and Cowork. Members who have the model router turned on can
      use some models in Chat and Cowork at any effort level, even if this setting turns
      those models off or limits their effort. Other products and features can have
      similar exceptions.

      - `type: optional "model_access"`

        default: model_access

      - `value: array of object`

        - `api_name: string`

          The API name of the model.

        - `enabled: boolean`

          Whether the model is turned on for the organization.

        - `max_effort_level: "high" or "low" or "max" or 2 more or null`

          The organization-wide limit on the effort level for the model, or null when none is set.

          - `"high"`

          - `"low"`

          - `"max"`

          - `"medium"`

          - `"xhigh"`

      - `name: optional "model_access"`

        default: model_access
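
      A minimal sketch of checking a model and effort level against the
      organization-wide setting only, without the role, offer, and router exceptions.
      The ranking `low`, `medium`, `high`, `xhigh`, `max` is an assumption, because this
      reference does not order the levels. The helper `allowedByOrganization` and the
      model names are hypothetical.

      ```typescript
      type EffortLevel = "high" | "low" | "max" | "medium" | "xhigh";

      interface ModelAccessEntry {
        api_name: string;
        enabled: boolean;
        max_effort_level: EffortLevel | null;
      }

      // Assumption: relative order of the effort levels, lowest first.
      const EFFORT_RANK: Record<EffortLevel, number> = {
        low: 0,
        medium: 1,
        high: 2,
        xhigh: 3,
        max: 4,
      };

      // Hypothetical helper: returns undefined when the model is not in the list.
      function allowedByOrganization(
        entries: ModelAccessEntry[],
        apiName: string,
        effort: EffortLevel,
      ): boolean | undefined {
        for (const entry of entries) {
          if (entry.api_name !== apiName) continue;
          if (!entry.enabled) return false;
          if (entry.max_effort_level === null) return true; // No limit is set.
          return EFFORT_RANK[effort] <= EFFORT_RANK[entry.max_effort_level];
        }
        return undefined;
      }

      // Hypothetical sample values.
      const sampleAccess: ModelAccessEntry[] = [
        { api_name: "model-a", enabled: true, max_effort_level: "high" },
        { api_name: "model-b", enabled: false, max_effort_level: null },
      ];
      console.log(allowedByOrganization(sampleAccess, "model-a", "max")); // false
      ```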