---
title: User Preferences
url: https://platform.claude.com/docs/en/api/compliance/organizations/user_preferences
---

# User Preferences

## List organization members' personal preferences

**GET** `/v1/compliance/organizations/{org_uuid}/user_preferences`

This endpoint is in beta.

List the personal preferences of an organization's current members.

Returns each member's "Instructions for Claude" and Cowork "Global
instructions" text. Both are account-level settings: the same text is
returned under every Enterprise organization the member belongs to.
A request for any other kind of organization, such as a Console
organization or one on the Team plan, returns a 404.

Members are listed in the order they joined the organization, oldest
first; use `limit` and `page` to paginate. A page may hold fewer than
`limit` rows, or none at all, without being the last page, because the
server bounds the work it does per request. Follow `next_page` until it
is `null`.
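
A minimal sketch of that pagination rule, assuming `curl` and `jq` are installed and that `ORG_UUID` and `ANTHROPIC_COMPLIANCE_API_KEY` are set in the environment. The function name `list_user_preferences` is hypothetical, and resending `limit` alongside `page` on every request is an assumption.

```bash
# Hypothetical helper: print one compact JSON object per member, across all pages.
# Assumes curl and jq are installed and that ORG_UUID and
# ANTHROPIC_COMPLIANCE_API_KEY are set.
list_user_preferences() {
  local url="https://api.anthropic.com/v1/compliance/organizations/$ORG_UUID/user_preferences"
  local page=""
  local body
  while :; do
    # Assumption: the same `limit` is resent with every page request.
    set -- --data-urlencode "limit=100"
    if [ -n "$page" ]; then
      # The token is opaque, so it is URL-encoded and passed back unchanged.
      set -- "$@" --data-urlencode "page=$page"
    fi

    # -G moves the encoded data into the query string; -f fails on HTTP errors.
    body=$(curl -fsS -G "$url" "$@" \
      -H 'anthropic-version: 2026-10-21' \
      -H "Authorization: Bearer $ANTHROPIC_COMPLIANCE_API_KEY") || return 1

    # An empty `data` array prints nothing and does not end the loop.
    printf '%s\n' "$body" | jq -c '.data[]'

    # Stop only when `next_page` is null.
    page=$(printf '%s\n' "$body" | jq -r '.next_page // empty')
    [ -n "$page" ] || break
  done
}
```

For example, `list_user_preferences > preferences.jsonl` would collect every listed member into one file. The loop deliberately ignores the row count, since stopping at a short or empty page could skip members.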

Both values are withheld for a member whose personal account was subject
to a domain claim and who either chose to start fresh or did not respond
to the claim by its deadline. Text the member saved afterward is withheld
too, and the member is treated as having set neither value. The same
applies to a member who started moving their account's data into an
organization before September 1, 2026 (UTC), even if the move didn't
finish.

### Path parameters

- `org_uuid: string`

  The organization's UUID

### Query parameters

- `include_unset: optional boolean`

  When true, list every current member, with `null` for each value they have not set. By default only members with at least one value set are listed.

  default: false

- `limit: optional number`

  Maximum results (default: 20, max: 100)

  default: 20, minimum: 1, maximum: 100

- `page: optional string`

  Opaque pagination token from a previous response's `next_page` field. Pass this to retrieve the next page of results. Clients should treat this value as an opaque string and not attempt to parse or interpret its contents, as the format may change without notice.

- `"user_ids[]": optional array of string`

  Restrict the list to these users (max 10 per request). An entry that does not name a current member of the organization matches nothing. Omit to list every eligible member. Enumerate IDs via `GET /v1/compliance/organizations/{org_uuid}/users`.

  maxItems: 10
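
Because `user_ids[]` accepts at most 10 entries, a longer list has to be split across requests. A minimal sketch, assuming the array is sent as a repeated `user_ids[]` key (with the brackets percent-encoded), that user IDs contain only URL-safe characters, and that `ORG_UUID` and `ANTHROPIC_COMPLIANCE_API_KEY` are set. Both function names are hypothetical.

```bash
# Hypothetical helper: print one query string per batch of up to 10 user IDs.
# Assumptions: the array is a repeated `user_ids[]` key (%5B%5D encodes "[]"),
# and the IDs need no further URL encoding.
user_id_queries() {
  local query
  local count
  while [ "$#" -gt 0 ]; do
    # include_unset=true keeps members who have set neither value.
    query="include_unset=true"
    count=0
    while [ "$#" -gt 0 ] && [ "$count" -lt 10 ]; do
      query="$query&user_ids%5B%5D=$1"
      shift
      count=$((count + 1))
    done
    printf '%s\n' "$query"
  done
}

# Hypothetical helper: request the first page of results for each batch.
# Assumes ORG_UUID and ANTHROPIC_COMPLIANCE_API_KEY are set.
fetch_first_pages() {
  user_id_queries "$@" | while IFS= read -r query; do
    curl -fsS "https://api.anthropic.com/v1/compliance/organizations/$ORG_UUID/user_preferences?$query" \
      -H 'anthropic-version: 2026-10-21' \
      -H "Authorization: Bearer $ANTHROPIC_COMPLIANCE_API_KEY" || return 1
    echo
  done
}

user_id_queries user_a user_b
# include_unset=true&user_ids%5B%5D=user_a&user_ids%5B%5D=user_b
```

Each batch can still span more than one page, so a complete client would follow `next_page` for every batch. With `include_unset=true`, an ID that is absent after the last page should be one that does not name a current member.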

### Headers

- `"anthropic-version": string`

  The version of the Claude API to use. Send an available version on every request. A request that sends any other value, including an empty one, returns a 400 error. This endpoint treats a request that omits this header as version `2023-06-01`; some other Compliance API endpoints return a 400 error instead.

  See [API versions](https://platform.claude.com/docs/en/api/versioning?sdk=http) for the available versions.

- `"x-api-key": optional string`
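
`curl` drops a header that has nothing after the colon, so an empty version variable would omit `anthropic-version` entirely and fall back to `2023-06-01` instead of failing. A minimal sketch that guards against this and reports the documented error statuses, assuming `ORG_UUID` and `ANTHROPIC_COMPLIANCE_API_KEY` are set. The `ANTHROPIC_VERSION` variable, the function name, and the messages are hypothetical.

```bash
# Hypothetical helper: send one small request with an explicit API version
# and describe the resulting status code.
# Assumes ORG_UUID and ANTHROPIC_COMPLIANCE_API_KEY are set;
# ANTHROPIC_VERSION is a hypothetical variable name.
check_preferences_access() {
  local code
  if [ -z "${ANTHROPIC_VERSION:-}" ]; then
    # Refuse to send the request rather than let curl drop the empty header.
    echo "ANTHROPIC_VERSION is not set" >&2
    return 2
  fi

  # Discard the body and capture only the HTTP status code.
  code=$(curl -sS -o /dev/null -w '%{http_code}' \
    "https://api.anthropic.com/v1/compliance/organizations/$ORG_UUID/user_preferences?limit=1" \
    -H "anthropic-version: $ANTHROPIC_VERSION" \
    -H "Authorization: Bearer $ANTHROPIC_COMPLIANCE_API_KEY") || return 1

  case "$code" in
    200) echo "ok" ;;
    400) echo "400: check that $ANTHROPIC_VERSION is an available version"; return 1 ;;
    404) echo "404: check that the organization is an Enterprise organization"; return 1 ;;
    *)   echo "unexpected status $code"; return 1 ;;
  esac
}
```

The messages point at the causes described on this page; either status may have other causes as well.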

### Returns

- `data: array of object`

  Current organization members in the order they joined the organization, oldest first. By default, only members with at least one value set are listed; with `include_unset=true`, every current member is listed.

  - `conversation_preferences: string or null`

    The member's "Instructions for Claude" text from their personal settings, with leading and trailing whitespace removed. This field is `null` if the member hasn't set the text or has cleared it. The field is also `null` if the API withholds the text after a domain claim or an account move.

  - `cowork_global_instructions: string or null`

    The member's "Global instructions" text for Cowork, Claude's desktop agent, with leading and trailing whitespace removed. This field is `null` if the member hasn't set the text or has cleared it. The field is also `null` if the API withholds the text after a domain claim or an account move.

  - `user: object`

    The organization member.

    - `id: string`

      User identifier

    - `email_address: string`

      User's current email address

- `has_more: boolean`

  Whether there is a further page to request. A page can hold fewer records than `limit`, or none, and still have more: the server bounds the work it does per request.

- `next_page: string or null`

  Token to retrieve the next page. Pass it as the `page` parameter in your next request. The value is `null` on the last page.
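
A `null` value can mean the text was never set, was cleared, or is withheld, and none of the fields above distinguishes these cases. A minimal sketch that summarizes one response page without overstating what `null` means, assuming `jq` is installed. The function name and the `set` / `unset_or_withheld` labels are hypothetical.

```bash
# Hypothetical helper: read one response page on stdin and print a
# tab-separated row per member: email, conversation state, Cowork state.
# Assumes jq is installed; the state labels are illustrative only.
summarize_preferences() {
  jq -r '
    # null covers "never set", "cleared", and "withheld" alike.
    def describe: if . == null then "unset_or_withheld" else "set" end;
    .data[]
    | [ .user.email_address,
        (.conversation_preferences | describe),
        (.cowork_global_instructions | describe) ]
    | @tsv
  '
}
```

For example, `summarize_preferences < page.json` prints one row per member in a saved response. Rows where both columns read `unset_or_withheld` should appear only when the request used `include_unset=true`.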

### Example

```bash
curl "https://api.anthropic.com/v1/compliance/organizations/$ORG_UUID/user_preferences" \
    -H 'anthropic-version: 2026-10-21' \
    -H "Authorization: Bearer $ANTHROPIC_COMPLIANCE_API_KEY"
```

#### Response (200)

```json
{
  "data": [
    {
      "conversation_preferences": "Always answer in British English.",
      "cowork_global_instructions": "Prefer short status updates.",
      "user": {
        "id": "user_01WxYzAbCdEfGhJkMnPqRsTu",
        "email_address": "jane.doe@example.com"
      }
    }
  ],
  "has_more": true,
  "next_page": "cGFnZV90b2tlbl9leGFtcGxlXzE3MzQ1Njc4OTA="
}
```

## Domain types

### User Preference List Response

- `UserPreferenceListResponse object`

  The personal preferences a member of the organization has written in their settings.

  - `conversation_preferences: string or null`

    The member's "Instructions for Claude" text from their personal settings, with leading and trailing whitespace removed. This field is `null` if the member hasn't set the text or has cleared it. The field is also `null` if the API withholds the text after a domain claim or an account move.

  - `cowork_global_instructions: string or null`

    The member's "Global instructions" text for Cowork, Claude's desktop agent, with leading and trailing whitespace removed. This field is `null` if the member hasn't set the text or has cleared it. The field is also `null` if the API withholds the text after a domain claim or an account move.

  - `user: object`

    The organization member.

    - `id: string`

      User identifier

    - `email_address: string`

      User's current email address