---
title: Users
url: https://platform.claude.com/docs/en/api/compliance/organizations/users
---

# Users

## List organization users

**GET** `/v1/compliance/organizations/{org_uuid}/users`

List the users who are currently members of an organization.

### Path parameters

- `org_uuid: string`

  The organization UUID

### Query parameters

- `limit: optional number`

  Maximum results (default: 500, max: 1000)

  default: 500, minimum: 1, maximum: 1000

- `page: optional string`

  Pagination token from a previous response's `next_page` field. Pass it to retrieve the next page of results. Treat the value as an opaque string and do not parse or interpret it, because the format may change without notice.
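
A minimal sketch of sending these two query parameters, assuming the base URL, headers, and environment variables (`ORG_UUID`, `ANTHROPIC_COMPLIANCE_API_KEY`) from this page's request example. The function name `fetch_users_page` is hypothetical, and the client-side range check is an illustrative choice rather than something the API requires.

```bash
# Hypothetical helper: fetch one page of users.
# Usage: fetch_users_page LIMIT [PAGE_TOKEN]
fetch_users_page() {
    local limit="$1"
    local page="${2:-}"

    # Illustrative check: accept only integers in the documented range 1 to 1000.
    case "$limit" in
        '' | *[!0-9]*) echo "limit must be an integer" >&2; return 2 ;;
    esac
    if [ "$limit" -lt 1 ] || [ "$limit" -gt 1000 ]; then
        echo "limit must be between 1 and 1000" >&2
        return 2
    fi

    # Collect the query parameters; add `page` only when a token was given.
    set -- --data-urlencode "limit=$limit"
    if [ -n "$page" ]; then
        set -- "$@" --data-urlencode "page=$page"
    fi

    # -G appends the --data-urlencode values to the URL as a GET query string.
    # Assumption: URL and headers match this page's request example.
    curl -sS -G "https://api.anthropic.com/v1/compliance/organizations/$ORG_UUID/users" \
        -H 'anthropic-version: 2026-10-21' \
        -H "Authorization: Bearer $ANTHROPIC_COMPLIANCE_API_KEY" \
        "$@"
}
```

`--data-urlencode` percent-encodes the token without inspecting it, which matters because a token can contain reserved characters such as the trailing `=` in the sample response.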

### Headers

- `"anthropic-version": string`

  The version of the Claude API to use. Send an available version on every request. A request that sends any other value, including an empty one, returns a 400 error. This endpoint treats a request that omits this header as version `2023-06-01`; some other Compliance API endpoints return a 400 error instead.

  See [API versions](https://platform.claude.com/docs/en/api/versioning?sdk=http) for the available versions.

- `"x-api-key": optional string`
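
A minimal sketch of probing whether an `anthropic-version` value is accepted, assuming the base URL, bearer token, and environment variables from this page's request example. The function name `check_api_version` is hypothetical, and attributing a 400 response to the version header is an assumption, since other request errors could produce the same status.

```bash
# Hypothetical helper: report whether the endpoint accepts a version string.
# Usage: check_api_version VERSION
check_api_version() {
    local version="${1:-}"
    local http_code

    # curl omits a -H header whose value is blank, so refuse an empty version.
    if [ -z "$version" ]; then
        echo "version must not be empty" >&2
        return 2
    fi

    # Request a single record, discard the body, and keep only the status code.
    http_code=$(curl -sS -o /dev/null -w '%{http_code}' -G \
        "https://api.anthropic.com/v1/compliance/organizations/$ORG_UUID/users" \
        --data-urlencode 'limit=1' \
        -H "anthropic-version: $version" \
        -H "Authorization: Bearer $ANTHROPIC_COMPLIANCE_API_KEY") || return 1

    case "$http_code" in
        200) echo "accepted" ;;
        # Assumption: the 400 is caused by the version value.
        400) echo "rejected"; return 1 ;;
        *) echo "unexpected status $http_code" >&2; return 1 ;;
    esac
}
```

The empty-value guard matters because an unset shell variable would make `curl` drop the header, and this endpoint would then fall back to `2023-06-01` without reporting an error.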

### Returns

- `data: array of object`

  Current organization members, sorted by the date they joined the organization in ascending order

  - `id: string`

    User identifier (tagged ID)

  - `created_at: string`

    User account creation timestamp

    format: date-time

  - `email: string`

    User's current email address

  - `full_name: string`

    User's current full name

  - `organization_role: "admin" or "billing" or "claude_code_user" or 8 more`

    User's built-in role within the organization. This is distinct from any custom RBAC roles that may also be assigned.

    - `"admin"`

    - `"billing"`

    - `"claude_code_user"`

    - `"developer"`

    - `"managed"`

    - `"membership_admin"`

    - `"owner"`

    - `"parent_org_admin"`

    - `"parent_org_owner"`

    - `"primary_owner"`

    - `"user"`

- `has_more: boolean`

  Whether more records exist beyond the current result set

- `next_page: string or null`

  Token to retrieve the next page. Pass it as the `page` query parameter in your next request.
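
The `has_more` and `next_page` fields can drive a pagination loop. A minimal sketch, assuming `jq` is installed and reusing the base URL, headers, and environment variables from this page's request example; the function name `list_all_users` is hypothetical, and retries and rate-limit handling are left out.

```bash
# Hypothetical helper: print every member as one compact JSON object per line.
# Assumption: jq is available on PATH.
list_all_users() {
    local page=""
    local body

    while :; do
        # The first request carries no token; later requests pass it unchanged.
        if [ -n "$page" ]; then
            set -- --data-urlencode "page=$page"
        else
            set --
        fi

        # -f makes curl exit with a nonzero status on HTTP error responses.
        body=$(curl -fsS -G \
            "https://api.anthropic.com/v1/compliance/organizations/$ORG_UUID/users" \
            -H 'anthropic-version: 2026-10-21' \
            -H "Authorization: Bearer $ANTHROPIC_COMPLIANCE_API_KEY" \
            --data-urlencode 'limit=1000' \
            "$@") || return 1

        printf '%s\n' "$body" | jq -c '.data[]'

        # Yields an empty string when has_more is false or next_page is null.
        page=$(printf '%s\n' "$body" |
            jq -r 'if .has_more then (.next_page // empty) else empty end')
        [ -n "$page" ] || break
    done
}
```

Checking both fields keeps the loop from sending the literal string `null` as a `page` value. For example, `list_all_users > users.jsonl` collects the full membership into one file.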

### Example

```bash
curl "https://api.anthropic.com/v1/compliance/organizations/$ORG_UUID/users" \
    -H 'anthropic-version: 2026-10-21' \
    -H "Authorization: Bearer $ANTHROPIC_COMPLIANCE_API_KEY"
```

#### Response (200)

```json
{
  "data": [
    {
      "id": "user_01WxYzAbCdEfGhJkMnPqRsTu",
      "created_at": "2025-03-12T18:22:41.123456Z",
      "email": "jane.doe@example.com",
      "full_name": "Jane Doe",
      "organization_role": "admin"
    }
  ],
  "has_more": true,
  "next_page": "cGFnZV90b2tlbl9leGFtcGxlXzE3MzQ1Njc4OTA="
}
```
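
One way to consume a response of this shape is to tally members by `organization_role`. A minimal sketch, assuming `jq` is installed; the function name `count_by_role` is hypothetical, and it covers only the single page it receives on standard input.

```bash
# Hypothetical helper: read one response body on stdin and print
# "<role><TAB><count>" for each organization_role present in `data`.
# Assumption: jq is available on PATH.
count_by_role() {
    jq -r '.data
        | group_by(.organization_role)
        | .[]
        | "\(.[0].organization_role)\t\(length)"'
}
```

Piping the sample response above into `count_by_role` prints a single line containing `admin`, a tab, and `1`.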

## Domain types

### User List Response

- `UserListResponse object`

  Information about an organization member, as returned in compliance responses.

  - `id: string`

    User identifier (tagged ID)

  - `created_at: string`

    User account creation timestamp

    format: date-time

  - `email: string`

    User's current email address

  - `full_name: string`

    User's current full name

  - `organization_role: "admin" or "billing" or "claude_code_user" or 8 more`

    User's built-in role within the organization. This is distinct from any custom RBAC roles that may also be assigned.

    - `"admin"`

    - `"billing"`

    - `"claude_code_user"`

    - `"developer"`

    - `"managed"`

    - `"membership_admin"`

    - `"owner"`

    - `"parent_org_admin"`

    - `"parent_org_owner"`

    - `"primary_owner"`

    - `"user"`
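
A minimal sketch of checking a record against the fields and roles listed above, assuming `jq` 1.6 or later (for `IN`). The function name `is_user_record` is hypothetical, and the check confirms only types and role membership; it does not validate the `date-time` format of `created_at`.

```bash
# Hypothetical helper: read one JSON object on stdin and exit 0 only when
# it matches the documented UserListResponse shape.
# Assumption: jq 1.6+ is available on PATH.
is_user_record() {
    # -e makes jq exit nonzero when the result is false or null.
    jq -e '
        ([.id, .created_at, .email, .full_name] | all(type == "string"))
        and (.organization_role | IN(
            "admin", "billing", "claude_code_user", "developer", "managed",
            "membership_admin", "owner", "parent_org_admin",
            "parent_org_owner", "primary_owner", "user"))
    ' >/dev/null
}
```

A client might log records that fail this check instead of rejecting them, so that a role value not on this list does not stop processing.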